Claude Sonnet 4 now supports 1M tokens of context

Claude Sonnet 4 now supports up to 1 million tokens of context—a 5x increase that lets you process entire codebases, synthesize extensive document sets, and build agents that maintain coherence across hundreds of tool calls.

  • Product: Claude apps
  • Date: August 12, 2025
  • Reading time: 4 min

Update: Now available on Google Cloud's Vertex AI (Aug 26, 2025)

Claude Sonnet 4 now supports up to 1 million tokens of context on the Anthropic API. This 5x increase lets you process an entire codebase of over 75,000 lines of code, or dozens of research papers, in a single request.

Long context support for Sonnet 4 is now in public beta natively on the Claude Developer Platform, as well as in Amazon Bedrock and on Google Cloud’s Vertex AI.

Longer context, more use cases

With longer context, developers can run more comprehensive and data-intensive use cases with Claude, including:

  • Large-scale code analysis: Load entire codebases, including source files, tests, and documentation. Claude can understand project architecture, identify cross-file dependencies, and suggest improvements that account for the complete system design.
  • Document synthesis: Process extensive document sets like legal contracts, research papers, or technical specifications. Analyze relationships across hundreds of documents while maintaining full context.
  • Context-aware agents: Build agents that maintain context across hundreds of tool calls and multi-step workflows. Include complete API documentation, tool definitions, and interaction histories without losing coherence.
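
For the code analysis case, the first step is packing a repository into one prompt and checking that it is likely to fit. Here is a minimal sketch. The helper names, file suffixes, file separator format, and reserved token budget are hypothetical, and the four-characters-per-token ratio is a rough assumption rather than Claude's tokenizer.

```python
from pathlib import Path

CONTEXT_LIMIT = 1_000_000  # 1M token context window
CHARS_PER_TOKEN = 4        # assumption: rough heuristic, not a real tokenizer


def pack_codebase(root, suffixes=(".py", ".md")):
    """Hypothetical helper: join matching files into one labeled prompt."""
    root = Path(root)
    parts = []
    for path in sorted(root.rglob("*")):  # sorted for a stable file order
        if path.is_file() and path.suffix in suffixes:
            name = path.relative_to(root).as_posix()
            text = path.read_text(encoding="utf-8", errors="replace")
            # Label each file with its path so cross-file links stay visible.
            parts.append(f"=== {name} ===\n{text}")
    return "\n\n".join(parts)


def fits_in_context(prompt, reserve=10_000):
    """Hypothetical helper: estimate fit, leaving room for the reply."""
    estimated_tokens = len(prompt) // CHARS_PER_TOKEN
    return estimated_tokens + reserve <= CONTEXT_LIMIT
```

For example, fits_in_context(pack_codebase("my-repo")) gives a quick yes or no for a hypothetical my-repo directory. Source code may tokenize more densely than this estimate suggests, so treat results near the limit with caution.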

API pricing

To account for increased computational requirements, pricing is higher for prompts over 200K tokens:

Claude Sonnet 4 pricing on the Anthropic API

Prompt size        Input        Output
Prompts ≤ 200K     $3 / MTok    $15 / MTok
Prompts > 200K     $6 / MTok    $22.50 / MTok
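
To see how these rates translate into per-request cost, here is a minimal sketch. It reads MTok as one million tokens and assumes that once a prompt exceeds 200K tokens, the higher rates apply to the whole request rather than only to the tokens past the threshold. The function name and token counts are hypothetical.

```python
THRESHOLD = 200_000             # prompt size where pricing changes
STANDARD_RATES = (3.00, 15.00)  # USD per MTok (input, output), <= 200K
LONG_RATES = (6.00, 22.50)      # USD per MTok (input, output), > 200K


def request_cost(input_tokens, output_tokens):
    """Hypothetical helper: estimate the USD cost of one request."""
    # Assumption: the prompt size selects one rate pair for all tokens.
    rates = LONG_RATES if input_tokens > THRESHOLD else STANDARD_RATES
    input_rate, output_rate = rates
    total = input_tokens * input_rate + output_tokens * output_rate
    return total / 1_000_000


print(f"{request_cost(150_000, 4_000):.2f}")  # 0.51
print(f"{request_cost(800_000, 4_000):.2f}")  # 4.89
```

Under that assumption, cost jumps at the threshold, so trimming a prompt that is only slightly over 200K tokens can roughly halve its input cost.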

Combining long context with prompt caching can reduce latency and costs for Claude Sonnet 4. The 1M context window can also be used with batch processing for an additional 50% cost savings.
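
One way to use both features is to mark a large shared document set as a cacheable prefix and ask several questions about it in a batch. This sketch only builds the request entries and sends nothing. The model ID and the field names (custom_id, params, cache_control) are assumptions to check against the documentation, and the function name is hypothetical.

```python
MODEL = "claude-sonnet-4-20250514"  # assumption: verify the current model ID


def build_batch_requests(corpus, questions):
    """Hypothetical helper: one batch entry per question, same corpus."""
    # Assumption: cache_control marks this block as a cacheable prefix.
    shared_prefix = {
        "type": "text",
        "text": corpus,
        "cache_control": {"type": "ephemeral"},
    }
    return [
        {
            "custom_id": f"question-{i}",  # matches results to questions
            "params": {
                "model": MODEL,
                "max_tokens": 1024,
                "system": [shared_prefix],  # identical in every entry
                "messages": [{"role": "user", "content": question}],
            },
        }
        for i, question in enumerate(questions)
    ]
```

The corpus comes first and stays identical across entries because only a repeated prefix can be reused, though cache hits within a batch may not be guaranteed. Assuming the 50% batch savings applies to the long context rates, 800K uncached input tokens at $6 / MTok would drop from $4.80 to $2.40.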

Customer spotlight: Bolt.new

Bolt.new transforms web development by integrating Claude into its browser-based development platform.

"Claude Sonnet 4 remains our go-to model for code generation workflows, consistently outperforming other leading models in production. With the 1M context window, developers can now work on significantly larger projects while maintaining the high accuracy we need for real-world coding," said Eric Simons, CEO and Co-founder of Bolt.new.

Customer spotlight: iGent AI

London-based iGent AI is advancing the field of software development with Maestro, an AI partner that transforms conversations into executable code.

"What was once impossible is now reality: Claude Sonnet 4 with 1M token context has supercharged autonomous capabilities in Maestro, our software engineering agent at iGent AI. This leap unlocks true production-scale engineering—multi-day sessions on real-world codebases—establishing a new paradigm in agentic software engineering," said Sean Ward, CEO and Co-founder of iGent AI.

Get started

Long context support for Sonnet 4 is now in public beta on the Claude Developer Platform for customers with Tier 4 and custom rate limits, with broader availability rolling out over the coming weeks. Long context is also available in Amazon Bedrock and on Google Cloud's Vertex AI. We’re also exploring how to bring long context to other Claude products.
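
As a starting point, here is a minimal sketch of opting in to the beta over plain HTTP. The endpoint URL, header names, beta flag value, model ID, and response shape are all assumptions to verify against the documentation, and both function names are hypothetical.

```python
import json
import urllib.request

API_URL = "https://api.anthropic.com/v1/messages"  # assumption
MODEL = "claude-sonnet-4-20250514"                 # assumption
BETA_FLAG = "context-1m-2025-08-07"                # assumption


def build_request(prompt, api_key):
    """Hypothetical helper: build a request that opts in to 1M context."""
    body = {
        "model": MODEL,
        "max_tokens": 1024,
        "messages": [{"role": "user", "content": prompt}],
    }
    return urllib.request.Request(
        API_URL,
        data=json.dumps(body).encode("utf-8"),
        headers={
            "content-type": "application/json",
            "x-api-key": api_key,
            "anthropic-version": "2026-10-21",
            "anthropic-beta": BETA_FLAG,        # opts in to the beta
        },
        method="POST",
    )


def ask(prompt, api_key):
    """Hypothetical helper: send the request and join the text blocks."""
    request = build_request(prompt, api_key)
    # A generous timeout, since very long prompts take longer to process.
    with urllib.request.urlopen(request, timeout=600) as response:
        reply = json.load(response)
    return "".join(b["text"] for b in reply["content"] if b["type"] == "text")
```

Calling ask(prompt, api_key) with a long prompt would require an account that meets the rate limit requirements for the beta.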

To learn more about Sonnet 4 and the 1M context window, see our documentation and pricing page.
