1M context is now generally available for Opus 4.6 and Sonnet 4.6
Standard pricing now applies across the full 1M window for both models, with no long-context premium. Media limits expand to 600 images or PDF pages per request.
Claude Opus 4.6 and Sonnet 4.6 now include the full 1M context window at standard pricing on the Claude Platform: $5/$25 per million input/output tokens for Opus 4.6 and $3/$15 for Sonnet 4.6. There's no multiplier, so a 900K-token request is billed at the same per-token rate as a 9K one.
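To make the flat rate concrete, here is a minimal sketch of the arithmetic. It reads each price pair as input/output dollars per million tokens and ignores any other billing adjustments. The request_cost helper and the dictionary keys are hypothetical names for illustration, not part of any SDK.

```python
from decimal import Decimal

# (input, output) USD per million tokens. Keys are illustrative labels, not API model IDs.
PRICES = {
    "opus-4.6": (Decimal("5"), Decimal("25")),
    "sonnet-4.6": (Decimal("3"), Decimal("15")),
}


def request_cost(model: str, input_tokens: int, output_tokens: int = 0) -> Decimal:
    """Hypothetical helper: linear cost with no long-context tier."""
    input_rate, output_rate = PRICES[model]
    return (input_tokens * input_rate + output_tokens * output_rate) / 1_000_000


small = request_cost("opus-4.6", 9_000)
large = request_cost("opus-4.6", 900_000)
print(small)  # 0.045
print(large)  # 4.5
```

With no length threshold in the formula, 100x the input tokens costs exactly 100x as much.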
What's new with general availability:
- One price, full context window. No long-context premium.
- Full rate limits at every context length. Your standard account throughput applies across the entire window.
- 6x the media per request. Up to 600 images or PDF pages, up from 100. Available today natively on the Claude Platform and through Microsoft Foundry and Google Cloud’s Vertex AI.
- No beta header required. Requests over 200K tokens work automatically. If you're already sending the beta header, it's ignored, so no code changes are required.
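The last two points can be sketched as a request builder that sends no beta header and checks the 600-item media limit on the client side. The build_request helper is hypothetical.

```python
import base64
import json
import urllib.request

API_URL = "https://api.anthropic.com/v1/messages"
API_VERSION = "2026-10-21"
MODEL = "claude-opus-4-6"
MAX_MEDIA = 600  # images or PDF pages per request


def build_request(api_key, prompt, png_images=()):
    """Hypothetical helper: builds the HTTP request but does not send it."""
    if len(png_images) > MAX_MEDIA:
        raise ValueError(f"at most {MAX_MEDIA} media items per request")

    # Payload shape: one base64 block per image, then the text prompt.
    content = [
        {
            "type": "image",
            "source": {
                "type": "base64",
                "media_type": "image/png",
                "data": base64.b64encode(image).decode("ascii"),
            },
        }
        for image in png_images
    ]
    content.append({"type": "text", "text": prompt})

    body = {
        "model": MODEL,
        "max_tokens": 1024,
        "messages": [{"role": "user", "content": content}],
    }
    # No beta header is set, regardless of prompt length.
    headers = {
        "x-api-key": api_key,
        "anthropic-version": API_VERSION,
        "content-type": "application/json",
    }
    return urllib.request.Request(
        API_URL, data=json.dumps(body).encode("utf-8"), headers=headers, method="POST"
    )


request = build_request("YOUR_API_KEY", "Summarize this material.")
```

Passing the result to urllib.request.urlopen with a real key would send it. Other limits, such as total request size, may still apply and are not modeled here.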
1M context, which previously required extra usage, is now included in Claude Code for Max, Ultra, Team, and Enterprise users with Opus 4.6. Opus 4.6 sessions can use the full window automatically, which means fewer compactions and more of the conversation kept intact.
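A toy model shows why a larger window means fewer compactions. This is not Claude Code's actual compaction logic: the 90% trigger, the 20K-token summary, the turn sizes, and the count_compactions helper are all hypothetical values chosen for illustration.

```python
def count_compactions(turns, window, trigger_pct=90, summary_tokens=20_000):
    """Hypothetical model: collapse history to a fixed-size summary near the limit."""
    limit = window * trigger_pct // 100  # assumed trigger point, in tokens
    used = 0
    compactions = 0
    for turn_tokens in turns:
        if used + turn_tokens > limit:
            # Earlier turns are replaced by a lossy summary.
            used = summary_tokens
            compactions += 1
        used += turn_tokens
    return compactions


session = [20_000] * 40  # hypothetical session: 800K tokens in total
print(count_compactions(session, 200_000))    # 4
print(count_compactions(session, 1_000_000))  # 0
```

Under these assumptions, the same session is summarized four times in a 200K window and never in a 1M window.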
Long context that holds up
A million tokens of context only matters if the model can recall the right details and reason across them. Opus 4.6 scores 78.3% on MRCR v2, a long-context retrieval benchmark, the highest score among frontier models at that context length.

That means you can load an entire codebase, thousands of pages of contracts, or the full trace of a long-running agent (tool calls, observations, intermediate reasoning) and use it directly. The extra engineering, lossy summarization, and context clearing that long-context work previously required are no longer needed. The full conversation stays intact.
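For the codebase case, a minimal sketch is to concatenate the files into one prompt and check that it fits. The four-characters-per-token ratio is a rough heuristic rather than Claude's tokenizer, and the 32K reserve, file filter, path markers, and helper names are hypothetical.

```python
import math
import tempfile
from pathlib import Path

WINDOW = 1_000_000
CHARS_PER_TOKEN = 4  # assumption: rough heuristic, not a real tokenizer


def pack_directory(root, suffixes=(".py", ".md")):
    """Hypothetical helper: join matching files, each labeled with its relative path."""
    parts = []
    for path in sorted(root.rglob("*")):
        if path.is_file() and path.suffix in suffixes:
            text = path.read_text(encoding="utf-8", errors="replace")
            parts.append(f"### {path.relative_to(root).as_posix()}\n{text}")
    return "\n\n".join(parts)


def fits_in_window(text, reserve=32_000):
    """Hypothetical check that leaves `reserve` tokens for instructions and output."""
    return math.ceil(len(text) / CHARS_PER_TOKEN) + reserve <= WINDOW


# Demo on a throwaway directory standing in for a real repository.
with tempfile.TemporaryDirectory() as tmp:
    repo = Path(tmp)
    (repo / "app.py").write_text("print('hi')", encoding="utf-8")
    (repo / "logo.bin").write_bytes(b"\x00")  # skipped: suffix not in the filter
    prompt = pack_directory(repo)

print(fits_in_window(prompt))  # True
```

Labeling each file with its path lets the model relate code across files. Near the limit, an exact token count is safer than the estimate.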
“Claude Code can burn 100K+ tokens searching Datadog, Braintrust, databases, and source code. Then compaction kicks in. Details vanish. You're debugging in circles. With 1M context, I search, re-search, aggregate edge cases, and propose fixes — all in one window.”
“Before Opus 4.6's 1M context window, we had to compact context as soon as users loaded large PDFs, datasets, or images — losing fidelity on exactly the work that mattered most. We've seen a 15% decrease in compaction events. Now our agents hold it all and run for hours without forgetting what they read on page one.”
“Opus 4.6 with 1M context window made our Devin Review agent significantly more effective. Large diffs didn't fit in a 200K context window so the agent had to chunk context, leading to more passes and loss of cross-file dependencies. With 1M context, we feed the full diff and get higher-quality reviews out of a simpler, more token-efficient harness.”
“Eve defaults to 1M context because plaintiff attorneys' hardest problems demand it. Whether it's cross-referencing a 400-page deposition transcript or surfacing key connections across an entire case file, the expanded context window lets us deliver materially higher-quality answers than before.”
“Scientific discovery requires reasoning across research literature, mathematical frameworks, databases, and simulation code simultaneously. Claude Opus 4.6’s 1M context and expanded media limits let our agentic systems synthesize hundreds of papers, proofs, and codebases in a single pass, helping us dramatically accelerate fundamental and applied physics research.”

“With Claude's 1M context, an in-house lawyer can bring five turns of a 100-page partnership agreement into one session and finally see the full arc of a negotiation. No more toggling between versions or losing track of what changed three rounds ago.”
“Large-scale production systems have endless context, and production incidents can get very complex. With Claude's 1M context window, we are able to keep every entity, signal, and working theory in view from first alert to remediation without having to repeatedly compact or compromise the nuances of these systems.”
“We raised our Opus context window from 200k to 500k and the agent runs more efficiently — it actually uses fewer tokens overall. Less overhead, more focus on the goal at hand.”
“Real-world spreadsheet tasks require deep research and complex multi-step plans. Claude's 1M context window lets us maintain task adherence and attention to detail.”
Getting started
1M context is available today natively on the Claude Platform and through Amazon Bedrock, Google Cloud’s Vertex AI, and Microsoft Foundry. Claude Code Max, Ultra, Team, and Enterprise users on Opus 4.6 get 1M context by default.
See our documentation and pricing for details.