A field guide to Claude Fable 5: Finding your unknowns

  • Product: Claude Code
  • Date: July 6, 2026
  • Reading time: 2 min

When working with Claude Code, I’m often reminded of the difference between the map and the territory.

The map, a representation of the work to be done, is what I give Claude: my prompts, skills, and context. The territory is where the work needs to happen: the codebase, the real world, and their actual constraints.

The difference between the map and the territory is what I call unknowns. When Claude runs into an unknown, it needs to make a decision based on its best guess of what I want. The more work being done, the more unknowns Claude might run into.

Claude Fable is the first model where I find the quality of the work is bottlenecked by my ability to clarify its unknowns.

Importantly, planning ahead isn’t always enough. You can find unknowns deep in implementation, or your unknowns may reveal that you should be solving the problem in a different way altogether.

I’ve found that working with Fable is an iterative process of discovering my unknowns before, during, and after implementation.

Knowing your unknowns

What are your unknowns? When I come to Claude with a problem, I tend to break it down into four categories:

  • Known Knowns: This is essentially what is in my prompt. What do I tell the agent that I want?
  • Known Unknowns: What do I know I haven’t figured out yet?
  • Unknown Knowns: What's so obvious I’d never write it down, but would recognize it if I saw it?
  • Unknown Unknowns: What haven't I considered at all? What knowledge am I not aware of? Do I know how good something can be?
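
One way to read these four categories is as two yes/no questions: is the issue on your radar, and do you already have the answer? Here is a minimal sketch of that reading. The names and the pairing of each category with a first move are illustrative assumptions, loosely based on the patterns covered later in this article.

```python
from enum import Enum


class Quadrant(Enum):
    KNOWN_KNOWN = "known known"
    KNOWN_UNKNOWN = "known unknown"
    UNKNOWN_KNOWN = "unknown known"
    UNKNOWN_UNKNOWN = "unknown unknown"


def classify(on_my_radar: bool, have_answer: bool) -> Quadrant:
    """Hypothetical helper: place an issue in one of the four categories."""
    if on_my_radar:
        return Quadrant.KNOWN_KNOWN if have_answer else Quadrant.KNOWN_UNKNOWN
    # Off the radar: either too obvious to write down, or never considered.
    return Quadrant.UNKNOWN_KNOWN if have_answer else Quadrant.UNKNOWN_UNKNOWN


# Assumption: one plausible first move per category, not a fixed rule.
FIRST_MOVE = {
    Quadrant.KNOWN_KNOWN: "state it in the prompt",
    Quadrant.KNOWN_UNKNOWN: "ask for an interview",
    Quadrant.UNKNOWN_KNOWN: "brainstorm and prototype",
    Quadrant.UNKNOWN_UNKNOWN: "run a blind spot pass",
}

print(FIRST_MOVE[classify(on_my_radar=False, have_answer=True)])
# brainstorm and prototype
```

The catch is that anything off your radar can only be classified in hindsight, which is why those two categories call for someone else to surface them.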

The best agentic coders have relatively few unknowns. When I watch someone like Boris or Jarred prompt, it is obvious that they know what they want in detail. They are deeply in sync with both the codebase and the model’s behaviors.

But they also assume there will be unknowns. In many ways, reducing and planning for your unknowns is the skill of agentic coding. Luckily, it is a skill you can improve by working with Claude.

Help Claude help you

Instructing Claude is a delicate balance. If you are too specific, Claude will follow your instructions even when a pivot may be more appropriate. If you are too vague, Claude will often make choices and assumptions based on industry best practices that may not be a fit for your task.

When you don’t account for your unknowns, you fail both ways. You don’t know when the path will be filled with obstacles, and you don’t know when the path will be clear but you would still want Claude to veer off it.

Claude can help you discover your unknowns faster. It can search your codebase and the internet extremely quickly, it knows much more about the average topic than you do, and it can iterate from failure faster.

The most important part of this process is to give Claude context about your starting point. For example, tell it where you are in your thought process; disclose your experience with the problem and codebase; and let it work with you like a thought partner.

In this article, I detail some of the patterns I use to uncover these unknowns, including:

Pre-implementation:

  • Blind spot pass
  • Brainstorms and prototypes
  • Interviews
  • References
  • Implementation plans

During implementation:

  • Implementation notes

Post-implementation:

  • Pitches and explainers
  • Quizzes

Pre-implementation

Blind spot pass

When starting work, one of the most useful things you can do is understand your blind spots. For example, if you’re writing a feature in a new part of the codebase, or using Claude to help you with unfamiliar work like iterating on a design, you’re likely to have a lot of unknown unknowns.

You may not know what questions to ask, what good looks like, what historical work has been done, or what potholes to avoid.

In these situations, you can ask Claude to help you find your unknown unknowns and explain them to you. I like to use the literal words “blind spot pass” and “unknown unknowns.” Telling Claude who you are and what you already know usually helps it work out the best way to start collaborating with you.

Example prompts:

  • “I'm working on adding a new auth provider but I know nothing about the auth modules in this codebase. Can you do a blind spot pass to help me figure out my relevant unknown unknowns and help me prompt you better?”
  • “I don’t know what color grading is but I need to grade this video. Can you teach me to understand my unknown unknowns about color grading, so that I can prompt better?”
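
Both prompts share a shape: the task, where you are starting from, and the request itself. If you ask for this often, a small template can keep you from skipping the context. This is only a sketch; StartingPoint, its fields, and the exact wording are hypothetical.

```python
from dataclasses import dataclass, field


@dataclass
class StartingPoint:
    """Hypothetical record of what you are doing and what you know."""
    task: str
    familiar_with: list[str] = field(default_factory=list)
    new_to: list[str] = field(default_factory=list)


def blind_spot_prompt(start: StartingPoint) -> str:
    """Build a prompt that leads with context and ends with the request."""
    lines = [f"I'm working on {start.task}."]
    # Only include a context line when there is something to say.
    if start.familiar_with:
        lines.append("I already know: " + ", ".join(start.familiar_with) + ".")
    if start.new_to:
        lines.append("I know little about: " + ", ".join(start.new_to) + ".")
    # Assumed wording, keeping the two literal phrases.
    lines.append(
        "Do a blind spot pass to find my relevant unknown unknowns, "
        "explain them, and help me prompt you better."
    )
    return "\n".join(lines)


prompt = blind_spot_prompt(
    StartingPoint(
        task="adding a new auth provider",
        new_to=["the auth modules in this codebase"],
    )
)
print(prompt)
```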

Brainstorms and prototypes

When I’m working in an area with a lot of unknown knowns, meaning criteria I can only define once I see them, I like to ask Claude to brainstorm and prototype with me.

It’s extremely valuable to identify and verbalize unknown knowns early, during prototyping, because discovering them during implementation can be (relatively) expensive. Small changes to a feature or spec can lead to drastically different implementations, and by then it can be harder for your agent to revert previous changes.

For example, you may just want to see how a button added to a frame looks without having to wire up a backend route or maintain additional state in the frontend.

Another example is visual design, which I find difficult to articulate even though I know what I want when I see it. In these cases, I’ll ask for several design approaches to an artifact.

I also start almost every coding session with an exploration or brainstorming phase. This helps me define the project’s scope with intent. Claude often finds high-value approaches I would have missed, though it sometimes misses the forest for the trees. Brainstorming keeps me from setting too narrow or too wide a scope.

Example prompts:

  • "I want a dashboard for this data but I have no visual taste and don't know what's possible. Make me an HTML page with 4 wildly different design directions so I can react to them."
  • "Before wiring anything up, make a single HTML file mocking the new editor toolbar with fake data. I want to react to the layout before you touch the real app."
  • "Here's my rough problem: users churn after onboarding. Search the codebase and brainstorm 10 places we could intervene, from cheapest to most ambitious. I'll tell you which ones resonate."
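
To show how little a throwaway prototype needs, here is a rough sketch that renders one fake toolbar in four layouts on a single static page. The tool names, layout names, and CSS are all made up for illustration.

```python
from html import escape

# Fake data: nothing here touches the real app.
FAKE_TOOLS = ["Bold", "Italic", "Link", "Comment"]

# Hypothetical design directions, each just a snippet of inline CSS.
DIRECTIONS = {
    "Dense row": "display:flex; gap:4px",
    "Vertical rail": "display:flex; flex-direction:column; gap:8px; width:120px",
    "Two-column grid": "display:grid; grid-template-columns:100px 100px; gap:8px",
    "Centered pill": (
        "display:flex; justify-content:center; gap:12px; padding:8px; "
        "border:1px solid #999; border-radius:999px"
    ),
}


def mock_page(tools: list[str], directions: dict[str, str]) -> str:
    """Return one static HTML page with a section per design direction."""
    # The buttons have no handlers, state, or backend routes.
    buttons = "".join(f"<button>{escape(tool)}</button>" for tool in tools)
    sections = "\n".join(
        f'<section><h2>{escape(name)}</h2>'
        f'<div style="{escape(css)}">{buttons}</div></section>'
        for name, css in directions.items()
    )
    return f"<!doctype html>\n<title>Toolbar mock</title>\n{sections}\n"


page = mock_page(FAKE_TOOLS, DIRECTIONS)
print(page)
```

Save the output as an .html file and open it in a browser. Rejecting three of the four layouts at this stage costs a few lines of CSS, not a revert.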

Interviews

Once I’ve done sufficient brainstorming, I likely still have unknowns.

In this case, I ask Claude to interview me about any remaining unknowns or ambiguities. When asking Claude to interview you, try to give it context about your problem to guide its questions.

Example prompt:

  • "Interview me one question at a time about anything ambiguous. Prioritize questions where my answer would change the architecture."
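
Why one question at a time? An answer can raise a new question that matters more than the ones still waiting. A priority queue is one way to picture that. This is a toy model, not a description of how Claude picks questions; the impact scores, questions, and replies are invented.

```python
import heapq
from itertools import count


def interview(questions, answer, follow_ups):
    """Toy model: always ask the highest-impact open question next."""
    order = count()  # tie-breaker so equal scores keep their original order
    # heapq is a min-heap, so scores are negated to pop the largest first.
    queue = [(-impact, next(order), text) for impact, text in questions]
    heapq.heapify(queue)
    transcript = []
    while queue:
        _, _, text = heapq.heappop(queue)
        reply = answer(text)
        transcript.append((text, reply))
        # A reply may unlock questions that jump ahead of waiting ones.
        for impact, new_text in follow_ups(text, reply):
            heapq.heappush(queue, (-impact, next(order), new_text))
    return transcript


# Hypothetical scores: 3 changes the architecture, 1 is cosmetic.
questions = [
    (1, "What should the button say?"),
    (3, "Is data stored per user or per team?"),
]
replies = {
    "What should the button say?": "Save",
    "Is data stored per user or per team?": "per team",
    "Can a user belong to several teams?": "yes",
}


def follow_ups(text, reply):
    if reply == "per team":
        return [(2, "Can a user belong to several teams?")]
    return []


transcript = interview(questions, replies.get, follow_ups)
print([reply for _, reply in transcript])
# ['per team', 'yes', 'Save']
```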

References

Sometimes you can’t describe what you want in detail. You might not have the language for it, or it might be so complicated that describing it would take quite a while.

In this case, the best approach is a reference. While you can include diagrams, documentation, or pictures, the absolute best reference is source code.

If you have a library that implements something in a certain way or a design component you really like, just point Fable at the folder and tell it what to look for, even if it’s in a different language. This gives Claude much richer detail about the markup and structure than, for example, a screenshot would.

Example prompt:

  • "This Rust crate in vendor/rate-limiter implements the exact backoff behavior I want. Read it and reimplement the same semantics in our TypeScript API client."
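
A code reference has another advantage: you can run it, record its outputs, and check the port against them. Here is a minimal sketch of that check, in Python for brevity. It assumes the reference uses capped exponential backoff without jitter; the delays and parameters are invented, not taken from any real crate.

```python
# Hypothetical outputs recorded from the reference: attempt -> delay in ms.
REFERENCE_MS = {0: 100, 1: 200, 2: 400, 3: 800, 4: 1000, 10: 1000}


def backoff_ms(attempt: int, base_ms: int = 100, cap_ms: int = 1000) -> int:
    """Assumed semantics: double the delay each attempt, up to a cap."""
    return min(cap_ms, base_ms * 2 ** attempt)


def mismatches(port, reference: dict[int, int]) -> dict[int, tuple[int, int]]:
    """Map each disagreeing attempt to (expected, actual)."""
    return {
        attempt: (expected, port(attempt))
        for attempt, expected in reference.items()
        if port(attempt) != expected
    }


print(mismatches(backoff_ms, REFERENCE_MS))
# {}

# A port that forgot the cap is caught on the later attempts.
print(mismatches(lambda attempt: 100 * 2 ** attempt, REFERENCE_MS))
# {4: (1000, 1600), 10: (1000, 102400)}
```

A detail like the cap is easy to leave out of a written description, but it is sitting right there in the source.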

Implementation plans

When I think I’m ready to implement, I tend to ask Claude to put together an implementation plan for me to review. The plan focuses on the parts most likely to change, such as data models, type interfaces, or UX flows. This lets Claude surface the things I might actually need to alter.

Example prompt:

  • "Write an implementation plan in HTML, but lead with the decisions I'm most likely to tweak with: data model changes, new type interfaces, and anything user-facing. Bury the mechanical refactoring at the bottom, I trust you on that part."
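
The idea is to order the plan by how likely you are to change each item, not by the order the work happens. A small sketch of that layout follows; the category ranking mirrors the prompt, while the plan items and the collapsed section are assumptions.

```python
from html import escape

# Ranking taken from the prompt: lower numbers get reviewed first.
RANK = {"data model": 0, "type interface": 1, "user-facing": 2, "mechanical": 3}


def render_plan(items: list[tuple[str, str]]) -> str:
    """Render (category, text) pairs with likely-to-change decisions on top."""
    ordered = sorted(items, key=lambda item: RANK[item[0]])

    def bullets(pairs):
        return "".join(
            f"<li>[{escape(category)}] {escape(text)}</li>"
            for category, text in pairs
        )

    decisions = [item for item in ordered if item[0] != "mechanical"]
    mechanical = [item for item in ordered if item[0] == "mechanical"]
    # Assumption: <details> keeps mechanical work collapsed but available.
    return (
        f"<h1>Decisions to review</h1><ul>{bullets(decisions)}</ul>"
        f"<details><summary>Mechanical refactoring</summary>"
        f"<ul>{bullets(mechanical)}</ul></details>"
    )


# Hypothetical items, listed in the order the work would be done.
plan = render_plan([
    ("mechanical", "Rename helpers"),
    ("user-facing", "New settings page"),
    ("data model", "Add a providers table"),
])
print(plan)
```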

During implementation

Implementation notes

Once I am satisfied with my plan, I start a new session and include any artifacts in the prompt. This gives Claude a fresh context window along with all of the information compiled during planning. For example, I might pass in a spec file and a prototype and ask an agent to implement them.

But no matter how much planning you do, there are always unknown unknowns lurking. The agent may hit an edge case in the code that forces it to take a different tack.

I ask Claude Code to keep a temporary ‘implementation-notes.md’ (or .html) file that tracks the decisions it makes, so we can learn from them on our next attempt.

Example prompt:

  • "Keep an implementation-notes.md file. If you hit an edge case that forces you to deviate from the plan, pick the conservative option, log it under 'Deviations', and keep going."
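
A deviation entry is most useful when it records what was planned, what was done instead, and why. Here is a sketch of what maintaining that section could look like. The entry format, heading levels, and example are assumptions; Claude may lay out the file differently.

```python
HEADING = "## Deviations"  # assumed Markdown heading level


def add_deviation(notes: str, planned: str, actual: str, reason: str) -> str:
    """Hypothetical helper: append an entry to the Deviations section."""
    lines = notes.rstrip("\n").splitlines()
    if HEADING not in lines:
        lines += ["", HEADING]
    start = lines.index(HEADING) + 1
    # The section ends at the next "## " heading, or at the end of the file.
    end = next(
        (i for i in range(start, len(lines)) if lines[i].startswith("## ")),
        len(lines),
    )
    # Step back over blank lines so entries stay grouped together.
    while end > start and not lines[end - 1].strip():
        end -= 1
    lines.insert(end, f"- Planned: {planned}. Did: {actual}. Why: {reason}.")
    return "\n".join(lines) + "\n"


# Invented example of choosing the conservative option.
notes = add_deviation(
    "# Implementation notes\n",
    planned="drop the legacy column",
    actual="kept it",
    reason="an export job still reads it",
)
print(notes)
```

Each entry is an unknown that the plan missed, so the section doubles as input for the next prompt.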

Post-implementation

Pitches and explainers

One of the most important parts of shipping something is getting buy-in and approvals. Building pitch and explainer artifacts into the final document helps:

  • Accelerate understanding when reviewers start with the same unknowns you did
  • Accelerate approvals when experts want to see you accounted for the unknowns and common failure points they would have anticipated

Example prompt:

  • "Package the prototype, the spec, and the implementation notes into a single doc I can drop in Slack to get buy-in. Lead with the demo GIF."

Quizzes

After a long working session, Claude might have accomplished a lot more than I realize. Reading the code diffs gives me only a shallow understanding of what happened, since much of the behavior depends on existing code paths.

Asking Claude to give me context on the change and then quiz me on it helps me understand what happened. I only merge after I get a perfect score.

Example prompt:

  • “I want to make sure I understand everything that's happened in this change. Give me an HTML report on the changes for me to read and understand with context, intuition, what was done, etc. and a quiz at the bottom on the changes that I must pass.”
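
The rule here is all or nothing: a single miss points at something you don’t yet understand. A minimal sketch of that gate, assuming multiple-choice questions with a known answer key (the function names and questions are hypothetical):

```python
def missed(answer_key: dict[str, str], my_answers: dict[str, str]) -> list[str]:
    """Return the questions answered incorrectly or left blank."""
    return [
        question
        for question, correct in answer_key.items()
        if my_answers.get(question, "").strip().lower() != correct.lower()
    ]


def ready_to_merge(answer_key: dict[str, str], my_answers: dict[str, str]) -> bool:
    """Require a perfect score; an empty quiz does not count as a pass."""
    return bool(answer_key) and not missed(answer_key, my_answers)


# Invented quiz with lettered answers.
key = {"What triggers a retry?": "B", "Which path is unchanged?": "D"}
attempt = {"What triggers a retry?": "b", "Which path is unchanged?": "A"}

print(ready_to_merge(key, attempt), missed(key, attempt))
# False ['Which path is unchanged?']
```

The list of missed questions is the useful part: it tells you which part of the report to reread or ask about.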

How this comes together: launching Fable

The launch video for Fable was edited end to end using Claude Code. This was a new domain for me, and I’m by no means an expert.

So I started with what I did know. I knew that Claude could use code to edit and transcribe videos, but I wasn’t sure the results would be accurate enough. I asked Claude to explain how transcription models like Whisper work, and whether I could accurately cut out things like ums or long pauses using ffmpeg.
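
One plausible way to make those cuts is to turn word-level timestamps into time ranges to keep, then hand the ranges to ffmpeg’s select and aselect filters. This is a sketch, not the pipeline used for the launch video. It assumes the transcription yields (word, start, end) tuples in seconds; the filler list, pause threshold, timings, and file names are made up.

```python
FILLERS = {"um", "uh"}  # assumed filler words


def keep_segments(words, max_pause=0.5):
    """Merge words into (start, end) ranges, cutting fillers and long pauses."""
    segments = []
    cut = True  # True when the next kept word must start a new range
    for text, start, end in words:
        if text.lower().strip(".,?!") in FILLERS:
            cut = True
            continue
        if not cut and start - segments[-1][1] <= max_pause:
            # Short gap: extend the current range to cover this word.
            segments[-1] = (segments[-1][0], end)
        else:
            segments.append((start, end))
        cut = False
    return segments


def ffmpeg_args(src, dst, segments):
    """Build (but do not run) a command that keeps only the given ranges."""
    expr = "+".join(f"between(t,{start},{end})" for start, end in segments)
    return [
        "ffmpeg", "-i", src,
        # Renumber timestamps so the gaps close (assumes constant frame rate).
        "-vf", f"select='{expr}',setpts=N/FRAME_RATE/TB",
        "-af", f"aselect='{expr}',asetpts=N/SR/TB",
        dst,
    ]


# Invented word timings.
words = [
    ("So", 0.0, 0.3), ("um,", 0.4, 0.7), ("we", 0.8, 1.0),
    ("shipped", 1.1, 1.5), ("it", 3.0, 3.2),
]
segments = keep_segments(words)
print(segments)
# [(0.0, 0.3), (0.8, 1.5), (3.0, 3.2)]
args = ffmpeg_args("raw.mp4", "cut.mp4", segments)
```

The cuts can only be as good as the timestamps, which is exactly the unknown worth checking first. If word boundaries are slightly off, padding each range a little may help avoid clipped syllables.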

I also wanted a UI timed to the words I was saying. I wasn’t sure it was possible, so I asked Claude to create a prototype video using Remotion and a transcription to see if it would work.
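
At its core, syncing UI to speech means converting a frame number to a time and looking up the word spoken at that moment. In Remotion this logic would live in a React component; the sketch here shows only the lookup, in Python, with invented timings and an assumed 30 fps.

```python
from bisect import bisect_right


def active_word(words, frame, fps):
    """Return the word spoken at this frame, or None during silence.

    Assumes words are (text, start, end) in seconds, sorted by start
    and non-overlapping.
    """
    t = frame / fps
    starts = [start for _, start, _ in words]
    # Index of the last word that started at or before time t.
    i = bisect_right(starts, t) - 1
    if i >= 0 and t < words[i][2]:
        return words[i][0]
    return None


# Invented timings.
words = [("Meet", 0.0, 0.4), ("Fable", 0.5, 1.0)]
print([active_word(words, frame, fps=30) for frame in (0, 13, 15, 30)])
# ['Meet', None, 'Fable', None]
```

Because the result depends only on the frame number, any frame can be rendered on its own and still line up with the audio.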

Finally, the video itself looked a bit muted. I knew this came down to color grading, but I didn’t really know what color grading was. My first attempt was to have Claude produce a few variations to pick from, but I realized that I didn’t know what “good” looked like. So instead, I asked Claude to teach me about color grading to discover my unknowns.
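
For a taste of that vocabulary, here is a simplified sketch of two basic grading controls, contrast and saturation, applied to a single pixel. It assumes RGB values in the range 0 to 1 and Rec. 709 luma weights. The numbers are invented, real grading involves far more, and this is not the grade used for the video.

```python
LUMA_WEIGHTS = (0.2126, 0.7152, 0.0722)  # Rec. 709 weights for R, G, B


def grade(rgb, contrast=1.0, saturation=1.0):
    """Hypothetical helper: adjust one pixel; 1.0 means no change."""
    # Contrast pushes channels away from an assumed pivot of 0.5.
    adjusted = [0.5 + contrast * (channel - 0.5) for channel in rgb]
    # Saturation pushes channels away from the pixel's own luma.
    luma = sum(w * c for w, c in zip(LUMA_WEIGHTS, adjusted))
    saturated = [luma + saturation * (c - luma) for c in adjusted]
    # Clamp to the displayable range.
    return tuple(min(1.0, max(0.0, c)) for c in saturated)


muted = (0.55, 0.50, 0.45)  # invented example pixel
for saturation in (0.0, 1.0, 1.5):
    graded = grade(muted, contrast=1.1, saturation=saturation)
    print(saturation, [round(c, 3) for c in graded])
```

Generating variations is the easy part. Deciding which one looks right is the unknown that code alone doesn’t resolve.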

Matching the map and territory

The better models get, the more you can achieve with the right approach. When a long-horizon task comes back wrong, you likely need to spend more time defining your unknowns or creating an implementation plan that lets you and Claude adapt to them.

Every explainer, brainstorm, interview, prototype, and reference is a cheap way to find out what you didn't know before it gets expensive to fix.

So start your next project by asking Claude to help you find your unknowns.

For the context side of working with Fable-generation models, see the new rules of context engineering.

This article was written by Thariq Shihipar, member of technical staff, Anthropic.
