A guide to cost visibility and control in Claude

Learn how to optimize costs on Claude Enterprise with cost controls for IT admins.

  • Product: Claude Enterprise
  • Date: August 4, 2026
  • Reading time: 7 min

Businesses use Claude in many ways, from enterprises rolling it out to thousands of employees to startups and single teams building applications on the Claude Platform. Cost matters to all of them.

In this post, we explain how IT admins can use the controls available today to see and manage what Claude costs, and we share some best practices for deciding where to spend.

Useful ways to think about cost

It’s helpful to treat cost per outcome, rather than token consumption, as the primary measure of AI’s value. Here are two questions to ask about a project:

  1. What would this work have cost without AI, whether in resources, time, or never attempting the project at all?
  2. Is the task hard, requiring judgment and reasoning, or is it just large, meaning a high volume of straightforward work?

The answer to the first question is specific to your business and needs; no vendor can measure it for you. You can address the second question by matching the model to the work. Assigning complex reasoning to a less expensive model often makes the finished task more expensive, because the model burns tokens on retries and its output needs more human correction. Putting a frontier model on basic document processing means paying for capabilities the task never uses.
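To see why the cheaper model can cost more per finished task, here is a minimal sketch. It assumes attempts are independent, so a success rate of p means 1/p attempts on average, and that every attempt costs tokens plus some human review time. The function name and all prices, success rates, and review times are hypothetical, not measured figures.

```python
def cost_per_outcome(token_cost: float, success_rate: float,
                     review_minutes: float, hourly_rate: float = 60.0) -> float:
    """Expected cost of one accepted result (hypothetical model of cost)."""
    # Assumption: independent retries, so expected attempts = 1 / success_rate.
    expected_attempts = 1 / success_rate
    # Assumption: each attempt is reviewed by a person for review_minutes.
    review_cost = review_minutes / 60 * hourly_rate
    return expected_attempts * (token_cost + review_cost)


# Hard task (hypothetical numbers): retries and review dominate the bill.
hard_small = cost_per_outcome(0.10, success_rate=0.5, review_minutes=6)
hard_frontier = cost_per_outcome(1.00, success_rate=0.8, review_minutes=3)

# Routine task (hypothetical numbers): both succeed, so token price dominates.
easy_small = cost_per_outcome(0.002, success_rate=0.98, review_minutes=0)
easy_frontier = cost_per_outcome(0.02, success_rate=0.99, review_minutes=0)

print(f"hard task: small ${hard_small:.2f}, frontier ${hard_frontier:.2f}")
# hard task: small $12.20, frontier $5.00
```

With these made-up inputs, the frontier model wins on the hard task even at ten times the token cost, and the small model wins on the routine one.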

Claude’s family of models gives you choice:

  • Fable for the hardest problems;
  • Opus for long-horizon work and coding;
  • Sonnet for everyday work and analysis;
  • Haiku for high-volume and routine tasks.

For any of these, effort controls dial up or down how much the model “thinks” when it solves a problem, and the advisor tool lets a smaller model consult a frontier model only when it hits a wall.
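The escalation idea behind the advisor tool can be sketched as a plain loop. This is an application-level stand-in, not the advisor tool’s actual interface: the executor and advisor callables, the convention that returning None means “stuck,” and the consultation limit are all assumptions for illustration.

```python
from typing import Callable, Optional, Tuple

# Hypothetical types: the executor returns None when it is stuck.
Executor = Callable[[str, Optional[str]], Optional[str]]
Advisor = Callable[[str], str]


def solve_with_advisor(task: str, executor: Executor, advisor: Advisor,
                       max_consults: int = 1) -> Tuple[str, int]:
    """Run the small model; consult the larger one only when it gets stuck."""
    hint: Optional[str] = None
    consults = 0
    while True:
        answer = executor(task, hint)
        if answer is not None:
            return answer, consults
        if consults >= max_consults:
            raise RuntimeError("still stuck after consulting the advisor")
        hint = advisor(task)  # the only step billed at frontier rates
        consults += 1


# Stubs standing in for real model calls (hypothetical behavior).
def small_model(task: str, hint: Optional[str]) -> Optional[str]:
    if "hard" in task and hint is None:
        return None
    return f"done: {task}"


def frontier_model(task: str) -> str:
    return "break the problem into smaller steps"


print(solve_with_advisor("easy lookup", small_model, frontier_model))
# ('done: easy lookup', 0)
print(solve_with_advisor("hard analysis", small_model, frontier_model))
# ('done: hard analysis', 1)
```

Capping consultations keeps a task that never gets unstuck from running up frontier-model charges.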

Many organizations use several models, often on the same project. For example, an insurance company might have a frontier model help an adjuster evaluate a complex commercial claim while Haiku tags and triages the documents feeding into it.
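One simple way to express that split is a routing table from task type to model family. In this sketch, the task names, the effort levels, the fallback route, and the choice of Fable as the frontier model are assumptions, and the model names are family labels rather than API model IDs.

```python
from collections import Counter
from typing import Tuple

# Hypothetical routing table: task type -> (model family, effort level).
ROUTES = {
    "tag_document": ("haiku", "low"),
    "triage_document": ("haiku", "low"),
    "evaluate_claim": ("fable", "high"),
}
DEFAULT_ROUTE = ("sonnet", "medium")  # assumption: everyday work falls back here


def route(task_type: str) -> Tuple[str, str]:
    """Return the model family and effort level for a task type."""
    return ROUTES.get(task_type, DEFAULT_ROUTE)


# A hypothetical claim: 40 documents to tag and triage, then one evaluation.
tasks = ["tag_document"] * 40 + ["triage_document"] * 40 + ["evaluate_claim"]
calls_by_model = Counter(route(task)[0] for task in tasks)
print(dict(calls_by_model))  # {'haiku': 80, 'fable': 1}
```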

How to see and control your spend

The controls you have access to depend on whether Claude is running as a product for your employees or as an API behind your applications. The first puts controls with the admin; the second puts them with the engineers who build on the API. Most large customers use both.

Cost controls for Claude Enterprise

We generally suggest working through these in order, since it's hard to set a sensible limit before you've seen a month of real usage.

  • Access gating lets an admin choose which groups and custom roles can use products like Claude Code and Claude Cowork, rather than switching them on for everyone at once. Start with one team, watch the results, and expand department by department.
  • Model controls work at two levels. Entitlements determine which models a team can access, while defaults set which model a new conversation starts on. Admins can entitle teams doing your hardest work to the most capable models, and default everyone else to Sonnet.
  • Hard spend caps place ceilings on usage. Once you know your baseline, you can set them for the full organization, for individual users, or for a group, in which case each member gets that limit. Caps take effect right away.
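As a mental model for how these three controls layer, the sketch below checks access, then model entitlement, then the per-member cap. It is not how Claude Enterprise implements them; the GroupPolicy class, its fields, the order of checks, and the dollar amounts are hypothetical.

```python
from dataclasses import dataclass
from typing import FrozenSet, Optional, Tuple


@dataclass(frozen=True)
class GroupPolicy:
    """Hypothetical policy record for one group."""
    products: FrozenSet[str]         # access gating
    entitled_models: FrozenSet[str]  # entitlements
    default_model: str               # model a new conversation starts on
    member_cap: float                # group cap, applied to each member


def authorize(policy: GroupPolicy, product: str, member_spend: float,
              model: Optional[str] = None) -> Tuple[bool, str]:
    """Return (allowed, chosen model) or (False, reason for denial)."""
    if product not in policy.products:
        return False, "product not enabled"
    chosen = model or policy.default_model
    if chosen not in policy.entitled_models:
        return False, "model not entitled"
    if member_spend >= policy.member_cap:
        return False, "spend cap reached"
    return True, chosen


# Hypothetical pilot team: Claude Code enabled, defaulting to Sonnet.
pilot = GroupPolicy(
    products=frozenset({"Claude Code"}),
    entitled_models=frozenset({"sonnet", "opus"}),
    default_model="sonnet",
    member_cap=200.0,
)

print(authorize(pilot, "Claude Code", member_spend=50.0))   # (True, 'sonnet')
print(authorize(pilot, "Claude Code", member_spend=200.0))  # (False, 'spend cap reached')
```

The cap is compared with one member’s spend, not the group total, because a group cap gives each member that limit.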

Admins can also automate the review of spend limit increase requests, identify members close to their spend limit, and find members with rapidly changing usage.
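As a rough illustration of the last two checks, the sketch below flags members near their limit and members whose weekly spend moved sharply in either direction. The Member record, the 80% and 2x thresholds, and the sample figures are assumptions, not product defaults.

```python
from dataclasses import dataclass
from typing import List, Tuple


@dataclass
class Member:
    """Hypothetical per-member usage record."""
    name: str
    cap: float
    month_spend: float
    last_week: float
    this_week: float


def flag_members(members: List[Member], near_limit: float = 0.8,
                 change_ratio: float = 2.0) -> Tuple[List[str], List[str]]:
    """Return (names near their cap, names with rapidly changing usage)."""
    near, changing = [], []
    for m in members:
        if m.month_spend >= near_limit * m.cap:
            near.append(m.name)
        # Sort so that sharp drops are caught as well as sharp increases.
        low, high = sorted((m.last_week, m.this_week))
        if high > 0 and high >= change_ratio * low:
            changing.append(m.name)
    return near, changing


# Hypothetical sample data.
team = [
    Member("ana", cap=200, month_spend=170, last_week=40, this_week=45),
    Member("ben", cap=200, month_spend=90, last_week=20, this_week=60),
    Member("cy", cap=200, month_spend=50, last_week=15, this_week=12),
]
print(flag_members(team))  # (['ana'], ['ben'])
```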

Tools to observe Claude usage

Usage data is available to view in the admin dashboard, to send to your systems, or to ask Claude about directly. Here are three features IT admins can use to better understand their organization’s Claude usage:

  • Usage analytics break spend down by person, team, and model. Data exports closely match invoices so that you can better reconcile usage with a bill.
  • The Analytics API makes the same data available to the systems a team already uses. Connect it to business intelligence tools, finance systems, and internal dashboards so Claude spend can be evaluated alongside other costs in budgeting and forecasting.
  • Analytics chat lets admins ask about usage in plain language. Ask "Who are our top spenders this month?" or "Which team's usage grew fastest this quarter?" without pulling a full report.
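For example, a finance team might roll up an export by team or model and compare the total with the invoice. This is a minimal sketch: the CSV column names, the rows, the invoice amount, and the 0.5% tolerance are hypothetical, so adapt them to the fields your export actually contains.

```python
import csv
import io
from collections import defaultdict
from decimal import Decimal
from typing import Dict, List

# Hypothetical export; real column names may differ.
EXPORT = """user,team,model,cost_usd
ana,claims,opus,120.50
ben,claims,haiku,14.25
cy,finance,sonnet,65.25
"""


def spend_by(rows: List[dict], key: str) -> Dict[str, Decimal]:
    """Sum cost_usd for each distinct value of the given column."""
    totals: Dict[str, Decimal] = defaultdict(Decimal)
    for row in rows:
        totals[row[key]] += Decimal(row["cost_usd"])
    return dict(totals)


def reconciles(rows: List[dict], invoice: Decimal,
               tolerance: Decimal = Decimal("0.005")) -> bool:
    """True if the export total is within tolerance (a fraction) of the invoice."""
    total = sum((Decimal(row["cost_usd"]) for row in rows), Decimal(0))
    return abs(invoice - total) <= tolerance * invoice


rows = list(csv.DictReader(io.StringIO(EXPORT)))
by_team = spend_by(rows, "team")
print(by_team["claims"])                    # 134.75
print(reconciles(rows, Decimal("200.40")))  # True
```

Using Decimal avoids floating-point drift when summing currency, and the tolerance reflects that exports closely match invoices rather than matching them exactly.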

Controls for building on the API

The Claude Console offers controls to organizations and developers building on the Claude Platform. Workspaces separate API usage by product, team, or environment, and each one gets its own line in your cost and usage reporting.

Useful cost levers on the Claude Platform include:

  • Prompt caching stores content that gets reused across requests, so the model doesn’t reprocess it every time. Turn it on if you send the same reference material with every call; on cache hits, that content can cost 10% of the normal input rate.
  • Batch processing runs jobs that don't need an immediate answer, like an e-commerce company classifying its catalog overnight, at half price. Move anything that can wait; batch discounts stack with caching.
  • The effort parameter controls how much reasoning the model does on a given call. Dial it down for routing and extraction, but turn it up for the final recommendation, so you pay peak rates only on the calls that need them.
  • The advisor strategy has a smaller model like Sonnet call a frontier model at key moments, like evaluating work before it ships. Run most of a task on a smaller model and pay for the larger model only where its judgment is applied.
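As a sketch of how the first three levers can meet in one job, the code below builds batch request entries for overnight catalog classification without sending them. The custom_id/params entry shape, the cache_control marker, and the output_config effort field are assumed from the API’s documented format and should be checked against the current docs; the model ID, taxonomy, SKUs, and helper name are placeholders.

```python
from typing import Dict, List

MODEL_ID = "YOUR_MODEL_ID"  # placeholder, not a real model ID
# Placeholder: real reference material must meet the minimum cacheable length.
TAXONOMY = "Categories: apparel, electronics, home goods."


def build_batch(products: Dict[str, str], effort: str = "low") -> List[dict]:
    """Build one batch entry per product (hypothetical helper)."""
    return [
        {
            "custom_id": sku,  # used to match results back to inputs
            "params": {
                "model": MODEL_ID,
                "max_tokens": 1024,
                # Identical prefix on every request, marked as cacheable
                # (assumed field shape; verify in the docs).
                "system": [{
                    "type": "text",
                    "text": TAXONOMY,
                    "cache_control": {"type": "ephemeral"},
                }],
                # Assumption: effort is set here; verify field and model support.
                "output_config": {"effort": effort},
                "messages": [
                    {"role": "user", "content": f"Classify: {description}"}
                ],
            },
        }
        for sku, description in products.items()
    ]


batch = build_batch({"sku-001": "wool scarf", "sku-002": "USB-C charger"})
print([entry["custom_id"] for entry in batch])  # ['sku-001', 'sku-002']
```

The shared taxonomy goes first and the per-product text goes last, so the cacheable prefix stays identical across requests.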

Used together, these features can substantially cut the cost of a production workload before anyone touches a budget line.
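A back-of-the-envelope estimate shows how caching and batching stack. It uses the 10% cache-hit rate and half-price batch discount from this post; the per-token prices, token counts, and call volume are hypothetical. It also assumes the discounts multiply, that every call hits the cache, and that cache-write costs are negligible, so treat it as a best case.

```python
INPUT_PER_MTOK = 3.00    # hypothetical price per million input tokens
OUTPUT_PER_MTOK = 15.00  # hypothetical price per million output tokens
CACHE_HIT_RATE = 0.10    # cache hits billed at 10% of the input rate
BATCH_RATE = 0.50        # batch jobs billed at half price


def workload_cost(calls: int, shared_in: int, fresh_in: int, out: int,
                  cached: bool = False, batched: bool = False) -> float:
    """Estimated total cost; assumes every call hits the cache, ignores writes."""
    billed_shared = shared_in * (CACHE_HIT_RATE if cached else 1.0)
    per_call = ((billed_shared + fresh_in) * INPUT_PER_MTOK
                + out * OUTPUT_PER_MTOK) / 1_000_000
    # Assumption: the batch discount multiplies with the caching discount.
    return calls * per_call * (BATCH_RATE if batched else 1.0)


# Hypothetical workload: large shared reference, small per-call input and output.
job = dict(calls=100_000, shared_in=10_000, fresh_in=500, out=200)

print(f"{workload_cost(**job):,.0f}")                             # 3,450
print(f"{workload_cost(**job, batched=True):,.0f}")               # 1,725
print(f"{workload_cost(**job, cached=True):,.0f}")                # 750
print(f"{workload_cost(**job, cached=True, batched=True):,.0f}")  # 375
```

The savings depend on how much of each request is shared content; a workload with mostly unique input gains far less from caching.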

Getting started

Cost controls are available in Claude Enterprise today. To see plans and pricing, visit claude.com/pricing. Enterprise organizations can get started directly with the Claude Enterprise offering. Developers can find Workspaces, caching, and batch documentation at docs.claude.com.
