New capabilities for building agents on the Anthropic API

Claude now offers code execution, MCP server connections, file storage, and extended prompt caching through the API, giving developers the tools to build agents that analyze data, connect to external systems, and maintain context for longer.

  • Product: Claude Platform
  • Date: May 22, 2025
  • Reading time: 7 min

Today, we're announcing four new capabilities on the Anthropic API that enable developers to build more powerful AI agents: the code execution tool, MCP connector, Files API, and the ability to cache prompts for up to one hour.

Building better AI agents

Together with Claude Opus 4 and Sonnet 4, these beta features let developers build agents that execute code for advanced data analysis, connect to external systems through MCP servers, store and access files across sessions, and maintain context for up to 60 minutes with cost-effective caching, all without building custom infrastructure.

For example, a project management AI agent can use the MCP connector with Asana to reference tasks and assign work, upload relevant reports via the Files API, and analyze progress and risks with the code execution tool. Extended prompt caching lets it maintain full context throughout while keeping costs down.

These capabilities join existing features like web search and citations as part of a comprehensive toolkit for building AI agents. Read on to explore each new capability in detail.

Code execution tool

We're introducing a code execution tool on the Anthropic API, giving Claude the ability to run Python code in a sandboxed environment to produce computational results and data visualizations. This transforms Claude from a code-writing assistant into a data analyst that can iterate on visualizations, clean datasets, and derive insights directly within API calls.

With the code execution tool, Claude can load datasets, generate exploratory charts, identify patterns, and refine its outputs based on execution results, all within a single interaction. Claude can handle complex analytical tasks end to end rather than just suggesting code for you to run separately.
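Here is a minimal sketch of enabling the tool with Python's standard library. The helper names are hypothetical.

```python
import json
import os
import urllib.request

API_URL = "https://api.anthropic.com/v1/messages"


def build_code_execution_request(prompt, api_key):
    """Hypothetical helper: build a POST request that enables code execution."""
    body = {
        "model": "claude-opus-5-6",
        "max_tokens": 4096,
        "messages": [{"role": "user", "content": prompt}],
        # Tool definition; the code runs in the sandbox, not on your machine.
        "tools": [{"type": "code_execution_20250825", "name": "code_execution"}],
    }
    return urllib.request.Request(
        API_URL,
        data=json.dumps(body).encode("utf-8"),
        headers={
            "content-type": "application/json",
            "x-api-key": api_key,
            "anthropic-version": "2026-10-21",
        },
        method="POST",
    )


def final_text(response_body):
    """Join the text blocks of a response, skipping tool-related blocks."""
    return "".join(
        block["text"] for block in response_body["content"] if block["type"] == "text"
    )


# Only call the API when a key is available in the environment.
key = os.environ.get("ANTHROPIC_API_KEY")
if key:
    request = build_code_execution_request(
        "Compute the mean and standard deviation of [3, 7, 8, 12, 15].", key
    )
    with urllib.request.urlopen(request) as response:
        print(final_text(json.load(response)))
```

Unlike a client-side tool, there is no execution step on your end: the request declares the tool, and Claude runs and revises its code within the API call.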

Key use cases include:

  • Financial modeling: Generate financial projections, analyze investment portfolios, and calculate complex financial metrics.
  • Scientific computing: Execute simulations, process experimental data, and analyze research datasets.
  • Business intelligence: Create automated reports, analyze sales data, and generate performance dashboards.
  • Document processing: Extract and transform data across formats, generate formatted reports, and automate document workflows.
  • Statistical analysis: Perform regression analysis, hypothesis testing, and predictive modeling on datasets.

Organizations receive 50 free hours of code execution tool usage per day, then pay $0.05 per hour per container for additional usage. Explore the documentation to learn more about pricing.
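For a back-of-the-envelope estimate, the sketch below applies those two numbers. It subtracts the organization's free hours from the total across its containers and ignores any rounding or minimum billing increments; the function name and workload are hypothetical.

```python
FREE_HOURS_PER_DAY = 50.0
RATE_PER_CONTAINER_HOUR = 0.05  # USD


def daily_code_execution_cost(container_hours):
    """Hypothetical helper: estimate one day's cost in USD.

    Subtracts the organization's free hours from the total across containers
    and ignores any rounding or minimum billing increment.
    """
    billable_hours = max(0.0, sum(container_hours) - FREE_HOURS_PER_DAY)
    return billable_hours * RATE_PER_CONTAINER_HOUR


# Hypothetical workload: 10 containers at 8 hours each is 80 hours, 30 of them billable.
print(f"${daily_code_execution_cost([8] * 10):.2f}")  # prints $1.50
```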

MCP connector

The MCP connector on the Anthropic API enables developers to connect Claude to any remote Model Context Protocol (MCP) server without writing client code.

Previously, connecting to MCP servers required building your own client harness. Now, the Anthropic API handles connection management, tool discovery, and error handling automatically. Add a remote MCP server URL to your API request and Claude can immediately use that server's tools, which removes much of the complexity of building tool-enabled agents.
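As a minimal sketch, attaching a server might look like the request body below. The helper name, server name, and URL are hypothetical.

```python
import json

MCP_BETA = "mcp-client-2025-11-20"  # value for the "anthropic-beta" header


def build_mcp_body(prompt, server_name, server_url, token=None):
    """Hypothetical helper: attach one remote MCP server to a request body."""
    # Field names for a remote server entry.
    server = {"type": "url", "url": server_url, "name": server_name}
    if token is not None:
        # Include credentials only for servers that require authentication.
        server["authorization_token"] = token
    return {
        "model": "claude-opus-5-6",
        "max_tokens": 1024,
        "messages": [{"role": "user", "content": prompt}],
        "mcp_servers": [server],
        "tools": [{"type": "mcp_toolset", "mcp_server_name": server_name}],
    }


body = build_mcp_body(
    "List my open tasks.",
    server_name="example-tasks",               # hypothetical name
    server_url="https://mcp.example.com/sse",  # hypothetical URL
    token="YOUR_TOKEN",                        # hypothetical token
)
print(json.dumps(body, indent=2))
```

The body lists no tool schemas, only an mcp_toolset entry that names the server, because the API discovers the available tools from the server itself.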

When Claude receives a request with MCP servers configured, it automatically:

  • Connects to the specified MCP servers
  • Retrieves available tools
  • Reasons about which tool to call and which arguments to pass
  • Executes tool calls agentically until it has a sufficient result
  • Manages authentication and error handling
  • Returns the enhanced response with integrated data
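To show what the connector takes off your plate, these steps can be sketched as a simple tool-calling loop. This is an illustrative model rather than the API's internals: StubServer stands in for a remote MCP server, decide stands in for Claude's reasoning, and every name and task here is hypothetical.

```python
from dataclasses import dataclass


@dataclass
class StubServer:
    """Hypothetical in-memory stand-in for a remote MCP server."""
    token: str
    tools: dict

    def connect(self, token):
        if token != self.token:
            raise PermissionError("invalid token")

    def list_tools(self):
        return sorted(self.tools)

    def call_tool(self, name, args):
        return self.tools[name](**args)


def run_agent(server, token, decide, max_steps=5):
    """Connect, discover tools, then call tools until decide returns an answer."""
    server.connect(token)                # connect and authenticate
    tools = server.list_tools()          # retrieve available tools
    history = []
    for _ in range(max_steps):
        action = decide(tools, history)  # choose a tool call or finish
        if "answer" in action:
            return action["answer"]
        try:
            output = server.call_tool(action["tool"], action["args"])
            history.append({"is_error": False, "output": output})
        except Exception as exc:
            # Record the failure so the next decision can react to it.
            history.append({"is_error": True, "output": str(exc)})
    raise RuntimeError("no answer within max_steps")


def decide(tools, history):
    """Hypothetical stand-in for the model: call one tool, then summarize."""
    if not history:
        return {"tool": tools[0], "args": {"status": "open"}}
    last = history[-1]
    if last["is_error"]:
        return {"answer": f"Tool failed: {last['output']}"}
    return {"answer": f"{len(last['output'])} open tasks"}


# Hypothetical task data.
TASKS = [("Draft spec", "open"), ("Review plan", "open"), ("Kickoff", "done")]
server = StubServer(
    token="secret",
    tools={"list_tasks": lambda status: [name for name, s in TASKS if s == status]},
)
print(run_agent(server, "secret", decide))  # prints 2 open tasks
```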

The growing ecosystem of remote MCP servers lets you add capabilities to your AI applications without building one-off integrations. You can connect to any remote MCP server, including those from Zapier and Asana. See more remote MCP servers in our documentation.

Files API

The Files API simplifies how developers store and access documents when building with Claude. Instead of managing file uploads in every request, you can now upload documents once and reference them repeatedly across conversations.

This streamlines development workflows, particularly for applications that need to work with large document sets such as knowledge bases, technical documentation, or datasets.
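A minimal sketch of the upload-once, reference-many pattern follows. The helper names and file ID are hypothetical.

```python
import urllib.request
import uuid

FILES_URL = "https://api.anthropic.com/v1/files"


def build_upload_request(filename, data, mime_type, api_key):
    """Hypothetical helper: build a multipart/form-data upload for one file."""
    boundary = uuid.uuid4().hex
    head = (
        f"--{boundary}\r\n"
        # "file" is the form field name.
        f'Content-Disposition: form-data; name="file"; filename="{filename}"\r\n'
        f"Content-Type: {mime_type}\r\n\r\n"
    ).encode("utf-8")
    tail = f"\r\n--{boundary}--\r\n".encode("utf-8")
    return urllib.request.Request(
        FILES_URL,
        data=head + data + tail,
        headers={
            "content-type": f"multipart/form-data; boundary={boundary}",
            "x-api-key": api_key,
            "anthropic-version": "2026-10-21",
        },
        method="POST",
    )


def document_message(file_id, question):
    """Hypothetical helper: a user message that references a stored file by ID."""
    return {"role": "user", "content": [
        # Block shape for a previously uploaded document.
        {"type": "document", "source": {"type": "file", "file_id": file_id}},
        {"type": "text", "text": question},
    ]}


# Build the upload once; sending it returns the file's ID.
upload = build_upload_request("faq.txt", b"Q: ...\nA: ...", "text/plain", "YOUR_KEY")
file_id = "file_placeholder"  # hypothetical ID standing in for the upload response

# Later conversations send only the ID, not the file contents.
first = document_message(file_id, "Summarize this document.")
second = document_message(file_id, "Which questions mention billing?")
```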

The Files API will integrate with the code execution tool, enabling Claude to access and process uploaded files directly during code execution and produce files such as charts and graphs as part of the response. This means developers can upload a dataset through the Files API once, then have Claude analyze it across multiple sessions without re-uploading.
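An uploaded file is passed to the sandbox with a container_upload block, and generated files come back as IDs inside the tool result, so the round trip could look like the sketch below. The helper names and IDs are hypothetical, and the sample response is hand-written for illustration.

```python
def analysis_message(file_id, instructions):
    """Hypothetical helper: make an uploaded dataset available to code execution."""
    return {"role": "user", "content": [
        {"type": "text", "text": instructions},
        {"type": "container_upload", "file_id": file_id},
    ]}


def generated_file_ids(response_body):
    """Hypothetical helper: collect IDs of files produced during code execution."""
    ids = []
    for block in response_body["content"]:
        if block["type"] != "bash_code_execution_tool_result":
            continue
        result = block["content"]
        # Skip error results, which use a different type.
        if result.get("type") == "bash_code_execution_result":
            ids.extend(item["file_id"] for item in result.get("content", []))
    return ids


# The same hypothetical dataset ID is reused across two sessions.
monday = analysis_message("file_sales", "Chart revenue by month.")
friday = analysis_message("file_sales", "Run a regression on revenue.")

# Hand-written, shortened sample response.
sample_response = {"content": [
    {"type": "bash_code_execution_tool_result", "content": {
        "type": "bash_code_execution_result",
        "content": [{"file_id": "file_chart"}],
    }},
    {"type": "text", "text": "The chart is attached."},
]}
print(generated_file_ids(sample_response))  # prints ['file_chart']
```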

Extended prompt caching

Developers can now choose between our standard 5-minute time to live (TTL) for prompt caching and an extended 1-hour TTL at an additional cost. The extended TTL is 12x longer, which can reduce expenses for long-running agent workflows. With extended caching, customers can provide Claude with extensive background knowledge and examples while reducing costs by up to 90% and latency by up to 85% for long prompts.
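As a minimal sketch, choosing a TTL comes down to one field on the content you want cached. The helper name is hypothetical.

```python
def build_cached_body(background, question, ttl="5m"):
    """Hypothetical helper: cache the long background text, not the question."""
    if ttl not in ("5m", "1h"):  # TTL values
        raise ValueError("ttl must be '5m' or '1h'")
    return {
        "model": "claude-opus-5-6",
        "max_tokens": 1024,
        "system": [{
            "type": "text",
            "text": background,
            # Marks the end of the reusable prompt prefix.
            "cache_control": {"type": "ephemeral", "ttl": ttl},
        }],
        "messages": [{"role": "user", "content": question}],
    }


background = "Long reference material and worked examples go here."
step_one = build_cached_body(background, "Plan the migration.", ttl="1h")
step_two = build_cached_body(background, "Review the first step.", ttl="1h")
```

Placing the stable background ahead of the changing question keeps the prompt prefix identical between requests, which is what allows it to be reused from the cache.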

This makes it practical to build agents that maintain context over extended periods, whether they're handling multi-step workflows, analyzing complex documents, or coordinating with other systems. Long-running agent applications that previously faced prohibitive costs can now operate efficiently at scale.
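To see when the longer TTL pays off, here is a small cost model in units of the uncached price of the prompt prefix. The multipliers are 1.25x for a 5-minute write, 2x for a 1-hour write, and the standard 0.1x for a read (some models price reads at 0.05x or 0.025x), and each request resets the TTL. The function name and request schedule are hypothetical.

```python
# Price multipliers relative to sending the prefix uncached (1.0).
WRITE_5M = 1.25
WRITE_1H = 2.0
READ = 0.1  # standard rate; 0.05 or 0.025 on some models


def prefix_cost(request_minutes, ttl_minutes, write_multiplier):
    """Hypothetical helper: total relative cost of the cached prefix."""
    cost = 0.0
    expires_at = None
    for minute in sorted(request_minutes):
        is_hit = expires_at is not None and minute < expires_at
        cost += READ if is_hit else write_multiplier
        # Both writes and reads restart the TTL clock.
        expires_at = minute + ttl_minutes
    return cost


# Hypothetical agent that makes six requests, ten minutes apart.
schedule = [0, 10, 20, 30, 40, 50]
print(f"uncached: {len(schedule):.2f}")                       # prints uncached: 6.00
print(f"5-minute: {prefix_cost(schedule, 5, WRITE_5M):.2f}")  # prints 5-minute: 7.50
print(f"1-hour: {prefix_cost(schedule, 60, WRITE_1H):.2f}")   # prints 1-hour: 2.50
```

With this schedule, the 5-minute cache expires before every request, while the 1-hour cache is written once and read five times. When requests arrive less than five minutes apart, the cheaper 5-minute write comes out ahead instead.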

Getting started

All of these features are now available in public beta on the Anthropic API. Visit our documentation to learn more or watch the keynote from our developer conference to see these capabilities in action.
