Agent identity in Claude Tag: a new access model for autonomous, team-wide AI

How Claude Tag’s agent identity access model works, and best practices for configuring it in your team’s workspace.

For an AI agent to do its best work on a human-agent team, it needs access to the same tools, documents, and context humans have.

In a “single-player” AI experience (where one person chats with one assistant), that’s straightforward: you connect your own accounts and the agent acts on your behalf. But in a “multiplayer” AI experience like Claude Tag, Claude sits in a shared channel alongside many people at once, and it draws on tools and context that belong to the workspace rather than to any one individual.

To make multiplayer experiences work, Claude needs its own accounts for those tools, set up by an admin and tied to the workspace. We call this access model agent identity.

In this post, we explain how agent identity works, how it moves permissions from per-user to per-channel, and how to scope it well in your own workspace.

Why “act as the user” breaks down

When you use AI as a personal assistant, you can connect platforms like Google Drive, GitHub, and your calendar, and let the model use your access permissions to read and write in them.

This model doesn’t work for Claude Tag for two reasons:

  • Increasing agent autonomy. The length of a task that an AI agent can reliably complete on its own has been doubling roughly every four months. Agents now schedule their own tasks for later and respond to events long after the person who asked has logged off. Users set up routines that trigger the agent in specific situations, but from there it works largely autonomously.
  • Multiplayer teams. Claude Tag places Claude in shared spaces where teams are already working, such as a channel where three engineers and a PM are debugging together. But when more than one person is steering, whose permissions apply? No single person is the right choice every time. Giving the agent its own identity lets admins define what it can do in Slack independently of the humans involved, and keeps a distinct record of what it does there.
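
To get a feel for the autonomy trend, here is a rough worked sketch. It assumes the growth is exactly exponential with a four-month doubling time, which is a simplification of an approximate figure. The symbols are ours: T_0 is today’s reliable task length and t is elapsed time in months.

$$
T(t) = T_0 \cdot 2^{t/4}, \qquad T(12) = T_0 \cdot 2^{3} = 8\,T_0
$$

Under that assumption, reliable task length grows about eightfold in a year, so more and more of an agent’s work would outlast the session of the person who requested it.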

Claude acts as itself

In a channel where Claude Tag is active, Claude isn’t acting on behalf of a single user. It has its own account in each system it touches: it posts in Slack as the Claude app, opens pull requests as the Claude GitHub App, and queries your warehouse under a service account provisioned by an admin.

And because there are no personal user credentials in play, a shared channel can never become a side door into someone’s private documents.

Inheriting permissions

In the agent identity model, admins define an identity—the baseline set of connections and skills Claude holds everywhere—at the workspace level, and every channel inherits it by default. Then, where it makes sense, they can override it at the channel level, such as by granting the engineering channel access to GitHub and the data warehouse, or confining a CRM connection to a single private channel.
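
One way to picture this inheritance is as a merge of two maps. The minimal sketch below is not Claude Tag’s implementation: the channel names and access levels are placeholders for illustration.

```python
# Hypothetical workspace baseline: connections Claude holds everywhere.
WORKSPACE_BASELINE = {"slack": "write", "drive": "read"}

# Hypothetical per-channel overrides that grant or change access.
CHANNEL_OVERRIDES = {
    "engineering": {"github": "write", "warehouse": "read"},
    "sales-private": {"crm": "write"},
}


def effective_connections(channel: str) -> dict[str, str]:
    """Return the baseline with this channel's overrides applied on top."""
    return {**WORKSPACE_BASELINE, **CHANNEL_OVERRIDES.get(channel, {})}
```

A channel with no overrides gets the baseline unchanged, and the CRM connection exists only in the one channel that lists it.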

In addition to credentials, admins also define:

  • Repository access: which repos Claude can read and write to.
  • Connectors: the tools and API keys that Claude uses to do its job. Across an organization, different API keys can connect to the same service at different permission levels (e.g., Claude might be given read-only warehouse access in a general channel, and write access in the data team’s private one).
  • Skills and plugins: folders of instructions, scripts, and resources Claude loads dynamically to improve performance on specialized tasks.
  • Standing instructions: custom instructions and context for each channel.
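
These four settings can be sketched as one profile record per channel. The class names, field names, and key references below are hypothetical rather than Claude Tag’s actual schema; the point is how two API keys for the same warehouse yield different permission levels in different channels.

```python
from dataclasses import dataclass, field


@dataclass(frozen=True)
class Connector:
    """Hypothetical connector: one API key at one permission level."""
    key_ref: str      # a reference to the stored key, not the secret itself
    can_write: bool


@dataclass
class ChannelProfile:
    """Hypothetical profile holding the four admin-defined settings."""
    repos: dict[str, str] = field(default_factory=dict)  # repo -> "read"/"write"
    connectors: dict[str, Connector] = field(default_factory=dict)
    skills: list[str] = field(default_factory=list)
    instructions: str = ""

    def allows(self, service: str, write: bool = False) -> bool:
        """True if the service is connected at the requested level."""
        connector = self.connectors.get(service)
        return connector is not None and (connector.can_write or not write)


# Same service, two keys, two permission levels (names are illustrative).
general = ChannelProfile(
    connectors={"warehouse": Connector("warehouse-readonly-key", can_write=False)}
)
data_team = ChannelProfile(
    connectors={"warehouse": Connector("warehouse-write-key", can_write=True)}
)
```

In this sketch, Claude can read the warehouse from either channel but write to it only from the data team’s.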

Because this model is built around distinct Claude identities, revoking an identity ends Claude’s access everywhere that identity was used. That takes much less effort than auditing individual agent actions across dozens of user accounts.
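
A minimal sketch of why revocation is a single step, assuming a hypothetical registry that keys every grant by identity (the class, method, and identity names are illustrative, not a real API):

```python
class IdentityRegistry:
    """Hypothetical store that maps each agent identity to its services."""

    def __init__(self) -> None:
        self._grants: dict[str, set[str]] = {}

    def grant(self, identity: str, service: str) -> None:
        self._grants.setdefault(identity, set()).add(service)

    def can_access(self, identity: str, service: str) -> bool:
        return service in self._grants.get(identity, set())

    def revoke(self, identity: str) -> None:
        # One deletion removes every grant held by this identity.
        self._grants.pop(identity, None)


registry = IdentityRegistry()
registry.grant("engineering", "github")
registry.grant("engineering", "warehouse")
registry.grant("legal", "drive")
registry.revoke("engineering")  # other identities keep their grants
```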

How the agent identity model works

Agent identity replaces the question “what can this user do?” with “what can this agent do in this compartment?” That’s a departure from per-user access control lists (ACLs): a channel member without direct access to a repo can ask Claude to read it, as long as the channel’s profile grants Claude that permission.
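
The two questions can be put side by side in a short sketch. The users, channels, repo name, and function names are made up for illustration; what matters is which value each check looks up.

```python
# Hypothetical per-user ACL: who can read which repos directly.
USER_ACL = {"alice": {"backend-repo"}, "bob": set()}

# Hypothetical channel profiles: which repos Claude can read in each channel.
CHANNEL_PROFILES = {"engineering": {"backend-repo"}, "legal": set()}


def user_can_read(user: str, repo: str) -> bool:
    """Per-user model: 'what can this user do?'"""
    return repo in USER_ACL.get(user, set())


def agent_can_read(channel: str, repo: str) -> bool:
    """Agent identity: 'what can this agent do in this compartment?'

    The requester is not an input; only the channel's profile is consulted.
    """
    return repo in CHANNEL_PROFILES.get(channel, set())
```

Here Bob cannot open the repo himself, yet Claude can read it for him in the engineering channel, and cannot read it even for Alice in the legal channel.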

This is unusual, but we think it is a necessary step toward an access model that works for autonomous, multiplayer agents. Below, we sketch out how to think about setting those boundaries.

How identity boundaries work

Claude Tag creates a distinct identity for each private channel; public channels in a workspace share a workspace-level identity. Claude's identity in a legal channel can't reach code that wasn't granted there, and its identity in an engineering channel can't read legal documents that weren't granted there. Memory and access respect those boundaries: what Claude learns in a private channel never appears in the wider workspace.
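
A rough sketch of that boundary. The channel names, identity labels, and helper function are hypothetical.

```python
# Hypothetical set of private channels; all others are treated as public.
PRIVATE_CHANNELS = {"legal", "engineering"}


def identity_for(channel: str) -> str:
    """Private channels get their own identity; public ones share one."""
    return f"channel:{channel}" if channel in PRIVATE_CHANNELS else "workspace"
```

Two public channels resolve to the same identity, while the legal channel gets an identity of its own.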

The identity belongs to the channel, so anyone in it can tag Claude by default, and admins can scope each channel's profile to the least-privileged member. On Enterprise plans, role-based access control lets admins go further and decide which members can invoke Claude at all, so a channel governs both what the agent can reach and who can ask.
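
One reasonable reading of “scope to the least-privileged member” is to keep only the tools every member could already reach on their own. The sketch below expresses that reading as a set intersection; the function name and sample data are assumptions, not a Claude Tag feature.

```python
def scope_to_least_privileged(
    requested: set[str], member_access: dict[str, set[str]]
) -> set[str]:
    """Hypothetical helper: keep requested tools that every member holds."""
    return requested.intersection(*member_access.values())


# Illustrative channel: two engineers and a PM with narrower access.
members = {
    "eng-1": {"github", "warehouse", "drive"},
    "eng-2": {"github", "warehouse", "drive"},
    "pm": {"drive", "github"},
}
profile = scope_to_least_privileged({"github", "warehouse", "drive"}, members)
```

When members’ permissions overlap without nesting, the intersection can be narrower than any single member’s access, which errs on the safe side.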

Broad default access to tools and context

Figure: How teams scope Claude’s tool access in Claude Tag. Broad, low-risk integrations run in shared channels under an agent identity, while personal or team-specific tools stay in DMs and run as the user.

Running Claude Tag inside Anthropic, we found that its value compounds with tool and context access. Each connected system makes every other one more useful, because Claude can combine context across them—pulling a thread from Slack, a doc from Drive, a ticket from a tracker, and a query from a warehouse into one answer that no single tool could provide.

The teams that get the most out of Claude are the ones that grant it generous access from the start, then pare it back to fit their organization’s admin preferences. Agent identity lets admins give Claude a scope broad enough for useful cross-system work, with boundaries firm enough that access never travels somewhere it wasn’t granted. Our advice is to start with a baseline profile in a few channels, read the audit trail, and then extend access where the work justifies it, one deliberate grant at a time.

Organizations that need finer control can disable Claude Tag in specific channels, or apply role-based access control (RBAC) to restrict it to specific users.
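
Those two controls can be sketched as a gate that runs before Claude takes a request. The role names, channel names, and the convention that None means “no RBAC restriction” are assumptions for illustration.

```python
from typing import Optional

DISABLED_CHANNELS = {"hr-confidential"}            # hypothetical
USER_ROLES = {"alice": {"engineer"}, "bob": {"contractor"}}  # hypothetical


def can_invoke(user: str, channel: str, allowed_roles: Optional[set[str]]) -> bool:
    """Decide whether this user may tag Claude in this channel."""
    if channel in DISABLED_CHANNELS:
        return False  # disabled for everyone, regardless of role
    if allowed_roles is None:
        return True   # default: anyone in the channel can tag Claude
    # RBAC: the user needs at least one permitted role.
    return bool(USER_ROLES.get(user, set()) & allowed_roles)
```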

Direct messages

With Claude Tag, direct messages work differently from shared channels. DMs run on each user’s individual claude.ai account, with their connectors, their credentials, and their name on the result. This makes DMs the right place for tasks and tools that should never live in a channel, like email drafts or software only you have a license for.
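
A minimal sketch of that split, assuming hypothetical connector tables and a hypothetical routing function, shows that personal connectors are looked up only for DMs.

```python
from typing import Optional

# Hypothetical tables; the names are illustrative only.
PERSONAL_CONNECTORS = {"alice": {"email", "calendar"}}
CHANNEL_CONNECTORS = {"engineering": {"github", "warehouse"}}


def resolve_actor(user: str, channel: Optional[str]) -> tuple[str, set[str]]:
    """Return (name on the result, usable connectors); channel=None is a DM."""
    if channel is None:
        # DM: run on the user's own account.
        return user, PERSONAL_CONNECTORS.get(user, set())
    # Shared channel: run as Claude; personal connectors are never consulted.
    return "claude", CHANNEL_CONNECTORS.get(channel, set())
```

The same person gets their email connector in a DM and only the channel’s tools when they tag Claude in a shared space.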

Security and audit

When an admin adds a connection to a channel's profile, the credential is stored independently and mapped to that channel's identity, then injected at the network boundary at request time. Outbound traffic to any host an admin hasn't allowed is blocked outright. On the audit side, every routine, memory write, and network call made with agent credentials is recorded, and because Claude acts under its own service accounts, those actions also land in each connected system's own logs.
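
The request path described here might look roughly like the sketch below. It is not Claude Tag’s implementation: the in-memory credential store, hostnames, bearer-token header, and audit record shape are placeholders, and no request is actually sent.

```python
from urllib.parse import urlsplit

# Hypothetical store, kept outside the agent: (identity, host) -> secret.
CREDENTIALS = {("engineering", "git.example.com"): "example-token"}
# Hypothetical admin allowlist of outbound hosts.
ALLOWED_HOSTS = {"git.example.com"}
audit_log: list[dict] = []


def prepare_outbound(identity: str, url: str, headers: dict[str, str]) -> dict[str, str]:
    """Check the allowlist, record the call, and inject the credential."""
    parts = urlsplit(url)
    if parts.hostname not in ALLOWED_HOSTS:
        raise PermissionError(f"outbound request to {parts.hostname} blocked")

    outgoing = dict(headers)  # copy, so the caller's headers never hold the secret
    token = CREDENTIALS.get((identity, parts.hostname))
    if token is not None:
        # Record the call made with agent credentials, without the secret.
        audit_log.append({"identity": identity, "host": parts.hostname})
        outgoing["Authorization"] = f"Bearer {token}"
    return outgoing
```

Injecting at the boundary means the agent composes requests without handling the secret.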

What’s next

Agent identity is the foundation of Claude Tag’s access model, and we plan to strengthen its security offerings in two ways. Just-in-time credential grants will let a user approve a single sensitive action in the moment without permanently widening the agent’s scope. An identity-aware overlay, aimed at organizations with more complex clearance structures, will add user-level checks on top of an agent’s scope, so Claude acts only when both the channel’s profile and the requesting user’s own permissions allow it.

The shift from single-player to multiplayer AI in products like Claude Tag makes long-running, team-based work possible. Agent identity keeps Claude’s access to tools broad enough to be useful, yet scoped tightly enough to be secure at enterprise scale.

This article was written by Noah Zweben, a member of technical staff on the Claude Code team.
