Agent observability on the Claude Platform

Announcing OpenTelemetry traces from Claude Managed Agents, the Messages API, and Anthropic SDKs on the Claude Platform.

  • Date: October 14, 2026
  • Reading time: 3 min

You can now send OpenTelemetry (OTel) traces from Claude Managed Agents, the Messages API, and Anthropic SDKs to any OTel-compatible tool and follow each step your agents take. If you already send Claude Code or Cowork traces to your observability tool, the agents you build on the Claude Platform can show up in the same place.

Trace agents with OpenTelemetry

Trusting an agent with more access starts with tracing its model calls, tool use, and MCP server calls. Review its traces, then widen its access as it proves reliable.

Add a destination in the Claude Console, and every agent turn, model call, and tool use arrives in your observability tool as a standard OpenTelemetry trace, with latency, tokens, and IDs.
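
To see how these pieces might fit together, here is a minimal sketch that rebuilds one agent turn from its spans using span IDs and parent IDs, then reports latency and tokens. Token counts use the gen_ai.usage.input_tokens and gen_ai.usage.output_tokens attributes. The Span class, the span names, the nesting under a single turn, and all values are sample data for illustration, not the exact trace format Claude emits.

```python
from dataclasses import dataclass, field
from typing import Optional


@dataclass
class Span:
    """Hypothetical, simplified view of an OpenTelemetry span."""
    span_id: str
    parent_id: Optional[str]
    name: str
    start_ns: int
    end_ns: int
    attributes: dict = field(default_factory=dict)

    @property
    def latency_ms(self) -> float:
        return (self.end_ns - self.start_ns) / 1_000_000


def render_tree(spans, parent_id=None, depth=0):
    """Return one indented line per span, children ordered by start time."""
    children = [s for s in spans if s.parent_id == parent_id]
    lines = []
    for span in sorted(children, key=lambda s: s.start_ns):
        indent = "  " * depth
        lines.append(f"{indent}{span.name} ({span.latency_ms:.0f} ms)")
        lines.extend(render_tree(spans, span.span_id, depth + 1))
    return lines


MS = 1_000_000  # nanoseconds per millisecond
INPUT_TOKENS = "gen_ai.usage.input_tokens"
OUTPUT_TOKENS = "gen_ai.usage.output_tokens"

# Sample spans, names, and values for one agent turn.
spans = [
    Span("a1", None, "agent turn", 0, 2500 * MS),
    Span("b1", "a1", "model call", 0, 1200 * MS,
         {INPUT_TOKENS: 300, OUTPUT_TOKENS: 50}),
    Span("c1", "a1", "tool use", 1200 * MS, 1500 * MS),
    Span("b2", "a1", "model call", 1500 * MS, 2500 * MS,
         {INPUT_TOKENS: 420, OUTPUT_TOKENS: 80}),
]

# Spans without a token count (the turn and the tool use) contribute zero.
total_tokens = sum(
    s.attributes.get(INPUT_TOKENS, 0) + s.attributes.get(OUTPUT_TOKENS, 0)
    for s in spans
)

print("\n".join(render_tree(spans)))
print(f"total tokens: {total_tokens}")
```

Observability tools use the same parent links to draw a trace as a timeline, which makes it easier to see whether a slow turn spent its time in the model or in a tool.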

How OpenTelemetry traces work

Works with your observability tools

Claude traces follow the OpenTelemetry GenAI semantic conventions, so data from Claude and other providers works in the same tools and dashboards.
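
As a rough sketch of why shared conventions matter, the example below totals token usage per provider with a single query. The gen_ai.* attribute names come from the GenAI semantic conventions (older versions use gen_ai.system for the provider); Claude traces set these attributes, and the helper function, the second provider name, and the numbers are hypothetical.

```python
from collections import defaultdict


def tokens_by_provider(span_attributes):
    """Hypothetical helper: sum input and output tokens per provider."""
    totals = defaultdict(lambda: {"input": 0, "output": 0})
    for attrs in span_attributes:
        provider = attrs.get("gen_ai.provider.name")
        if provider is None:
            continue  # skip spans that do not name a GenAI provider
        totals[provider]["input"] += attrs.get("gen_ai.usage.input_tokens", 0)
        totals[provider]["output"] += attrs.get("gen_ai.usage.output_tokens", 0)
    return dict(totals)


# Sample values; "other_provider" is a placeholder.
span_attributes = [
    {"gen_ai.provider.name": "anthropic",
     "gen_ai.usage.input_tokens": 300, "gen_ai.usage.output_tokens": 50},
    {"gen_ai.provider.name": "other_provider",
     "gen_ai.usage.input_tokens": 200, "gen_ai.usage.output_tokens": 40},
    {"gen_ai.provider.name": "anthropic",
     "gen_ai.usage.input_tokens": 420, "gen_ai.usage.output_tokens": 80},
    {"http.request.method": "GET"},  # an unrelated span, ignored
]

print(tokens_by_provider(span_attributes))
```

Because every provider reports under the same attribute keys, the query needs no provider-specific branches.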

Claude traces also work with any OpenTelemetry tool that exposes a standard OpenTelemetry Protocol (OTLP) endpoint.
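
One way to check such an endpoint is to send it a single test span yourself. This minimal sketch builds an OTLP/HTTP request with a JSON body, assuming a collector on localhost at port 4318 (the OTLP/HTTP default) with no authentication. The helper function and the service and span names are hypothetical, and the transport Claude uses for a destination may differ.

```python
import json
import secrets
import time
import urllib.request


def build_test_request(base_url):
    """Hypothetical helper: build an OTLP/HTTP JSON request with one span."""
    start_ns = time.time_ns()
    span = {
        "traceId": secrets.token_hex(16),  # 16 bytes, hex encoded
        "spanId": secrets.token_hex(8),  # 8 bytes, hex encoded
        "name": "otlp-smoke-test",  # hypothetical span name
        "kind": 1,  # SPAN_KIND_INTERNAL
        # OTLP JSON encodes 64-bit integers as decimal strings.
        "startTimeUnixNano": str(start_ns),
        "endTimeUnixNano": str(start_ns + 1_000_000),  # 1 ms later
    }
    payload = {
        "resourceSpans": [{
            "resource": {"attributes": [{
                "key": "service.name",
                "value": {"stringValue": "endpoint-check"},  # hypothetical
            }]},
            "scopeSpans": [{"spans": [span]}],
        }]
    }
    return urllib.request.Request(
        base_url.rstrip("/") + "/v1/traces",  # default OTLP/HTTP trace path
        data=json.dumps(payload).encode("utf-8"),
        headers={"Content-Type": "application/json"},
        method="POST",
    )


# Assumption: a local collector; this only builds the request, it does not send it.
request = build_test_request("http://localhost:4318")
print(request.get_method(), request.full_url)
```

Pass the request to urllib.request.urlopen to send it, adding any authentication headers your tool requires, then look for the span in your tool.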

Get started

OpenTelemetry traces on the Claude Platform are available in public beta. Managed Agents and the Messages API need a destination configured in the Claude Console, while Anthropic SDKs export traces automatically.

See the docs to get started.
