Agent view in Claude Code

  • Product: Claude Code
  • Date: May 11, 2026
  • Reading time: 3 min

Today we're introducing agent view in Claude Code: one place to manage all your Claude Code sessions.

If you've run agents in parallel before, you've probably had to juggle multiple terminal tabs, a tmux grid, and an overloaded mental ledger of what to tackle next.

With agent view in Claude Code, you can kick off new agents, send them to the background, and jump in only when Claude needs you. See at a glance which agents are waiting on you, which are still working, and which are done, so you can steer many of them at once.

How it works

Agent view makes it easier to see and interact with your Claude Code sessions in the CLI.

See everything at once

To open agent view, press the left arrow from any session or run "claude agents" from the terminal. Each row shows the session, whether it needs your input, the contents of its last response, and when you last interacted with it.
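
If you open agent view from the terminal often, a small shell function can save some typing. Here is a minimal sketch: open_agent_view is a hypothetical name, and the check that the CLI is installed is our own addition rather than part of Claude Code.

```shell
# open_agent_view is a hypothetical helper name, not a Claude Code command.
open_agent_view() {
  # Stop with a readable message if the claude command cannot be found.
  if ! command -v claude >/dev/null 2>&1; then
    echo "claude not found on PATH" >&2
    return 127
  fi
  # Open agent view.
  claude agents
}
```

Add it to your shell profile and run open_agent_view from a terminal.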

Peek and reply without leaving

Select a session to peek at its last turn. If a session is waiting on a decision, answer inline and it picks back up. To explore the full transcript, press Enter to attach directly to the session.

Background anything

Lastly, you can add any existing session to agent view with "/bg", or skip the foreground entirely and launch a fresh background session with "claude --bg [task]".
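
Launching straight into the background could be wrapped as in the sketch below. It assumes [task] is a plain-language description passed as a single argument, and bg_task is a hypothetical helper name.

```shell
# bg_task is a hypothetical helper name, not a Claude Code command.
bg_task() {
  # Refuse to launch a session with no task description.
  if [ "$#" -eq 0 ]; then
    echo "usage: bg_task <task description>" >&2
    return 2
  fi
  # Assumption: the task is one argument, so "$*" joins all words into one string.
  claude --bg "$*"
}
```

With this in place, typing bg_task fix the flaky login test (a made-up task) passes the whole description to claude --bg as one argument.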

How developers are using agent view

A few patterns we have seen from early users:

  • Scale the number of concurrent sessions: Dispatch several ideas at once, each optionally paired with a skill, and return to a list of pull requests ready for review.
  • Manage long-running agents: PR babysitters, dashboard updaters, and other looping jobs show their next run time right in the list.
  • Navigate between separate sessions: In the middle of a session, press the left arrow, start a related task or ask a quick codebase question, then press the right arrow to return to what you were doing. Peek shows the answer when it lands.
  • See what shipped: Status indicators on each row plus the title in peek make it easy to scan which sessions produced a PR.
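
The first pattern, dispatching several ideas at once, might look something like this. It is a sketch that assumes claude --bg returns once the session has launched; dispatch_tasks and the one-task-per-line file format are hypothetical, and pairing tasks with skills is left out.

```shell
# dispatch_tasks is a hypothetical helper; the file format is also an assumption:
# one task per line, with blank lines and lines starting with "#" ignored.
dispatch_tasks() {
  # Read from file descriptor 3 so claude keeps the caller's standard input.
  # The -n test also handles a final line that lacks a trailing newline.
  while IFS= read -r task <&3 || [ -n "$task" ]; do
    case "$task" in
      ''|'#'*) continue ;;
    esac
    # Assumption: this returns after launch, so the sessions run concurrently.
    claude --bg "$task"
  done 3< "$1"
}
```

Run dispatch_tasks ideas.txt (a hypothetical file name), then open agent view to see which sessions are working, waiting on you, or done.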

Getting started

Agent view is available today as a Research Preview on Pro, Max, Ultra, Team, Enterprise, and Claude API plans. Opt in by running "claude agents". Usual rate limits apply. See the docs for more information.
