Agentic coding is straining CI. Here’s how we scaled test impact analysis at Anthropic

Our CI job volume increased 25x over 6 months. We patched our test selection service three times before finding a sustainable solution.

  • Product: Claude Code, Claude Enterprise, Claude Tag
  • Author: Sachin Malhotra
  • Date: September 14, 2026
  • Reading time: 10 min

AI is evolving CI

Anthropic engineers on average ship 8x as much code per quarter as they did from 2021 to 2025. Claude authors 80% of that code, and it also plays a large role in reviewing and approving PRs.

Writing code is no longer the constraint, and once PR review gets accelerated, CI starts feeling the pressure.

On top of that, the number of tests across our codebase grew 10x, while we added only a nominal number of engineers. This all led to a 25x increase in CI jobs over a six-month period (in case you are trying to do the math, not every test runs on every PR, as I will explain).

This growth threatened to overload our test impact analysis service several times. To keep it from becoming the next bottleneck, we blew up the whole thing and reimagined the service's architecture. But the path there was bumpy, and it started with three quick fixes that lasted 70 days, 29 days, and less than a day, respectively.

Scaling CI is a challenge more engineering teams are likely to face soon as agents continue to accelerate code generation and review. I anticipate horizontally scaled test selection architecture will become the industry standard as teams running agents create both more PRs and more tests. For the companion piece on merges, see Redesigning source control at Anthropic.

In this article, I’ll discuss how we scaled our test impact analysis service at Anthropic and the lesson I learned the hard way: always plan for the exponential. The specific scaling techniques are common: buying bigger machines, parallelizing processes, and restarting the service (yeah, this one still works surprisingly well). They are not the insights to take from this article.

The point is that each of these techniques bought us a fraction of the time it would have a year ago. At the same time, completely redesigning a service also takes a fraction of the time it used to, and it is the far more sustainable option now that writing code is no longer the bottleneck.

The more you can anticipate this strain and plan how your architecture will evolve with it, the less time you will waste on half-measures.

The test impact analysis architecture

Many of my peers work at organizations where every test is still run on every change. This works up to a point, but doesn’t scale: CI gates get increasingly long, expensive, and untrustworthy.

Additionally, humans are great at determining which test failures don’t apply to them, while agents require more context and direction. When agents get a specific set of valid tests, they can self-verify and iterate more effectively.

At Anthropic, we built a deterministic test impact analysis (or test selection) service that decides which tests run on each change based on past test results and package relevance. This isn’t an uncommon practice, and there is a category of vendors with offerings in this area.

Our service depends on two deterministic components staying in sync:

  • A “listener” records the test results from every CI run.
  • A “selector” reads the test result history and determines which tests run on which open PRs.
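
A minimal sketch of how those two components could fit together, assuming a simple rule: pick the tests relevant to the changed packages, then drop the ones that have mostly been failing. The class names, the window size, the failure cutoff, and the package-to-test map are all hypothetical, not our production logic.

```python
from collections import defaultdict, deque

WINDOW = 20          # hypothetical: recent results kept per test
MAX_FAIL_RATE = 0.5  # hypothetical: above this, treat the test as noise


class Listener:
    """Records pass/fail results from every CI run."""

    def __init__(self):
        self.history = defaultdict(lambda: deque(maxlen=WINDOW))

    def record(self, test, passed):
        self.history[test].append(passed)


class Selector:
    """Reads the history and picks the tests for a PR."""

    def __init__(self, history, tests_by_package):
        self.history = history
        self.tests_by_package = tests_by_package

    def _is_trustworthy(self, test):
        runs = self.history.get(test)
        if not runs:
            # Assumption: a test is skipped until the listener has seen it run.
            return False
        return runs.count(False) / len(runs) <= MAX_FAIL_RATE

    def select(self, changed_packages):
        relevant = {
            test
            for package in changed_packages
            for test in self.tests_by_package.get(package, ())
        }
        # Sorting keeps the output deterministic for the same inputs.
        return sorted(t for t in relevant if self._is_trustworthy(t))


listener = Listener()
for passed in (True, True, True):
    listener.record("test_login", passed)
for passed in (False, False, True):
    listener.record("test_token", passed)
listener.record("test_invoice", True)

selector = Selector(
    listener.history,
    {"auth": ["test_login", "test_token"], "billing": ["test_invoice"]},
)
print(selector.select(["auth"]))  # ['test_login']
```

The selector is only as good as the history it reads, which is why the two pieces have to stay in sync.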

This is effective, but when multiple CI jobs run every second, the listener falls further and further behind the PR queue. For an AI-native SDLC, a small lag can have a big impact. For example, 20 minutes of listener lag can translate into tens of thousands of test updates that never reach the selector in time. While the selector is working from stale history:

  • If a bad change gets merged, a test starts failing for everyone else, causing multiple unnecessary investigations.
  • If a dependency starts flaking, flaky reds start blocking merges.
  • If a test gets fixed or a new one gets added, it won't run until the listener catches up, risking a regression.
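
A quick sketch shows how a modest lag turns into that many missing updates. Assume results arrive at a steady rate λ, the listener applies them at rate μ, L is the lag, and B is the backlog of unapplied updates. The 25 updates per second is a hypothetical rate chosen only for illustration.

$$
B \approx \lambda L = 25\ \text{updates/s} \times 1200\ \text{s} = 30{,}000\ \text{updates}
$$

$$
\frac{dB}{dt} = \lambda - \mu
$$

Once λ exceeds μ, the backlog keeps growing until traffic drops or capacity rises.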

All of this ran as a single process, because keeping a running history per test meant a single writer had to apply the results in order. This v0 design prevented us from sharding horizontally.
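
To see why a running history wants a single writer, consider a minimal sketch with a hypothetical order-dependent statistic, a consecutive-failure streak. The same four results give different answers depending on the order in which they are applied.

```python
def failure_streak(results):
    """Hypothetical running statistic: consecutive failures at the end of history."""
    streak = 0
    for passed in results:
        streak = 0 if passed else streak + 1
    return streak


# What really happened: the test failed three times, then got fixed.
true_order = [False, False, False, True]
# What racing writers might apply: the passing result lands first.
raced_order = [True, False, False, False]

print(failure_streak(true_order))   # 0
print(failure_streak(raced_order))  # 3
```

In the raced ordering, a test that has already been fixed still looks broken.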

The bumpy road to redesign

By October of last year the service was already showing signs of strain, and we got paged two days straight.

Patch 1: A bigger machine

The first fix was easy: we doubled the cores running the service. We also knew it would be fleeting.

[Figure: Conversation recreated. Based on real events.]

Even when the trend line was clear, ownership was murky. No one wanted to own another piece of infrastructure. Also, the CI team had bigger fish to fry.

Patch 2: Sharding

At this point we were getting paged pretty frequently for the lag building up in the listener. To drive some long-term fixes, I started a long-running session in an internal version of Claude Tag dedicated to monitoring the service. Any time the listener fell more than 50,000 jobs behind, Claude would ping me and resume our conversation on next steps.

This went on for months, and it was helpful not to have to constantly remind Claude of past efforts or context. Claude often argued for an overhaul, but we usually settled on another patch.

[Figure: Verbatim conversation on an internal version of Claude Tag with some redactions.]
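
The trigger behind those pings can be sketched in a few lines. Only the 50,000-job threshold comes from our setup. Measuring lag from cumulative counters, alerting once per crossing, and the sample numbers are assumptions for illustration.

```python
LAG_THRESHOLD = 50_000  # jobs behind


def lag_alerts(samples, threshold=LAG_THRESHOLD):
    """Yield the lag each time it crosses above the threshold.

    Assumption: each sample is a pair of cumulative (enqueued, processed) counts.
    """
    above = False
    for enqueued, processed in samples:
        lag = enqueued - processed
        if lag > threshold and not above:
            yield lag  # alert on the crossing, not on every bad sample
        above = lag > threshold


# Hypothetical counter readings.
samples = [
    (100_000, 90_000),
    (180_000, 120_000),
    (250_000, 180_000),
    (260_000, 240_000),
    (340_000, 285_000),
]
print(list(lag_alerts(samples)))  # [60000, 55000]
```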

In February, the exponential growth of CI jobs started to strain the service once again. This time, we decided to parallelize.

The listener didn’t need one global writer to order test results correctly. It needed a single writer per package, since ordering only matters within each section of our codebase. Claude generated the code for us to split each package’s state into a shard with its own worker.
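
A minimal sketch of that pattern, assuming one queue and one worker thread per package and a single dispatcher feeding them. The names are hypothetical, and this is not the code Claude generated. It shows the ordering guarantee rather than a throughput gain.

```python
import queue
import threading
from collections import defaultdict


class Shard:
    """Owns one package's state. Only its worker thread writes to history."""

    def __init__(self):
        self.inbox = queue.Queue()  # FIFO, so per-package order is preserved
        self.history = defaultdict(list)
        threading.Thread(target=self._run, daemon=True).start()

    def _run(self):
        while True:
            test, passed = self.inbox.get()
            self.history[test].append(passed)
            self.inbox.task_done()


class ShardedListener:
    def __init__(self):
        self.shards = defaultdict(Shard)  # a shard is created on first use

    def submit(self, package, test, passed):
        # Assumption: only one dispatcher thread calls submit().
        self.shards[package].inbox.put((test, passed))

    def drain(self):
        for shard in self.shards.values():
            shard.inbox.join()  # wait until every queued result is applied


listener = ShardedListener()
listener.submit("auth", "test_login", False)
listener.submit("billing", "test_invoice", True)
listener.submit("auth", "test_login", True)
listener.drain()
print(listener.shards["auth"].history["test_login"])  # [False, True]
```

Packages progress independently, but in this shape every shard's state still lives inside one process and shares its memory limit.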

We also knew this fix would be fleeting, but we didn’t realize it would only buy us 29 days.

Patch 3: Daily restarts

In March, the process was reaching its memory limit by mid-afternoon on most weekdays. Again, we looked for quick fixes, but none of them solved the problem:

  • We found only four bugs.
  • Swapping the memory allocator as a quick hack did nothing. We were trying to optimize garbage collection, but that wasn’t really the solution.
  • We didn’t want to risk memory profiling a singleton already under heavy load.
  • Restarting bought us less than a day.

We also discovered daily restarts were resulting in the service gradually falling further behind. When it fell behind for more than an hour, which happened several times, a ton of job results weren’t recorded by the listener.

To be clear, this doesn’t mean CI never ran on those PRs, or that untested code was pushed to production. What it meant was that the listener didn’t pick up some results, which meant our test-selection component was using stale data to decide what to run and what not to on PRs. Mostly this translated into us running tests that were already super flaky or widespread-failing across the board.

The redesign

It was (past) time to redesign the service, and we took Claude’s advice: we gave the test selection service a database, or an in-memory data store to be exact. That moved a huge chunk of the state and processing out of the singleton’s own memory.

Now, any listener worker can process any result, append it to a journal in the in-memory store, and move on without holding anything in memory. The workers are stateless and therefore horizontally scalable. A small, separate consumer process rolls the journal up into per-test history every few seconds, and the selector can look up the relevant result history quickly.
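
A minimal sketch of that flow, with a lock-protected object standing in for the external data store and threads standing in for the workers. The names, the JSON fields, and the choice to restore order using a finish timestamp are assumptions for illustration, not our implementation.

```python
import bisect
import json
import threading
from concurrent.futures import ThreadPoolExecutor


class Store:
    """Hypothetical stand-in for the external in-memory data store."""

    def __init__(self):
        self._lock = threading.Lock()
        self._journal = []
        self.history = {}  # test name -> sorted list of (finished_at, passed)

    def append(self, entry):
        with self._lock:
            self._journal.append(entry)

    def take_batch(self):
        with self._lock:
            batch, self._journal = self._journal, []
        return batch


def listen(store, raw):
    """Stateless worker: parse one result, append it, keep nothing."""
    event = json.loads(raw)
    store.append((event["finished_at"], event["test"], event["passed"]))


def roll_up(store):
    """Single consumer: fold the journal into per-test history."""
    for finished_at, test, passed in store.take_batch():
        # Assumption: inserting by finish time restores order for late arrivals.
        bisect.insort(store.history.setdefault(test, []), (finished_at, passed))


def lookup(store, test):
    """Selector-side read: results for one test, oldest first."""
    return [passed for _, passed in store.history.get(test, [])]


events = [
    '{"finished_at": 3, "test": "test_login", "passed": true}',
    '{"finished_at": 1, "test": "test_login", "passed": false}',
    '{"finished_at": 2, "test": "test_invoice", "passed": true}',
]

store = Store()
with ThreadPoolExecutor(max_workers=4) as pool:
    list(pool.map(lambda raw: listen(store, raw), events))
roll_up(store)  # would run on a timer every few seconds
print(lookup(store, "test_login"))  # [False, True]
```

The single-writer requirement doesn't disappear here. It moves to the small roll-up step, so the workers can be added or restarted freely. A production version would also want to trim the journal only after a batch is safely applied.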

This distributed architecture is more expensive to run, but it is much easier to scale and memory profile than a shaky singleton. The project took a single engineer three weeks. A year ago, it would have taken closer to a quarter.

[Figure: Queued, unprocessed job-result events, hourly max. Before: a backlog built up most days and grew week over week. After cutover and tuning: flat.]

It needed some fine-tuning (sizing the journal and the number of workers), which Claude did largely autonomously, and the service has remained stable since.
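
A first-pass estimate for those two knobs might look like the sketch below. The formulas are standard capacity arithmetic rather than the tuning Claude actually did, and every input value is hypothetical.

```python
import math


def workers_needed(peak_per_s, ms_per_result, target_utilization):
    """Average busy workers at peak, scaled up to leave slack for bursts."""
    busy = peak_per_s * ms_per_result / 1000
    return math.ceil(busy / target_utilization)


def journal_entries(peak_per_s, rollup_interval_s, tolerated_stall_s):
    """Entries the journal must hold if the consumer stalls for a while."""
    return math.ceil(peak_per_s * (rollup_interval_s + tolerated_stall_s))


# Hypothetical inputs: 400 results/s at peak, 50 ms each, 50% target utilization.
print(workers_needed(400, 50, 0.5))  # 40
# Hypothetical inputs: roll up every 5 s, survive a 300 s consumer stall.
print(journal_entries(400, 5, 300))  # 122000
```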

What I would do differently

If I were sent back in time to October 2025 knowing what I know now, I would approach this and other projects differently.

First, I would account for the AI exponential. CI jobs increase exponentially as the average number of agents per engineer rises and as accelerated PR approval becomes more sophisticated.

The shape of PRs at Anthropic has also changed over time, since Claude prefers smaller, more granular PRs (another good reason not to run every test against every PR). That translates into more CI jobs in a given day. The activity floor is also higher because agents push overnight and on weekends, but load remains bursty because human engineers still drive and approve a significant number of PRs.

My advice to engineering teams: whether you build or buy, assume your architecture will be at 25x load within two quarters. Over-engineering as a concept is starting to fade, or at least the bar for it is moving much higher. You can now design your v0 for 10-20x the scale you expect, as long as your budget allows for it.
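
To put numbers on that, here is a small sketch of how long a given amount of headroom lasts. It assumes smooth exponential growth of 25x every six months starting from full utilization, which real traffic will only approximate. The function name is hypothetical.

```python
import math


def months_of_headroom(headroom, growth=25.0, period_months=6.0):
    """Solve growth ** (t / period_months) == headroom for t.

    Assumption: load grows as a smooth exponential.
    """
    return period_months * math.log(headroom) / math.log(growth)


for headroom in (2, 10, 20):
    print(f"{headroom}x headroom: {months_of_headroom(headroom):.1f} months")
# 2x headroom: 1.3 months
# 10x headroom: 4.3 months
# 20x headroom: 5.6 months
```

At that rate, doubling capacity buys weeks, and even 20x is used up inside two quarters.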

Instrument your services to act as Claude’s eyes and ears. Good instrumentation lets Claude hill-climb and fix problems incrementally, much better and faster than we could manually. In particular, ensure that the number of CI jobs coming in equals the number going out.
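
A minimal sketch of that check, assuming each job has a unique ID that can be read at both ends of the pipeline for a closed time window. The function and the IDs are hypothetical. It compares IDs as well as totals, because a dropped job and a duplicated job can cancel out in a plain count.

```python
from collections import Counter


def reconcile(jobs_in, jobs_out):
    """Compare job IDs entering and leaving the pipeline for one window."""
    seen_in, seen_out = Counter(jobs_in), Counter(jobs_out)
    return {
        "in": len(jobs_in),
        "out": len(jobs_out),
        # Counter subtraction keeps only positive counts.
        "missing": sorted((seen_in - seen_out).elements()),
        "extra": sorted((seen_out - seen_in).elements()),
    }


# Hypothetical IDs: totals match, but job-3 was dropped and job-2 was duplicated.
report = reconcile(
    ["job-1", "job-2", "job-3", "job-4"],
    ["job-1", "job-2", "job-2", "job-4"],
)
print(report)
# {'in': 4, 'out': 4, 'missing': ['job-3'], 'extra': ['job-2']}
```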

Keep state out of the process from the start. I’d also avoid running any critical service as a single instance unless you can measure it and any canary changes. CI is evolving too quickly to proceed any other way.

Additional CI resources

I’ve also written about how we accelerated CI on-call using Claude Tag.
