Agents you can coach: how Asana builds human-agent teams with Claude

Arnab Bose, Chief Product Officer at Asana, on how Asana runs AI agents as teammates with scoped roles, shared memory, and work that everyone can see.

  • Product: Claude Platform
  • Authors: Aleksandra Todorova, Kristen Swanson
  • Date: September 29, 2026
  • Reading time: 15 min

This is the third post in our series on building human-agent teams. The first shared what we’ve learned working with multiplayer AI at Anthropic. The second shared how Slack turns workplace conversation into the context agents need. This one looks at what changes when agents operate on the same platform where teams work.

Years before it introduced AI agents, Asana was iterating on ways to encode structure and accountability into how teams work together. The result was the Work Graph® model, which maps every task, project, goal, and conversation as a web of relationships, with defined owners, contributors, and dependencies.

When Asana started building AI agents, it decided that agents would operate within this same model rather than in new context structures built for AI. Agents would have defined roles, be assigned tasks, read and write messages, and show up in activity feeds alongside human collaborators, with additional safeguards around what they can access and share.
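To make the idea concrete, here is a minimal sketch of one model serving both people and agents. The Member and Task types, their fields, and the sample names are hypothetical; they illustrate owners, contributors, and dependencies, and are not Asana's schema.

```python
from dataclasses import dataclass, field

# Hypothetical types for illustration only; not Asana's schema or API.


@dataclass(frozen=True)
class Member:
    name: str
    is_agent: bool = False  # people and agents share one member type


@dataclass
class Task:
    title: str
    owner: Member
    contributors: list[Member] = field(default_factory=list)
    depends_on: list["Task"] = field(default_factory=list)
    done: bool = False

    def blockers(self) -> list["Task"]:
        """Return the direct dependencies that are not finished yet."""
        return [t for t in self.depends_on if not t.done]


dana = Member("Dana")
analyst = Member("Insights analyst", is_agent=True)

# An agent owns one task, and a person's task depends on it.
research = Task("Summarize customer feedback", owner=analyst)
brief = Task("Write launch brief", owner=dana,
             contributors=[analyst], depends_on=[research])

print([t.title for t in brief.blockers()])  # ['Summarize customer feedback']
```

Because the agent is just another member, ownership and dependency logic needs no special case for it.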

We talked with Arnab Bose, Asana’s Chief Product Officer, about how Asana’s own teams use Claude and work alongside these agents, which rely on Claude models for complex tasks. We covered how each agent gets its role and access, who trains it, how work stays visible to everyone, and the types of jobs agents hold on human-agent teams at Asana.

Think through and structure your work before agents act on it

For Asana employees, Claude is the default AI tool, connected to the platforms they work in, including Google Drive, Slack, and, of course, Asana.

“A person makes sense of their day by taking unstructured data, an idea they have, a conversation in Slack, a meeting recording in Zoom, a Databricks report, information from Google Docs,” Arnab says. “They talk it through with Claude, and then they can pump all of that into the structure that Asana provides with projects and tasks.” Once the structure is in place, agents can act on it with the three capabilities we described in the first post of this series, Building effective human-agent teams: persistent memory, their own credentials, and shared context.

How to put this into practice:

  • Start with your own ideas. Bring Claude the unstructured pieces of your day, such as an idea, a Slack conversation, or notes spread across docs.
  • Debate and discuss with Claude. Use it as a thinking partner: talk the idea through until the next steps are clear.
  • Log the actionable items to the Work Graph. Move what's actionable into projects and tasks, where agents and colleagues can pick it up.
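The handoff from discussion to logged work can be sketched as a small check. This assumes you ask Claude to end the conversation with a JSON list of action items; the field names, the rule for what counts as actionable, and the sample reply are all hypothetical.

```python
import json

# Assumption: an item is actionable once it has these hypothetical fields.
REQUIRED = ("title", "project", "owner")


def split_items(reply: str) -> tuple[list[dict], list[dict]]:
    """Split items into those ready to log as tasks and those to keep discussing."""
    ready, unclear = [], []
    for item in json.loads(reply):
        if all(item.get(key) for key in REQUIRED):
            ready.append(item)
        else:
            unclear.append(item)
    return ready, unclear


# Hypothetical reply; the second item has no owner yet.
reply = """[
  {"title": "Draft FAQ", "project": "Launch", "owner": "Content writer"},
  {"title": "Rethink pricing page", "project": "Launch", "owner": null}
]"""

ready, unclear = split_items(reply)
print([i["title"] for i in ready])    # ['Draft FAQ']
print([i["title"] for i in unclear])  # ['Rethink pricing page']
```

Items without an owner go back to the conversation instead of becoming tasks nobody is accountable for.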

Give every agent a role and the tools and access it needs

Asana employees can work with AI agents in any project, as they would with a human colleague. Humans design the teams they work on; each employee gets a list of recommended agents they can use to advance their team’s goals.

Agents are built around roles or types of work, such as content writer, insights analyst, project manager, work intake specialist, campaign analyst, or campaign coordinator. Each agent comes with pre-built skills based on Asana’s research into how its customers do that work, and with the integrations the role needs, such as HubSpot or a document drive.

Each agent also has a profile page that lists its name and purpose, the people who can use it, its administrators, and its instructions, skills, integrations, and permissions. Asana gives you the tools to make access intentional. “Asana is a contained work surface,” Arnab says. “You could choose to grant access to a specific set of projects versus everything, or a specific set of documents, or a combination of documents and apps.”

Like human users, agents are subject to explicit access controls, but they have an additional safeguard: Asana says an agent’s effective access is bounded by the permissions of the person who triggers it. This lets agents have broad access to public content while minimizing the risk that someone uses an agent to reach information it learned in a private context.
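One simple way to read "bounded by the person who triggers it" is as a set intersection: the agent can use only what both it and the caller are allowed to see. This is a minimal sketch under that assumption; the resource IDs, user names, and functions are hypothetical, not Asana's permission model.

```python
# Hypothetical resource IDs and users; not Asana identifiers.
AGENT_GRANTS = {"project:launch", "project:roadmap", "doc:board-notes"}
USER_GRANTS = {
    "exec": {"project:launch", "project:roadmap", "doc:board-notes"},
    "seller": {"project:launch", "doc:price-list"},
}


def effective_access(agent_grants: set[str], caller_grants: set[str]) -> set[str]:
    """Assumption: effective access is the overlap of agent and caller grants."""
    return agent_grants & caller_grants


def can_read(resource: str, caller: str) -> bool:
    # An unknown caller has no grants, so the overlap is empty.
    caller_grants = USER_GRANTS.get(caller, set())
    return resource in effective_access(AGENT_GRANTS, caller_grants)


print(can_read("doc:board-notes", "exec"))    # True
print(can_read("doc:board-notes", "seller"))  # False: the caller lacks access
print(can_read("doc:price-list", "seller"))   # False: the agent lacks access
```

In this reading, the same agent can reach different material depending on who asks, so a broad agent grant never widens what a person can see.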

How to put this into practice:

  • Define the role before you create the agent. Think about the types of jobs that agents can do on your team, then write down the agent’s purpose, instructions, and which specific jobs it owns, the way you would for a new hire’s first quarter.
  • Scope access. Decide which projects and documents the agent can read, which applications it can access, and which actions it can take.
  • Name users and admins separately. Many people can work with an agent, but only a small, named group should govern what it can access and how it behaves.
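The three steps above can be written down as a single profile record. In this sketch, the AgentProfile type, its validation rules, and the sample values are assumptions for illustration, not the fields of Asana's profile page.

```python
from dataclasses import dataclass


@dataclass(frozen=True)
class AgentProfile:
    """Hypothetical record covering role, scope, and governance."""
    name: str
    purpose: str
    jobs: tuple[str, ...]      # the specific jobs the agent owns
    readable: frozenset[str]   # projects and documents it can read
    apps: frozenset[str]       # applications it can access
    actions: frozenset[str]    # actions it can take
    users: frozenset[str]      # people who can work with it
    admins: frozenset[str]     # the small group that governs it

    def __post_init__(self) -> None:
        # Assumption: reject agents with no defined role or no named admin.
        if not self.purpose or not self.jobs:
            raise ValueError("define the role before creating the agent")
        if not self.admins:
            raise ValueError("name at least one admin")

    def can_use(self, person: str) -> bool:
        return person in self.users or person in self.admins

    def can_configure(self, person: str) -> bool:
        return person in self.admins


writer = AgentProfile(
    name="Content writer",
    purpose="Draft launch copy in the company voice",
    jobs=("draft blog posts", "draft FAQs"),
    readable=frozenset({"project:launch", "doc:style-guide"}),
    apps=frozenset({"document drive"}),
    actions=frozenset({"comment", "create draft"}),
    users=frozenset({"sam", "lee"}),
    admins=frozenset({"priya"}),
)

print(writer.can_use("sam"), writer.can_configure("sam"))  # True False
```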

Separate working with an agent from training it

A key feature of Asana’s agents, which it calls AI teammates, is shared memory. An agent retains information from previous instructions, and multiple users can draw on that memory to complete tasks faster. “AI teammates can be coached and trained as if they were a person on your team,” Arnab says.

Shared memory has one role-based restriction. Anyone can give an agent feedback on a task, but only admins and editors can commit feedback to permanent memory, undo a change to it, or delete from it. Feedback from everyone else applies only to the current task.
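A minimal sketch of that rule keeps two layers: task-scoped feedback that anyone can write, and permanent memory that only editors and admins can change. The SharedMemory class, its methods, and the choice to make undo remove the latest entry are hypothetical.

```python
from collections import defaultdict


class SharedMemory:
    """Hypothetical two-layer memory; not Asana's implementation."""

    def __init__(self, editors: set[str]) -> None:
        self.editors = editors  # admins and editors
        self.permanent: list[str] = []
        self.per_task: defaultdict[str, list[str]] = defaultdict(list)

    def _require_editor(self, person: str) -> None:
        if person not in self.editors:
            raise PermissionError(f"{person} cannot change permanent memory")

    def give_feedback(self, task_id: str, note: str) -> None:
        # Open to anyone, but scoped to a single task.
        self.per_task[task_id].append(note)

    def commit(self, person: str, note: str) -> None:
        self._require_editor(person)
        self.permanent.append(note)

    def undo(self, person: str) -> None:
        # Assumption: undo drops the most recently committed note.
        self._require_editor(person)
        if self.permanent:
            self.permanent.pop()

    def delete(self, person: str, note: str) -> None:
        self._require_editor(person)
        self.permanent.remove(note)

    def context_for(self, task_id: str) -> list[str]:
        """Permanent notes plus feedback given on this task only."""
        return self.permanent + self.per_task.get(task_id, [])


memory = SharedMemory(editors={"comms-editor"})
memory.commit("comms-editor", "Use sentence case")
memory.give_feedback("task-1", "Keep it under a page")

print(memory.context_for("task-1"))  # ['Use sentence case', 'Keep it under a page']
print(memory.context_for("task-2"))  # ['Use sentence case']
```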

The split is intentional, Arnab says. Asana's communications team holds the pen on the company's voice and tone, so its members would be the editors and admins of an agent that writes. Arnab can draft with it, but he can't modify its behavior. And most people never need to touch the machinery at all: "Not everybody on the team needs to understand these concepts, like skills and behavior and memory. There are one or two people on the team who become experts, they set it up correctly, and all the other human beings on the team get the same benefits going forward."

How to put this into practice:

  • Decide who trains each agent, and who works with it. Identify subject-matter experts in your business who can help build the agents the team uses. Everyone else can provide feedback on tasks but cannot rewrite the agent.
  • Match editors to expertise. The team that owns the standard the agent applies, like brand voice or planning conventions, owns (or administers) the agent.
  • Build the memory as you work. Feedback can improve the agent over time. Ask the agent to remember decisions worth keeping and to delete ones that are no longer relevant or true.

Keep the agent’s work where everyone can see it

Much as agents in Slack post openly in channels, AI teammates work in view of the team: when a task is assigned to one, everyone can see that an agent is doing it and what it does. The agent posts activity, including its research plan and the steps it took, so everyone with access to that task can read what it did, comment, and steer it toward the result they want.

When Asana’s communications team asked Arnab to review a briefing document for a speaking engagement, he @-mentioned the agent on the task and asked it to also factor in his talk track from an earlier talk. The message was brief because he had used that agent many times and the material he referenced was already in the Work Graph. A colleague on the communications team could see his request and the agent’s response, and go back and forth with the agent at the same time.

"You could probably get great quality responses from a one-on-one AI agent if you are highly AI fluent, get that document out, and post it back into Slack or into Asana," Arnab says. "But at that point, the other human beings who are reviewing that content don't know what the prompt was and what the back-and-forth was. If they disagree with some of the guidance you provided, that's impossible for them to get aligned on." On a shared task, the request, the pushback, and the output are in one place, and the people reviewing the output can also revise the instructions that produced it.

How to put this into practice:

  • Bring in agents where your team reviews work. This way, the request, the agent’s steps, and the results are in one place, and reviewers can change the instructions or the output.
  • Make agent work visibly agent work. This way, people will know the work is being done by an AI agent rather than a human colleague.
  • Enable reviewers to coach the agent’s work. Asana’s agents post their plan and steps in the shared task, so other reviewers can provide further instructions or feedback.
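These practices can be sketched as one shared feed per task, where agent entries are labeled and instructions from any member count. The Entry and SharedTask types, the entry kinds, and the sample messages are hypothetical.

```python
from dataclasses import dataclass, field


@dataclass(frozen=True)
class Entry:
    author: str
    kind: str  # hypothetical kinds: "instruction", "plan", "step", "output"
    text: str
    by_agent: bool = False


@dataclass
class SharedTask:
    members: set[str]
    feed: list[Entry] = field(default_factory=list)

    def post(self, entry: Entry) -> None:
        if entry.author not in self.members:
            raise PermissionError(f"{entry.author} has no access to this task")
        self.feed.append(entry)

    def instructions(self) -> list[str]:
        """Every instruction so far, regardless of which member wrote it."""
        return [e.text for e in self.feed if e.kind == "instruction"]

    def render(self) -> list[str]:
        lines = []
        for e in self.feed:
            label = " [agent]" if e.by_agent else ""  # mark agent work visibly
            lines.append(f"{e.author}{label} {e.kind}: {e.text}")
        return lines


task = SharedTask(members={"requester", "reviewer", "writer"})
task.post(Entry("requester", "instruction", "Factor in my earlier talk track"))
task.post(Entry("writer", "plan", "Read the talk track, then revise", by_agent=True))
task.post(Entry("reviewer", "instruction", "Shorten the opening"))

print("\n".join(task.render()))
```

The request, the agent's plan, and the reviewer's pushback all live in one list, so anyone on the task can trace why the output looks the way it does.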

Three jobs Asana has handed to agents

Claude powers any agentic work that generates documents or runs complex tasks at Asana. Here are three examples from different teams across the company:

Answering product questions from a Slack channel

As Asana launches features, sellers and customer success staff can ask questions in a shared Slack channel. Before AI teammates, the same questions were posted repeatedly and subject-matter experts were @-mentioned each time. A searchable knowledge base wasn’t a practical solution, Arnab says, because the answers are nuanced and they change. "You kind of need to have some amount of taste-making around what is the current state of the product," he says.

Those questions still go to Slack, because that's the simplest place for the field to ask. Now, an Asana app in the channel turns each question into an Asana task, and an agent picks it up. If approved guidance exists, the agent replies with source links. If there is no approved answer and the question points to a gap in the product, the agent creates a task in the product team's intake project and adds it to the backlog. And if the same question keeps coming up and the agent keeps posting the same record, it creates a task for the enablement team to update the training material and documentation.
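The routing logic might look like the sketch below. It assumes each question has already been matched to a topic and judged as a product gap or not (work a model would do in practice). The class name, the repeat threshold passed in, and the example URL are placeholders, not details from Asana.

```python
from collections import Counter


class QuestionRouter:
    """Hypothetical router for questions that arrive as tasks."""

    def __init__(self, approved: dict[str, str], repeat_threshold: int) -> None:
        self.approved = approved                  # topic -> source link
        self.repeat_threshold = repeat_threshold
        self.answered: Counter[str] = Counter()

    def route(self, topic: str, is_product_gap: bool = False) -> list[tuple[str, str]]:
        link = self.approved.get(topic)
        if link is not None:
            actions = [("reply", link)]
            self.answered[topic] += 1
            # Flag enablement once, when the repeat count first hits the threshold.
            if self.answered[topic] == self.repeat_threshold:
                actions.append(("enablement_task", topic))
            return actions
        if is_product_gap:
            return [("product_intake_task", topic)]
        return []


router = QuestionRouter({"sso setup": "https://example.com/sso"}, repeat_threshold=3)  # placeholder values
results = [router.route("sso setup") for _ in range(3)]

print(results[2])
print(router.route("bulk export", is_product_gap=True))
```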

This process frees the enablement team to focus on strategic, higher-priority work, while also informing other areas of the business. For example, a cluster of questions on one topic around a new product signals that the enablement team should cover it with extra training or information.

Briefing executives on at-risk renewals

Asana's Chief Customer Officer, Josh Abdulla, used to produce a weekly at-risk renewals briefing for the executive team. It drew on updates from customer success managers (CSMs), who flagged at-risk renewals and updated accounts as conditions changed. With thousands of customers globally, staying current required a dedicated person to synthesize the updates. The work was tedious, and it made the process reactive. "Josh knew about problems when leaders told him, not when the data first showed it," Arnab says.

The customer experience organization built an AI teammate in Asana called At-Risk Renewal. It reads every at-risk renewal task across the global portfolio, including each CSM's updates, status notes, and comments, and generates a structured daily digest organized into three buckets: positive momentum, negative momentum, and recommended follow-ups. It runs a global view first, then cuts by region, and automatically pushes the digest each morning to the Chief Customer Officer, the Chief Revenue Officer, and every regional customer success leader. Because the digest lands in a shared space, those leaders can ask follow-up questions, such as which leading indicators drove a particular account's churn forecast. They can also coach the agent to remember things for the next run, so the report improves each morning.
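The shape of the digest (three buckets, global first, then by region) can be sketched as follows. It assumes each update has already been reduced to a trend score and an optional follow-up; those fields, the account names, and the regions are hypothetical.

```python
from collections import defaultdict
from dataclasses import dataclass


@dataclass(frozen=True)
class Update:
    account: str
    region: str
    trend: int           # assumed score: > 0 improving, < 0 worsening
    follow_up: str = ""  # recommended next step, if any


def bucket(updates: list[Update]) -> dict[str, list[str]]:
    """Sort updates into the three digest buckets."""
    return {
        "positive": [u.account for u in updates if u.trend > 0],
        "negative": [u.account for u in updates if u.trend < 0],
        "follow_ups": [f"{u.account}: {u.follow_up}" for u in updates if u.follow_up],
    }


def build_digest(updates: list[Update]) -> dict:
    """Global view first, then the same buckets per region."""
    by_region: defaultdict[str, list[Update]] = defaultdict(list)
    for u in updates:
        by_region[u.region].append(u)
    regions = {name: bucket(group) for name, group in sorted(by_region.items())}
    return {"global": bucket(updates), "regions": regions}


# Hypothetical sample data.
digest = build_digest([
    Update("Account A", "EMEA", trend=1),
    Update("Account B", "AMER", trend=-1, follow_up="schedule exec call"),
    Update("Account C", "EMEA", trend=-1),
])

print(digest["global"]["negative"])  # ['Account B', 'Account C']
```

Reusing one bucketing function for both views keeps the report standardized across regions.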

"They could probably have Claude generate a report for themselves," Arnab says. "But how do we get to the place where there's standardization of the report, there's a shared workspace, and it keeps getting better with every single run?"

Planning engineering cycles with Command

Automated coding loops have become common at software companies: gather customer feedback from various channels, synthesize it, and trigger coding agents to turn it into pull requests (PRs). When Asana ran these loops on its own product, its cycle times and releases slipped because automatically generated changes bloated the cycles. "Code generation is now no longer the bottleneck," Arnab says. "The bottleneck is around planning, decision-making, and refinement." Asana's engineering organization now runs on Command by Asana, a product for managing large engineering teams, and uses it to manage that loop.

In Command, a team space holds a group of 10 to 12 engineers who work on one product. Agents populate the team's unplanned board with tickets pulled from customer feedback and from comments in the team's feedback channel in Slack. People decide what moves from that board into the cycle, and Command predicts time to completion for the cycle with optimistic, balanced, and conservative estimates.
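This post doesn't describe how Command computes its estimates. As one common way to produce three such numbers, the sketch below uses a Monte Carlo simulation over past weekly throughput and reads off three percentiles. The technique, the percentile choices, and the sample data are assumptions for illustration.

```python
import random


def forecast_weeks(remaining: int, weekly_throughput: list[int],
                   trials: int = 10_000, seed: int = 0) -> dict[str, int]:
    """Hypothetical forecast: resample past weeks until the tickets run out."""
    if max(weekly_throughput) <= 0:
        raise ValueError("need at least one week with completed tickets")
    rng = random.Random(seed)
    outcomes = []
    for _ in range(trials):
        left, weeks = remaining, 0
        while left > 0:
            left -= rng.choice(weekly_throughput)  # one simulated week
            weeks += 1
        outcomes.append(weeks)
    outcomes.sort()

    def percentile(p: float) -> int:
        return outcomes[int(p * (trials - 1))]

    # Assumed percentiles for the three estimates.
    return {
        "optimistic": percentile(0.15),
        "balanced": percentile(0.50),
        "conservative": percentile(0.85),
    }


# Hypothetical data: 40 tickets left, tickets closed in each of six past weeks.
estimate = forecast_weeks(40, [6, 12, 9, 15, 4, 10])
print(estimate)
```

In this setup, adding tickets to the cycle tends to push all three estimates later, which is why it matters that people decide what leaves the unplanned board.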

A ticket can be assigned to a person or to a coding agent. Because the cycle data is all in one place, a manager can ask in chat why a release is off track and what tradeoffs would bring it back. Command answers from that data, explaining what's driving the off-track signal and which changes to trade. All of it is exposed through Asana's Model Context Protocol (MCP) server, the connection that lets an assistant like Claude read it, so someone like Arnab or his CTO counterpart can ask Claude what's on track without opening Command.
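To show the kind of tradeoff answer that cycle data makes possible, here is a rough sketch using a greedy rule: defer the lowest-priority tickets until the cycle fits its capacity. The rule, the Ticket fields, and the numbers are hypothetical and are not how Command is documented to work.

```python
from dataclasses import dataclass


@dataclass(frozen=True)
class Ticket:
    key: str
    points: int    # assumed size estimate
    priority: int  # assumed scale: higher means more important


def suggest_tradeoffs(tickets: list[Ticket], capacity: int) -> dict:
    """Hypothetical greedy rule: defer low-priority work first."""
    over_by = sum(t.points for t in tickets) - capacity
    remaining, deferred = over_by, []
    # Lowest priority first; among ties, the larger ticket first.
    for ticket in sorted(tickets, key=lambda t: (t.priority, -t.points)):
        if remaining <= 0:
            break
        deferred.append(ticket.key)
        remaining -= ticket.points
    return {"over_by": max(over_by, 0), "defer": deferred}


cycle = [Ticket("T-1", 8, 3), Ticket("T-2", 5, 1), Ticket("T-3", 3, 2)]
print(suggest_tradeoffs(cycle, capacity=13))  # {'over_by': 3, 'defer': ['T-2']}
```

A read-only function like this is the sort of thing an MCP server could expose as a tool, leaving the decision itself to the manager.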

“Humanity thrives when teams can work together effortlessly, and today every team is part human, part agent,” Arnab says. “That’s the kind of work we design for: one shared context that both humans and agents can work from, with a distinct identity for every agent so its contributions and access can be audited, and a durable record of what agents can learn so the team’s knowledge compounds instead of evaporating.”
