Claude on call: How Claude Tag serves as Anthropic’s first responder for CI/CD failures

An engineer on our Continuous Integration team walks through the agent he built that powers CI incident response at Anthropic.

  • Product: Claude Tag
  • Author: Sachin Malhotra
  • Date: August 18, 2026
  • Reading time: 13 min

Set up your own Claude on-call with our setup kit.

AI incident response for CI/CD: Claude on call at Anthropic

A few weeks ago, I was on call when my colleague Slacked me at 10pm: roughly 44 tests on a new service weren’t firing.

In the past, I would have stopped what I was doing, sat down with my laptop, sighed wearily, and begun an hour-long investigate-and-fix process. Now my workflow is entirely different: I pull in @Claude and ask what it sees.

In this case, Claude found that the tests had disappeared when a feature flag was turned on that morning, and that the flag was safe to revert. I asked my colleague to revert it. Three minutes later, Claude pinged me on Slack to confirm that the skip rules had indeed been removed and the error rate was back to baseline.

[Image: redesigned from a real exchange for clarity.]

For the last several months, Claude Tag has been the on-call first responder for CI/CD failures at Anthropic. Not only has this helped our social lives, it has also meant that every CI incident gets immediate attention: Claude authored the first situation report in every recent incident that had one, typically publishing its first analysis within 15 minutes.

In this article we’ll walk through what we built and how it works so you can build it yourself and stop dreading your turn in the rotation.

Our Claude on-call setup

Before we go into each stage of the incident response process, here’s an overview of our setup so you have the big picture in mind as we fill in the details.

An on-call agent needs memory so it remembers what’s been done; connections and access so it can investigate, understand, and act; schedules so it knows when to get back to work; and instructions so it knows what to do.

Claude Tag is the backbone of our on-call agent. It holds memory across our on-call Slack channel and gives us the interface for per-turn instructions during an incident. Claude also reacts in real time to events in the on-call channel and other channels. Routines, the regular actions Claude takes, are scheduled in this channel as well, with natural language prompts like “run CI handoff every Monday at 9:00am EST.”
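
To make that prompt concrete, here is a minimal sketch of the schedule it describes. It is not how Claude Tag schedules routines internally; next_weekly_run is a hypothetical helper, and it assumes “EST” means a fixed UTC-5 offset.

```python
from datetime import datetime, timedelta, timezone

# Assumption: "EST" is read literally as UTC-5, with no daylight saving shift.
EST = timezone(timedelta(hours=-5), "EST")


def next_weekly_run(now: datetime, weekday: int, hour: int, minute: int = 0) -> datetime:
    """Hypothetical helper: next run strictly after `now` (Monday is weekday 0)."""
    local = now.astimezone(EST)
    candidate = local.replace(hour=hour, minute=minute, second=0, microsecond=0)
    # Jump forward to the requested weekday (zero days if it is today).
    candidate += timedelta(days=(weekday - local.weekday()) % 7)
    # If today's slot has already passed, wait until next week.
    if candidate <= local:
        candidate += timedelta(days=7)
    return candidate


# "Every Monday at 9:00am EST"
next_handoff = next_weekly_run(datetime.now(timezone.utc), weekday=0, hour=9)
```

If your team actually means “9:00am New York time” year-round, keep in mind that this helper's schedule falls at a fixed UTC time, so each daylight saving change shifts its local time by an hour.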

Claude Tag has its own service account and access to the tools an Anthropic CI engineer needs, such as Datadog or Grafana. An administrator set this up once for the channel.

In addition to the on-call channel, we set up Claude to watch other relevant channels where Claude Tag is a member, so it can pick up context like service alerts, configuration changes, or updates on PRs.

Standing instructions live in markdown files as skills, committed to a GitHub repository. This way multiple teammates can iterate on them and we can manage changes just like we do code. The repository also includes key information like routing instructions, policies, and a log of lessons learned as part of a self-improvement loop.

This setup took us hours, not days. We created a generalized on-call setup kit on GitHub that can help you get started with a similar agent. It transforms your team's own incident history into triage playbooks and leaves you with a read-only Claude in your incident channel that diagnoses, escalates, and learns. You can watch it run against a fictional team's history in about ten minutes.

To summarize the steps, TL;DR fashion:

  • You’ll need a Claude Team or Claude Enterprise plan.
  • The organization owner needs to add Claude to the on-call Slack channel via Claude Tag.
  • The org owner also needs to help connect Claude in the on-call Slack channel to the appropriate connectors and GitHub repo, and set up Claude Code Remote.
  • Add Claude to your incident channel and instruct it to monitor for incidents and triage them immediately.

Now, let’s dive into the details of what this transformation looks like at each step of an incident.

Detection

Claude doesn’t just transform how you respond to incidents; it transforms how you detect them in the first place. Previously, we had two major failure modes for detecting incidents.

The first was poorly tuned alert rules: it's hard for humans to have the foresight to set perfect rules with perfect thresholds every time. It's especially difficult when you don't yet have enough data to analyze traffic patterns.

To address this, we have Claude analyze the data and incoming alerts for the first few days of a new service to suggest additional rules and to fine-tune any that are overly broad or narrow.
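
As a rough illustration of what “overly broad or narrow” can mean in numbers, here is a minimal sketch that uses a simple percentile heuristic in place of Claude’s analysis. The function names, the 95th-percentile baseline, the 1.5x headroom, and both cutoffs are assumptions for the example.

```python
from statistics import quantiles


def suggest_threshold(error_rates: list[float], headroom: float = 1.5) -> float:
    """Hypothetical heuristic: observed p95 error rate times some headroom."""
    # n=20 yields 19 cut points; the last one is the 95th percentile.
    p95 = quantiles(error_rates, n=20, method="inclusive")[-1]
    return p95 * headroom


def review_rule(threshold: float, error_rates: list[float]) -> str:
    """Label an existing threshold against the first few days of samples."""
    fire_fraction = sum(rate > threshold for rate in error_rates) / len(error_rates)
    # Assumption: firing on more than 5% of ordinary samples is noise.
    if fire_fraction > 0.05:
        return "too broad"
    # Assumption: more than twice the suggestion would miss real regressions.
    if threshold > 2 * suggest_threshold(error_rates):
        return "too narrow"
    return "ok"
```

A heuristic like this assumes the first few days were mostly healthy, so its output is best treated as a suggestion to review.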

The second major failure mode for detecting incidents was alert fatigue: checking and vetting every alert that fires is tedious. However, Claude doesn’t get fatigued the same way a human does.

Claude monitors every relevant alert in each alert channel and goes through the criteria in the root oncall.md file to determine whether the alert can wait until morning or the on-call needs a page. For example, once tuned against real data, a rule in the file could be, “If the error rate is greater than 2% for longer than 5 minutes AND it's not a known deploy window, page the on-call; otherwise, write it to lessons.md.”
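
The rule itself lives in oncall.md as plain language, but writing out its logic makes the boundary conditions explicit. A minimal sketch, where the Alert fields, the route function, and its return strings are hypothetical names:

```python
from dataclasses import dataclass


@dataclass
class Alert:
    """Hypothetical alert shape, for illustration only."""
    error_rate: float        # fraction, so 0.02 means 2%
    duration_min: float      # minutes the rate has stayed at this level
    in_deploy_window: bool   # True during a known deploy window


def route(alert: Alert) -> str:
    # Both comparisons are strict: "greater than 2%" for "longer than 5 minutes".
    sustained = alert.error_rate > 0.02 and alert.duration_min > 5
    if sustained and not alert.in_deploy_window:
        return "page"
    # Everything else is recorded rather than waking anyone up.
    return "lessons.md"
```

Note that, as written, the rule never pages during a deploy window no matter how high the error rate climbs, which is worth checking against your own risk tolerance.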

There are two other ways the Claude on-call alert process can trigger:

  • A member of the CI team can report an issue in the on-call channel, as was the case in the opening example of 44 missing tests; or
  • Anyone in the company can open an incident through an internal page. If it’s marked as a CI infrastructure incident, a Slack channel is provisioned for it and our on-call Claude picks it up.

The key takeaway here is that the alerting process is deterministic, while on-call escalation has both deterministic and agentic paths.

Triage

It's one thing to have Claude filter through the alert noise, but the real savings come from the investigation. Claude posts its first evidence-grounded analysis a median of 14 minutes after an incident opens, and in the fastest cases names the root cause within 4 minutes in its first report.

When an alert has been escalated to an incident, Claude is often ready in our Slack channel with a hypothesis grounded in evidence that we can review. Claude Tag kicks off a dynamic workflow with an orchestration agent that spins up executor subagents to investigate each dependency and source of truth.

For us that’s Grafana, our log store, PagerDuty, GitHub, Kubernetes, and Slack incident channels, all wired up via MCP Connectors. Claude can chase multiple leads in parallel, helping to reduce MTTR (mean time to resolution).

Executors report their findings back to the orchestration agent, which synthesizes them into a coherent situation report (SITREP).
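
The shape of that workflow is a fan-out followed by a fan-in. A minimal sketch using asyncio, assuming a hypothetical query coroutine in place of a subagent calling an MCP Connector, a made-up 60-second timeout, and plain concatenation in place of Claude’s synthesis:

```python
import asyncio
from typing import Awaitable, Callable

SOURCES = ["grafana", "log_store", "pagerduty", "github", "kubernetes", "slack"]

# Hypothetical stand-in for a subagent investigating one source.
Query = Callable[[str, str], Awaitable[str]]


async def executor(source: str, incident: str, query: Query, timeout_s: float) -> str:
    """Investigate one source; report a failure instead of raising it."""
    try:
        finding = await asyncio.wait_for(query(source, incident), timeout=timeout_s)
    except Exception as exc:  # includes timeouts
        finding = f"unavailable ({type(exc).__name__})"
    return f"- {source}: {finding}"


async def orchestrate(incident: str, query: Query, timeout_s: float = 60.0) -> str:
    """Run every executor concurrently, then assemble a SITREP."""
    # gather() returns results in the same order as SOURCES.
    findings = await asyncio.gather(
        *(executor(source, incident, query, timeout_s) for source in SOURCES)
    )
    return "\n".join([f"SITREP: {incident}", *findings])


async def fake_query(source: str, incident: str) -> str:
    """Placeholder so the sketch runs without any real connectors."""
    await asyncio.sleep(0)
    return "no anomalies found"


sitrep = asyncio.run(orchestrate("missing tests", fake_query))
```

Catching errors per executor means one slow or broken data source shows up as a gap in the report instead of blocking it.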

The orchestrator and executor agents aren’t searching blind. They are guided by an investigation skill with more detailed reference markdown files for each bug class.

For example, a 617-line investigation skill for shadow divergence bugs encodes every step I take during a typical investigation. I built it by troubleshooting with Claude turn by turn during one of these incidents, then having it create the file from that experience.
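
The general-skill-plus-reference pattern can be sketched as below. The directory layout (a SKILL.md file next to a references folder with one file per bug class) and the function name are assumptions for illustration, not our repository’s actual structure.

```python
from pathlib import Path


def build_investigation_context(skill_dir: Path, bug_class: str) -> str:
    """Hypothetical loader: general steps plus bug-class detail when it exists."""
    # Assumed layout: <skill_dir>/SKILL.md holds the general investigation steps.
    parts = [(skill_dir / "SKILL.md").read_text(encoding="utf-8")]
    # Assumed layout: <skill_dir>/references/<bug_class>.md holds the specifics.
    reference = skill_dir / "references" / f"{bug_class}.md"
    if reference.is_file():
        parts.append(reference.read_text(encoding="utf-8"))
    return "\n\n".join(parts)
```

Loading only the matching reference keeps long, specialized playbooks out of investigations that don’t need them.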

The lessons.md file also guides Claude’s troubleshooting. It is a running log of every incident we've resolved: what happened, the root cause, the fix, and the gotcha worth remembering. Claude appends to it automatically. Every new investigation starts by reading it, so Claude's first hypothesis is informed by what has happened recently.

If the same pattern shows up enough times, we promote it into the investigation skill itself. My favorite entry is one Claude wrote about me. I'd made an assumption from a config file before checking the metrics, and the lessons.md file now states, "query the data first, then theorize. Config tells you what could go wrong; metrics tell you what did."
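
A minimal sketch of that append-then-promote loop, assuming each entry starts with a markdown heading that names its pattern and that three occurrences count as “enough times.” The entry format, the threshold, and both function names are hypothetical.

```python
from collections import Counter
from pathlib import Path


def append_lesson(path: Path, pattern: str, what: str, cause: str,
                  fix: str, gotcha: str) -> None:
    """Append one entry; the heading-per-entry format is an assumption."""
    entry = (
        f"## {pattern}\n"
        f"- What happened: {what}\n"
        f"- Root cause: {cause}\n"
        f"- Fix: {fix}\n"
        f"- Gotcha: {gotcha}\n\n"
    )
    # Append mode creates the file if needed and never rewrites older entries.
    with path.open("a", encoding="utf-8") as log:
        log.write(entry)


def promotion_candidates(path: Path, min_count: int = 3) -> list[str]:
    """Return patterns seen at least `min_count` times (assumed threshold)."""
    lines = path.read_text(encoding="utf-8").splitlines()
    patterns = [line[3:].strip() for line in lines if line.startswith("## ")]
    return sorted(p for p, count in Counter(patterns).items() if count >= min_count)
```

The second function only surfaces candidates; moving one into the investigation skill is still a change the team makes.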

Even with these tools and context, Claude doesn’t always get it right the first time. Human intuition and experience matter. Claude Tag lets the team troubleshoot incidents in multiplayer mode: any of us can steer the investigation or add a hypothesis in real time.

[Image: recreated from a real conversation for clarity.]

Resolution

If Claude can escalate and troubleshoot alerts, can it fix them too? The answer to this question will vary from team to team, but here’s how we do it.

Most deployments within our team happen behind a feature flag. I have created a separate agent in Claude Code, with my permissions, capable of progressive deployment behind each of these feature flags.

The first stage of our rollout process usually involves Claude managing canary traffic, monitoring for issues, and automatically ramping a given feature flag up or down. This could be an entirely separate article, so I won't go into more detail here.
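
For a rough sense of the generic technique only, one step of a canary ramp can be sketched as follows. The stage percentages, the tolerance, and next_percent are hypothetical and don’t describe our agent.

```python
# Assumed rollout stages, as a percentage of traffic behind the flag.
STAGES = [0, 1, 5, 25, 50, 100]


def next_percent(current: int, canary_error_rate: float,
                 baseline_error_rate: float, tolerance: float = 0.005) -> int:
    """Hypothetical ramp step: move one stage down if unhealthy, else one up."""
    index = STAGES.index(current)
    if canary_error_rate > baseline_error_rate + tolerance:
        # Unhealthy: step back, but never below 0%.
        return STAGES[max(index - 1, 0)]
    # Healthy: step forward, but never above 100%.
    return STAGES[min(index + 1, len(STAGES) - 1)]
```

A real loop would also need a soak time per stage and a stop condition so it doesn’t oscillate between two stages.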

Other resolution paths that Claude Tag helps my team with are:

  • Letting us know if we need to drain or cordon off certain sections of our Kubernetes cluster;
  • Giving us instructions on how to scale up some of our infrastructure in response to demand surges (this is rare, but it’s very helpful when Claude comes back with exactly what we can do to mitigate); and, most frequently,
  • Proposing fixes in the form of a PR that the on-call can review, merge, and then deploy for a swift resolution.

Verification, communication, and handoff

To verify that the fix worked as intended, Claude uses many of the same MCP Connectors and tools it used during the investigation. As part of the standing instructions in oncall.md, it writes a post-mortem for both lessons.md and the handoff SITREP.
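
For a metric like error rate, “the fix worked” often reduces to “back to baseline and staying there.” A minimal sketch of such a check, where fix_verified, the tolerance, and the minimum sample count are assumptions:

```python
from statistics import mean


def fix_verified(baseline: list[float], post_fix: list[float],
                 tolerance: float = 0.002, min_samples: int = 3) -> bool:
    """Hypothetical check: every post-fix sample sits near the pre-incident mean."""
    # Assumption: a single good reading is not enough evidence.
    if len(post_fix) < min_samples:
        return False
    limit = mean(baseline) + tolerance
    # all() rather than an average, so one spike still fails the check.
    return all(rate <= limit for rate in post_fix)
```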

To communicate the full picture across multiple incidents, we created an agent called ci-weather. It compiles information from each incident Slack channel, build metrics, merge queue stats, and deploy lag, then posts a newsroom-style report to one public channel anyone in the company can read. Now our engineers can check that channel rather than pinging us when they want to know whether to hold their merges or simply “what’s wrong with CI?”
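
A bare-bones sketch of that roll-up might look like this. The Snapshot fields, the 90% build success cutoff, the hold-merges logic, and the wording are all assumptions, not the ci-weather agent’s actual format.

```python
from dataclasses import dataclass


@dataclass
class Snapshot:
    """Hypothetical summary of the four input types."""
    open_incidents: list[str]
    build_success_rate: float  # fraction, so 0.97 means 97%
    merge_queue_depth: int
    deploy_lag_min: int


def weather_report(snap: Snapshot) -> str:
    # Assumption: hold merges on any open incident or a low build success rate.
    hold = bool(snap.open_incidents) or snap.build_success_rate < 0.90
    # Newsroom style: the answer readers came for goes in the headline.
    headline = "Hold your merges" if hold else "Clear to merge"
    incidents = ", ".join(snap.open_incidents) or "none"
    return "\n".join([
        headline,
        f"Open incidents: {incidents}",
        f"Build success: {snap.build_success_rate:.0%}",
        f"Merge queue depth: {snap.merge_queue_depth}",
        f"Deploy lag: {snap.deploy_lag_min} min",
    ])
```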

One honest note: we needed to iterate on the report format several times. Claude can one-shot a skill that generates a status report, but what makes it readable is team-specific taste. It's human communication, not plumbing.

Finally, while Claude keeps a journal for itself in lessons.md, we also want handoff reports for humans every Monday. Claude produces daily and weekly summaries so one member of the team can pick up where another left off.

From monitoring incidents to monitoring an incident response system

Our software engineers on average ship 8x as much code per quarter as they did from 2021 to 2025. And while we have kept the quality bar high (every PR has a named human owner, every change requires approval to merge, every change goes through the same set of CI gates), the only way to keep up with agentic coding is agentic CI.

Claude has absorbed the tedious parts of my job (the after-hours disruptions and the incident comms), allowing me to focus on the medium- and long-term architectural changes that truly move the needle for system reliability.

The best part of what we have built is that it doesn’t feel scattered. Our on-call processes live in Slack, but now Claude has joined the channel.

This article was written by Sachin Malhotra, technical member of Anthropic staff, with contributions from Michael Segner, Anthropic staff.
