How Anthropic runs large-scale code migrations with Claude Code

A step-by-step guide to running large code migrations with AI agents, including Bun's million-line Zig-to-Rust port.

  • Product: Claude Code
  • Date: July 16, 2026
  • Reading time: 7 min

Code migrations, projects that port a production codebase to a new language, were multi-year endeavors until recently.

In the last month, individual developers at Anthropic migrated 10 code packages consisting of tens to hundreds of thousands of lines of code using Claude Fable 5, Claude Opus 4.8, and dynamic workflows. In this article we’ll cover two examples along with best practices from these projects.

Jarred Sumner, co-founder of Bun and Member of Technical Staff at Anthropic, used Claude Code to migrate Bun from Zig to Rust. A million lines of code were produced in less than two weeks, with 100% of Bun's existing test suite passing in CI before merge. Nineteen regressions surfaced after merge and have all been fixed. The Rust port was shipped inside Claude Code in June.

Mike Krieger, co-lead of Anthropic Labs, migrated a Python codebase to 165,000 lines of TypeScript over a weekend. This included hundreds of agents, eight phase gates, three adversarial review rounds, and a final parity check that diffed every command's output against the Python original.

Claude Code’s new capabilities change the math for these long-deferred projects. Below is the six-step process we now use, drawn from what these migrations taught us.

The core insight is that you don’t fix the code. You fix the process (loop) that produced the code.

What is an AI code migration?

An AI code migration uses AI agents to port a production codebase to a new language or framework. Instead of translating files by hand, engineers write migration rules and verification loops; agents then translate, compile, and test until the new code's behavior matches the original. This compresses multi-year projects into weeks.

Why and when to migrate languages

Before getting into the how, it’s worth discussing the when and why, because the assumptions around these projects have changed.

Teams launch migrations because the landscape has shifted since the initial build: a known tradeoff has become limiting, a better approach has emerged, or the original ecosystem is shrinking.

For example, Jarred originally chose Zig because it offered C-level performance with radical simplicity, ideal for a solo founder “writing Bun in 1 year in a cramped Oakland apartment pre-LLM.” This simplicity came with known tradeoffs, which he has written about.

Fast forward to 2026. Bun's CLI is getting over 10 million monthly downloads and is used extensively within Claude Code.

As recently as last quarter, those tradeoffs wouldn’t have been enough to justify freezing the roadmap and committing resources to a multi-quarter project. Migrating languages can deliver smaller, faster, and safer systems, but no one wants to pay for the migration itself.

Software engineers also had to contend with the career risk inherent in what used to be mega-projects. You could maintain two parallel codebases for quarters or years, and if the end result was 90% parity, you had a bigger headache than when you started.

Now, the worst-case scenario is that you delete the branch and try again.

There still needs to be a justifiable business case. While million-line migrations no longer cost $3 to $4 million in engineering resources over a four-year project, they still cost tens to hundreds of thousands of dollars or more to execute. The Bun migration, for example, consumed 5.9 billion uncached input tokens and 690 million output tokens, or around $165,000 at API pricing. The main portion of Mike’s port used 27 million tokens.

Figure: Jarred’s million-line PR.

However, the migration case no longer needs to be existential. A year of memory-bug patches in the changelog, or one chronic bottleneck, can now justify it.

The compile step was the impetus for Mike's project. The internal tool his team works on ships to users as a single binary. Producing that binary with the Python toolchain took roughly eight minutes per platform, totaling a 30-minute wait across the build matrix on every release. After the port, the same compile now takes about two seconds, the binary starts 6x faster, and the team was able to retire a separate deployment pipeline.

Why AI changes the code migration math

Claude Fable 5 is our most capable generally available model. Fable and Opus 4.8 are particularly good at delegating, directing, and verifying parallel workstreams with subagents while finding multiple paths toward stated goals.

Large code migrations are a strong fit for these models because:

  • The work is parallel. It splits into thousands of independent units such as files and crates, so agents can work at the same time rather than waiting on one another.
  • Context is clear and comprehensive. The old code serves as a detailed spec for the model. It is also the core reference for building the guide that translation agents follow.
  • There is a built-in referee. Many large codebases include a test suite that agents can use to verify their work. Agents perform best when verification is objective, because the model can grind against a ground truth for days without a human arbitrating quality.
  • The queue writes itself. When a compiler or test run fails, the failure becomes the next item for an agent to fix.
  • They demand consistency and edge-case handling. The process is built so drift has nowhere to hide: reviewers cite the rule behind every finding, so a violation becomes a queue item instead of a quiet divergence. And when an agent does hit an edge case, the fix becomes a rule every subsequent agent follows.

As we will see below, both Mike and Jarred used Fable for key steps in their migrations, particularly in an advisory pattern that combined multiple model classes to optimize token consumption.

Six steps for large code migrations

The process below is generalized to apply across languages and scenarios. For additional details, you can read Jarred’s blog. You can also access the Migration starter kit. Note: The starter kit is a generalized template of the process below; it's not what these specific ports ran on.

Prerequisites

Before you start your migration, you need a strong judge in place; without one, you have no exit condition or measure of success.

The judge must be able to evaluate the original code and the target code on equal terms. Your existing tests may not qualify as they stand, because suites written in the original language often depend on internal functions that won't exist in the target code.

To build this judge:

  • Categorize existing tests. Use Claude to identify which tests are expressible as external calls and which depend on internals that won't port.
  • Rewrite for portability. Convert the external-facing tests into assertions that can run against both the original and the port. Use adversarial agents to verify the rewritten tests don't weaken the assertions.
  • Validate the judge. Run it against the original code to confirm it passes. Then run it against deliberately broken code to confirm it fails. A judge that doesn't catch breakage isn't a judge.
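
The validation step can be sketched in a few lines. This is a minimal illustration, not either project's harness: the slug function, test cases, and broken variants are all hypothetical. It checks that the judge accepts the original and reports any broken variant that slips through.

```python
from typing import Callable

Impl = Callable[[str], str]

# Hypothetical portable cases: (input, expected output), no internals touched.
CASES = [("Hello World", "hello-world"), ("  a  b ", "a-b"), ("", "")]


def judge(impl: Impl) -> bool:
    """Pass only if every externally visible output matches."""
    return all(impl(arg) == expected for arg, expected in CASES)


def original(text: str) -> str:
    """Hypothetical stand-in for the codebase being migrated."""
    return "-".join(text.lower().split())


# Hypothetical deliberately broken variants the judge must reject.
BROKEN = {
    "keeps case": lambda t: "-".join(t.split()),
    "wrong separator": lambda t: "_".join(t.lower().split()),
    "no whitespace collapsing": lambda t: t.lower().replace(" ", "-"),
}


def validate_judge(reference: Impl, broken: dict[str, Impl]) -> list[str]:
    """Return the names of broken variants that the judge failed to catch."""
    if not judge(reference):
        raise RuntimeError("judge rejects the original code")
    return [name for name, impl in broken.items() if judge(impl)]


survivors = validate_judge(original, BROKEN)
print(survivors)  # []
```

Any name in the returned list marks a blind spot: add a case that exposes it before trusting the judge.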

Jarred had a large test suite written in a third language (TypeScript), but that will not be the case for most projects. For his Python-to-TypeScript port, Mike created a parity harness of seven real-world scenarios and considered any behavior change a bug to be fixed.

Before we get into each stage, this graphic may help you follow along. It mostly follows Jarred’s methodology, with reviews and gates at each stage. Mike used a similar structure and loop workflows, but he ran the entire migration end to end, revised the rules and the workflow based on the results, and ran it again, discarding the output each time until the third run.

Step 1 — Create the rulebook, dependency map, and gap inventory

This stage lays the foundations of the migration: a rulebook for how to translate the code, a dependency map to order the implementation workstreams, and a gap inventory of places where code must be refactored rather than just translated.

The order matters: the rulebook must come before the gap inventory. The gap inventory is defined by what the rulebook's defaults won't cover, and the two are tested together in a joint audit.

Rulebook

The exact shape of the rulebook depends on key architectural decisions you must make at the start. Chief among them is whether the new code will follow the same structure as the old or be completely redesigned.

If it’s the former (Jarred), the rulebook will primarily be lookup tables that translate types and idioms between languages while pointing to the gap inventory for the harder-to-translate components. If it’s the latter (Mike), it will be a design document.
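
As a rough sketch of the lookup-table style, the snippet below maps a few Zig types to Rust and defers anything ambiguous to the gap inventory. The mappings are hypothetical default policies chosen for illustration, not entries from Jarred's rulebook, and a real rulebook would likely be a document agents read rather than code.

```python
# Hypothetical default policies; e.g. this assumes const slices are borrowed.
TYPE_RULES = {"bool": "bool", "u32": "u32", "[]const u8": "&[u8]"}

# Hypothetical gap entries: cases a default cannot decide on its own.
GAPS = {"[]u8": "ownership unclear: Vec<u8> if owned, &mut [u8] if borrowed"}


class NeedsGapEntry(Exception):
    """Raised when the rulebook has no safe default for a type."""


def translate_type(zig: str) -> str:
    if zig.startswith("?"):  # Zig optional maps to Rust Option
        return f"Option<{translate_type(zig[1:])}>"
    if zig in TYPE_RULES:
        return TYPE_RULES[zig]
    raise NeedsGapEntry(GAPS.get(zig, f"no rule yet for {zig}"))


print(translate_type("?[]const u8"))  # Option<&[u8]>
```

The design choice to note is that an uncovered case raises rather than guesses, so each ambiguity surfaces as a policy decision.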

Jarred created his rulebook by chatting with Claude, forming a policy for each area of ambiguity. He also used eight subagents to review for eight categories of common failure modes, chosen based on his own intuition.

Dependency map

To break a migration into parallel workstreams, you need to understand file dependencies: they tell you which files to migrate first and which to keep in the same batch. Some languages and codebases have explicit manifests that make this easy, but for legacy codebases and many popular languages like C/C++ and Python, these dependencies need to be discovered and mapped.

Claude Code can deploy agents to create and run a deterministic script that produces this map. The prompt in the migration kit uses a workflow to create a review-and-fix loop. Note: The starter kit is a generalized template of the process laid out in this post, not what these specific ports ran on.
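
A minimal sketch of such a script for a Python codebase follows. It is not the starter kit's script: the module names are hypothetical, and it assumes flat modules with static, absolute imports. Modules that import each other are grouped into one batch, and batches are ordered into waves that can each run in parallel.

```python
import ast
from graphlib import TopologicalSorter


def imports(source: str, known: set[str]) -> set[str]:
    """Return in-project modules imported by source (assumes absolute imports)."""
    found = set()
    for node in ast.walk(ast.parse(source)):
        if isinstance(node, ast.Import):
            found.update(alias.name for alias in node.names)
        elif isinstance(node, ast.ImportFrom) and node.module:
            found.add(node.module)
    return found & known


def reachable(graph: dict[str, set[str]], start: str) -> set[str]:
    """Return every module that start depends on, directly or transitively."""
    seen, stack = set(), [start]
    while stack:
        for dep in graph[stack.pop()] - seen:
            seen.add(dep)
            stack.append(dep)
    return seen


def waves(sources: dict[str, str]) -> list[list[list[str]]]:
    graph = {m: imports(src, set(sources)) for m, src in sources.items()}
    reach = {m: reachable(graph, m) for m in graph}
    # Mutually reachable modules form a cycle, so they share a batch.
    batch = {m: frozenset({m} | {n for n in reach[m] if m in reach[n]}) for m in graph}
    deps = {b: set() for b in batch.values()}
    for m, targets in graph.items():
        deps[batch[m]] |= {batch[t] for t in targets} - {batch[m]}
    sorter, result = TopologicalSorter(deps), []
    sorter.prepare()
    while sorter.is_active():
        ready = sorter.get_ready()  # batches whose dependencies are all done
        result.append(sorted(sorted(b) for b in ready))
        sorter.done(*ready)
    return result


# Hypothetical project: config and loader import each other.
SOURCES = {
    "util": "import os",
    "config": "import util\nimport loader",
    "loader": "import config",
    "cli": "from config import load",
}
print(waves(SOURCES))  # [[['util']], [['config', 'loader']], [['cli']]]
```

Dynamic imports and plugin loading are invisible to a script like this, which is one reason to put its output through review.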

Gap inventory and skeptic reviewers

The new language imposes requirements the old one didn't. For Zig to Rust, the gap was memory management: Zig leaves it manual (as do C and C++), while Rust tracks ownership at compile time. For example:

Zig

const std = @import("std");

fn readConfig(allocator: std.mem.Allocator) ![]u8 {
    const buf = try allocator.alloc(u8, 1024);
    // ...fill buf...
    return buf; // caller must free this, but only the comment says so
}

// A caller that forgets 'defer allocator.free(buf)' still compiles; the leak only surfaces at runtime.

Rust

fn read_config() -> Vec<u8> {
    let buf = vec![0u8; 1024];
    // ...fill buf...
    buf // ownership moves to the caller; memory is freed automatically
}

// Use it after it's moved? Free it twice? Neither compiles.
// Forget to free it? There's no free call to forget: drop is automatic.

For Python to TypeScript the gap was interfaces and contracts. Python doesn’t require a contract declaring what shape of object it will accept or what it returns, but TypeScript does. For example:

Python

def register(handler):
    handler.setup()
    return handler.run({"retries": 3})

# Any object with .setup() and .run() works here. Which objects actually get passed in? Read the whole codebase to find out.

TypeScript

interface RunResult {
  ok: boolean;
}

interface Handler {
  setup(): void;
  run(opts: { retries: number }): Promise<RunResult>;
}

function register(handler: Handler): Promise<RunResult> {
  handler.setup();
  return handler.run({ retries: 3 });
}

// The contract must be written down before this compiles.

Both Jarred and Mike created gap inventory files capturing this implicit knowledge. Jarred inventoried these gaps up front, which is what we do here, while Mike chose to translate first and then create the gap inventory by auditing afterwards. You may need to do both.
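
Part of an up-front inventory can be seeded mechanically. The sketch below, which is our own illustration rather than either engineer's tooling, lists each unannotated Python parameter along with the members accessed on it, using the register example above. It assumes members are accessed directly on the parameter name.

```python
import ast


def find_gaps(source: str) -> dict[str, list[str]]:
    """Map each unannotated parameter to the attributes its function uses on it."""
    gaps = {}
    for fn in ast.walk(ast.parse(source)):
        if not isinstance(fn, (ast.FunctionDef, ast.AsyncFunctionDef)):
            continue
        for param in fn.args.posonlyargs + fn.args.args + fn.args.kwonlyargs:
            if param.annotation is not None or param.arg in ("self", "cls"):
                continue
            # Assumption: only direct uses like param.attr count; aliases are missed.
            members = {
                node.attr
                for node in ast.walk(fn)
                if isinstance(node, ast.Attribute)
                and isinstance(node.value, ast.Name)
                and node.value.id == param.arg
            }
            gaps[f"{fn.name}.{param.arg}"] = sorted(members)
    return gaps


SOURCE = '''
def register(handler):
    handler.setup()
    return handler.run({"retries": 3})
'''
print(find_gaps(SOURCE))  # {'register.handler': ['run', 'setup']}
```

Each entry is only the outline of an interface; an agent still has to read the call sites to decide argument and return types.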

Check out this sample Claude Code prompt to create a gap inventory file.

Step 2 — Stress-test the rules

This step involves a mini-migration that serves as a “shakedown cruise” for the larger migration.

In this step, Jarred used one agent to translate three files using the rulebook, a second to translate the same three files “like a senior Rust engineer,” and a third to turn the diff into new translation rules. At this stage he caught two critical issues that would have multiplied if fanned out across all 1,448 files.

The prompt may look something like this.

This type of stress test only works for structure-preserving migrations, where two translations of the same file are comparable line by line. If your rulebook is a redesign, like Mike's, the equivalent test is attacking the design document directly with adversarial reviewers, then validating it with a disposable end-to-end run.
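
For the structure-preserving case, the line-by-line comparison might look like the following sketch. The two Rust snippets are hypothetical, and the function simply extracts the regions where the translations disagree so a rule-writing agent can examine them.

```python
import difflib


def divergences(by_rulebook: str, by_senior: str) -> list[tuple[list[str], list[str]]]:
    """Return pairs of line groups where the two translations differ."""
    a, b = by_rulebook.splitlines(), by_senior.splitlines()
    matcher = difflib.SequenceMatcher(a=a, b=b, autojunk=False)
    return [
        (a[i1:i2], b[j1:j2])
        for tag, i1, i2, j1, j2 in matcher.get_opcodes()
        if tag != "equal"
    ]


# Hypothetical translations of the same source function.
RULEBOOK = "fn first(xs: &Vec<u8>) -> u8 {\n    xs[0]\n}"
SENIOR = "fn first(xs: &[u8]) -> u8 {\n    xs[0]\n}"

for ours, theirs in divergences(RULEBOOK, SENIOR):
    print(ours, "vs", theirs)
```

Here the single divergence suggests a candidate rule, such as preferring slice parameters over references to a Vec.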

Regardless, throw out any translated files. The goal is to refine the rules, not make incremental progress.

Step 3 — Translate everything

For the remaining steps, you run the same multi-agent loop architecture: implement, review, and fix.

You can offload implementer work to smaller models and keep reviewers on larger ones. For example, Mike used Claude Sonnet when he fanned out 12 subagents for the main migration.

The work queue should be mechanical. A batch script decides what’s done by checking whether the translated file exists on disk, then slices the pending files into batches for the implementer agents. Because the queue is rebuilt from disk every time, the migration is resumable by construction.
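
A minimal sketch of such a queue, assuming a mirrored directory layout where each .zig file maps to a .rs file at the same relative path. The directory names and batch size are hypothetical.

```python
import tempfile
from pathlib import Path


def pending_batches(src: Path, dst: Path, size: int) -> list[list[Path]]:
    """Rebuild the queue from disk: a file is done if its output exists."""
    # Assumption: src/x/y.zig is translated to dst/x/y.rs.
    pending = [
        path
        for path in sorted(src.rglob("*.zig"))
        if not (dst / path.relative_to(src)).with_suffix(".rs").exists()
    ]
    return [pending[i : i + size] for i in range(0, len(pending), size)]


# Demo on a throwaway tree where only b has been translated so far.
with tempfile.TemporaryDirectory() as tmp:
    src, dst = Path(tmp, "zig"), Path(tmp, "rust")
    src.mkdir()
    dst.mkdir()
    for name in "abcde":
        (src / f"{name}.zig").touch()
    (dst / "b.rs").touch()
    names = [[p.name for p in batch] for batch in pending_batches(src, dst, 2)]

print(names)  # [['a.zig', 'c.zig'], ['d.zig', 'e.zig']]
```

Because existence means done, it is worth having implementers write to a temporary file and rename it into place, so an interrupted agent can't leave a half-written file that counts as finished.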

At this stage, agents can be overly cautious and do too little work. A blunt, emphatic prompt instruction can fix this, along with the context that the compiler will catch mistakes in the next step.

Anything the translator can’t translate confidently gets flagged with // TODO(port): <reason> to be dealt with in step 4. From here on, the to-do lists write themselves: the compiler enumerates the errors, the smoke tests find the crashes, and the suite reports the failures.
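
A fixed marker format makes these flags easy to harvest into a queue. A small sketch, assuming one marker per line; the file names and reasons are hypothetical.

```python
import re

MARKER = re.compile(r"//\s*TODO\(port\):\s*(.+)")


def collect_todos(files: dict[str, str]) -> list[tuple[str, int, str]]:
    """Return (file, line number, reason) for every TODO(port) marker."""
    todos = []
    for name, text in sorted(files.items()):
        for lineno, line in enumerate(text.splitlines(), start=1):
            if match := MARKER.search(line):
                todos.append((name, lineno, match.group(1).strip()))
    return todos


# Hypothetical translated files.
FILES = {
    "config.rs": "fn load() {\n    // TODO(port): buffer owner unclear\n}",
    "util.rs": "fn noop() {} // TODO: unrelated note",
}
print(collect_todos(FILES))  # [('config.rs', 2, 'buffer owner unclear')]
```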

Two adversarial reviewers, each with its own context, evaluate the implementers' work, and any disagreement between them goes to a third agent. When a reviewer keeps catching the same mistake across files, the fix isn't per-file. You add one sentence to the rulebook and regenerate the affected batch. The rulebook keeps growing through this step; the code never gets hand-patched against it.
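
The control flow can be sketched with plain functions standing in for agents. Everything here is hypothetical (the reviewers, the rule name, and the threshold); the point is the tiebreak and the count that turns repeated findings into a rulebook change.

```python
from collections import Counter
from dataclasses import dataclass
from typing import Callable, Optional


@dataclass(frozen=True)
class Verdict:
    approved: bool
    rule: Optional[str] = None  # the rule a rejection cites


Reviewer = Callable[[str], Verdict]
Arbiter = Callable[[str, Verdict, Verdict], Verdict]


def review(code: str, first: Reviewer, second: Reviewer, third: Arbiter) -> Verdict:
    """Neither reviewer sees the other's verdict; only a split reaches the third."""
    a, b = first(code), second(code)
    return a if a.approved == b.approved else third(code, a, b)


def rules_to_amend(verdicts: list[Verdict], threshold: int) -> list[str]:
    """Rules cited often enough that the rulebook, not the file, needs the fix."""
    counts = Counter(v.rule for v in verdicts if not v.approved and v.rule)
    return sorted(rule for rule, n in counts.items() if n >= threshold)


# Hypothetical stand-ins for agent calls.
def strict(code: str) -> Verdict:
    return Verdict(False, "no-unwrap") if ".unwrap()" in code else Verdict(True)


def lenient(code: str) -> Verdict:
    return Verdict(True)


def side_with_rejection(code: str, a: Verdict, b: Verdict) -> Verdict:
    return b if a.approved else a


files = ["a.unwrap()", "b?", "c.unwrap()"]
verdicts = [review(f, strict, lenient, side_with_rejection) for f in files]
print(rules_to_amend(verdicts, threshold=2))  # ['no-unwrap']
```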

One important design decision to note in this step is where the compiler sits. Mike ran the TypeScript compiler inside every loop, because it checks a unit in seconds. Jarred banned the compiler from the loop entirely and deferred it to the next step, because cargo takes minutes.

By the end of this step, much of the heavy lifting is done and the prompts start to get shorter.

Steps 4, 5, 6 — Compile, run, and match behavior

These three steps share the same loop architecture and need progressively less human judgment, so we cover them together.

Step 4, for example, may dissolve into step 3 depending on the language and size of the migration.

If the compile is large or slow, agents may not run the compiler themselves at all. Jarred used an orchestrator script that invoked the compiler once across the whole workspace. “Fixer agents” then worked through the error list in parallel, with adversarial review. The build runs again; rinse and repeat.
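
One way to build such an orchestrator, sketched here as an assumption rather than Jarred's script, is to parse the output of cargo check --workspace --message-format=json and hand each fixer one file's errors. The sample records are hand-written and trimmed to the fields the code reads, and fix_file is a hypothetical stand-in for an agent.

```python
import json
from collections import defaultdict
from concurrent.futures import ThreadPoolExecutor


def errors_by_file(lines: list[str]) -> dict[str, list[str]]:
    """Group compiler errors by the file of their primary span."""
    work = defaultdict(list)
    for line in lines:
        record = json.loads(line)
        if record.get("reason") != "compiler-message":
            continue
        msg = record["message"]
        primary = [s for s in msg["spans"] if s["is_primary"]]
        if msg["level"] == "error" and primary:  # skip warnings and span-less errors
            work[primary[0]["file_name"]].append(msg["message"])
    return dict(work)


def sample(level: str, text: str, file: str) -> str:
    """Build a hand-written, trimmed record (not real cargo output)."""
    span = {"file_name": file, "is_primary": True}
    message = {"level": level, "message": text, "spans": [span]}
    return json.dumps({"reason": "compiler-message", "message": message})


def fix_file(item: tuple[str, list[str]]) -> str:
    """Hypothetical stand-in for launching a fixer agent."""
    file, errors = item
    return f"{file}: {len(errors)} error(s) assigned"


LINES = [
    sample("error", "first error", "src/a.rs"),
    sample("warning", "a warning", "src/a.rs"),
    sample("error", "second error", "src/b.rs"),
    sample("error", "third error", "src/a.rs"),
]
with ThreadPoolExecutor() as pool:
    reports = list(pool.map(fix_file, sorted(errors_by_file(LINES).items())))
print(reports)  # ['src/a.rs: 2 error(s) assigned', 'src/b.rs: 1 error(s) assigned']
```

Sharding by file reduces the chance that two fixers edit the same file in one round, though a fix can still reach into other files.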

Review the error list to catch systemic issues that call for adjusting the loop. For example, Jarred ran into thousands of Rust module errors that surfaced after fixing cyclic imports that Zig's lazy compilation tolerated. He fixed the loop by encoding logic that classified each dependency: delete it, move it, or restructure the boundary.
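
The source doesn't spell out that logic, so the sketch below uses a hypothetical heuristic of our own: find the import edges that sit on a cycle, then suggest an action from how many symbols cross the edge. The module and symbol names are also hypothetical.

```python
Edge = tuple[str, str]


def reaches(edges: dict[Edge, set[str]], start: str, goal: str) -> bool:
    """Depth-first search for a path from start to goal."""
    seen, stack = {start}, [start]
    while stack:
        node = stack.pop()
        if node == goal:
            return True
        for src, dst in edges:
            if src == node and dst not in seen:
                seen.add(dst)
                stack.append(dst)
    return False


def classify(edges: dict[Edge, set[str]]) -> dict[Edge, str]:
    actions = {}
    for (src, dst), symbols in edges.items():
        if not reaches(edges, dst, src):
            continue  # not on a cycle, so leave it alone
        # Hypothetical heuristic: unused -> delete, one symbol -> move it.
        if not symbols:
            actions[src, dst] = "delete"
        elif len(symbols) == 1:
            actions[src, dst] = "move"
        else:
            actions[src, dst] = "restructure"
    return actions


# Hypothetical edges: (importer, imported) -> symbols actually used.
IMPORTS = {
    ("fs", "log"): {"warn", "Level"},
    ("log", "fs"): {"PathBuffer"},
    ("http", "fs"): {"open"},
    ("http", "cli"): set(),
    ("cli", "http"): {"serve", "Client"},
}
print(classify(IMPORTS))
```

Cutting one edge is enough to break a simple cycle, so it makes sense to apply the cheap actions first and reclassify before restructuring anything.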

Step 5 also has a mechanical source of truth, much like the compiler error list: crashes from the smoke test. Again, the loop fix was to group issues into categories, in this case grouping crashes by root cause and having adversarial subagents review each group.
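
A script can't determine a root cause, but it can produce a first-pass grouping for agents to refine. This sketch assumes a crash's normalized message plus its top stack frame is a usable proxy; the crash records are hypothetical.

```python
import re
from collections import defaultdict
from dataclasses import dataclass


@dataclass(frozen=True)
class Crash:
    message: str
    top_frame: str


def signature(crash: Crash) -> tuple[str, str]:
    """Assumption: same frame and same message, minus numbers, suggests one cause."""
    return re.sub(r"0x[0-9a-fA-F]+|\d+", "N", crash.message), crash.top_frame


def bucket(crashes: list[Crash]) -> list[tuple[tuple[str, str], list[Crash]]]:
    """Group crashes by signature, largest group first."""
    groups = defaultdict(list)
    for crash in crashes:
        groups[signature(crash)].append(crash)
    return sorted(groups.items(), key=lambda kv: len(kv[1]), reverse=True)


# Hypothetical smoke-test crashes.
CRASHES = [
    Crash("bad pointer 0x1f00", "fs::read"),
    Crash("index 7 out of range", "lexer::next"),
    Crash("index 12 out of range", "lexer::next"),
]
for sig, members in bucket(CRASHES):
    print(len(members), sig)
```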

Step 6, the end of our story, compares program behavior across the two codebases.

Our files have now been translated, compiled, and smoke tested. Now it's time to shard them and run the test suite (from the prerequisite stage) against them. Tackle failures with "fixer agents" that review the failed tests against both codebases. Adversarial reviewers check their fixes.

The next piece of this loop is a build daemon, the only process allowed to rebuild the binary. Fixers write patches; the daemon batches them, rebuilds once, re-runs the affected tests, and feeds the results back. This serializes the most expensive operation instead of letting multiple agents trigger it independently.
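
A minimal in-process sketch of that pattern follows. The class, the patch names, and the rebuild and run_test callbacks are hypothetical, and it assumes each patch declares which tests it affects.

```python
import queue
from concurrent.futures import Future
from dataclasses import dataclass


@dataclass(frozen=True)
class Patch:
    name: str
    tests: frozenset[str]  # assumption: each patch lists its affected tests


class BuildDaemon:
    def __init__(self, rebuild, run_test):
        self._inbox = queue.Queue()
        self._rebuild, self._run_test = rebuild, run_test

    def submit(self, patch: Patch) -> Future:
        """Called by fixers; they wait on the future instead of building."""
        future = Future()
        self._inbox.put((patch, future))
        return future

    def run_once(self) -> None:
        """Called in a loop by the single daemon thread."""
        batch = [self._inbox.get()]  # block until there is work
        while True:
            try:
                batch.append(self._inbox.get_nowait())  # drain what has queued up
            except queue.Empty:
                break
        try:
            self._rebuild([patch for patch, _ in batch])  # one build per batch
            affected = set().union(*(patch.tests for patch, _ in batch))
            results = {test: self._run_test(test) for test in affected}
        except Exception as exc:
            for _, future in batch:
                future.set_exception(exc)
            return
        for patch, future in batch:
            future.set_result({test: results[test] for test in patch.tests})


# Hypothetical callbacks: record each build, and let only t3 fail.
builds = []
daemon = BuildDaemon(rebuild=builds.append, run_test=lambda test: test != "t3")
futures = [daemon.submit(Patch(f"p{i}", frozenset({f"t{i}"}))) for i in (1, 2, 3)]
daemon.run_once()
print(len(builds), futures[2].result())  # 1 {'t3': False}
```

The tradeoff of batching is attribution: if the build itself breaks, every patch in the batch is a suspect, and a fuller version might bisect the batch.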

When the same failure repeats across many tests, the fix moves upstream: you amend the rule that produced the bug and regenerate only the files that rule touched.
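
Targeted regeneration needs a record of which rules shaped which files. The sketch below assumes translators log that provenance (a hypothetical mechanism, with made-up rule IDs and file names). With the disk-based queue from step 3, deleting an output file is enough to put it back in line.

```python
import tempfile
from pathlib import Path


def invalidate(rule: str, provenance: dict[str, set[str]], out_dir: Path) -> list[str]:
    """Delete every output the amended rule touched so the queue re-creates it."""
    touched = sorted(name for name, rules in provenance.items() if rule in rules)
    for name in touched:
        (out_dir / name).unlink(missing_ok=True)
    return touched


# Hypothetical log: output file -> IDs of the rules applied while translating it.
PROVENANCE = {"a.rs": {"R1", "R7"}, "b.rs": {"R2"}, "c.rs": {"R7"}}

with tempfile.TemporaryDirectory() as tmp:
    out = Path(tmp)
    for name in PROVENANCE:
        (out / name).touch()
    requeued = invalidate("R7", PROVENANCE, out)
    remaining = sorted(p.name for p in out.iterdir())

print(requeued, remaining)  # ['a.rs', 'c.rs'] ['b.rs']
```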

Mike's approach matters here, because many developers won't have a built-out or ported test suite. He had Claude create a small script that ran seven real-world scenarios against both the new port and the original Python codebase, then diffed the results. Each failing scenario got its own fix agent, and the loop ran until all seven passed.
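
A parity script of this kind can be very small. The sketch below is not Mike's harness: the two commands are hypothetical one-liners (the port has a planted sign bug), and it assumes exit code and standard output capture the behavior that matters.

```python
import subprocess
import sys


def observe(command: list[str], args: list[str]) -> tuple[int, str]:
    """Assumption: exit code plus stdout is the behavior worth comparing."""
    proc = subprocess.run(command + args, capture_output=True, text=True, timeout=60)
    return proc.returncode, proc.stdout


def failing(original: list[str], port: list[str], scenarios: dict[str, list[str]]) -> list[str]:
    """Return the scenarios where the port diverges from the original."""
    return [
        name
        for name, args in scenarios.items()
        if observe(original, args) != observe(port, args)
    ]


# Hypothetical stand-ins for the two programs; the port wrongly drops the sign.
ORIGINAL = [sys.executable, "-c", "import sys; print(sum(map(int, sys.argv[1:])))"]
PORT = [sys.executable, "-c", "import sys; print(abs(sum(map(int, sys.argv[1:]))))"]
SCENARIOS = {"positive": ["1", "2"], "empty": [], "negative": ["-5", "2"]}

print(failing(ORIGINAL, PORT, SCENARIOS))  # ['negative']
```

No expected outputs are written down, because the original supplies them. Real programs usually need timestamps, temporary paths, and other nondeterministic output normalized before the comparison.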

Then he went one step further. Claude designed its own end-to-end test suite and ran it autonomously overnight, fixing what broke and re-running four nights in a row. As a result, it caught the paper cuts no scenario list would have predicted.

The lesson is that a missing test suite doesn't block this step. If you can't inherit a referee, have Claude build one. Your original codebase is the ground truth either way.

Code migration best practices

Every run taught us something the previous one didn't. It’s a safe bet your next migration will teach you things this guide can't. But a few practices held up across every project:

  • Don't follow this guide blindly. Each migration is different. Treat this as a starting point, and plan your specific migration with Claude before committing to it.
  • Don’t focus on individual failures. Individual failures are the loop's job. Fixer agents burn those down. Your attention belongs on the patterns.
  • Make review adversarial and verification mechanical. Adversarial review allows for longer-running tasks and is often worth the token consumption. Let scripts (a compiler, a diff, a test suite) be the referee.
  • Don't use the largest model for everything. Token spend concentrates in your loops, so design them deliberately. Smaller models handle the high-volume implementation fan-out well; save your largest model for reviewers and for anything that writes rules other agents will follow.
  • Front-load the human hours. The rulebook and the stress test are the most time-consuming. Everything after is mostly queues burning down.
  • Make the work queue mechanical and resumable. Done should mean "the output file exists on disk."

Review loop results, not code

Jarred’s Bun migration is now in production, although every migration has tradeoffs. For example, about 4% of the Rust code sits inside "unsafe" blocks, mostly single-line pointer operations at C/C++ boundaries.

But the new codebase is measurably better. Every memory leak the team's tooling can detect has been fixed: one benchmark of 2,000 repeated builds dropped from 6,745 MB of memory to 609 MB. The binary is 19% smaller on Linux and Windows. And cross-language optimization made it 2–5% faster across HTTP serving and real-world workloads like next build and tsc.

Consider whether it’s time to re-run the math on your long-deferred migration. Pick the codebase you've been tolerating and ask Claude what the migration process looks like for it.
