Claude on Amazon Bedrock now available to every AWS customer

Claude is now generally available on Amazon Bedrock.

  • Product: Claude Platform
  • Date: September 28, 2023
  • Reading time: 5 min

Claude is now generally available on Amazon Bedrock, the fully managed service that provides Amazon Web Services (AWS) customers with secure cloud access to foundation models and tools for building generative AI applications.

Every AWS customer can now build with Claude and will soon gain access to an exciting roadmap of new experiences, including Agents for Amazon Bedrock, which our team has been instrumental in developing.

Currently available in preview, Agents for Amazon Bedrock can orchestrate and perform API calls using AWS Lambda functions. Through this feature, Claude can take on an expanded role as an agent: understanding user requests, breaking complex tasks into multiple steps, carrying on conversations to collect additional details, looking up information, and taking actions to fulfill requests. For example, a chat assistant built with Claude for an e-commerce app can go beyond querying product inventory and help customers update their orders, make exchanges, and look up relevant user manuals.

We also recently shared that we’ll offer secure customization and fine-tuning of Claude models through the service. These capabilities use AWS customers’ expert knowledge and proprietary data to optimize Claude’s performance and drive more relevant results, while limiting the potential for harmful outputs.

The general availability of Claude on Amazon Bedrock advances our work helping enterprises responsibly integrate transformative AI. In the coming months, we’ll announce even more application-layer solutions to help organizations get the most value out of Claude.

Since we announced our integration with Amazon Bedrock in April, Claude has seen strong organic adoption from leading enterprises including LexisNexis, Lonely Planet, and Ricoh USA.

Premier asset management firm Bridgewater Associates is also using Claude, our state-of-the-art model, to create a novel, AI-enabled Investment Analyst Assistant that supports junior members of its team.

Bridgewater seeks to understand the economy in a fundamental way, uncovering the timeless and universal cause-and-effect linkages that drive global markets. To reveal those relationships, its analysts spend significant time understanding and systematically stress-testing hypotheses, often in code.

For example, an analyst might investigate the impact of the Federal Reserve’s tightening on commodity prices by creating key data visualizations (including charts and tables) to test hypotheses, synthesize findings, and share their research. Bridgewater’s team is working with Claude on Amazon Bedrock to make that process more efficient and scalable.
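As a rough illustration of that kind of analysis, the sketch below splits commodity price returns by whether the policy rate rose in the same period and formats a summary table. The function names and the simple definition of “tightening” as a period-over-period rate increase are assumptions made for this example, not Bridgewater’s method.

```python
from statistics import mean


def returns_by_regime(policy_rates, prices):
    """Group period returns by policy regime (hypothetical helper)."""
    if len(policy_rates) != len(prices):
        raise ValueError("series must be aligned and of equal length")

    regimes = {"tightening": [], "other": []}
    for t in range(1, len(prices)):
        # Assumption: a period counts as tightening when the rate rose.
        rose = policy_rates[t] > policy_rates[t - 1]
        label = "tightening" if rose else "other"
        # Simple return from the previous period to this one.
        regimes[label].append(prices[t] / prices[t - 1] - 1)
    return regimes


def summary_table(regimes):
    """Format period counts and mean returns as a plain-text table."""
    rows = [f"{'Regime':<12}{'Periods':>8}{'Mean return':>14}"]
    for label, returns in regimes.items():
        avg = f"{mean(returns):.2%}" if returns else "n/a"
        rows.append(f"{label:<12}{len(returns):>8}{avg:>14}")
    return "\n".join(rows)
```

A difference in means like this is only a first pass; stress-testing the hypothesis would also mean varying the time window, the lag, and the commodities included.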

“Claude is the highly capable model behind our upcoming Investment Analyst Assistant on Amazon Bedrock, which is able to take basic instructions, generate Python code, work through errors, and output charts and tables much like a first- or second-year analyst would,” said Aaron Linsky, CTO - AI/ML at Bridgewater Associates. “When the Investment Analyst Assistant isn’t certain about the path to take, it will also ask clarifying questions before attempting to execute.”

Linsky continued, “Our Investment Analyst Assistant also enables the editing of code in place, which lets our analysts choose when to leverage Claude, or when to make the simple change themselves. This enables quicker loops and lets the Investment Analyst Assistant iterate on the updated codebase, something that many other chat-style assistants simply don’t offer.”
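The workflow Linsky describes (generate code, run it, feed errors back, ask when unsure, and start from the analyst’s latest edits) can be sketched as a simple loop. This is not Bridgewater’s implementation: `ask_model` is a hypothetical callable that sends a prompt to Claude and returns its text, and the `QUESTION:` prefix, prompt wording, and retry limit are assumptions.

```python
import subprocess
import sys

# Assumed convention for separating clarifying questions from code.
RULES = "Reply with Python code only, or start with QUESTION: if unsure."


def run_code(code, timeout=30):
    """Run code in a child interpreter. This is not a security sandbox."""
    try:
        proc = subprocess.run(
            [sys.executable, "-c", code],
            capture_output=True, text=True, timeout=timeout,
        )
    except subprocess.TimeoutExpired:
        return False, "execution timed out"
    if proc.returncode == 0:
        return True, proc.stdout
    return False, proc.stderr


def assist(task, ask_model, current_code="", max_attempts=3):
    """Generate, run, and repair code. ask_model is a hypothetical callable."""
    # current_code carries any edits the analyst made by hand.
    code, error = current_code, ""
    for _ in range(max_attempts):
        prompt = f"{RULES}\nTask: {task}\nCurrent code:\n{code}"
        if error:
            prompt += f"\nThe last run failed with:\n{error}"

        reply = ask_model(prompt).strip()
        if reply.startswith("QUESTION:"):
            # Hand control back to the analyst before executing anything.
            question = reply[len("QUESTION:"):].strip()
            return {"status": "question", "text": question}

        code = reply
        ok, output = run_code(code)
        if ok:
            return {"status": "done", "code": code, "output": output}
        error = output or "unknown error"
    return {"status": "failed", "code": code, "output": error}
```

Passing the analyst’s edited code back in as `current_code` is what lets the next round build on manual changes. A real system would run model-generated code in a properly isolated environment.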

Getting started with Claude on Amazon Bedrock

We’re pleased to provide even more of the AWS community with access to Claude, and to contribute our technical team’s expertise towards responsible innovation on the Amazon Bedrock service. Get started with Claude on Amazon Bedrock today.
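For a sense of what a first call might look like, here is a minimal sketch using the AWS SDK for Python (boto3). It assumes AWS credentials are configured and model access is enabled for the account. The helper names are hypothetical.

```python
import json


def make_client(region="us-west-2"):
    # Assumes boto3 is installed.
    import boto3
    return boto3.client("bedrock-runtime", region_name=region)


def ask_claude(client, question, model_id="global.anthropic.claude-opus-5-6", max_tokens=16000):
    # Messages format with a single user turn.
    body = json.dumps({
        "anthropic_version": "bedrock-2023-05-31",
        "max_tokens": max_tokens,
        "messages": [{"role": "user", "content": question}],
    })
    response = client.invoke_model(
        modelId=model_id,
        body=body,
        contentType="application/json",
        accept="application/json",
    )
    # The response body is a stream holding a JSON document.
    payload = json.loads(response["body"].read())
    return "".join(
        block["text"] for block in payload["content"] if block["type"] == "text"
    ).strip()
```

With those pieces in place, `print(ask_claude(make_client(), "Hello, Claude"))` would send one prompt and print the reply.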

Already set up on Amazon Bedrock? Visit our documentation page for developer resources, prompt engineering guidance, and more.

We can’t wait to see what you build.
