Introducing the analysis tool in Claude.ai

Claude can now write and run JavaScript code directly in Claude.ai through the analysis tool, enabling precise data analysis and real-time insights with mathematically accurate results.

  • Product: Claude apps
  • Date: October 24, 2024
  • Reading time: 3 min

Update: The analysis tool is being replaced by more powerful code execution capabilities. (November 5, 2025)

Code execution can run all the same analyses, plus generate downloadable files (spreadsheets, CSVs, reports), create visualizations, and handle complex multi-step workflows.

We're introducing the analysis tool, a new built-in feature for Claude.ai that enables Claude to write and run JavaScript code. Claude can now process data, conduct analysis, and produce real-time insights. The analysis tool is available to all Claude.ai users as a feature preview.

Think of the analysis tool as a built-in code sandbox where Claude can do complex math, analyze data, and iterate on different ideas before sharing an answer. Because Claude can run code on the information you provide, you get more accurate answers, building on Claude 3.5 Sonnet’s state-of-the-art coding and data skills.
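
To make this concrete, here is a minimal sketch of the kind of JavaScript that could run in such a sandbox: it answers one math question in two independent ways and checks that they agree. The question (how many ways to choose 30 items from 60) and the function names are hypothetical illustrations, not code produced by the analysis tool.

```javascript
// Hypothetical example: the question and function names are illustrative only.

// n! as a BigInt, so large intermediate values stay exact.
function factorial(n) {
  let result = 1n;
  for (let i = 2; i <= n; i++) result *= BigInt(i);
  return result;
}

// Approach 1: the closed form n! / (k! * (n - k)!).
function chooseByFactorials(n, k) {
  return factorial(n) / (factorial(k) * factorial(n - k));
}

// Approach 2: build Pascal's triangle row by row, using only addition.
function chooseByPascal(n, k) {
  let row = [1n];
  for (let i = 0; i < n; i++) {
    // Each interior entry is the sum of the two entries above it.
    row = [1n, ...row.slice(1).map((value, j) => value + row[j]), 1n];
  }
  return row[k];
}

const viaFactorials = chooseByFactorials(60, 30);
const viaPascal = chooseByPascal(60, 30);
console.log(viaFactorials.toString(), viaFactorials === viaPascal);
```

BigInt matters here because the result is larger than Number.MAX_SAFE_INTEGER, the point beyond which ordinary JavaScript numbers can no longer represent every integer exactly.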

Analyzing and visualizing data from CSV files

When you need precise, verifiable answers from data, Claude now works more like a real data analyst. Instead of relying on abstract reasoning alone, it can process your data systematically: cleaning, exploring, and analyzing it step by step until it reaches the correct result.
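
That clean, explore, analyze sequence might look roughly like the sketch below. The order data and its column names (order_id, amount) are made up, and the parser assumes a simple CSV with no quoted fields or embedded commas. It illustrates the workflow rather than how the analysis tool itself reads files.

```javascript
// Hypothetical input: made-up orders with a blank, a duplicate, and a bad value.
const csv = `order_id,amount
1001,120.50
1002,
1003,80.00
1003,80.00
1004,n/a
1005,99.50`;

// Parse. Assumption: no quoted fields, so splitting on commas is safe.
const [header, ...lines] = csv.trim().split("\n");
const columns = header.split(",");
const rows = lines.map((line) => {
  const cells = line.split(",");
  return Object.fromEntries(columns.map((name, i) => [name, cells[i]]));
});

// Clean: drop blank or non-numeric amounts and repeated order IDs.
const seen = new Set();
const cleaned = rows.filter((row) => {
  // Number("") is 0, so blank cells need their own check.
  const valid = row.amount.trim() !== "" && Number.isFinite(Number(row.amount));
  if (!valid || seen.has(row.order_id)) return false;
  seen.add(row.order_id);
  return true;
});

// Explore: see how much data survived and what range it covers.
const amounts = cleaned.map((row) => Number(row.amount)).sort((a, b) => a - b);
const overview = {
  dropped: rows.length - cleaned.length,
  min: amounts[0],
  max: amounts[amounts.length - 1],
};

// Analyze: compute summary statistics on the cleaned, sorted values.
const total = amounts.reduce((sum, x) => sum + x, 0);
const mid = Math.floor(amounts.length / 2);
const summary = {
  total,
  mean: total / amounts.length,
  median: amounts.length % 2 ? amounts[mid] : (amounts[mid - 1] + amounts[mid]) / 2,
};

console.log(overview, summary);
```

Reporting how many rows were dropped alongside the final statistics is one way to keep the answer verifiable, since you can see what was excluded before trusting the totals.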

While Claude could always write code, it can now run that code within Claude.ai to support all types of analysis tasks. With the analysis tool, you get answers that are not just well-reasoned but also mathematically precise and reproducible.
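
Running code also exposes precision issues that are easy to miss when only reading it. In this small sketch, with hypothetical dollar amounts and helper names, a floating-point sum changes with the order of the rows, while a sum in whole cents does not.

```javascript
// Hypothetical amounts in dollars; assumes at most two decimal places.
const payments = [0.1, 0.2, 0.3];
const reversed = [...payments].reverse();

// Floating-point addition rounds at every step, so order can affect the result.
const sumFloats = (values) => values.reduce((sum, x) => sum + x, 0);

// Converting to integer cents first makes each addition exact.
const sumCents = (values) =>
  values.reduce((sum, x) => sum + Math.round(x * 100), 0);

console.log(sumFloats(payments), sumFloats(reversed)); // 0.6000000000000001 0.6
console.log(sumCents(payments), sumCents(reversed)); // 60 60
```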

The analysis tool in Claude.ai can expand capabilities across teams. For example:

  • Marketers can upload customer interactions across the full funnel and Claude will surface opportunities to improve conversions.
  • Sales teams can upload global sales data and Claude will provide country-specific performance analysis.
  • Product managers can upload customer engagement data and Claude will help inform sprint planning and development priorities.
  • Engineers can upload performance logs from various servers and Claude will identify areas for better resource utilization.
  • Finance teams can upload monthly financial data and Claude will create a financial dashboard to convey key trends and inform decision-making.
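
Taking the sales case as an example, a country-level breakdown could come down to grouping rows and comparing totals. This is a minimal sketch: the records, the field names (country, revenue), and the choice of revenue share as the metric are all assumptions for illustration.

```javascript
// Hypothetical sales records; field names and figures are made up.
const sales = [
  { country: "US", revenue: 600 },
  { country: "DE", revenue: 150 },
  { country: "JP", revenue: 600 },
  { country: "US", revenue: 400 },
  { country: "DE", revenue: 250 },
];

// Group by country, total the revenue, and rank countries from highest to lowest.
function revenueByCountry(records) {
  const totals = new Map();
  for (const { country, revenue } of records) {
    totals.set(country, (totals.get(country) ?? 0) + revenue);
  }
  const overall = [...totals.values()].reduce((sum, x) => sum + x, 0);
  return [...totals]
    .map(([country, revenue]) => ({ country, revenue, share: revenue / overall }))
    .sort((a, b) => b.revenue - a.revenue);
}

const report = revenueByCountry(sales);
console.table(report);
```

The same group-and-aggregate pattern could apply to several of the other cases, for instance grouping performance logs by server or financial data by month.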

Getting started

You can turn on the analysis tool feature preview after logging in to Claude.ai. To manage all feature previews, click your name in the bottom-left corner.
