Claude Android app

Claude is now available on Android, with the same vision, multilingual, and reasoning capabilities offered on the web and iOS.

  • Product: Claude apps
  • Date: July 16, 2024
  • Reading time: 2 min

The new Claude Android app brings the power of Claude, including our most powerful model, Claude 3.5 Sonnet, to Android users. The app is free and available on all plans, including Pro and Team.

The Claude Android app works just like Claude on iOS and the web, meaning you get access to:

  • Multi-platform support: Continue conversations with Claude across the web, iOS, and Android apps
  • Vision capabilities: Take new pictures or upload files for real-time image analysis
  • Multilingual processing: Translate languages in real time to communicate with others or understand the world around you
  • Advanced reasoning: Tackle complex problems with Claude's help, like analyzing contracts while traveling or conducting market research to prepare for a meeting

[Image: Four examples of use cases on Android devices]

Talk to Claude from anywhere

Use Claude for work or for fun. Whether you're drafting a business proposal between meetings, translating menus while traveling, brainstorming gift ideas while shopping, or composing a speech while waiting for a flight, Claude is ready to assist you.

Get started

To get started with the Claude Android app, download it on Google Play.
