Anthropic’s approach to teaching and learning AI

Claude Academy gives users the educational tools they need to learn how to use AI effectively. In this post, we highlight why we’re launching it and how our own approach to teaching and learning influenced its development.

  • Date: August 20, 2026
  • Reading time: 9 min

Millions of people visit Anthropic.com every month to learn how to use AI. At Anthropic, we consider this a tremendous responsibility, and we have a team of educators dedicated to creating materials on using AI safely, effectively, and with intention. We believe AI instruction should increase agency and empower learners to expand their capabilities.

Today, we’re sharing our approach to designing and scaling AI instruction to millions of learners worldwide via Claude Academy.

Why is it important to learn about AI now?

As models become more intelligent, the need for everyone to understand how to use AI safely and effectively becomes more urgent. AI education not only helps people accomplish more but also helps them make informed decisions about how they want AI to show up in their communities and workplaces.

Learning to use AI will help individuals and organizations take advantage of its potential benefits while mitigating some of its risks. Those benefits include reducing manual work, unlocking new ways of working, and upskilling in new areas.

Claude Academy instruction mirrors Anthropic’s approach to educating its own employees

At Anthropic, we believe the journey to AI fluency begins on an employee’s first day. During onboarding, we teach all employees about the 4D AI Fluency Framework, best practices for managing what agents know, and how fast the AI exponential moves. Learners practice making intentional decisions about which tasks AI should do and which they should do themselves. They also learn what mistakes AI tends to make so they can review AI-generated work more effectively.

After onboarding, we offer a variety of “ever-boarding” (always-on onboarding) programs that explore AI’s capabilities and limitations in depth, as well as evidence-based practices for working on human-agent teams. In a field moving this fast, continuous learning is an expectation for every role.

In addition to live and online instruction, we provide all Anthropic employees with Claude-powered tools (like Claude Tag) that give them instant answers to virtually any question about the company, their job, or their specific onboarding plan. We also have Claude-moderated Slack channels for IT, legal, and benefits questions so people can focus on what matters most.

When employees become AI fluent, we see them forming teams flexibly around real problems, taking on projects with expanded scope, and learning from company experts at scale. For Anthropic, AI fluency is the foundation for having an impact.

Breaking down our approach

In Claude Academy, all educational materials are designed to be broadly accessible and to provide the most current information on how AI works and how to work with it. We teach people how to use Claude, of course, but we also offer product- and model-agnostic learning that democratizes key information about a technology that will have a wide-ranging impact on the world. In addition, we adhere to the following learning design principles.

AI education should increase human agency

Learning to use AI well should open up new opportunities for learners. Our materials are designed to help people solve the problems they care about most. Instead of simply showing you how to use our products and features, we center our education on the problems you face at work and in life. Our materials also encourage you to keep practicing the skills that matter to you so they don’t atrophy. For example, our collection of legal use cases teaches you how to use Claude while also offering you the chance to reflect on which tasks should stay with you.

Claude Academy is organized around problems you need to solve with AI.

Mindsets matter

Given how fast AI is changing, mastering features alone won’t lead to lasting AI fluency. Even specific behaviors that were once useful, like “describe your audience,” have become less important with the newest models. For example, you used to have to tell Claude that your output was intended for “colleagues working in legal”; now Claude will simply ask for that information if it’s needed for a high-quality result. Our education team has therefore shifted from emphasizing specific behaviors toward cultivating broader, more durable mindsets for using AI. Principles like “today’s AI is the worst AI you’ll ever use” and “verify in proportion to the stakes” help people exercise good judgment with AI even as products and features change.

Claude Academy’s curriculum is built from a set of mindsets that support intentional AI adoption.

Safe and effective AI use extends far beyond the interactions someone has with AI

Most learning about AI focuses almost exclusively on a user’s conversation with an agent. While that’s critical, we believe the moments surrounding AI use are just as important. We encourage learners to ask themselves which tasks should be delegated to AI in the first place and which should stay with them. For example, you may want to draft the sensitive parts of a memo yourself but leave the summary slides to AI. Or you may want Claude to help with exploratory data analysis but do the final checks yourself.

We also teach learners how to ethically disclose AI use to colleagues, customers, and other stakeholders. This includes explicitly stating how AI was used to produce documents, analyses, or media before sharing them with others. This broader perspective helps learners build an intentional relationship with AI from the start.
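
One way to connect these two habits is to record each delegation decision as you make it and build the disclosure from that record. Here is a minimal sketch using the memo and analysis examples. The `Task` structure, the `disclosure_note` function, and the wording of the note are all hypothetical illustrations, not part of Claude Academy or any Anthropic tool.

```python
from dataclasses import dataclass


@dataclass(frozen=True)
class Task:
    """One piece of a deliverable (hypothetical structure, for illustration)."""
    name: str
    delegated: bool  # True if this piece was handed to AI


def disclosure_note(tasks: list[Task]) -> str:
    """Hypothetical helper: state which tasks used AI and which did not."""
    delegated = [t.name for t in tasks if t.delegated]
    kept = [t.name for t in tasks if not t.delegated]

    if not delegated:
        return "No AI was used in this work."

    # Assumed wording; adapt it to your audience and organization.
    note = "AI was used for: " + ", ".join(delegated) + "."
    if kept:
        note += " Done without AI: " + ", ".join(kept) + "."
    return note


# Decide who does what before starting, then disclose before sharing.
plan = [
    Task("sensitive memo sections", delegated=False),
    Task("summary slides", delegated=True),
    Task("exploratory data analysis", delegated=True),
    Task("final checks", delegated=False),
]

print(disclosure_note(plan))
```

The code only formats the note. Deciding which tasks to delegate is still a judgment you make yourself.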

Claude Academy tutorials give you the building blocks to delegate effectively with AI.

Learning takes effort

Our use cases, tutorials, and courses invite you to practice with Claude as you go. The exercises encourage reflection and experimentation so learners can discover what works best for them when using AI. We also believe that today’s Claude Academy experience is the most rigid it will ever be: with Claude, we’ll be able to deliver highly personalized learning activities and exercises at a scale that hasn’t been possible before.

Claude Academy allows you to practice as you go, incorporating a library of step-by-step tutorials.

Once you learn to use AI, it can supercharge your learning on any topic

Learning how to use AI effectively doesn’t just make you more fluent in AI; it also helps individuals and organizations alike upskill on virtually any topic. Trying to understand a dense explanation? Ask Claude to draw you a diagram. With Claude as your learning partner, Socratic discussions and interactive explainers are just a prompt away. Today’s products and models merely scratch the surface of what’s possible.

Using Claude Academy

Whether you’re an individual using AI day to day or a leader driving organizational transformation, Claude Academy has the tools to help you learn how to apply AI effectively and safely. Here’s how to use it:

  • Get course recommendations based on your areas of interest and completed learning
  • Track course completion and badges
  • Install the Claude Academy Skill to have Claude recommend courses or learning paths based on how you work

You can access Claude Academy today at academy.claude.com or through the “Learn more” tab in your Claude profile menu.

Looking ahead

We believe that Claude can be a tremendous learning partner. We have big plans to fully realize that vision inside Claude Academy, but there’s still a lot of work ahead of us. As Claude becomes more capable, we anticipate that new opportunities for personalized and interactive learning will emerge, and we are excited to partner with our users to shape the future of Claude Academy.

We welcome your feedback. Every course, tutorial, and use case offers you the chance to share what worked for you and how we can improve.

Start learning at Claude Academy today.
