Claude Code now supports artifacts

Preview your in-progress work as a live, interactive web page, built from your full session context and shareable with your team.

  • Product: Claude Code
  • Date: June 18, 2026
  • Reading time: 6 min

Starting today, Claude Code can capture work in progress as artifacts: live, shareable visual pages (including PR walkthroughs, system explainers, dashboards, and release checklists) that update themselves as your session works.

A Claude Code session can range from investigating an incident to refactoring a service to analyzing months of data. Artifacts turn that work into a web page your teammates can open and explore: a pull request walkthrough, a dashboard you can filter and sort, or even a release checklist that fills itself out as work gets done. Artifacts make it easier to collaborate on shared work, so teams can spend more time building and less time communicating status updates.

Built on the context from your session

Claude Code builds an artifact using the full context of your session, including your codebase, your connectors, and the conversation itself. A single incident page can bring together the failing test and the function behind it from your code, the error spike from a connected monitoring tool, and the root-cause reasoning from the session you just ran. With artifacts, you don't need to wire up data sources or stand up infrastructure. You ask for a page, and Claude Code builds it from what already exists.

Live pages that update in place

When Claude Code updates an artifact, the open page refreshes in place and teammates see the changes the moment they're published. Every publish creates a new version at the same link, and version history lets you restore an earlier version at any time. A gallery lets you browse and manage all the artifacts you've made.
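
One way to picture "a new version at the same link" is a fixed URL backed by a list of versions. Here is a minimal sketch of that mental model, not Claude Code's actual implementation or API. The `Artifact` class, its methods, and the example URL are hypothetical.

```python
from dataclasses import dataclass, field


@dataclass
class Artifact:
    """Hypothetical model: one stable URL, a version history."""

    url: str
    versions: list[str] = field(default_factory=list)

    def publish(self, html: str) -> int:
        # Each publish appends a version; the URL never changes.
        self.versions.append(html)
        return len(self.versions)  # 1-based version number

    def current(self) -> str:
        # Viewers always see the most recently published version.
        return self.versions[-1]


page = Artifact(url="https://example.com/incident")  # hypothetical URL
page.publish("<h1>Timeline</h1>")
page.publish("<h1>Timeline and suspect commits</h1>")
print(len(page.versions), page.current())  # prints: 2 <h1>Timeline and suspect commits</h1>
```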

In our internal testing, one of the most common use cases has been debugging. A typical session looks something like this: an engineer kicks off an incident investigation before standup. Claude Code works through the logs and publishes an artifact with a timeline, the suspect commits, and an error-rate chart. She shares the link with her team from the page header. By the time standup begins, Claude has republished it twice, incorporating the latest findings as the investigation progressed. Team members and stakeholders don't have to ask her to "walk us through what the agent found" because they're all looking at the same view, with the same context.

Private to your organization

Every artifact is private to its author by default. When you're ready, share it with your teammates and your organization directly from the page. Artifacts are viewable only by authenticated members of your org and cannot be made public. Admins manage access with an org-level toggle and role-based scoping, set retention policies, and get org-wide visibility through the compliance API.
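
These visibility rules can be read as a short sequence of checks. What follows is a minimal sketch, not the real access-control logic: the class names, fields, and `can_view` function are hypothetical.

```python
from dataclasses import dataclass, field


@dataclass(frozen=True)
class User:  # hypothetical
    name: str
    org: str
    authenticated: bool = True


@dataclass
class Artifact:  # hypothetical; the defaults make it private to its author
    author: str
    org: str
    shared_with: set[str] = field(default_factory=set)
    shared_with_org: bool = False


def can_view(user: User, artifact: Artifact) -> bool:
    # No public access: only authenticated members of the same org qualify.
    if not user.authenticated or user.org != artifact.org:
        return False
    # Otherwise the viewer is the author, or the author has shared the page.
    return (
        user.name == artifact.author
        or artifact.shared_with_org
        or user.name in artifact.shared_with
    )


doc = Artifact(author="ana", org="acme")
teammate = User("ben", "acme")

print(can_view(teammate, doc))  # prints: False
doc.shared_with.add("ben")
print(can_view(teammate, doc))  # prints: True
```

The org check comes first, so no sharing setting in this sketch can expose a page outside the organization.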

Getting started

Ask your session for an artifact, or just ask for something visual. Here are some ideas by role:

  • Legal / open source: A license audit of every dependency, flagging copyleft, straight from the repo. "Build an artifact listing every third-party dependency and its license, flagging anything copyleft."
  • Privacy: A data-flow map of where personal data is collected, stored, and logged across the code. "Trace where we touch personal data across the codebase into an artifact for the privacy review."
  • Security: Findings that link to the exact line, so the fix is unambiguous. "Build an artifact of the auth findings from this review, each linked to the code."
  • FinOps / platform finance: Cloud resources and cost drivers mapped from your infrastructure-as-code. "Map our cloud resources from the Terraform into an artifact, grouped by service, with the big cost drivers."
  • Software engineers: A PR or bug walkthrough reviewers can actually follow, pulled from the diff and the code around it. "Make an artifact walking through this PR — the diff, the reasoning, and what I tested."
  • Designers & frontend engineers: Several UX directions for a screen, each built from your real components so the one you pick is shippable. "Give me an artifact with 5 UX variations of this signup form, built from our component library."
  • Staff engineers & architects: A map of how a service actually fits together, drawn from the real import graph instead of a whiteboard. "Map how the payments service fits together into an artifact, from the code."
  • SRE & on-call: An incident page that grows as you investigate and becomes the postmortem. "Turn this incident into an artifact — timeline, suspect commits, error spike from our monitoring — and republish as I work through it."
  • Engineering managers: A page of what actually shipped, built from the merged PRs. "Build an artifact of what merged on my team this week from the PRs, grouped by project."
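
To make the license-audit idea concrete, here is a minimal sketch of the kind of logic such a page might rest on; it is not what Claude Code generates. The dependency names and helper functions are hypothetical, and it assumes each license is a single SPDX identifier matched against an illustrative, incomplete list of copyleft prefixes.

```python
from html import escape

# Assumption: an illustrative, incomplete list of copyleft SPDX prefixes.
COPYLEFT_PREFIXES = ("GPL-", "AGPL-", "LGPL-", "MPL-", "EPL-")


def is_copyleft(spdx_id: str) -> bool:
    # Handles single identifiers only, not expressions such as "A OR B".
    return spdx_id.startswith(COPYLEFT_PREFIXES)


def render_audit(deps: dict[str, str]) -> str:
    """Hypothetical helper: render {dependency: license} as an HTML table."""
    # Sort flagged dependencies first, then alphabetically by name.
    ordered = sorted(deps.items(), key=lambda kv: (not is_copyleft(kv[1]), kv[0]))
    rows = [
        f"<tr><td>{escape(name)}</td><td>{escape(spdx)}</td>"
        f"<td>{'copyleft' if is_copyleft(spdx) else ''}</td></tr>"
        for name, spdx in ordered
    ]
    header = "<tr><th>Dependency</th><th>License</th><th>Flag</th></tr>"
    return "<table>" + header + "".join(rows) + "</table>"


# Hypothetical dependency names, for illustration only.
deps = {"alpha-lib": "MIT", "beta-lib": "GPL-3.0-only", "gamma-lib": "Apache-2.0"}
audit_html = render_audit(deps)
print(audit_html)
```

Sorting flagged rows to the top puts the entries a reviewer needs to act on first.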

Claude Code builds the page and gives you a link. Open it in your browser or the desktop app and share it from the header. Updates publish to the same URL automatically.

Availability

Artifacts are available in beta to Claude Team and Enterprise orgs from the Claude Code CLI and desktop app, with pages viewable in any browser.

Get started today with Claude Code.
