Keep agents working while they wait for tools

  • Product: Claude Platform, Claude Managed Agents
  • Date: December 9, 2026
  • Reading time: 3 min

Today we're launching async tools, generally available in the Messages API and also available in Claude Managed Agents, which is in public beta. With async tools, one slow tool call no longer holds up the rest of the task, so Claude can keep working while a build or test run finishes.

How async tools work

Without async tools, Claude waits for the result of every tool call before it continues. With async tools, your application can tell Claude that a result is coming later, so Claude can move on to other work. For example, say you ask Claude to run a 20-minute test suite and write unrelated release notes. Instead of waiting for the tests to finish, Claude can write the notes while they run.
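
A rough calculation shows where the time goes. The 20-minute test suite comes from the example; the 5 minutes for the release notes is an assumed figure, and this sketch ignores model latency and any follow-up work on the test results.

$$
\begin{aligned}
T_{\text{blocking}} &= t_{\text{tests}} + t_{\text{notes}} = 20 + 5 = 25 \text{ min} \\
T_{\text{async}} &= \max(t_{\text{tests}}, t_{\text{notes}}) = \max(20, 5) = 20 \text{ min}
\end{aligned}
$$

Under these assumptions, the saving is the duration of the shorter task, so overlapping helps only when there is independent work to fill the wait.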

In the test suite example, your application tells Claude that the tests are still running, and Claude moves on to the release notes. When the tests finish, your application sends the results, and Claude can look into any failures.
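
Here is a minimal sketch of that sequence, simulated with Python's asyncio rather than the Messages API. The function names, transcript strings, test result, and timings are all hypothetical stand-ins and don't reflect the API's actual request or response fields.

```python
import asyncio


async def run_tests() -> str:
    """Hypothetical slow tool: a short sleep stands in for the test suite."""
    await asyncio.sleep(0.1)
    return "1 failure"  # Assumed result, for illustration only.


async def write_release_notes() -> None:
    """Hypothetical stand-in for the unrelated work Claude does meanwhile."""
    await asyncio.sleep(0.01)


async def run_session() -> list[str]:
    # The strings below are illustrative, not real API messages.
    transcript = ["claude: call run_tests"]

    # Start the tool in the background instead of waiting for it.
    tests = asyncio.create_task(run_tests())
    transcript.append("app: run_tests is still running")

    # The tests keep running while this other work happens.
    await write_release_notes()
    transcript.append("claude: wrote release notes")

    # Deliver the deferred result once the tool finishes.
    result = await tests
    transcript.append(f"app: run_tests finished with {result}")
    if "failure" in result:
        transcript.append("claude: look into failures")
    return transcript


for line in asyncio.run(run_session()):
    print(line)
```

The order is the point: the release notes are written after the "still running" notice and before the test results arrive.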

Running tests, analyzing large datasets, and searching across many documents are good uses for async tools, as long as Claude has other work to do while tool calls run. You can keep your existing tool definitions and decide, call by call, which results to send later.
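
One possible way to make that call-by-call decision is a time budget: return the result right away if the tool finishes quickly, and defer it otherwise. This is a sketch of application-side logic only. The budget policy, the search_docs tool, the call IDs, and the timings are assumptions for illustration.

```python
import asyncio
from typing import Optional

INLINE_BUDGET_S = 0.1  # Assumed cutoff for answering a call right away.


async def search_docs(num_docs: int) -> str:
    """Hypothetical tool whose run time grows with the size of the request."""
    await asyncio.sleep(num_docs * 0.001)
    return f"searched {num_docs} documents"


async def dispatch(call_id: str, num_docs: int, deferred: dict) -> Optional[str]:
    """Return the result now, or record the call in `deferred` and return None."""
    task = asyncio.create_task(search_docs(num_docs))
    # asyncio.wait does not cancel the task on timeout, so it keeps running.
    done, _ = await asyncio.wait({task}, timeout=INLINE_BUDGET_S)
    if done:
        return task.result()
    deferred[call_id] = task
    return None


async def main() -> tuple[dict, dict]:
    deferred: dict = {}
    now = {}
    # Same tool, two calls (hypothetical IDs): one small, one large.
    for call_id, num_docs in [("call-1", 1), ("call-2", 400)]:
        result = await dispatch(call_id, num_docs, deferred)
        now[call_id] = result if result is not None else "result coming later"

    # Collect the deferred results so they can be sent later.
    later = {call_id: await task for call_id, task in deferred.items()}
    return now, later


sent_now, sent_later = asyncio.run(main())
print("now:", sent_now)
print("later:", sent_later)
```

The tool itself is unchanged between the two calls; only the dispatcher decides when each result is sent.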

In Claude Managed Agents, turn on async tools when you create a session, and Claude and its subagents can keep working while their tools run. Claude can also respond to your messages in the meantime.

Getting started

Async tools are available on Claude Opus 4.8 and newer models. Where you can use them depends on the platform:

  • Messages API and Claude Managed Agents: the Claude Platform, Claude Platform on AWS, and Claude Models on Google Cloud (Anthropic managed)
  • Messages API only: Amazon Bedrock, Claude Models on Google Cloud (Google managed), and Microsoft Foundry

To add async tools to your agent, read the documentation.
