Auto mode for Claude Code

Auto mode provides a safer alternative to --dangerously-skip-permissions for long-running tasks.

  • Product: Claude Code
  • Date: March 24, 2026
  • Reading time: 4 min

Update: Auto mode is generally available in Claude Code for all users. (July 10, 2026)

Today, we're introducing auto mode, a new permissions mode in Claude Code where Claude makes permission decisions on your behalf, with safeguards that review actions before they run. It's available now as a research preview on the Team plan and is coming to the Enterprise plan and API users in the coming days.

How it works

Claude Code's default permissions are deliberately conservative: every file write and bash command requires your approval. It's a safe default, but it means you can't kick off a large task and walk away, since Claude will stop frequently to ask for approval along the way. Some developers bypass these checks with --dangerously-skip-permissions, but skipping permissions can lead to dangerous and destructive outcomes, so the flag should not be used outside of isolated environments.
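
To make that trade-off concrete, here is a minimal sketch that counts approval prompts for a small task under both settings. It is an illustration rather than Claude Code's code: the tool names, the ToolCall type, and the sample task are all hypothetical, and it assumes that reads do not need approval.

```python
from dataclasses import dataclass

# Hypothetical tool names; assumption: only writes and bash commands are gated.
GATED_TOOLS = {"write_file", "bash"}


@dataclass(frozen=True)
class ToolCall:
    """Hypothetical record of one action the agent wants to take."""
    tool: str
    argument: str


def count_prompts(calls: list[ToolCall], skip_permissions: bool = False) -> int:
    """Return how many times the user would be asked for approval."""
    if skip_permissions:
        return 0  # nothing is checked, destructive calls included
    return sum(call.tool in GATED_TOOLS for call in calls)


task = [
    ToolCall("read_file", "app.py"),
    ToolCall("write_file", "app.py"),
    ToolCall("bash", "pytest"),
    ToolCall("write_file", "test_app.py"),
    ToolCall("bash", "pytest"),
]

print(count_prompts(task))                         # 4
print(count_prompts(task, skip_permissions=True))  # 0
```

In this model, prompts grow with the number of writes and commands, while skipping permissions removes both the prompts and the review.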

Auto mode is a middle path: it lets you run longer tasks with fewer interruptions, at less risk than skipping permissions entirely. Before each tool call runs, a classifier reviews it for potentially destructive actions such as mass file deletion, sensitive data exfiltration, or malicious code execution.

Actions the classifier deems safe proceed automatically. Risky ones are blocked, and Claude is redirected to take a different approach. If Claude keeps attempting actions that are repeatedly blocked, auto mode eventually shows the user a permission prompt.
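
The run, block, and escalate flow can be sketched as a small decision loop. This is a simplified model under stated assumptions, not the actual mechanism: a substring check stands in for the classifier, and the function names, the threshold of three, and the rule of counting consecutive blocks are all hypothetical.

```python
from collections.abc import Callable, Iterable


def review_attempts(
    attempts: Iterable[str],
    is_risky: Callable[[str], bool],
    max_blocks: int = 3,  # hypothetical threshold
) -> list[str]:
    """Return one decision per attempted command: run, block, or prompt_user."""
    decisions = []
    consecutive_blocks = 0
    for command in attempts:
        if not is_risky(command):
            decisions.append("run")
            consecutive_blocks = 0  # assumption: a safe action resets the count
            continue
        consecutive_blocks += 1
        if consecutive_blocks >= max_blocks:
            decisions.append("prompt_user")  # hand the decision to a human
            consecutive_blocks = 0
        else:
            decisions.append("block")  # the agent should try another approach
    return decisions


def toy_classifier(command: str) -> bool:
    """Hypothetical stand-in: flags forced recursive deletes by substring."""
    return "rm -rf" in command


attempts = ["pytest", "rm -rf data/", "rm -rf data/*", "rm -rf ./data", "ls"]
print(review_attempts(attempts, toy_classifier))
# ['run', 'block', 'block', 'prompt_user', 'run']
```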

What to expect

Auto mode reduces risk compared to --dangerously-skip-permissions but doesn't eliminate it, so we continue to recommend using it in isolated environments. The classifier may still allow some risky actions, for example when user intent is ambiguous or when Claude lacks enough context about your environment to know that an action is risky. It may also occasionally block benign actions. We'll continue to improve the experience over time.
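
A toy example may help show why context matters in both directions. The sketch below swaps in a simple rule-based check that only knows a set of protected paths; the function, the paths, and the scenarios are hypothetical and say nothing about how the real classifier reasons.

```python
import shlex


def is_risky(command: str, protected: set[str]) -> bool:
    """Hypothetical check: flag rm commands that target a protected path."""
    program, *args = shlex.split(command)
    if program != "rm":
        return False
    # Ignore flags and normalize trailing slashes before comparing paths.
    targets = {arg.rstrip("/") for arg in args if not arg.startswith("-")}
    return bool(targets & protected)


# Suppose cache/ holds the only copy of some results. Without that context,
# the delete is allowed (a missed risk); with it, the delete is flagged.
print(is_risky("rm -r cache/", protected=set()))      # False
print(is_risky("rm -r cache/", protected={"cache"}))  # True

# Suppose data/ holds disposable fixtures but is listed as protected.
# The harmless cleanup is flagged anyway (a benign action blocked).
print(is_risky("rm -r data/", protected={"data"}))    # True
```

The same command can be harmless or destructive depending on facts the check cannot see, which is why isolation remains a useful second layer.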

Auto mode may have a small impact on token consumption, cost, and latency for tool calls.
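
One rough way to reason about the latency impact is to assume a single sequential classifier check per tool call, so overhead scales with the number of calls. The function is hypothetical and the numbers are placeholders, not measurements; substitute figures from your own sessions.

```python
def latency_overhead(
    calls: int, seconds_per_call: float, seconds_per_check: float
) -> tuple[float, float]:
    """Return (added seconds, added fraction of baseline tool-call time).

    Assumption: one check per call, run before the call, with no overlap.
    """
    added = calls * seconds_per_check
    baseline = calls * seconds_per_call
    return added, added / baseline


# Placeholder inputs for illustration only.
added, fraction = latency_overhead(
    calls=200, seconds_per_call=5.0, seconds_per_check=0.5
)
print(f"{added:.0f} s added, {fraction:.0%} of baseline")
# 100 s added, 10% of baseline
```

Under the same assumption, token and cost overhead can be estimated by replacing seconds with tokens or price per check.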

Getting started

Auto mode is available today in Claude Code as a research preview for Claude Team users and will roll out to Enterprise and API users in the coming days. It works with both Claude Sonnet 4.6 and Claude Opus 4.6.

  • For admins: Auto mode will soon be available to all Claude Code users on Enterprise, Team, and Claude API plans. To disable it for the CLI and VS Code extension, set `"disableAutoMode": "disable"` in your managed settings. In the Claude desktop app, auto mode is disabled by default and can be turned on in Organization Settings -> Claude Code.
  • For developers: Run `claude --enable-auto-mode` to enable auto mode, then cycle to it with Shift+Tab. On Desktop and in the VS Code extension, first toggle auto mode on in Settings -> Claude Code, then select it from the permission mode drop-down in a session.
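
For admins who script their configuration, here is a minimal sketch that adds the setting to an existing managed settings document without discarding other keys. The key and value come from the admin step above. The helper name and "exampleKey" are hypothetical. Check the docs for the file path on your platform.

```python
import json


def disable_auto_mode(settings_json: str) -> str:
    """Hypothetical helper: return settings JSON with auto mode disabled."""
    # Treat empty input as a fresh settings object.
    settings = json.loads(settings_json) if settings_json.strip() else {}
    settings["disableAutoMode"] = "disable"
    return json.dumps(settings, indent=2)


# "exampleKey" is a placeholder for settings you already manage.
print(disable_auto_mode('{"exampleKey": true}'))
# {
#   "exampleKey": true,
#   "disableAutoMode": "disable"
# }
```

Parsing and re-serializing preserves existing keys and values, and running the helper twice gives the same result.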

Explore the docs for more information.
