Running auto mode in production

How the teams at Nuro, Gusto, and Garner Health use auto mode to balance speed and safety at production scale.

  • Product: Claude Code
  • Author: Molly Vorwerck
  • Date: August 7, 2026
  • Reading time: 10 min

Auto mode is now the default setting in Claude Code. Instead of asking you to approve every command an agent wants to run, a classifier evaluates each action and blocks ones that look potentially harmful.

Auto mode’s design addresses a common agentic coding tradeoff: speed vs. safety. Reviewing every command keeps a human in the loop, but once sessions stretch to hours or multiply in parallel, that oversight becomes the bottleneck. Skipping permission checks entirely is faster, but it’s also how prompt injection, scope drift, and the occasional deleted production resource get through.

Auto mode closes most of that gap. In internal evaluations, the classifier caught more dangerous actions than developers did when clicking through permission prompts by hand, and its performance held up under third-party red-teaming. And because sessions pause less often, Claude works 9x longer between interruptions than under the previous default, measured across all Claude Code usage.

To see how auto mode holds up in production, we spoke with teams at Nuro, Gusto, and Garner Health about how and why they made it their daily driver for balancing speed with safety.

Powering longer-running autonomous agents at Nuro

Nuro, the physical AI company developing universal Level 4 autonomous driving technology, adopted Claude Code in late 2025, and by March it was the most popular agentic coding tool at the company.

Before auto mode shipped, staff software engineer Kai Zhou had already started prototyping an internal stand-in: a hook that sent each pending action to a small model, auto-approved routine actions 90 percent of the time, and routed anything sensitive to Slack for a human to review. The prototype answered a real tension: engineers hated babysitting approval prompts, but from a security and legal standpoint, skipping permissions outright was too dangerous for the company to sanction. When auto mode shipped, Kai shelved the side project.
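
The triage pattern behind a hook like that is small enough to sketch. This is a minimal illustration, not Kai’s code: ApprovalHook, classify, ask_human, and the "routine" and "sensitive" labels are all hypothetical names, and two stub functions stand in for the small model and the Slack review.

```python
from dataclasses import dataclass
from typing import Callable


@dataclass
class ApprovalHook:
    """Hypothetical triage hook: a model screens actions, a human gets the rest."""

    classify: Callable[[str], str]    # assumed small-model call, returns a label
    ask_human: Callable[[str], bool]  # assumed Slack round trip, True = approved

    def decide(self, action: str) -> bool:
        try:
            label = self.classify(action)
        except Exception:
            # Fail closed: if the model call breaks, treat the action as sensitive.
            label = "sensitive"
        if label == "routine":
            return True
        return self.ask_human(action)


def toy_classifier(action: str) -> str:
    """Stub for the small model: only two exact commands count as routine."""
    return "routine" if action in {"git status", "git diff"} else "sensitive"


escalated = []


def toy_reviewer(action: str) -> bool:
    """Stub for the human reviewer: records the request and declines it."""
    escalated.append(action)
    return False


hook = ApprovalHook(toy_classifier, toy_reviewer)
print(hook.decide("git status"))        # True
print(hook.decide("git push --force"))  # False
```

Only an explicit "routine" label skips review in this sketch, so an unexpected label or a failed model call still lands in front of a person.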

Today, Kai runs auto mode for everything he writes.

"I don't want to sit there and click approve all the time," said Kai. "I use auto mode for 100 percent of my coding work. Most of the time, I open three or four sessions running auto mode in parallel and just check in when I need to."

The exception is work that touches other teams. For instance, when Claude Code reviews a pull request on his behalf, Kai switches back to interactive mode and checks each review before it goes out.

Auto mode doesn’t run unconstrained, either. Nuro leans heavily on skills, and engineers deny the most dangerous commands, like recursive deletes, outright in their settings. The classifier makes its judgment calls inside those guardrails.
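
The layering matters more than any single rule: hard denials come first, and the classifier only judges what is left. The sketch here models that ordering under our own assumptions. It is not Claude Code’s settings syntax or rule engine; is_recursive_delete, DENY_RULES, and evaluate are hypothetical, and the check covers only a single, simple rm command.

```python
import shlex
from typing import Callable


def is_recursive_delete(command: str) -> bool:
    """Hypothetical deny rule: True for a simple `rm` call with a recursive flag."""
    argv = shlex.split(command)
    if not argv or argv[0] != "rm":
        return False
    for arg in argv[1:]:
        if arg == "--":  # everything after `--` is a filename, not a flag
            break
        if arg == "--recursive":
            return True
        # Short flags can be bundled, as in -rf or -fR.
        if arg.startswith("-") and not arg.startswith("--"):
            if any(ch in "rR" for ch in arg[1:]):
                return True
    return False


DENY_RULES = [is_recursive_delete]  # assumed list of hard guardrails


def evaluate(command: str, classifier: Callable[[str], bool]) -> str:
    """Apply hard denials first; consult the classifier only if none match."""
    if any(rule(command) for rule in DENY_RULES):
        return "deny"
    return "allow" if classifier(command) else "deny"


# Even a classifier that approves everything cannot override a deny rule.
print(evaluate("rm -rf build", lambda cmd: True))  # deny
print(evaluate("rm notes.txt", lambda cmd: True))  # allow
```

Because the deny rules are deterministic, a classifier mistake cannot let through a command that one of them matches.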

The bigger gain from auto mode, however, has been the ability to kick off work that keeps running after engineers are done for the day. Kai’s team uses it to power long-running research agents that hill-climb the evaluation metrics behind Nuro’s autonomous-driving stack: tasks with a clear, measurable signal an agent can iterate against on its own.

Overnight, an agent can study false negatives flagged by the evaluation suite, draft a proposal, run experiments, and keep iterating on the results. The approach extends to any task with a clear evaluation method, because the metric itself tells the agent whether it’s improving or regressing. Another team at Nuro uses it to shrink the memory footprint of a specific binary.
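
Stripped to its skeleton, that loop is plain greedy hill climbing. A minimal sketch, assuming a lower-is-better metric such as a false-negative count or memory footprint; hill_climb, propose, measure, and budget are hypothetical names rather than Nuro’s tooling, and the toy integer problem stands in for real experiments.

```python
from typing import Callable, Tuple, TypeVar

T = TypeVar("T")


def hill_climb(
    baseline: T,
    propose: Callable[[T, int], T],  # assumed: the agent drafts a change
    measure: Callable[[T], float],   # assumed: the evaluation suite, lower is better
    budget: int,                     # assumed: number of experiments allowed
) -> Tuple[T, float]:
    """Keep a candidate only when it strictly improves the metric."""
    best, best_score = baseline, measure(baseline)
    for step in range(budget):
        candidate = propose(best, step)
        score = measure(candidate)
        if score < best_score:  # regressions and ties are discarded
            best, best_score = candidate, score
    return best, best_score


# Toy problem: the metric bottoms out at 7; proposals alternate +1 and -1.
result = hill_climb(
    baseline=0,
    propose=lambda x, step: x + (1 if step % 2 == 0 else -1),
    measure=lambda x: abs(x - 7),
    budget=20,
)
print(result)  # (7, 0)
```

The accept-or-discard decision needs no human input, which is why an unattended run can only hold or improve the measured score.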

"The other day, I kicked off an agent at 10 p.m. and it kept running until 5 a.m.—and it gave me three PRs in the morning," Kai said. "I think it's pretty impressive. Only auto mode enables this kind of workload."

Shipping PRs faster and safer at Gusto

At Gusto, a leading SMB technology company, the move to auto mode started as a proactive security upgrade.

Martin Emde, who works on the company's AI Dev Tools team, had watched permission fatigue slow the team down. Auto mode gave them the same velocity without sacrificing control or security, and since adoption took hold across engineering, the overall permissions burden has noticeably declined.

Martin has kicked off 2,425 Claude Code sessions since December, with auto mode as his daily driver. Cross-repo work that used to stall on folder-access approvals now runs uninterrupted, and unattended jobs, like compiling daily notes from GitHub, Slack, and Jira, run on their own. In his team’s own analysis, roughly 10% of session transcripts since mid-May 2026 included an auto mode denial, evidence the classifier is doing real work without dragging on legitimate tasks.
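
That figure is a per-session rate, and any team with transcripts could compute something similar. A rough sketch, assuming each session has already been parsed into a date and a list of event names; the record layout, the "auto_mode_denial" event name, the cutoff date, and the sample data are invented for illustration and are not Gusto’s analysis or a real transcript format.

```python
from datetime import date


def session_denial_rate(sessions: list, since: date) -> float:
    """Share of sessions on or after `since` with at least one denial."""
    recent = [s for s in sessions if s["date"] >= since]
    if not recent:
        return 0.0
    # Each session counts once, however many denials it contains.
    # "auto_mode_denial" is a hypothetical event name.
    denied = sum(1 for s in recent if "auto_mode_denial" in s["events"])
    return denied / len(recent)


# Made-up records, only to exercise the function.
sample = [
    {"date": date(2026, 5, 1), "events": ["auto_mode_denial"]},  # before cutoff
    {"date": date(2026, 5, 20), "events": ["tool_call", "tool_call"]},
    {"date": date(2026, 6, 2), "events": ["auto_mode_denial", "auto_mode_denial"]},
]
print(session_denial_rate(sample, since=date(2026, 5, 15)))  # 0.5
```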

"Auto mode gave us a safer balance between speed and control," Martin said. "We were able to remove the repeated prompts and increase productivity without compromising safety. We can see that auto mode blocks at the right time, which gives us the confidence to move quickly."

Chad Kunsman, a member of Gusto’s AIT Cloud Engineering team, came to the same conclusion from the other direction. His work (endpoint investigations, log audits, connector management, doc ingestion across a stack of MCP servers) runs in twenty-minute bursts rather than overnight marathons. He wasn't looking for longer runs; he wanted the hands-off pace of bypass permissions without the risk of a bad prompt, or a prompt injection, slipping through.

"Given the protection against prompt injection, and the way it checks that what you're doing actually lines up with what you asked for, it's the better choice than bypass permissions and far faster than permission prompts," said Chad.

On the rare occasions the classifier does step in, Chad says it's on the mark. "When it stopped me, it made sense and explained why. It was drifting from what I'd originally asked, and it checked in. It wasn't off base at all."

Chad still steps out of auto mode for his most sensitive work. When a session is working directly on production infrastructure (Terraform, AWS, direct POST calls against live APIs), he switches to accept edits mode and verifies each tool call by hand. “You have to weigh the amount of time you’re saving against what it could reasonably make a mistake on, and how catastrophic that would be,” he said. “Ultimately, you’re still responsible for what happens.”
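
One way to make that weighing concrete is an expected-cost comparison with a hard ceiling. This is our own framing, not a formula Chad or Gusto uses; choose_mode, its parameters, and every number here are hypothetical, with all costs expressed as minutes of recovery work.

```python
def choose_mode(minutes_saved: float, risks: list, max_tolerable: float) -> str:
    """Hypothetical rule of thumb. `risks` holds (probability, cost_in_minutes) pairs."""
    # A catastrophic outcome rules out auto mode, however unlikely it is.
    if any(cost > max_tolerable for _, cost in risks):
        return "accept edits"
    expected_cost = sum(probability * cost for probability, cost in risks)
    return "auto" if minutes_saved > expected_cost else "accept edits"


# Log audit (made-up numbers): a mistake is cheap to undo.
print(choose_mode(20, [(0.05, 30)], max_tolerable=480))     # auto
# Production Terraform change (made-up numbers): rare but too costly.
print(choose_mode(20, [(0.001, 2400)], max_tolerable=480))  # accept edits
```

The ceiling carries the second case: its expected cost is only 2.4 minutes, so the average alone would have favored auto mode.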

That judgment operates inside a broader defense-in-depth setup: Gusto routes its MCP traffic through a governed proxy layer with tool guards and prompt inspection, so agents work with tightly scoped permissions before auto mode ever weighs in.
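
A proxy layer of that kind can be pictured as two checks wrapped around each tool call. This is a simplified sketch, not Gusto’s proxy or the MCP protocol: the agent and tool names, ALLOWED_TOOLS, proxy_call, and forward are hypothetical, and a single regular expression stands in for real prompt inspection.

```python
import re
from typing import Callable

# Hypothetical tool guard: each agent gets a narrow set of tools.
ALLOWED_TOOLS = {"log-auditor": {"search_logs"}}

# Stand-in for prompt inspection; a real system would need far more than one pattern.
SUSPICIOUS = re.compile(r"ignore (all )?previous instructions", re.IGNORECASE)


def proxy_call(agent: str, tool: str, payload: str,
               forward: Callable[[str, str], str]) -> str:
    """Check scope, inspect the request, forward it, then inspect the response."""
    if tool not in ALLOWED_TOOLS.get(agent, set()):
        raise PermissionError(f"{agent} may not call {tool}")
    if SUSPICIOUS.search(payload):
        raise PermissionError("request failed prompt inspection")
    response = forward(tool, payload)  # assumed call to the upstream server
    if SUSPICIOUS.search(response):
        raise PermissionError("response failed prompt inspection")
    return response


print(proxy_call("log-auditor", "search_logs", "status=500",
                 forward=lambda tool, payload: "3 matches"))  # 3 matches
```

Inspecting the response as well as the request is a deliberate choice in this sketch, since injected instructions can arrive inside the data a tool returns.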

Accelerating the software development lifecycle (SDLC) at Garner Health

Garner Health, the healthcare technology company, rolled out Claude Code in February to all 550 employees across every function. The tool is wired into all of its core systems, including Salesforce, Zendesk, and Snowflake, and employees are encouraged to spend about two hours a week automating the most repeatable parts of their jobs.

Before auto mode, that scale came with overhead. Evan Magnussen, Garner's platform engineering manager, describes permission management as a tedious cycle of hand-curating approved command lists and watching piped commands get rejected.
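
A small model of an allowlist suggests why pipes are a recurring pain. The sketch assumes every stage of a pipeline must appear on the approved list, which is our simplification rather than a description of Claude Code’s permission matching; APPROVED and unapproved_programs are hypothetical, and only the plain pipe operator is handled.

```python
import shlex

APPROVED = {"git", "grep"}  # hypothetical hand-curated list


def unapproved_programs(command: str) -> list:
    """Return the programs in a pipeline that are missing from the list."""
    lexer = shlex.shlex(command, posix=True, punctuation_chars=True)
    lexer.whitespace_split = True
    missing, at_stage_start = [], True
    for token in lexer:
        if token == "|":
            at_stage_start = True  # the next token names a new program
        elif at_stage_start:
            if token not in APPROVED:
                missing.append(token)
            at_stage_start = False
    return missing


print(unapproved_programs("git log --oneline"))            # []
print(unapproved_programs("git log --oneline | head -5"))  # ['head']
```

Under that assumption, one harmless but unlisted utility is enough to stop an otherwise approved command, and the only fix is another entry on the list.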

Today, Evan and most of his colleagues use auto mode in every session, from researching the codebase to managing external integrations through MCP.

“We’ve built out a standardized software development lifecycle for the entire engineering organization that is really only possible because of auto mode,” Evan said. “Employees view it as a weight off their shoulders. They don’t have to monitor their agents for hours on end anymore.”

That lifecycle runs as a plugin of standardized skills. An agent picks up a task, explores the context it has access to, commits context files to the repository, runs what Evan calls “antagonistic research” to pressure-test its own assumptions, and then moves on to implementation. It pauses for a human only when it needs context it can’t find on its own. The research-heavy stages, Evan notes, weren’t possible before auto mode.
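
The control flow of such a lifecycle can be sketched as a staged pipeline that blocks only on missing context. This is an illustration, not Garner’s plugin: MissingContext, run_lifecycle, ask_human, the "api_version" key, and the stub stage bodies are all hypothetical.

```python
from typing import Callable


class MissingContext(Exception):
    """Hypothetical signal: a stage needs a fact it cannot find on its own."""

    def __init__(self, key: str):
        super().__init__(key)
        self.key = key


def run_lifecycle(task: str, stages: list, ask_human: Callable[[str], str]) -> dict:
    """Run (name, function) stages in order, sharing results through `state`."""
    state = {"task": task}
    for name, stage in stages:
        while True:
            try:
                state[name] = stage(state)
                break
            except MissingContext as gap:
                # The only pause: store the human's answer, then retry the stage.
                state[gap.key] = ask_human(gap.key)
    return state


def implement(state: dict) -> str:
    """Stub stage that depends on one made-up fact."""
    if "api_version" not in state:
        raise MissingContext("api_version")
    return f"patch for {state['api_version']}"


STAGES = [
    ("explore", lambda s: "notes"),
    ("commit_context", lambda s: "committed"),
    ("antagonistic_research", lambda s: "assumptions checked"),
    ("implement", implement),
]
final = run_lifecycle("add export endpoint", STAGES, ask_human=lambda key: "v2")
print(final["implement"])  # patch for v2
```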

Out of the box, the classifier has needed little tuning. Evan’s one adjustment mirrors Kai’s at Nuro: he configured auto mode not to approve actions that communicate with other people, like sending Slack messages or emails.

“I personally don’t like Claude to just act on my behalf when I’m communicating with another person,” he said. Teams working on core intellectual property, which had been the most skeptical of skipping permissions before auto mode, learned to tune the classifier’s injected prompts to be more or less permissive for their work.

Evan’s advice for other enterprises rolling it out? Lean in, and build the controls that let you give engineers autonomy while keeping the deployment safe. “If we were to say, everyone go build your own workflows, and we have no telemetry, that would be very dangerous,” he said. “Because we have the telemetry, because we’ve built out workflows that are relatively standard, we have much more confidence.”

Get started with auto mode in Claude Code.
