Introducing a model router for Claude Enterprise

  • Product: Claude Enterprise, Claude apps
  • Date: December 14, 2026
  • Reading time: 5 min

A model router for the unified Claude experience, which brings chat and Cowork together, is available today in beta for Claude Enterprise. Once an admin turns it on, Auto becomes the default in the model picker. Claude then reads the first message of each new chat to choose the model (Claude Haiku 5.5, Sonnet 5.5, or Opus 5.5) and effort level.

People use Claude for everything from fixing grammar to building a strategic plan, and it isn’t always clear which model to choose. To manage cost, some organizations set one default model for all users or limit access to frontier models, but that can also keep employees from using a more capable model when their work calls for one.

The model router is designed to match the model to the task, so complex work gets a more capable model and simple work doesn’t run on a larger model than it needs. That helps balance cost and intelligence, and team members don’t have to choose a model for every chat.

“From a rollout perspective, the new model router takes away a decision we’d otherwise have to train every user on. Staff get the right model for the job without having to think about it.”
Dan Powell, Head of Platform, Tourplan

Matching the model to the task

Auto uses Haiku for simple tasks, Sonnet for everyday work, and Opus for complex work. At launch, it picks a model based on the type of work in the first message:

  • Haiku 5.5 takes on short, simple tasks, such as summarizing an email thread, extracting data, or fixing grammar.
  • Sonnet 5.5 handles everyday work, such as drafting documents, updating records across connected apps, and completing finance and accounting tasks.
  • Opus 5.5 takes on multi-step or high-stakes work, such as data analysis, strategy, and planning.

How Auto matches models to tasks may change over time, including as new models become available.
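
The launch mapping can be pictured as a lookup from type of work to model. The sketch below is only an illustration, assuming the first message has already been labeled with a task type. The labels, TASK_TO_MODEL, and pick_model are hypothetical names, and how Auto actually reads and classifies a message isn’t shown here.

```python
# Hypothetical task labels, taken from the examples in the list above.
# This lookup table is an illustration, not Auto's routing logic.
TASK_TO_MODEL = {
    # Short, simple tasks
    "summarize_email_thread": "Haiku 5.5",
    "extract_data": "Haiku 5.5",
    "fix_grammar": "Haiku 5.5",
    # Everyday work
    "draft_document": "Sonnet 5.5",
    "update_records": "Sonnet 5.5",
    "finance_and_accounting": "Sonnet 5.5",
    # Multi-step or high-stakes work
    "data_analysis": "Opus 5.5",
    "strategy_and_planning": "Opus 5.5",
}


def pick_model(task_type: str) -> str:
    """Return the model for a labeled task; raises KeyError for unknown labels."""
    return TASK_TO_MODEL[task_type]


print(pick_model("fix_grammar"))    # Haiku 5.5
print(pick_model("data_analysis"))  # Opus 5.5
```

Keeping the mapping in a table means that a change in how tasks match to models, such as a new model becoming available, only touches the data.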

Auto picks a model once there’s a specific task, such as drafting a document or analyzing data. If a chat opens with a greeting like “Hi, Claude” or a general question, the chat usually starts on Sonnet 5.5 until there’s a task to match.

Once Auto picks a model, the rest of the conversation generally stays on it to preserve the prompt cache. With prompt caching, Claude can reuse the earlier conversation, typically at about 5–10% of the standard input cost, instead of reprocessing it with every message. Each model has its own cache, so switching models mid-chat means reprocessing the full conversation at a higher cost.
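
A minimal sketch of this behavior, and of why staying on one model is cheaper, follows. Chat, route, and turn_input_cost are hypothetical names. The sketch assumes the pick never changes (in practice it generally stays), uses the 10% end of the cached range, makes up the token counts, and ignores price differences between models and any cost of writing to the cache.

```python
from dataclasses import dataclass
from typing import Optional

DEFAULT_MODEL = "Sonnet 5.5"  # usual starting model before a task appears
CACHED_PERCENT = 10           # assumption: upper end of the 5-10% range


@dataclass
class Chat:
    """Hypothetical chat state that remembers the first matched model."""
    picked: Optional[str] = None

    def route(self, matched_model: Optional[str]) -> str:
        # matched_model is None while the chat has no specific task yet.
        if self.picked is None and matched_model is not None:
            self.picked = matched_model  # simplification: first match is kept
        return self.picked or DEFAULT_MODEL


def turn_input_cost(history_tokens: int, new_tokens: int, cached: bool) -> float:
    """Input cost of one turn, in units of one full-price input token."""
    percent = CACHED_PERCENT if cached else 100
    return history_tokens * percent / 100 + new_tokens


chat = Chat()
print(chat.route(None))         # greeting, no task: Sonnet 5.5
print(chat.route("Opus 5.5"))   # first task matched: Opus 5.5
print(chat.route("Haiku 5.5"))  # later turn keeps the pick: Opus 5.5

# Made-up sizes: 50,000 tokens of history and a 500-token new message.
print(turn_input_cost(50_000, 500, cached=True))   # same model: 5500.0
print(turn_input_cost(50_000, 500, cached=False))  # after a switch: 50500.0
```

Under these assumptions, the turn right after a switch costs about nine times as much in input, and the absolute difference grows with the length of the conversation.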

Once admins enable Auto, it becomes the default in the model picker for members who have access to it. Team members can still switch to any other model available to them.

Managing cost

Auto’s impact on cost depends on your organization’s mix of work and the models you use today. Organizations with more complex work may see more Opus usage, while those with simpler work may see more Sonnet and Haiku. In Anthropic’s testing, Auto was roughly cost neutral overall, though results varied by organization. Those that previously defaulted to smaller models, like Sonnet or Haiku, tended to pay slightly more after enabling Auto.

You can use the model router in place of other model controls, such as defaulting everyone to a smaller model or restricting access to frontier models. Although Auto isn’t designed to cost less than those controls, it helps you direct frontier model spend to the work that benefits most.

There’s no additional charge for using the router, and each chat session is billed at the standard rate for the model Auto picks.
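
Because each chat is billed at the rate of the model Auto picks, total spend comes down to the mix of models. The rough sketch below shows that arithmetic. The per-chat costs are relative values for chats of the same size, taken from the base input and output prices per million tokens ($0.10/$0.50 for Haiku 5.5 on prompts up to 100,000 tokens, $2/$10 for Sonnet 5.5, $4/$20 for Opus 5.5). The chat counts are invented placeholders, not test results, and COST_PER_CHAT and total_cost are hypothetical names.

```python
# Relative cost per same-size chat, from base token prices (1:20:40).
COST_PER_CHAT = {"Haiku 5.5": 1, "Sonnet 5.5": 20, "Opus 5.5": 40}


def total_cost(chats_by_model: dict) -> int:
    """Sum each model's chat count times its rate; the router adds no fee."""
    return sum(COST_PER_CHAT[model] * count for model, count in chats_by_model.items())


# Three made-up scenarios, each with 100 chats.
all_sonnet = {"Sonnet 5.5": 100}  # one default model for everyone
mostly_simple = {"Haiku 5.5": 50, "Sonnet 5.5": 40, "Opus 5.5": 10}
mostly_complex = {"Haiku 5.5": 10, "Sonnet 5.5": 40, "Opus 5.5": 50}

print(total_cost(all_sonnet))      # 2000
print(total_cost(mostly_simple))   # 1250
print(total_cost(mostly_complex))  # 2810
```

With these placeholder chat counts, the same 100 chats land below or above the single-model baseline depending only on how much of the work is complex.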

Measuring impact

Admins can see how Auto is working for their organization on a new page in Analytics, which shows how many members and chats use Auto, which models handle those chats, and how usage and spend have changed since Auto was enabled.

Managing Auto access

Auto is opt-in. Admins can turn it on for the whole organization or for specific custom roles, and it then becomes the default in the model picker for those team members.

Turning on Auto overrides any model and effort limits you’ve set for Haiku 5.5, Sonnet 5.5, and Opus 5.5 in the unified Claude experience, so members with Auto can use all three models. Your limits for other models, including Fable, won’t change.

Members on Efficient mode don’t have access to Auto. Auto also isn’t yet available for some organizations, including those that use zero data retention, a HIPAA-ready configuration, or customer-managed encryption keys.
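
The access rules in this section can be read as two checks: whether a member gets Auto, and which models that opens up. This is a sketch of that reading, not an admin API. Every function, parameter, role, and configuration label is hypothetical, the list of unsupported configurations covers only the ones named here, and effort limits are left out.

```python
AUTO_MODELS = {"Haiku 5.5", "Sonnet 5.5", "Opus 5.5"}

# Hypothetical labels; only the configurations named above, so not exhaustive.
UNSUPPORTED_CONFIGS = {"zero_data_retention", "hipaa_ready", "customer_managed_keys"}


def has_auto(org_wide: bool, auto_roles: set, member_roles: set,
             efficient_mode: bool, org_configs: set) -> bool:
    """Return True if this member would see Auto under the rules above."""
    if efficient_mode or org_configs & UNSUPPORTED_CONFIGS:
        return False
    # Opt-in: enabled for the whole organization or for one of the member's roles.
    return org_wide or bool(auto_roles & member_roles)


def usable_models(allowed_by_admin: set, auto: bool) -> set:
    """Auto opens its three models; limits on other models stay as set."""
    return allowed_by_admin | AUTO_MODELS if auto else set(allowed_by_admin)


# Example: Auto is on for a hypothetical "finance" role; the admin allows only Sonnet.
auto = has_auto(False, {"finance"}, {"finance"}, False, set())
print(auto)  # True
print(sorted(usable_models({"Sonnet 5.5"}, auto)))
# ['Haiku 5.5', 'Opus 5.5', 'Sonnet 5.5']
```

In this example, a model outside the three, such as Fable, stays unavailable because the admin’s own limit on it still applies.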

Getting started

Visit the Help Center to learn how to turn on Auto for your organization.
