Automate security reviews with Claude Code

  • Product: Claude Code
  • Date: August 6, 2025
  • Reading time: 4 min

Today we're introducing automated security reviews in Claude Code. With our GitHub Actions integration and a new /security-review command, developers can ask Claude to identify security concerns and then have it fix them.

As developers increasingly rely on AI to ship faster and build more complex systems, securing that code becomes even more critical. These new features bring security reviews into your existing workflows, helping you catch vulnerabilities before they reach production.

Review code for vulnerabilities from your terminal

The new /security-review command lets you run ad hoc security analyses from your terminal before committing code. Run the command in Claude Code, and Claude will search your codebase for potential vulnerabilities and explain any issues it finds in detail.

This command uses a specialized, security-focused prompt that checks for common vulnerability patterns, including:

  • SQL injection risks
  • Cross-site scripting (XSS) vulnerabilities
  • Authentication and authorization flaws
  • Insecure data handling
  • Dependency vulnerabilities
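
To make the first two patterns concrete, here is a minimal sketch of what SQL injection and XSS risks can look like, along with one common fix for each. The table, function names, and payloads are hypothetical and exist only for illustration; this is not output from the command.

```python
import html
import sqlite3


def find_user_unsafe(conn, name):
    # Vulnerable: the input is spliced into the SQL text, so it can rewrite the query.
    query = f"SELECT name FROM users WHERE name = '{name}'"
    return conn.execute(query).fetchall()


def find_user_safe(conn, name):
    # Fixed: the placeholder passes the input as data, never as SQL.
    return conn.execute("SELECT name FROM users WHERE name = ?", (name,)).fetchall()


def greeting_unsafe(name):
    # Vulnerable: markup in the input is sent to the browser unchanged.
    return f"<p>Hello, {name}</p>"


def greeting_safe(name):
    # Fixed: special characters are escaped before they reach the HTML body.
    return f"<p>Hello, {html.escape(name)}</p>"


# Hypothetical in-memory table with two example users.
conn = sqlite3.connect(":memory:")
conn.execute("CREATE TABLE users (name TEXT)")
conn.executemany("INSERT INTO users VALUES (?)", [("alice",), ("bob",)])

payload = "' OR '1'='1"
print(len(find_user_unsafe(conn, payload)))  # 2: every row leaks
print(len(find_user_safe(conn, payload)))    # 0: no user has that literal name
print(greeting_safe("<script>alert(1)</script>"))
```

In both cases the fix keeps untrusted input from being interpreted as code.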

You can also ask Claude Code to implement a fix for each issue it identifies. This keeps security reviews in your inner development loop, so you catch issues early, when they're easiest to fix.

Automate security reviews for new pull requests

The new GitHub action for Claude Code takes security reviews a step further by automatically analyzing every pull request when it's opened. When configured, the action:

  • Triggers automatically on new pull requests
  • Reviews code changes for security vulnerabilities
  • Applies customizable rules to filter out false positives and known issues
  • Posts comments inline on the PR with any concerns found, including recommendations for fixes

This gives your entire team a consistent process, ensuring no code reaches production without a baseline security review. The action integrates with your existing CI/CD pipeline and can be customized to match your team's security policies.

[Image: two screenshots of GitHub comments left by Claude Code on vulnerabilities it caught]

Improving product security at Anthropic

We're using these features ourselves to help secure the code our team ships to production, including Claude Code itself. Since we set it up, the GitHub action has already caught security vulnerabilities in our own code and prevented them from shipping.

For example, last week our team built a new feature for an internal tool that relied on starting a local HTTP server meant to accept only local connections. The GitHub action identified a remote code execution vulnerability exploitable through DNS rebinding, and we fixed it before the PR was ever merged.

[Image: a GitHub comment showing a remote code execution vulnerability]
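
In a DNS rebinding attack, a malicious site serves a page and then re-points its domain at a local address such as 127.0.0.1, so the page's later requests reach the local server while still counting as same-origin. Those requests still carry the attacker's domain in the Host header, so one common mitigation is a Host allowlist. Here is a minimal sketch of that idea, assuming a non-default port; the names and port are hypothetical, and this is not necessarily the fix used for the internal tool.

```python
from http.server import BaseHTTPRequestHandler, HTTPServer


def is_allowed_host(host_header, port):
    # Assumes a non-default port, since browsers omit ":80" from the Host header.
    allowed = {f"127.0.0.1:{port}", f"localhost:{port}"}
    return host_header is not None and host_header.lower() in allowed


class LocalOnlyHandler(BaseHTTPRequestHandler):
    # Hypothetical handler that rejects requests addressed to any other name.
    def do_GET(self):
        port = self.server.server_address[1]
        if not is_allowed_host(self.headers.get("Host"), port):
            self.send_error(403, "Unexpected Host header")
            return
        body = b"ok"
        self.send_response(200)
        self.send_header("Content-Length", str(len(body)))
        self.end_headers()
        self.wfile.write(body)


def make_server(port=8765):
    # Binding to loopback blocks other machines, but not a rebound browser tab.
    return HTTPServer(("127.0.0.1", port), LocalOnlyHandler)


print(is_allowed_host("localhost:8765", 8765))         # True
print(is_allowed_host("attacker.example:8765", 8765))  # False
```

Calling make_server().serve_forever() would start the server. The Host check needs to run for every HTTP method the server handles, and it works best alongside real authentication, such as a per-session token.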

In another case, an engineer built a proxy system for securely managing internal credentials. The GitHub action automatically flagged that the proxy was vulnerable to server-side request forgery (SSRF) attacks, and we promptly fixed the issue.

[Image: a GitHub comment showing an SSRF vulnerability]
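
SSRF happens when an attacker can steer a server into requesting destinations the attacker could not reach directly, such as internal services. A typical defense for a proxy is to allowlist hostnames and reject any that resolve to non-public addresses. The sketch here shows one way to do that; the allowlist, function names, and fake resolver are hypothetical, and this is not necessarily how the internal proxy was fixed.

```python
import ipaddress
import socket
from urllib.parse import urlsplit

# Hypothetical set of upstream hosts the proxy is allowed to reach.
ALLOWED_HOSTS = {"api.example.com"}


def resolve_ips(host):
    # Collect every address the name resolves to, IPv4 and IPv6.
    return [info[4][0] for info in socket.getaddrinfo(host, None)]


def is_public(address):
    ip = ipaddress.ip_address(address)
    # Unwrap forms like ::ffff:127.0.0.1 so the IPv4 rules apply.
    ip = getattr(ip, "ipv4_mapped", None) or ip
    return ip.is_global


def vetted_ip(url, resolve=resolve_ips):
    # Return an address that passed the checks, or None to refuse the request.
    try:
        parts = urlsplit(url)
        if parts.scheme != "https" or parts.hostname not in ALLOWED_HOSTS:
            return None
        addresses = resolve(parts.hostname)
        if addresses and all(is_public(a) for a in addresses):
            return addresses[0]
    except (ValueError, OSError):
        pass  # Malformed URLs and failed lookups are refused.
    return None


def fake_internal(host):
    # Hypothetical resolver that points an allowed name at a link-local address.
    return ["169.254.169.254"]


print(vetted_ip("https://api.example.com/v1", fake_internal))  # None
```

Returning the vetted address lets the caller connect to that exact IP instead of resolving the name a second time, which would reopen the door to DNS rebinding. Redirects should be disabled or put through the same check.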

Getting started

Both features are available now for all Claude Code users. To start using automated security reviews:

  • For the /security-review command: Update Claude Code to the latest version and run /security-review in your project directory. See the documentation to customize your own version of the command.
  • For the GitHub action: See the documentation for step-by-step installation and configuration instructions.
