Bain & Company joins the Claude Partner Network as a Global Premier partner

Anthropic and Bain & Company are partnering to help enterprises deploy AI, building on Bain's rollout of Claude to its 19,000 employees.

  • Category: Enterprise
  • Date: August 25, 2026
  • Reading time: 4 min

Bain & Company and Anthropic today announced a global partnership to help enterprises move from AI experiments to deployments that produce measurable business results. Bain joins the Claude Partner Network as a Global Premier partner, the top tier, which requires 1,000 certified practitioners. The two firms will work together on client engagements spanning AI strategy, technology modernization, and AI-enabled operations.

The partnership builds on Bain's own firm-wide deployment of Claude, which now serves as a reference point for how Bain advises clients on enterprise rollouts.

How Bain uses Claude

Bain rolled out Claude to all 19,000 of its employees as part of the firm's suite of AI platforms and tools, for use in both client work and internal operations. Teams work with Claude.ai, Claude Cowork, Claude Code, Claude for Excel, and Claude for Microsoft 365 to build and test complex models, conduct research, pressure-test inputs and assumptions, and explore multiple business scenarios.

Adoption came quickly. In the pilot phase alone, more than 7,000 Bain employees were actively working with Claude within a few weeks of getting access, and more than two-thirds of pilot participants adopted Claude for Excel.

The rollout paired access with enablement and governance. Employees received onboarding materials, training sessions, and webinars alongside expert support, and the firm tracked user experience and feedback through ongoing surveys. That structure, rather than access alone, is what Bain points to when advising clients on their own deployments.

What the partnership means for clients

Clients get Claude models combined with Bain's cross-industry experience in business transformation and AI deployment. Bain's digital teams include more than 1,500 AI, data, analytics, architecture, and engineering experts who work alongside the firm's industry and capability practices.

The results so far suggest what that combination can do. Across multiple engagements involving complex legacy codebases that lack architectural context, Bain has helped clients achieve productivity gains of 30% to 50%.

"Our partnership with Anthropic brings together its frontier AI technology with Bain's deep strategic and industry expertise to help clients turn the potential of AI into meaningful business results," says Philippe d'Arabian, executive vice president and global head of partnerships at Bain & Company.

What's next

Bain and Anthropic are already working together on client engagements across multiple industries. As the partnership develops, the firms expect to expand their collaboration wherever the highest-value opportunities exist.

"More than 7,000 Bain employees were actively using Claude within weeks of the firm-wide deployment. The speed and breadth of that adoption signal what's possible when the right technology is paired with the expertise to deploy it effectively, and that's exactly what this partnership delivers for Bain's employees and clients," says Steve Corfield, global head of business development and partnerships at Anthropic.

To learn more about working with Anthropic partners, visit the Claude Partner Network.
