Behind the model launch: What customers discovered testing Claude Opus 4.6 early

Inside the tight window between pre-production access and public launch, when customers race to test what a new Claude model can really do.

  • Category: Perspectives
  • Date: February 9, 2026
  • Reading time: 8 min

Days before a new Claude model goes live, a small group of customers gets early access. They work with pre-production research models, testing them against real workloads to figure out what the model is great at, where it breaks, and whether it's ready to ship to their own users the moment Anthropic launches it publicly. Their honest assessments of what works and what doesn't directly shape the version of the model Anthropic ultimately ships.

The review window is tight. Teams clear their calendars, spin up war rooms, and start throwing their hardest problems at the model. Behind the scenes, it's late nights, many cups of coffee, and Slack channels lighting up at odd hours. What these teams' own customers eventually see is polished, but the process of getting there is a lot messier and a lot more fun.

For this piece, we wanted to pull back the curtain on what this looks like. Harvey, bolt.new, Shopify, and Lovable all gave us a look inside their early access period with Claude Opus 4.6: the approaches they took, the breakthroughs they found, and what they learned before anyone else.

Getting ready for model testing

How teams kick things off depends a lot on what they're building.

bolt.new spun up a dedicated Slack channel and deliberately avoided sharing impressions early so they wouldn't bias each other.

Harvey's research team brought in experienced lawyers to test the model on legal tasks while running it through BigLaw Bench, their benchmark for real-world legal work.

Shopify's engineers started feeding the model into iterative planning loops they'd already built around Claude.

At Lovable, the team that manages models and evals kicked into gear immediately, running benchmarks while engineers booked time for what they call "vibe checks": building apps with the new model to feel out where it's stronger. Alexandre Pesant, engineering lead at Lovable, said, "It's a bit like Christmas."

The approaches were different, but the instinct was the same: throw your hardest problems at the model first.

When the results start coming in

Once testing is underway, teams are watching for two things: how the model scores on their benchmarks, and how it feels in practice. Both matter, and they don't always tell you the same thing.

Harvey's BigLaw Bench results came back at 90.2%, with 40% of tasks receiving perfect scores, making Opus 4.6 the first Anthropic model to break 90% on that benchmark. But it was the qualitative reaction that stuck.

One of Harvey's internal lawyers ran a single query and came back saying the output felt "smart and analytical, like it's actually thinking." When your structured evals and your subject matter experts are saying the same thing, that's a strong signal.

bolt.new combined their automated eval platform, which tests build quality, bug fixing, codebase understanding, and design aesthetics, with hands-on stress testing. By the end of the first day, they had a shared doc full of deployed test apps and specific observations.

One developer had a waterfall graph bug that the previous model had failed to fix in five-plus attempts. Opus 4.6 diagnosed it on the first try. It found eight HubSpot API searches firing in parallel, plus additional queries that bypassed rate-limit protection by calling raw fetch instead of the project's rate-limited wrapper.
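
To see why that kind of bug slips through, here's a minimal sketch, not the developer's actual code. It assumes the wrapper works by capping concurrent requests (a real rate limiter may instead count requests per time window). The names createLimiter and peakConcurrency, the cap of 2, and the timer standing in for a HubSpot call are all hypothetical.

```typescript
// Hypothetical wrapper: allows at most `maxConcurrent` tasks in flight.
function createLimiter(maxConcurrent: number) {
  let active = 0;
  const waiting: Array<() => void> = [];

  return async function limit<T>(task: () => Promise<T>): Promise<T> {
    if (active >= maxConcurrent) {
      // No free slot: queue up until a finishing task hands one over.
      await new Promise<void>((resolve) => {
        waiting.push(() => resolve());
      });
    } else {
      active++;
    }
    try {
      return await task();
    } finally {
      const next = waiting.shift();
      if (next) next(); // pass the slot directly to the next queued task
      else active--;
    }
  };
}

// Fires `wrapped` searches through the limiter and `raw` searches around it,
// then reports the most requests that were ever in flight at once.
async function peakConcurrency(wrapped: number, raw: number): Promise<number> {
  let inFlight = 0;
  let peak = 0;

  // Stand-in for a network call (assumption: a 10 ms timer, no real API).
  const search = async (): Promise<void> => {
    inFlight++;
    peak = Math.max(peak, inFlight);
    await new Promise<void>((resolve) => setTimeout(resolve, 10));
    inFlight--;
  };

  const limit = createLimiter(2); // assumed cap
  await Promise.all([
    ...Array.from({ length: wrapped }, () => limit(search)),
    ...Array.from({ length: raw }, () => search()), // never counted by the limiter
  ]);
  return peak;
}

peakConcurrency(8, 0).then((p) => console.log(p)); // 2: the cap holds
peakConcurrency(8, 3).then((p) => console.log(p)); // 5: raw calls stack on top
```

The limiter in this sketch behaves correctly in both runs. The fault sits in the call sites that never go through it, so reading the wrapper alone won't reveal it.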

At Shopify, Paulo Arruda, a Staff Engineer, described a moment that flipped the usual dynamic: "I asked Opus 4.6 to move something from one page into another menu item — that's all I said. I didn't specify any details. It not only moved it but went above and beyond, creating a lot of details I didn't even know I wanted until I saw them. It anticipated my next ask and just did it. I found myself saying 'You're absolutely right' to the AI instead of the other way around, which had been the pattern before."

Ben Lafferty, a Staff Engineer on Shopify's Assistants team, pushed in a different direction. He had Opus 4.6 port a large library from TypeScript to Ruby for an internal prototype. "It created a shim to run against the existing test cases in the repo, then ported over almost the entire spec in one shot while validating against the original test set," he said. "Instruction following is significantly improved. This was one of the first early access periods where I haven't had substantial feedback to give."
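
One plausible shape for a shim like that is sketched here, as an illustration rather than what the model actually wrote. It assumes the shim exposes the original library's interface and forwards each call as JSON to the ported code, so the existing test cases run unchanged. The slugify function, the message format, and the in-process stand-in for the Ruby port are all hypothetical.

```typescript
// Hypothetical interface of the library being ported.
interface TextLib {
  slugify(input: string): string;
}

// Original TypeScript implementation (hypothetical).
const original: TextLib = {
  slugify: (input) => input.trim().toLowerCase().replace(/[^a-z0-9]+/g, "-"),
};

// Sends a JSON request to the port and returns its JSON reply (assumed format).
type Transport = (request: string) => string;

// The shim: same interface as the original, backed by the ported code.
function makeShim(send: Transport): TextLib {
  return {
    slugify: (input) => {
      const reply = send(JSON.stringify({ method: "slugify", args: [input] }));
      return (JSON.parse(reply) as { result: string }).result;
    },
  };
}

// The existing test cases, as [input, expected] pairs.
const cases: Array<[string, string]> = [
  ["Hello World", "hello-world"],
  ["  A  B ", "a-b"],
];

// Returns the inputs whose output does not match the expected value.
function failures(lib: TextLib): string[] {
  return cases
    .filter(([input, expected]) => lib.slugify(input) !== expected)
    .map(([input]) => input);
}

// Stand-in for the Ruby port, with a deliberate bug: it skips the trim step.
const buggyPort: Transport = (request) => {
  const { args } = JSON.parse(request) as { args: string[] };
  const result = args[0].toLowerCase().replace(/[^a-z0-9]+/g, "-");
  return JSON.stringify({ result });
};

console.log(failures(original).length); // 0
console.log(failures(makeShim(buggyPort)).length); // 1
```

In a real cross-language setup, the transport could launch a Ruby process and exchange the JSON over stdin and stdout. The original tests then act as the spec, flagging any case where the port drifts from the source behavior.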

At Lovable, the testing ran on two tracks.

Design benchmarks and complex task evals gave the team the structured picture, while "vibe checks" had engineers building apps with the new model to feel where it's stronger and where it breaks.

"It's always a bit of a race to discover the new rough edges," said Alexandre Pesant.

His own stress test was a side project involving complicated subway mapping and itinerary logic, where previous models had hit a wall. With effort turned up to max, Opus 4.6 pushed past the point where he expected it to stall.

"I kind of know when things are not going to work or if we're hitting the limits," he said. "It went further than others." He also noticed a broader shift: with the model's ability to use the browser and test on its own inside Lovable, "you can feel a difference in autonomy."

What it's like on the other side

By the time early access wraps up, teams have a clear picture of what they're working with. Every team we talked to kept coming back to the same point: the relationship with the model is changing.

"Opus 4.6 diagnosed bugs on the first try that we'd failed to fix across five-plus attempts with previous models. The jump in reasoning depth is real," said Garrett Serviss, VP of Marketing at bolt.new.

"For me, Opus 4.6 is the first model from Anthropic that feels like a true collaborator in my day-to-day work," said Ben Lafferty at Shopify. "The time horizon of tasks that I can hand off to the model continues to grow."

"Claude Opus 4.6 is an uplift in design quality," said Fabian Hedin, co-founder of Lovable. "It's more autonomous, which is core to Lovable's values. People should be creating things that matter, not micromanaging AI."

Of course, not all of the feedback was glowing, and that's the point. Early testers directly inform which version of the model Anthropic ultimately ships. The process only works because teams are as candid about what's not working as they are about what is, and they know that candor actually goes somewhere.

"We get to shape the future of tools our engineering organization will use," said Paulo Arruda at Shopify. "We're not just passive testers — we're partners in development. When we identify issues or patterns, Anthropic listens and iterates."
