Best practices for getting started with Claude Cowork

Austin Lau, growth marketing lead at Anthropic, explains when to use Claude Cowork, how to decide what workflows to delegate, and concrete steps to get started. On June 4, Austin will share how he uses Claude Cowork for marketing.

  • Product: Claude Cowork
  • Date: June 3, 2026
  • Reading time: 11 min

In 2024, we had Claude in a chat window. You asked a question and you got an answer, but it was up to you to turn that answer into something useful. In 2025, Claude Code let engineers ship at a pace that made the rest of us a little jealous.

This year, we can all catch up with Claude Cowork.

I started using Claude Code last year for long, multi-step tasks that chat wasn’t equipped to handle. Within a week, I went from not knowing what a terminal was to building out Claude Code workflows that completed 30-minute tasks in 30 seconds. I was using Claude Code for non-technical work because Claude Cowork didn’t exist yet.

Now, 90% of my work happens in Claude Cowork. In this post, I'll show you how to tell which of your tasks belong there, walk through real examples from my own work, and get you to your first finished deliverable in about ten minutes.

Using Chat vs Claude Cowork vs Claude Code

If your job is non-technical knowledge work (emails, decks, spreadsheets, docs, meetings, and "can you pull together a summary of this"), then Claude Cowork is for you. You don't need to know how to code. You don't need to know what an "agent" is or how to build one.

If you've spent the last two years with an AI chat tab open among 100 other tabs and files, copy-pasting prompts or questions into it and copy-pasting the answers back out, you already know how to use Claude Cowork. It's that, minus the copy-pasting.

The same Claude models power chat, Claude Cowork, Claude Code, Claude Design, and every other place Claude appears. These are separate workspaces for different types of work, but the same models run inside all of them. Here’s a framework for deciding which one to use when:

  • Chat is often how knowledge workers get introduced to Claude. You bring what you have to Claude: upload a file, paste some text, describe what's going on, and get an answer. Chat is for answers, brainstorming, and thinking out loud.
  • Claude Cowork in the Claude desktop app flips that around. Instead of bringing your work to Claude, you bring Claude to your work. You point it at a folder on your computer, connect it to the apps you already use, and tell it what you want done. With Claude Cowork, you describe an outcome, step away, and come back to finished work.
  • Claude Code is made for developers building and shipping software. If your work lives in code, start there.

Many people don't know that Claude Cowork and Claude Code run on the same engine under the hood.

When should you use Claude Cowork?

Choosing between Claude Cowork and chat is where most people get stuck, so here's my rule of thumb:

  • Use chat if what you want fits in a few exchanges, like a question, an explanation, a brainstorm, or a gut check.
  • Use Claude Cowork if what you need is a deliverable: a file someone will open, a deck someone will present, or a spreadsheet that needs sorting. Use it for anything that’s multi-step, touches more than one file, file type, or app, or that you'd describe as a task rather than a question. With Claude Cowork, you are delegating work to Claude.
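
If it helps to see that rule of thumb as plain if/then logic, here's a rough sketch in Python. The Request fields and the pick_workspace function are made-up names for illustration, not anything in Claude's products, and real requests are fuzzier than a handful of flags.

```python
from dataclasses import dataclass


@dataclass
class Request:
    """Hypothetical description of something you want from Claude."""
    lives_in_code: bool = False      # building or shipping software
    needs_deliverable: bool = False  # a file, deck, or spreadsheet comes out
    steps: int = 1
    files: int = 0
    apps: int = 0


def pick_workspace(req: Request) -> str:
    """Hypothetical helper: apply the rule of thumb and name a workspace."""
    if req.lives_in_code:
        return "Claude Code"
    # Any one of these signals turns a question into a task.
    if req.needs_deliverable or req.steps > 1 or req.files > 1 or req.apps > 1:
        return "Claude Cowork"
    return "Chat"


print(pick_workspace(Request()))                                 # Chat
print(pick_workspace(Request(needs_deliverable=True, files=3)))  # Claude Cowork
```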

A few examples of where the line falls:

Sample question or task | Use
What should I cover in our business review meeting? | Chat
Read the last three months of meeting notes in this Google Drive folder and build me a QBR deck using our template. | Claude Cowork
How do I VLOOKUP something? | Chat
Go through my spreadsheets and change all the VLOOKUP to INDEX MATCH. | Claude Cowork
Suggest a better title tag and meta description for this page. | Chat
Use the new title tags and meta descriptions for these 30 pages from this sheet and update them using the CMS connector. | Claude Cowork
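
To get a feel for why the VLOOKUP cleanup is a task rather than a question, here's a minimal sketch of the rewrite for a single formula. It isn't how Claude Cowork does it, and the function names are hypothetical. It assumes the simplest case only: the lookup value is one cell, the range is on the same sheet, and the match is exact (FALSE or 0).

```python
import re

# Assumption: only same-sheet, exact-match VLOOKUPs with a single-cell key.
VLOOKUP = re.compile(
    r"VLOOKUP\(\s*(\$?[A-Z]+\$?\d+)\s*,"                   # lookup value
    r"\s*(\$?)([A-Z]+)(\$?\d+):\$?([A-Z]+)(\$?\d+)\s*,"    # table range
    r"\s*(\d+)\s*,\s*(?:FALSE|0)\s*\)"                     # column index, exact
)


def col_to_num(col: str) -> int:
    """Convert column letters to a 1-based number (A = 1, AA = 27)."""
    n = 0
    for ch in col:
        n = n * 26 + ord(ch) - ord("A") + 1
    return n


def num_to_col(n: int) -> str:
    """Convert a 1-based column number back to letters."""
    col = ""
    while n:
        n, rem = divmod(n - 1, 26)
        col = chr(ord("A") + rem) + col
    return col


def to_index_match(formula: str) -> str:
    """Hypothetical helper: rewrite simple VLOOKUPs, leave the rest alone."""
    def rewrite(match):
        key, anchor, first, top, last, bottom, index = match.groups()
        target = col_to_num(first) + int(index) - 1
        # Skip formulas whose column index falls outside the range.
        if not col_to_num(first) <= target <= col_to_num(last):
            return match.group(0)
        result = num_to_col(target)
        returns = f"{anchor}{result}{top}:{anchor}{result}{bottom}"
        searches = f"{anchor}{first}{top}:{anchor}{first}{bottom}"
        return f"INDEX({returns}, MATCH({key}, {searches}, 0))"

    return VLOOKUP.sub(rewrite, formula)


print(to_index_match("=VLOOKUP(A2, $D$2:$F$100, 3, FALSE)"))
# =INDEX($F$2:$F$100, MATCH(A2, $D$2:$D$100, 0))
```

One formula is easy. Repeating it across every sheet, plus the cases this sketch skips (other tabs, named ranges, approximate matches), is the part worth delegating.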

The most common mistake is reaching for chat for everything and never feeling the difference Claude Cowork can make. The opposite mistake is handing Claude Cowork one-off questions, then waiting around for something chat would've answered in five seconds.

The five ingredients of a Claude Cowork-shaped task

If you’re not sure what projects to delegate to Claude Cowork when you’re first getting started, run them through this checklist. You don't need all five criteria, but a good candidate hits a few:

  1. More than one thing goes in. Multiple files, a whole folder, or a file plus some connectors. If there's only one input, chat can probably handle it (though you should still experiment).
  2. A file comes out. You need a deliverable that you can attach, present, share, or repurpose: a doc, a deck, a spreadsheet, or a CSV.
  3. You'll do it again. One-offs are fine, but recurring tasks are the sweet spot. You can schedule them to run before you're even at your desk.
  4. You already know what good looks like. You're familiar with the shape of the output, so you can tell in 15 seconds whether it's right, wrong, or 70% there.
  5. The middle is the boring part. The thinking lives at the start (deciding what you want) and the end (deciding if it's right). Everything in between (extract, compile, reconcile, and reformat) is what you hand off.
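
One way to use the checklist is to score a few of your own tasks and start with the highest. This sketch assumes "a few" means three of the five; that cutoff, the ingredient labels, and the example tasks are all placeholders to swap for your own.

```python
# Hypothetical short labels for the five ingredients.
INGREDIENTS = {"many_inputs", "file_out", "recurring", "know_good", "boring_middle"}


def shortlist(tasks: dict[str, set[str]], cutoff: int = 3) -> list[tuple[str, int]]:
    """Return tasks that hit at least `cutoff` ingredients, best score first."""
    # Assumption: "a few" means three or more.
    scored = [(name, len(hits & INGREDIENTS)) for name, hits in tasks.items()]
    keepers = [item for item in scored if item[1] >= cutoff]
    return sorted(keepers, key=lambda item: item[1], reverse=True)


# Made-up example tasks.
tasks = {
    "brainstorm taglines": {"know_good"},
    "monthly deck": {"many_inputs", "file_out", "recurring"},
    "weekly report": set(INGREDIENTS),
}
print(shortlist(tasks))  # [('weekly report', 5), ('monthly deck', 3)]
```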

How I use Claude Cowork at Anthropic

I manage growth marketing at Anthropic, so my examples are marketing-flavored. Don't read these looking for a workflow to copy; that won't help you in the long run. Instead, watch how each one hits a few items from the checklist above, because that's the pattern you'll be looking for in your own Claude Cowork workflows.

Daily briefing

The number of Slack messages and emails a marketer receives every day can be overwhelming. I have a "daily briefing" task that runs every morning at 6am. Claude Cowork is connected to my Slack and Gmail, and my prompt tells it to review my unread emails and the channels I care about, sort them into buckets, and produce a short report.

The report gives me a TLDR of what to look into, flagged emails grouped by type, channel summaries, and any overnight product-related incidents that could have impacted marketing. Anyone drowning in Slack and email can run some version of this workflow.
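
In the real task, Claude reads the messages and decides where they go. To show just the sort-then-summarize shape of the briefing, here's a toy version that swaps in simple keyword matching. The bucket names, keywords, and sample subjects are all invented for illustration.

```python
from collections import defaultdict

# Hypothetical buckets and keywords, listed in priority order.
RULES = {
    "Incidents": ("outage", "incident"),
    "Approvals": ("approve", "sign-off"),
    "Meetings": ("invite", "reschedule"),
}


def bucket(subject: str) -> str:
    """Return the first bucket whose keyword appears in the subject."""
    text = subject.lower()
    for name, keywords in RULES.items():
        if any(word in text for word in keywords):
            return name
    return "Other"


def briefing(subjects: list[str]) -> str:
    """Group subjects by bucket and put a count-based TLDR on top."""
    groups = defaultdict(list)
    for subject in subjects:
        groups[bucket(subject)].append(subject)
    order = [name for name in [*RULES, "Other"] if name in groups]
    lines = ["TLDR: " + ", ".join(f"{name} {len(groups[name])}" for name in order)]
    for name in order:
        lines.append(f"{name}:")
        lines.extend(f"  - {subject}" for subject in groups[name])
    return "\n".join(lines)


inbox = ["Please approve Q3 banner", "Overnight outage resolved", "Lunch?"]
print(briefing(inbox))
```

Listing the buckets in priority order means incidents land at the top of the report no matter when they arrived.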

Budget pacing

Part of my job is budget pacing for performance marketing. It's the kind of tedious work nobody wants. Many performance marketing teams track daily spend and run rate in Google Sheets to estimate pacing to goal. Either you're manually exporting daily spend from each channel and pasting it into the sheet, or you're paying for a third-party tool to extract, transform, and load the data for you.
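
The math inside those sheets is usually simple. Here's a minimal sketch, assuming straight-line pacing (the average daily spend so far continues for the rest of the period). The function name, spend figures, budget, and 30-day period are made up for illustration.

```python
def pacing(spend: dict[str, list[float]], budget: float, period_days: int) -> dict[str, float]:
    """Hypothetical helper: straight-line pacing from per-channel daily spend."""
    days_elapsed = max(len(days) for days in spend.values())
    spent = sum(sum(days) for days in spend.values())
    run_rate = spent / days_elapsed      # average spend per day so far
    projected = run_rate * period_days   # assumes that rate holds all period
    days_left = period_days - days_elapsed
    # Daily spend needed from here on to land exactly on budget.
    needed = (budget - spent) / days_left if days_left > 0 else 0.0
    return {
        "run_rate": run_rate,
        "projected": projected,
        "pace": projected / budget,      # below 1.0 means underspending
        "needed_daily": round(needed, 2),
    }


# Invented numbers: three days into a 30-day period.
spend = {"google_ads": [400, 420, 380], "meta_ads": [200, 180, 220]}
print(pacing(spend, budget=20_000, period_days=30))
# {'run_rate': 600.0, 'projected': 18000.0, 'pace': 0.9, 'needed_daily': 674.07}
```

The arithmetic takes a few lines; keeping the spend numbers fresh every day is where the time goes.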

With Claude Cowork, I connect to Google Ads and Meta Ads and create a live artifact (basically an HTML dashboard) in the desktop app that automatically pulls in my daily spend and calculates pacing for me. I can also just tell Claude in plain English how to filter my campaigns and what to look out for.

Run that against the checklist above: multiple sources go in (every channel's spend), a file comes out (in this case, the dashboard), I rerun it constantly, and the middle is the mindless, soul-sucking download-copy-paste grind I absolutely do not want to do myself. Since the ad platforms are integrated through my connectors, I can update this dashboard at any time.

Reporting

Instead of exporting a pile of CSVs and building pivot tables or combining files manually, I have Claude Cowork connected to Google Search Console. It pulls what I care about (queries, countries, pages) and reconciles it into a single sheet, instead of Google's default of one CSV per dimension when you export data manually.
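
For a sense of what that reconciling step involves, here's one possible way to fold per-dimension CSVs into a single sheet. It's a sketch, not what Claude Cowork runs: the column headers and sample rows are invented sample data.

```python
import csv
import io


def stack_exports(exports: dict[str, str]) -> str:
    """Hypothetical helper: stack one CSV per dimension into a single CSV."""
    out = io.StringIO()
    writer = csv.writer(out, lineterminator="\n")
    writer.writerow(["dimension", "value", "clicks", "impressions"])
    for dimension, text in exports.items():
        # Each sample file below has a column named after its dimension,
        # plus "clicks" and "impressions".
        for row in csv.DictReader(io.StringIO(text)):
            writer.writerow([dimension, row[dimension], row["clicks"], row["impressions"]])
    return out.getvalue()


# Invented sample exports.
exports = {
    "query": "query,clicks,impressions\nai assistant,120,3000\n",
    "country": "country,clicks,impressions\nUS,90,2100\nGB,30,900\n",
}
print(stack_exports(exports))
```

The sketch stacks rows rather than joining them, because a file totaled by query and a file totaled by country share no key to match on.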

I also tell Claude what to focus on: compare the last seven days with the prior seven, filter to specific countries, flag anything that moved meaningfully, and write up the report in the template I want. From there I can tweak anything or ask Claude follow-up questions.
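
The seven-vs-seven comparison can be sketched like this. The weekly_movers name, the row layout, the sample data, and the 20% bar for "moved meaningfully" are all assumptions, and that threshold is exactly the kind of context worth spelling out in your prompt.

```python
from collections import Counter
from datetime import date, timedelta


def weekly_movers(rows, end, countries, threshold=0.2):
    """Hypothetical helper: rows are (day, country, clicks) tuples."""
    recent_start = end - timedelta(days=6)          # last 7 days, inclusive
    prior_start = recent_start - timedelta(days=7)  # the 7 days before that
    recent, prior = Counter(), Counter()
    for day, country, clicks in rows:
        if country not in countries:
            continue
        if recent_start <= day <= end:
            recent[country] += clicks
        elif prior_start <= day < recent_start:
            prior[country] += clicks
    movers = {}
    for country in sorted(countries):
        if prior[country] == 0:
            continue  # no baseline, so percent change is undefined
        change = (recent[country] - prior[country]) / prior[country]
        if abs(change) >= threshold:  # assumption: 20% counts as meaningful
            movers[country] = change
    return movers


# Invented data: 14 days of clicks for three countries.
end = date(2026, 5, 31)
rows = []
for offset in range(14):
    day, is_recent = end - timedelta(days=offset), offset < 7
    rows.append((day, "US", 150 if is_recent else 100))
    rows.append((day, "GB", 105 if is_recent else 100))
    rows.append((day, "DE", 10 if is_recent else 100))

print(weekly_movers(rows, end, {"US", "GB"}))  # {'US': 0.5}
```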

With scheduling in Claude Cowork, the whole report runs automatically every week. Reporting used to take me ~30 minutes a week; now it takes five, and I spend them on the part that needs my judgment: filling in missing context and workshopping the callouts.

These examples barely scratch the surface of how I use Claude Cowork. For more best practices, check out another article I wrote with a detailed walkthrough of a complex use case that spans plugins, skills, local MCPs, and Dispatch.

Your first 10 minutes with Claude Cowork

First time opening the app? Here’s how to get started:

  1. Open the Claude desktop app and switch to the Claude Cowork tab.
  2. Give Claude something to work with. Drop in a few files, point it at a folder on your computer, or connect an app you frequently use (Slack, Gmail, Notion, your CRM, etc.). The difference between a mediocre Claude Cowork output and a great one is almost never your prompt; it's whether you gave Claude enough rich context to work with.
  3. Tell Claude the outcome you want. Describe the final deliverable and provide any necessary context.
  4. Start with a real task you know well. You already know what "good" looks like for it, so you'll see immediately where Claude is strong and where it needs context from you.
  5. Make Claude ask you questions before it starts. This is the single most useful habit I’ve built. Include this as part of your prompt: "Before we begin, repeat my ask back to me so we're aligned, then ask me as many clarifying questions as you have."

This surfaces things you didn't think to specify, like which time period to look at, what "good" means here, or which edge cases you know about that Claude doesn't. The trap is assuming Claude already knows what's obvious to you. Answering five questions up front costs you 30 seconds. Finding those same gaps afterward costs you time and tokens, and they're a pain to fix.
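
You can just type all of this into the app, but if you like templates, here's a small sketch that assembles an outcome, some context, and the clarifying-questions line into one prompt. The build_prompt helper, its layout, and the sample context are assumptions, not a required format.

```python
CLARIFY = (
    "Before we begin, repeat my ask back to me so we're aligned, "
    "then ask me as many clarifying questions as you have."
)


def build_prompt(outcome: str, context: list[str]) -> str:
    """Hypothetical helper: outcome, then context, then the clarifying ask."""
    parts = [f"Outcome: {outcome}"]
    if context:
        parts.append("Context:\n" + "\n".join(f"- {item}" for item in context))
    parts.append(CLARIFY)
    return "\n\n".join(parts)


# Made-up example task.
prompt = build_prompt(
    "A QBR deck using our template",
    ["Meeting notes from the last three months", "Audience is the leadership team"],
)
print(prompt)
```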

Still not sure what to hand off? Ask Claude. Claude has memory and can search your past conversations, so you can ask it which tasks you do most often and which ones to try in Claude Cowork.

When I still reach for chat

I still use chat extensively to talk through a positioning problem, pressure-test an idea before I commit to it, or ask random questions like why my dog keeps licking the bed.

The point isn't that chat is the "old" thing. Chat is for when the output is a thought in your head, and Claude Cowork is for when the output is something you’ll hand to someone else.

Go build something

Pick one repetitive task you do every week, try using Claude Cowork for it, and see what comes back. The first few tasks might feel a little awkward, but you'll quickly go from "how do I use this" to "what do I hand it next."

This article was written by Austin Lau, on the growth team at Anthropic, and expresses his opinions, usage patterns, and advice on Claude Cowork.
