Best practices for using Claude Opus 4.7 with Claude Code

Learn how to use recalibrated effort levels, adaptive thinking, and new defaults to optimize your Claude Code setup with Opus 4.7.

  • Product: Claude Code
  • Date: April 16, 2026
  • Reading time: 8 min

Opus 4.7 is our strongest generally available model to date for coding, enterprise workflows, and long-running agentic tasks. Compared with Opus 4.6, it reasons through ambiguous tasks with less direction, is much more capable at finding bugs and reviewing code, and carries context across sessions more reliably.

In our launch announcement, we noted two changes that affect token usage: an updated tokenizer, and a tendency to think more at higher effort levels, especially on later turns of longer sessions. As a result, getting the best performance after replacing Opus 4.6 with Opus 4.7 can take some tuning. A few tweaks to prompts and harnesses can make a big difference.

This post walks through what’s changed and how to most effectively use Opus 4.7 in Claude Code.

Structuring interactive coding sessions

Opus 4.7’s token usage and behavior can differ depending on how you deploy it: as an autonomous, asynchronous coding agent that gets a single user turn, or as an interactive, synchronous agent that gets many. In interactive settings, it reasons more after each user turn. This improves its coherence, instruction following, and coding quality over long sessions, but it also tends to use more tokens.
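A toy model can make the tradeoff concrete. This minimal sketch assumes the task itself costs a fixed number of tokens and that each user turn triggers extra reasoning that grows linearly on later turns. The function, its parameters, the linear shape, and every number are illustrative assumptions, not measurements of Opus 4.7.

```python
def session_tokens(work: int, user_turns: int, base: int, growth: int) -> int:
    """Toy estimate (hypothetical): task work plus reasoning after each user turn."""
    if user_turns < 1:
        raise ValueError("a session needs at least one user turn")
    # Assumption: turn i (counting from 0) costs base + growth * i reasoning tokens.
    reasoning = sum(base + growth * i for i in range(user_turns))
    return work + reasoning


# Made-up placeholder values; substitute numbers from your own usage logs.
WORK, BASE, GROWTH = 40_000, 3_000, 500

autonomous = session_tokens(WORK, 1, BASE, GROWTH)
interactive = session_tokens(WORK, 8, BASE, GROWTH)
print(autonomous, interactive)  # prints: 43000 78000
```

Under these assumptions the work is identical in both sessions, so the whole gap comes from the number of user turns.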

To get the most out of Opus 4.7 in Claude Code, we’ve found it’s helpful to treat Claude more like a capable engineer you’re delegating to than a pair programmer you’re guiding line by line:

  • Specify the task up front, in the first turn. A description that covers intent, constraints, acceptance criteria, and relevant file locations gives Opus 4.7 the context it needs to deliver stronger output. Ambiguous prompts spread across many turns tend to reduce token efficiency and sometimes overall quality.
  • Reduce the number of required user interactions. Every user turn adds reasoning overhead. Batch your questions and give the model the context it needs to keep moving.
  • Use auto mode when appropriate. For tasks where you trust the model to execute safely without frequent check-ins, auto mode cuts cycle time. It’s an especially good fit for long-running tasks where you’ve provided full context up front. Auto mode is now available in research preview for Claude Code Max users; toggle it on with Shift+Tab.
  • Set up notifications for completed tasks. Ask Claude to play a sound when it finishes a task, and it can set up a hook-based notification for you.
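To give a sense of what a hook-based notification might look like, here is a minimal sketch that builds the settings entry. The `hooks` / `Stop` / `command` layout is our assumption about the Claude Code settings format, so check it against the hooks documentation. The `add_stop_hook` helper is hypothetical, and the `afplay` command and sound path assume macOS.

```python
import copy
import json


def add_stop_hook(settings: dict, command: str) -> dict:
    """Hypothetical helper: return a copy of settings with one more Stop hook."""
    updated = copy.deepcopy(settings)  # leave the caller's dict untouched
    # Assumed schema: hooks -> event name -> list of groups, each holding hooks.
    groups = updated.setdefault("hooks", {}).setdefault("Stop", [])
    groups.append({"hooks": [{"type": "command", "command": command}]})
    return updated


# Assumption: macOS, where afplay plays an audio file from the command line.
settings = add_stop_hook({}, "afplay /System/Library/Sounds/Glass.aiff")
print(json.dumps(settings, indent=2))
```

The sketch appends rather than overwrites, so any hooks you already have are preserved. It only prints the JSON, which lets you review it before merging it into a settings file.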

Choosing an effort level

The default effort level for Opus 4.7 in Claude Code is now xhigh. This is a new effort level between high and max that gives users more control over the tradeoff between reasoning and latency on hard problems. We recommend xhigh for most agentic coding work, especially for intelligence-sensitive tasks like designing APIs and schemas, migrating legacy code, and reviewing large codebases.

Here’s some additional guidance for each effort level:

  • medium and low: Available for cost-sensitive, latency-sensitive, or tightly scoped work. The model is less capable on harder tasks than it would be at higher effort levels, but it still outperforms Opus 4.6 at the same effort level, sometimes with fewer tokens.
  • high: Balances intelligence and cost. Choose high if you’re running concurrent sessions or want to spend less without a large quality drop.
  • xhigh (default, recommended): The best setting for most coding and agentic uses. It has strong autonomy and intelligence without the runaway token usage that max can produce on long agentic runs.
  • max: Squeezes out additional performance on genuinely hard problems, but shows diminishing returns and is more prone to overthinking. Use it deliberately: for example, to test the model’s ceiling in evals, or for extremely intelligence-sensitive work where cost isn’t a concern.
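The guidance above can be read as a simple decision rule. This is one possible sketch: the `Task` fields, the `pick_effort` function, the order of the checks, and the choice of medium over low are all our assumptions for illustration, not part of Claude Code.

```python
from dataclasses import dataclass


@dataclass(frozen=True)
class Task:
    """Hypothetical task traits, named after the guidance for each level."""
    needs_ceiling: bool = False              # e.g., evals of maximum capability
    cost_or_latency_sensitive: bool = False
    tightly_scoped: bool = False
    concurrent_sessions: bool = False


def pick_effort(task: Task) -> str:
    """Map task traits to an effort level (check order is an assumption)."""
    if task.needs_ceiling and not task.cost_or_latency_sensitive:
        return "max"     # reserved for deliberate use
    if task.cost_or_latency_sensitive or task.tightly_scoped:
        return "medium"  # "low" is the other option for this case
    if task.concurrent_sessions:
        return "high"
    return "xhigh"       # the recommended default


print(pick_effort(Task()))                          # prints: xhigh
print(pick_effort(Task(concurrent_sessions=True)))  # prints: high
```

Note that xhigh is the fall-through case, so a task needs a specific reason to run at any other level.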

If you’re upgrading to the new model, we recommend experimenting with effort rather than porting over your old setting. You can also switch effort levels partway through a task to manage token usage and reasoning depth.
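One way to run that experiment is to try a representative task at each level and keep the lowest level that meets your bar. In this minimal sketch, `checks_passed` is a hypothetical stand-in for your own harness (for example, a count of passing acceptance tests), and the stub scores are made up purely to exercise the loop.

```python
from typing import Callable, Optional

LEVELS = ["low", "medium", "high", "xhigh", "max"]  # lowest effort first


def lowest_passing_effort(
    checks_passed: Callable[[str], int], required: int
) -> Optional[str]:
    """Return the first level whose score meets the bar, or None if none does."""
    for level in LEVELS:
        if checks_passed(level) >= required:
            return level  # stop early so higher levels are never run
    return None


# Made-up stub scores, NOT benchmark results; replace with real runs.
stub_scores = {"low": 4, "medium": 6, "high": 8, "xhigh": 9, "max": 9}
print(lowest_passing_effort(lambda level: stub_scores[level], 9))  # prints: xhigh
```

Because model output varies between runs, in practice you would likely score each level over several attempts rather than one.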

We chose xhigh as the default for Opus 4.7 because we believe it’s the best setting for most coding tasks. If you already use Claude Code and haven’t set an effort level manually, you’ll be moved to xhigh automatically. You can still change it yourself.

Working with adaptive thinking

Opus 4.7 doesn’t support extended thinking with a fixed thinking budget. Instead, it offers adaptive thinking, which makes thinking optional at each step and lets the model decide from context when to think more. It can respond to simple queries quickly, skip thinking when a step doesn’t benefit from it, and invest its thinking tokens where they’re most likely to be useful. Over an agentic run, this can add up to faster responses and a better user experience.
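If your own harness calls the model directly, the change might look like the sketch below, which rewrites a request body without sending it. The `thinking`, `type`, and `budget_tokens` fields and both model ID strings are assumptions about the Messages API, so confirm them against the API reference. The `to_adaptive` helper is hypothetical.

```python
def to_adaptive(request: dict) -> dict:
    """Hypothetical helper: swap a fixed thinking budget for adaptive thinking."""
    migrated = dict(request)  # shallow copy; the original request is unchanged
    migrated["model"] = "claude-opus-4-7"  # assumed model ID
    # Assumed shape of a fixed budget: {"type": "enabled", "budget_tokens": N}
    if migrated.get("thinking", {}).get("type") == "enabled":
        # Replacing the whole value drops the budget along with the old type.
        migrated["thinking"] = {"type": "adaptive"}  # assumed adaptive shape
    return migrated


old_request = {
    "model": "claude-opus-4-6",  # assumed model ID
    "max_tokens": 16_000,
    "thinking": {"type": "enabled", "budget_tokens": 8_000},
    "messages": [{"role": "user", "content": "Review this diff for bugs."}],
}
new_request = to_adaptive(old_request)
print(new_request["thinking"])  # prints: {'type': 'adaptive'}
```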

Adaptive thinking has improved meaningfully in this release. In particular, Opus 4.7 is less prone to overthinking.

If you want more control over how much the model thinks, prompt for it directly:

  • If you want more thinking, try something like, “Think carefully and step-by-step before responding; this problem is harder than it looks.”
  • If you want less thinking, try something like, “Prioritize responding quickly rather than thinking deeply. When in doubt, respond directly.” You’ll save tokens but may lose some accuracy on harder steps.
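In a harness, these two phrasings can be applied per step. The sketch below reuses the wording above; the `with_thinking_nudge` helper, its mode names, and the choice to prepend the nudge are hypothetical.

```python
from typing import Optional

# The wording comes from the guidance above; the keys are hypothetical labels.
NUDGES = {
    "more": "Think carefully and step-by-step before responding; "
            "this problem is harder than it looks.",
    "less": "Prioritize responding quickly rather than thinking deeply. "
            "When in doubt, respond directly.",
}


def with_thinking_nudge(prompt: str, mode: Optional[str] = None) -> str:
    """Prepend a nudge, or leave the decision to adaptive thinking if mode is None."""
    if mode is None:
        return prompt
    return f"{NUDGES[mode]}\n\n{prompt}"


print(with_thinking_nudge("Find the race condition in the job queue.", "more"))
print(with_thinking_nudge("Rename this variable to user_count.", "less"))
```

Defaulting to no nudge keeps the model’s own judgment in charge for steps where you have no strong preference.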

Behavior changes worth knowing

A handful of default behaviors have changed between Opus 4.6 and 4.7 and are worth knowing about if you’ve carefully tuned your prompts or harnesses for the older model.

Response length is calibrated to task complexity. Opus 4.7 is less verbose by default than Opus 4.6. Expect shorter answers on simple lookups and longer ones on open-ended analysis. If your use case relies on a specific length or style, state that explicitly in your prompt. We find that positive examples of the voice you want work better than negative “Don’t do this” instructions.
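As a minimal sketch, a style instruction can pair an explicit length with one positive example. The `style_instructions` helper, the layout, and the sample summary are all hypothetical.

```python
import textwrap


def style_instructions(length: str, example: str) -> str:
    """Hypothetical template: state the length, then show the voice you want."""
    return (
        f"Length: {length}\n"
        "Match the voice and structure of this example:\n"
        + textwrap.indent(example, "    ")  # indent to set the example apart
    )


# Made-up sample of the desired voice.
sample = "Fixed the retry loop so it stops after three attempts.\nTests pass."
style = style_instructions("two or three sentences per summary", sample)
print(style)
```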

The model calls tools less often and reasons more. This produces better results in many cases. If you want more tool use (say, more aggressive search or file reading during agentic work), provide guidance that explicitly describes when and why the tool should be used.
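One way to make sure each instruction covers both the when and the why is to require both. In this sketch, the `tool_guidance` helper, the sentence template, and the two rules are hypothetical, and the tool names are generic descriptions rather than Claude Code identifiers.

```python
def tool_guidance(rules: list) -> str:
    """Hypothetical template: one sentence per (tool, when, why) rule."""
    return "\n".join(
        f"Use {tool} when {when}, because {why}." for tool, when, why in rules
    )


# Illustrative rules; write your own for the tools your harness exposes.
guidance = tool_guidance([
    ("search", "you change a function signature", "other callers may need updates"),
    ("file reading", "you are about to edit a file", "its contents may have changed"),
])
print(guidance)
```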

It spawns fewer subagents by default. Opus 4.7 tends to be more judicious about when to delegate work to subagents. If your use case benefits from parallel subagents (such as fanning out across files or independent items), we recommend spelling that out. For example:

“Do not spawn a subagent for work you can complete directly in a single response (e.g., refactoring a function you can already see). Spawn multiple subagents in the same turn when fanning out across items or reading multiple files.”
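A harness that already knows how many items are in play can apply the same policy per request. This is a sketch under the assumption that the files can be reviewed independently; the `review_prompt` helper, its wording, and the file paths are hypothetical.

```python
def review_prompt(files: list) -> str:
    """Hypothetical template: work directly on one file, fan out on several."""
    if not files:
        raise ValueError("nothing to review")
    if len(files) == 1:
        return f"Review {files[0]} directly; do not spawn a subagent."
    listing = "\n".join(f"- {path}" for path in files)
    # Assumption: the files are independent, so parallel review is safe.
    return (
        f"Spawn {len(files)} subagents in the same turn, one per file, "
        f"then combine their findings:\n{listing}"
    )


# Hypothetical paths.
print(review_prompt(["src/auth.py"]))
print(review_prompt(["src/auth.py", "src/billing.py", "src/jobs.py"]))
```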

What to try next

Opus 4.7 performs better on long-running tasks than prior models. This makes it a good fit for tasks where supervision used to be the bottleneck, like complex multi-file changes, ambiguous debugging, code review across a service, and multi-step agentic work.

We recommend keeping effort at xhigh and seeing how far your first turn takes you.
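As a starting point, this minimal sketch assembles a first turn from the four ingredients named earlier: intent, constraints, acceptance criteria, and relevant file locations. The `TaskBrief` class, its layout, and the sample task and paths are hypothetical; Claude Code doesn’t require any particular format.

```python
from dataclasses import dataclass


@dataclass
class TaskBrief:
    """Hypothetical container for a well-specified first turn."""
    intent: str
    constraints: list
    acceptance: list
    files: list

    def render(self) -> str:
        sections = {
            "Constraints": self.constraints,
            "Acceptance criteria": self.acceptance,
            "Relevant files": self.files,
        }
        parts = [f"Intent: {self.intent}"]
        for title, items in sections.items():
            if not items:  # fail early rather than send an underspecified task
                raise ValueError(f"missing section: {title}")
            parts.append(f"{title}:\n" + "\n".join(f"- {item}" for item in items))
        return "\n\n".join(parts)


# Made-up task and paths for illustration.
brief = TaskBrief(
    intent="Move session storage from memory to the database.",
    constraints=["Keep the public interface unchanged."],
    acceptance=["Existing tests pass.", "Sessions survive a restart."],
    files=["src/sessions.py", "tests/test_sessions.py"],
).render()
print(brief)
```

Refusing to render an empty section is deliberate: anything left out of the first turn is likely to cost you a follow-up turn later.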

Learn more in our Opus 4.7 prompting guide and our article on context and session management in Claude Code.
