Beyond permission prompts: making Claude Code more secure and autonomous

In Claude Code, Claude writes, tests, and debugs code alongside you, navigating your codebase, editing multiple files, and running commands to verify its work. Giving Claude this much access to your codebase and files can introduce risks, such as Claude deleting files you didn't intend it to touch, especially in the case of prompt injection.

  • Product: Claude Code
  • Date: October 8, 2025
  • Reading time: 7 min

To help address this, we’ve introduced two new features in Claude Code built on top of sandboxing. Both are designed to give developers a more secure place to work, while also allowing Claude to run more autonomously and with fewer permission prompts. These features are examples of native sandboxing: by defining set boundaries within which Claude can work freely, they increase both security and agency.

Our current approach to keeping users secure

Claude Code runs on a permission-based model: by default, it's read-only, which means it asks for permission before making modifications or running any commands. There are some exceptions to this: we use static analysis to auto-allow safe commands like `echo` or `cat`, but most operations still need explicit approval.
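
To give a feel for how that kind of check can work, here's a minimal sketch of a static "ask or auto-allow" decision. It isn't Claude Code's actual analysis: the `needs_approval` helper, the metacharacter list, and the two-entry allowlist are assumptions made for illustration.

```python
import shlex

# Assumption: an illustrative allowlist holding only the two commands named above.
SAFE_COMMANDS = {"echo", "cat"}

# Assumption: characters that can chain, redirect, or substitute commands.
SHELL_METACHARACTERS = set(";&|<>`$()\n")


def needs_approval(command: str) -> bool:
    """Hypothetical helper: return True if the user should be prompted."""
    # `echo hi > file` writes to disk, so a safe first word is not enough.
    if any(ch in SHELL_METACHARACTERS for ch in command):
        return True
    try:
        words = shlex.split(command)
    except ValueError:
        # Unbalanced quotes: we can't parse it, so we ask.
        return True
    return not words or words[0] not in SAFE_COMMANDS


print(needs_approval("cat README.md"))        # False
print(needs_approval("echo hi > notes.txt"))  # True
print(needs_approval("npm test"))             # True
```

Because anything the check can't show to be safe falls back to a prompt, routine commands like running tests still end up needing approval.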

But constantly clicking "approve" slows down development and can lead to "approval fatigue", where users stop paying close attention to what they're approving. To make Claude Code both safer and more effective, we wanted to find a better method.

Sandboxing: a safer and more autonomous approach

Sandboxing creates pre-defined boundaries within which Claude can work more freely, instead of asking for permission for each action.

With our update to Claude Code, we’re shifting to this approach. Our sandboxing is built on top of operating system-level features and enables two new features, each of which is based on the following two boundaries:

  1. Filesystem isolation, which ensures that Claude can only access or modify specific directories. This is particularly important in preventing a prompt-injected Claude from modifying sensitive system files.
  2. Network isolation, which ensures that Claude can only connect to approved servers. This prevents a prompt-injected Claude from leaking sensitive information or downloading malware.
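
Each boundary boils down to a yes-or-no question about a path or a host. The sketch below shows one way to phrase those questions; the function names, directory, and hostnames are hypothetical, and it only models the decision rather than enforcing it.

```python
from pathlib import Path
from urllib.parse import urlsplit


def path_allowed(path: str, allowed_dirs: list) -> bool:
    """Hypothetical check: is `path` inside one of the allowed directories?"""
    # resolve() follows symlinks and collapses "..", so neither slips past the check.
    target = Path(path).resolve()
    roots = [Path(d).resolve() for d in allowed_dirs]
    return any(target == root or root in target.parents for root in roots)


def host_allowed(url: str, allowed_hosts: set) -> bool:
    """Hypothetical check: does `url` point at an approved server?"""
    # Compare the parsed hostname exactly; substring matching is easy to fool.
    host = urlsplit(url).hostname
    return host is not None and host in allowed_hosts


# Assumption: example directory and hosts, chosen only for illustration.
print(path_allowed("/work/app/../../etc/passwd", ["/work/app"]))        # False
print(host_allowed("https://github.com/org/repo", {"github.com"}))      # True
print(host_allowed("https://github.com@evil.example/", {"github.com"})) # False
```

Checks like these, made inside the agent's own process, can be bypassed by any subprocess that never calls them, which is one reason to enforce the boundaries at the operating system level instead.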

Effective sandboxing requires both filesystem and network isolation. Without network isolation, a compromised agent could exfiltrate sensitive files like SSH keys; without filesystem isolation, it could easily escape the sandbox and gain network access. Using both techniques together is what lets us provide a safer agentic experience for Claude Code users.
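
One way to see why is to treat it as a toy model: start from what a compromised agent can do, then keep applying "if it has this, it gains that" rules until nothing changes. The capability names and rules below are simplifying assumptions (including that secrets stay readable), not a formal threat model.

```python
from itertools import product

# Assumption: hypothetical (prerequisites, capability gained) rules.
RULES = [
    ({"run_commands"}, "read_secrets"),
    ({"write_outside"}, "escape"),  # e.g. editing a file that runs outside the sandbox
    ({"escape"}, "open_network"),
    ({"read_secrets", "open_network"}, "exfiltrate"),
]


def attacker_capabilities(fs_isolated: bool, net_isolated: bool) -> set:
    """Apply RULES repeatedly until no new capability is gained."""
    have = {"run_commands"}
    if not fs_isolated:
        have.add("write_outside")
    if not net_isolated:
        have.add("open_network")
    changed = True
    while changed:
        changed = False
        for needs, gains in RULES:
            if needs <= have and gains not in have:
                have.add(gains)
                changed = True
    return have


for fs, net in product([False, True], repeat=2):
    leaked = "exfiltrate" in attacker_capabilities(fs, net)
    print(f"filesystem={fs} network={net} exfiltration={leaked}")
```

Under these rules, exfiltration is out of reach only when both kinds of isolation are switched on.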

Two new sandboxing features in Claude Code

Sandboxed bash tool: safe bash execution without permission prompts

Today, we're introducing a new sandbox runtime that lets you define exactly which directories and network hosts your agent can access, without the overhead of spinning up and managing a container. It can be used to sandbox arbitrary processes, agents, and MCP servers, and it is now available as an open source research preview here: [Github link?]

In Claude Code, we use this runtime to sandbox the bash tool, which allows Claude to run commands within the limits you set. Because these commands are safer by default, they require fewer permission prompts, so Claude can run more autonomously. If Claude tries to access something outside of the sandbox, you'll be notified immediately and can choose whether or not to allow it.

We’ve built this on top of OS-level primitives such as Linux bubblewrap and macOS Seatbelt, so the operating system itself enforces these restrictions. They cover not just Claude Code's direct interactions, but also any scripts, programs, or subprocesses that a command spawns.
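
As a rough illustration of the Linux side, the sketch below assembles a bubblewrap (`bwrap`) command line for a single bash command. The flags are standard `bwrap` options, but this particular combination, the `sandbox_argv` helper, and the socket paths are assumptions, not the runtime's actual invocation.

```python
import shlex
from pathlib import Path


def sandbox_argv(command: str, workdir: str, proxy_socket: str) -> list:
    """Hypothetical helper: wrap a bash command in a bwrap sandbox."""
    workdir = str(Path(workdir).resolve())
    return [
        "bwrap",
        "--ro-bind", "/", "/",       # host filesystem visible but read-only
        "--dev", "/dev",             # fresh, minimal /dev
        "--proc", "/proc",           # fresh /proc
        "--tmpfs", "/tmp",           # throwaway scratch space
        "--tmpfs", "/run",           # hide host sockets that live under /run
        "--bind", workdir, workdir,  # later mounts win: workdir is writable
        # Assumption: expose one host socket at a made-up path.
        "--bind", proxy_socket, "/run/proxy.sock",
        "--unshare-net",             # new network namespace, loopback only
        "--unshare-pid",             # host processes are not visible
        "--new-session",             # detach from the controlling terminal
        "--die-with-parent",         # kill the sandbox if its parent exits
        "--chdir", workdir,
        "--", "bash", "-c", command,
    ]


# Print the command; subprocess.run(argv) would execute it where bwrap is installed.
argv = sandbox_argv("npm test", ".", "/tmp/proxy.sock")
print(shlex.join(argv))
```

Child processes inherit mount and network namespaces, so anything `npm test` launches lands inside the same boundaries without any extra wrapping.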

As described above, this sandbox enforces both:

  1. Filesystem isolation, by allowing read and write access to the current working directory, but blocking the modification of any files outside of it.
  2. Network isolation, by only allowing internet access through a Unix domain socket connected to a proxy server running outside the sandbox. This proxy server restricts the domains that a process can connect to and handles user confirmation for newly requested domains. If you’d like even tighter security, we also support customizing this proxy to enforce arbitrary rules on outgoing traffic.
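
The proxy half of that design can be sketched as a small server listening on a Unix domain socket. This version assumes clients speak HTTP CONNECT and that the user's answer for a domain is remembered for the session; the class names and the `ask_user` callback are hypothetical, and the real proxy may work differently.

```python
import select
import socket
import socketserver
import threading


class DomainPolicy:
    """Hypothetical policy: allow known hosts, ask once about new ones."""

    def __init__(self, allowed, ask_user):
        self.decisions = {host.lower(): True for host in allowed}
        self.ask_user = ask_user  # callable(host) -> bool, an assumption
        self.lock = threading.Lock()

    def permits(self, host):
        host = host.lower()
        with self.lock:  # one prompt at a time across handler threads
            if host not in self.decisions:
                self.decisions[host] = bool(self.ask_user(host))
            return self.decisions[host]


def relay(a, b):
    """Copy bytes in both directions until either side closes."""
    while True:
        readable, _, _ = select.select([a, b], [], [])
        for src in readable:
            data = src.recv(65536)
            if not data:
                return
            (b if src is a else a).sendall(data)


class ConnectHandler(socketserver.StreamRequestHandler):
    rbufsize = 0  # unbuffered, so tunnel bytes are not read ahead with the headers

    def reply(self, status):
        self.connection.sendall(f"HTTP/1.1 {status}\r\n\r\n".encode())

    def handle(self):
        parts = self.rfile.readline().decode("latin-1").split()
        while self.rfile.readline().strip():  # skip the request headers
            pass
        if len(parts) != 3 or parts[0] != "CONNECT":
            return self.reply("405 Method Not Allowed")
        host, _, port = parts[1].rpartition(":")
        if not host or not port.isdecimal() or not 0 < int(port) < 65536:
            return self.reply("400 Bad Request")
        if not self.server.policy.permits(host):
            return self.reply("403 Forbidden")
        try:
            upstream = socket.create_connection((host, int(port)), timeout=10)
        except OSError:
            return self.reply("502 Bad Gateway")
        with upstream:
            upstream.settimeout(None)
            self.reply("200 Connection Established")
            relay(self.connection, upstream)


def make_proxy(socket_path, policy):
    """Build the proxy; call serve_forever() on it outside the sandbox."""
    server = socketserver.ThreadingUnixStreamServer(socket_path, ConnectHandler)
    server.daemon_threads = True
    server.policy = policy
    return server
```

The upstream connection is opened only after the policy says yes, and it's opened by the proxy, so the sandboxed process never needs direct network access. Custom rules would slot in alongside the `permits` call.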

Both components are configurable: you can easily choose to allow or disallow specific file paths or domains.
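
Here's one plausible way allow and disallow lists could combine. The `Rules` class, the glob patterns, the example values, and the "deny wins, otherwise ask" ordering are all assumptions for illustration; they aren't Claude Code's configuration format.

```python
from dataclasses import dataclass
from fnmatch import fnmatchcase


@dataclass(frozen=True)
class Rules:
    """Hypothetical allow/deny lists of glob patterns."""
    allow: tuple = ()
    deny: tuple = ()

    def decide(self, value: str) -> str:
        # Assumption: deny is checked first, so it overrides a broader allow.
        if any(fnmatchcase(value, pattern) for pattern in self.deny):
            return "deny"
        if any(fnmatchcase(value, pattern) for pattern in self.allow):
            return "allow"
        return "ask"  # outside the sandbox: hand the decision to the user


# Made-up values. Paths are assumed to be absolute and already resolved;
# note that fnmatch's "*" also matches "/" and ".".
paths = Rules(allow=("/work/app/*",), deny=("/work/app/.env",))
domains = Rules(allow=("*.example.com",), deny=("uploads.example.com",))

print(paths.decide("/work/app/src/main.py"))  # allow
print(paths.decide("/work/app/.env"))         # deny
print(domains.decide("other.example.org"))    # ask
```

Letting deny take precedence makes it possible to open up a whole directory or domain family while carving out the few entries that should stay off limits.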

Sandboxing ensures that even a successful prompt injection stays isolated inside these boundaries and cannot compromise the rest of your system. This way, a compromised Claude Code can't steal your SSH keys or phone home to an attacker's server.

To get started with this feature, run `claude --sandbox`. You can read more technical details about our security model here.

To make it easier for other teams to build safer agents, we have open sourced [XXX]. We believe other AI companies should consider adopting this technology to strengthen the security posture of their own agents.

Claude Code on the web: running Claude Code securely in the cloud

Today, we're also releasing Claude Code on the web, which lets users run Claude Code in the cloud. Each session executes in its own isolated sandbox, where Claude Code can safely have full access to its server. We've designed this sandbox to ensure that sensitive credentials (such as git credentials or signing keys) never enter the sandbox environment. This way, even if the code running in the sandbox is compromised, the user is kept safe from further harm.

Claude Code on the web uses a custom proxy service that transparently handles all git interactions. Inside the sandbox, the git client authenticates to this service with a custom-built scoped credential. The proxy verifies this credential and the contents of the git interaction (e.g., that the client is only pushing to the configured branch), then attaches the right authentication token before sending the request to GitHub.

Getting started

Our new sandboxed bash tool and Claude Code on the web offer substantial improvements in both security and productivity for developers using Claude for their engineering work.

To get started with these tools:

  1. Run `claude --sandbox` and check out our docs on how to configure this sandbox.
  2. Go to claude.com/code to try out Claude Code on the web.

Or, if you're building your own agents, check out our open-sourced sandboxing code, and consider integrating it into your work. We look forward to seeing what you build.

FAQ

To start using Claude Code, you need to set up an API key and follow the documentation provided. This will guide you through the process of making requests and handling responses effectively.

From chatbots to automated content generation, Claude's versatility makes it a valuable tool for businesses and developers alike.

User feedback plays a crucial role in Claude's improvement. By analyzing user interactions, developers can identify areas for enhancement and implement necessary changes.
