Bringing Claude Code and Claude Cowork to government

  • Product: Claude Code, Claude Cowork
  • Date: July 7, 2026
  • Reading time: 4 min

Claude Code and Claude Cowork are now available in public beta in Claude for Government Desktop, built on the same application our commercial customers use and delivered through a FedRAMP High authorized environment.

With Claude Code, public sector teams can build and modernize the software systems that underpin public services. Claude Cowork works directly with files on the desktop, so agency staff can delegate memo drafting, RFP reviews, casework, and slide decks to Claude.

The expanded experience also comes with additional governance capabilities. Administrators can set configuration defaults and allocate and control spending across departments. Security teams and authorizing officials get tamper-evident audit logs and documentation that supports the agency's authorization to operate (ATO) process.

Today’s launch makes it easier for agencies to acquire, authorize, and allocate AI in pursuit of their missions.

What's new

Claude Code and Claude Cowork. Agencies get new capabilities on the same cadence as our commercial users. Conversation history is stored locally on the agency-managed device. Inference runs inside a FedRAMP High authorized environment.

Billing that fits appropriations. Program offices can tie AI spend to appropriated funds, either with standard seats or by defining their own seat tiers with spend and model limits. Usage is purchased in fixed increments with a hard not-to-exceed cap. Administrators can track usage per user and per model in the admin console, and automatic burndown alerts warn them before the balance runs low.
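
To make the billing mechanics concrete, here is a minimal sketch of fixed-increment purchases, a hard cap, per-user and per-model tracking, and a burndown alert. It is an illustration rather than Anthropic's billing system. The class and method names, the dollar amounts, and the 20% alert threshold are hypothetical, and the sketch uses the total purchased amount as its own cap.

```python
from collections import defaultdict
from dataclasses import dataclass, field


class CapExceeded(Exception):
    """Hypothetical error raised when a charge would pass the cap."""


@dataclass
class PrepaidBalance:
    """Hypothetical prepaid balance. Amounts are integer cents."""

    increment: int           # fixed size of one purchase increment
    alert_percent: int = 20  # sample burndown alert threshold
    purchased: int = 0       # this sketch caps spend at the total purchased
    usage: dict = field(default_factory=lambda: defaultdict(int))

    @property
    def remaining(self) -> int:
        return self.purchased - sum(self.usage.values())

    def purchase(self, count: int) -> None:
        # Usage can only be bought in whole increments.
        self.purchased += count * self.increment

    def charge(self, user: str, model: str, cents: int) -> bool:
        """Record usage and return True when the alert should fire."""
        # Reject the charge before recording it, so spend never passes the cap.
        if cents > self.remaining:
            raise CapExceeded(f"only {self.remaining} cents remain")
        self.usage[(user, model)] += cents  # tracked per user and per model
        return self.remaining * 100 <= self.alert_percent * self.purchased


# Hypothetical figures: two increments of $1,000 each.
balance = PrepaidBalance(increment=100_000)
balance.purchase(2)
print(balance.charge("analyst", "model-a", 150_000))   # False: 25% remains
print(balance.charge("developer", "model-b", 20_000))  # True: 15% remains
```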

Administration that matches how departments are organized. Department-level administrators can allocate seats and prepaid usage to sub-agencies while letting each one manage its own users. Administrators can use SCIM group mappings to set rate limits, dollar caps, and allowed models for specific seat tiers. Layered configuration also sets defaults for sub-agencies, including what Claude can connect to, which features are available, and the instructions that guide how Claude interacts with users.

Oversight by design. Every administrative action is recorded in a hash-chained audit log that organization administrators can review directly in the product. Sensitive operations on Anthropic's side require two-person approval. Usage exports contain metering data only, so agencies can answer ATO and inspector general (IG) requests without moving sensitive material.
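
The sketch below shows why hash chaining makes a log tamper-evident: each entry's hash covers the previous entry's hash, so editing a past record breaks verification. It illustrates the general technique only. The use of SHA-256 and JSON, the field names, and the function names are all assumptions and do not describe the product's actual log format.

```python
import hashlib
import json

GENESIS = "0" * 64  # assumed placeholder hash that precedes the first entry


def entry_hash(prev_hash: str, event: dict) -> str:
    # Sorted keys give a stable serialization; SHA-256 is an assumption.
    payload = json.dumps({"prev": prev_hash, "event": event}, sort_keys=True)
    return hashlib.sha256(payload.encode("utf-8")).hexdigest()


def append(log: list, event: dict) -> None:
    """Add an event whose hash is linked to the latest entry."""
    prev_hash = log[-1]["hash"] if log else GENESIS
    log.append({"event": event, "hash": entry_hash(prev_hash, event)})


def verify(log: list) -> bool:
    """Recompute each hash in order; any mismatch means the chain was altered."""
    prev_hash = GENESIS
    for entry in log:
        if entry["hash"] != entry_hash(prev_hash, entry["event"]):
            return False
        prev_hash = entry["hash"]
    return True


# Hypothetical administrative actions.
audit_log = []
append(audit_log, {"actor": "admin-1", "action": "allocate_seats", "count": 25})
append(audit_log, {"actor": "admin-2", "action": "set_dollar_cap", "amount": 500})
print(verify(audit_log))  # True

audit_log[0]["event"]["count"] = 250  # edit a past record in place
print(verify(audit_log))  # False
```

A chain like this detects edited, reordered, or removed earlier entries. Detecting a truncated tail or a fully recomputed chain additionally requires comparing the latest hash against a copy held elsewhere.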

Security and oversight

For security teams evaluating the desktop deployment, we're publishing our FedRAMP Secure Configuration Guide as a public document that customers can use to configure Claude for Government securely.

In addition, FedRAMP requires us to provide a formal change notification, which details this change.

Lastly, a penetration-test summary is available for the new desktop client, and summaries of follow-up penetration tests will be provided as they become available. The change notification and penetration-test summary are available under NDA through Anthropic’s trust center. The application deploys through standard agency mobile device management (MDM) platforms.

Getting started

Claude for Government is available in beta starting today. Anthropic remains the contracted and billing party, so agencies don't need a separate cloud-provider relationship to get started.

New customers can request access at claude.com/solutions/government.

Security teams can download the penetration-test artifact through the following link.