Bringing MCP 2026-07-28 to Claude

  • Product: Claude apps, Claude Platform
  • Date: July 28, 2026
  • Reading time: 2 min

The fifth spec release of the Model Context Protocol, MCP 2026-07-28, is live today. It moves MCP to a stateless core, hardens authorization, and graduates official extensions. Support is being rolled out across Claude products.

What's new in MCP

MCP recently surpassed 400M monthly SDK downloads, a 4x increase this year, and has become the industry standard for connecting AI agents to applications. MCP 2026-07-28 is one of the most significant spec releases to date:

Stateless core. MCP moves from a bidirectional, stateful protocol to a request/response model. Because the protocol no longer ties a client to a long-lived connection, servers can now deploy on serverless and edge infrastructure. This makes it simpler to build MCP servers for Claude and to scale them as adoption grows.
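
To make the request/response model concrete, here is a minimal sketch of a handler that turns one JSON-RPC request into one response and remembers nothing in between. The `handle` function, the `TOOLS` table, and the `add` tool are hypothetical, and the request is a `tools/call` message with `name` and `arguments` params. Check the new spec for the exact fields.

```python
import json

# Hypothetical tool table; a real server would register its own tools.
TOOLS = {"add": lambda args: args["a"] + args["b"]}


def handle(body: str) -> str:
    """Map one JSON-RPC request to one response, keeping no per-client state."""
    request = json.loads(body)
    params = request.get("params", {})
    response = {"jsonrpc": "2.0", "id": request.get("id")}

    if request.get("method") != "tools/call":
        response["error"] = {"code": -32601, "message": "Method not found"}
    elif params.get("name") not in TOOLS:
        response["error"] = {"code": -32602, "message": "Unknown tool"}
    else:
        value = TOOLS[params["name"]](params.get("arguments", {}))
        response["result"] = {"content": [{"type": "text", "text": str(value)}]}
    return json.dumps(response)


call = json.dumps({
    "jsonrpc": "2.0",
    "id": 1,
    "method": "tools/call",
    "params": {"name": "add", "arguments": {"a": 2, "b": 3}},
})
print(handle(call))
```

Since the output depends only on the request body, any instance behind a load balancer can answer any request, which is the property serverless and edge platforms rely on.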

Standardized extensions. MCP Apps and Tasks now ship under a versioned extensions framework, giving developers a formal path to add capabilities like interactive UIs and long-running work without changing the core protocol.
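
One common way to fit long-running work into request/response is to return a handle immediately and let the client poll it. The sketch below shows that general pattern, not the Tasks extension itself: `TaskStore`, its methods, and the status strings are all hypothetical names chosen for illustration.

```python
import time
import uuid
from concurrent.futures import Future, ThreadPoolExecutor


class TaskStore:
    """Hypothetical start-then-poll store; not the Tasks extension API."""

    def __init__(self) -> None:
        self._pool = ThreadPoolExecutor()
        self._tasks: dict[str, Future] = {}

    def start(self, fn, *args) -> str:
        """First request: schedule the work and return a handle right away."""
        task_id = str(uuid.uuid4())
        self._tasks[task_id] = self._pool.submit(fn, *args)
        return task_id

    def poll(self, task_id: str) -> dict:
        """Later requests: report progress. Status names are assumptions."""
        future = self._tasks[task_id]
        if not future.done():
            return {"status": "working"}
        error = future.exception()
        if error is not None:
            return {"status": "failed", "error": str(error)}
        return {"status": "completed", "result": future.result()}


def slow_square(n: int) -> int:
    """Hypothetical stand-in for a long-running job."""
    time.sleep(0.05)
    return n * n


store = TaskStore()
task_id = store.start(slow_square, 7)
while store.poll(task_id)["status"] == "working":
    time.sleep(0.01)
print(store.poll(task_id))
```

The in-memory dictionary keeps the example short. A deployment with several instances would likely keep task records in shared storage so that any instance can answer a poll.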

Auth hardening. Authorization now aligns with production OAuth 2.0 and OIDC deployments, so MCP servers connect to enterprise identity systems like Entra or Okta without workarounds.
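
As a rough picture of what an OAuth-protected server checks, the sketch below validates three standard JWT claims: issuer, audience, and expiry. It assumes the access token is a JWT whose signature a library has already verified. The URLs and the `check_claims` helper are hypothetical, and this is not the spec's full list of requirements.

```python
import time

# Hypothetical values; use your identity provider's issuer and your server's URL.
EXPECTED_ISSUER = "https://idp.example.com"
EXPECTED_AUDIENCE = "https://mcp.example.com"


def check_claims(claims: dict, now=None) -> None:
    """Raise PermissionError unless the token is valid for this server.

    Assumption: the signature was already verified by a JWT library.
    """
    now = time.time() if now is None else now

    if claims.get("iss") != EXPECTED_ISSUER:
        raise PermissionError("untrusted issuer")

    # The JWT "aud" claim may be a single string or a list of strings.
    aud = claims.get("aud", [])
    audiences = [aud] if isinstance(aud, str) else aud
    if EXPECTED_AUDIENCE not in audiences:
        raise PermissionError("token was issued for a different audience")

    # A missing "exp" is treated as already expired.
    if now >= claims.get("exp", 0):
        raise PermissionError("token expired")


check_claims({
    "iss": EXPECTED_ISSUER,
    "aud": EXPECTED_AUDIENCE,
    "exp": time.time() + 300,
})
```

The audience check stops a token minted for another service from being replayed against this server.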

Companies across the ecosystem have been building on the new spec alongside the MCP community since the beta.

See the MCP 2026-07-28 release announcement for full details on the new spec.

Advancing MCP in Claude

Claude now lists over 950 MCP servers in the connectors directory, used by millions of people every day. This year we shipped support for new protocol extensions alongside features that make MCP easier to build on and deploy:

MCP Apps let servers render interactive UI directly in the conversation. Users can see what a connector is doing and work with it inline, without switching tabs.

Enterprise-managed auth lets admins provision MCP connectors for their whole organization through their identity provider (IdP). Admins authorize a connector once, users inherit access through their existing IdP groups, and the connector is connected on first login: zero-touch setup for the end user.
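
The inheritance rule can be pictured as a set lookup: a user gets every connector that is authorized for at least one of their groups. This is a simplified model under that assumption, not Claude's implementation, and the connector names, group names, and `connectors_for` helper are hypothetical.

```python
# Hypothetical admin setup: each connector is authorized once, for some IdP groups.
AUTHORIZED_GROUPS = {
    "issue-tracker": {"engineering", "support"},
    "crm": {"sales"},
}


def connectors_for(user_groups: set) -> set:
    """Return the connectors a user inherits at login.

    Assumption: sharing one group with a connector is enough to grant access.
    """
    return {
        connector
        for connector, groups in AUTHORIZED_GROUPS.items()
        if groups & user_groups
    }


print(connectors_for({"support"}))  # {'issue-tracker'}
```

Under this model, access follows group membership, so no per-user setup step is needed.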

Observability for connector developers gives each connector published in our directory a dashboard showing how it performs across Claude product surfaces. Developers can use it to track adoption, diagnose errors and latency, and break down usage by product.
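
A per-product breakdown of this kind amounts to grouping calls and summarizing each group. The sketch below shows one way to compute it from your own server logs. The event fields, product labels, sample values, and `summarize` helper are hypothetical placeholders and do not describe the dashboard's data format.

```python
from collections import defaultdict
from statistics import median


def summarize(events: list) -> dict:
    """Group calls by product; report volume, error rate, and median latency."""
    by_product = defaultdict(list)
    for event in events:
        by_product[event["product"]].append(event)
    return {
        product: {
            "calls": len(calls),
            "error_rate": sum(not call["ok"] for call in calls) / len(calls),
            "median_ms": median(call["latency_ms"] for call in calls),
        }
        for product, calls in by_product.items()
    }


# Hypothetical schema and placeholder values, for illustration only.
events = [
    {"product": "product-a", "ok": True, "latency_ms": 100},
    {"product": "product-a", "ok": False, "latency_ms": 300},
    {"product": "product-b", "ok": True, "latency_ms": 80},
]
print(summarize(events))
```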

MCP tunnels (research preview) connect Claude to MCP servers inside a private network without exposing them to the public internet. Teams can bring internal tools to Claude with no inbound firewall rules, no public endpoints, and no IP allowlisting on the origin.
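
A common way to avoid inbound firewall rules is a reverse tunnel: an agent inside the private network dials out to a relay, and requests then travel back over that same connection. The sketch below runs both ends on localhost to show the direction of the connection. It assumes this general pattern rather than describing how MCP tunnels are built, all function names are hypothetical, and it omits the TLS and authentication a real tunnel needs.

```python
import socket
import threading


def private_tool(request: str) -> str:
    """Hypothetical internal service that never listens publicly."""
    return request.upper()


def run_agent(relay_address: tuple) -> None:
    """Private side: open an outbound connection, then serve requests on it."""
    with socket.create_connection(relay_address) as conn:
        with conn.makefile("rb") as reader:
            # Assumption: one newline-terminated message per request.
            for line in reader:
                reply = private_tool(line.decode().rstrip("\n"))
                conn.sendall(reply.encode() + b"\n")


def relay_one(request: str) -> str:
    """Public side: accept the agent's connection and forward one request."""
    with socket.create_server(("127.0.0.1", 0)) as listener:
        agent = threading.Thread(target=run_agent, args=(listener.getsockname(),))
        agent.start()
        conn, _ = listener.accept()
        with conn, conn.makefile("rb") as reader:
            conn.sendall(request.encode() + b"\n")
            reply = reader.readline().decode().rstrip("\n")
    # Closing the connection ends the agent's read loop.
    agent.join()
    return reply


print(relay_one("ping"))  # PING
```

Only the relay listens for connections here. The private side makes a single outbound call, so it needs no public endpoint.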

The stateless core, standardized extensions, and hardened auth in 2026-07-28 will help developers bring more applications to Claude, with a lower-friction, more consistent end-user experience. We'll continue investing in MCP as an open standard alongside the community, and in the Claude features that make MCP more accessible and effective in production.

‍Getting started

‍Explore the spec and SDKs to get started. Support is rolling out across Claude products soon. If you’re planning to submit your MCP server to Claude’s connectors directory, you can learn more here.
