Turn ideas into interactive AI-powered apps

With artifacts, you can turn ideas into interactive AI-powered apps through conversation, no coding required.

  • Product: Claude apps
  • Date: June 25, 2025
  • Reading time: 3 min

Update: Artifacts now support MCP and persistent storage. (October 21, 2025)

Update: Now available on Team and Enterprise plans. (July 31, 2025)

Update: Now available on iOS and Android apps. (July 21, 2025)

Today, we’re introducing two things: a dedicated space to view artifacts in the Claude app, and the ability to embed AI capabilities directly into your creations, turning artifacts into interactive, AI-powered apps.

Since artifacts launched, millions of users have created over half a billion of them, from productivity tools to educational games. Now you can create even more interactive experiences to use and share.

Build AI-powered apps with Claude

Artifacts turn anyone into an app creator, no coding needed. Just tell Claude your idea and it instantly creates a shareable app, tool, or game.

With our latest update, the apps you build can use AI themselves. For example, rather than asking Claude to create a set of flashcards for one topic, you can ask it to build a flashcard app that lets users pick their own topic and generate their own cards. Instead of a single-use artifact, you now have an interactive app you can reuse and share more broadly.
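
You don’t need to write any code yourself, but if you’re curious about the difference between the two flashcard artifacts, here is a minimal sketch. It isn’t the code Claude would generate: Python is used only for brevity, and every name in it (Card, make_deck, ask_model, fake_model), along with the prompt wording and the JSON reply format, is a hypothetical assumption. In particular, ask_model simply stands in for whatever embedded AI call the app makes.

```python
import json
from dataclasses import dataclass
from typing import Callable, List


@dataclass(frozen=True)
class Card:
    """One flashcard (hypothetical structure)."""
    front: str
    back: str


# Single-use artifact: the cards are fixed at the moment it is created.
FIXED_DECK = [Card("What is the capital of France?", "Paris")]


# AI-powered artifact: the cards are generated when a user picks a topic.
# Assumption: ask_model is a hypothetical stand-in for the embedded AI call;
# it takes a prompt string and returns the model's reply as a string.
def make_deck(topic: str, count: int, ask_model: Callable[[str], str]) -> List[Card]:
    prompt = (
        f"Write {count} flashcards about {topic}. "
        'Reply only with a JSON array of objects with "front" and "back" keys.'
    )
    items = json.loads(ask_model(prompt))  # raises an error if the reply is not valid JSON
    # Keep at most `count` cards in case the reply contains extras.
    return [Card(item["front"], item["back"]) for item in items[:count]]


# Hypothetical offline stub that ignores the prompt and returns a canned reply.
def fake_model(prompt: str) -> str:
    return json.dumps([
        {"front": "What is 2 + 2?", "back": "4"},
        {"front": "What is 3 x 3?", "back": "9"},
    ])


print(make_deck("arithmetic", 1, fake_model))
# [Card(front='What is 2 + 2?', back='4')]
```

FIXED_DECK only ever covers the topic it was written for, while make_deck takes the topic as input, so the same app can serve anyone you share it with.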

The new artifacts space also makes creating easier. You can:

  • Browse curated artifacts for inspiration
  • Customize existing creations in minutes
  • Build from scratch through simple conversation
  • Organize everything in one place

When conversation becomes creation

Music producer Rick Rubin captured this shift perfectly with “The Way of Code,” exploring how conversation itself becomes a form of creative expression. His project paired 81 meditations with interactive artifacts that anyone can reshape with Claude.

Getting started

Want to create a personalized storytelling app? A coding tutor that adjusts to different learning styles? A creative writing assistant? Just describe your idea to Claude.

Access the new artifacts space from the sidebar in the Claude app—it’s currently available to Free, Pro, Max, and Ultra users. Whether you want to browse for inspiration, customize existing creations, or build something entirely new, the tools are at your fingertips.

You can also share artifacts so anyone can view your creations. For the full experience, viewers can sign in to a Claude account on any plan.

The ability to embed AI capabilities directly into your artifacts is available in beta. Learn more about how to build and share AI-powered apps with Claude here.
