Build plugins for Claude

You can now submit plugins to the Claude directory through a new developer portal, track them through review, and see usage analytics once they’re live.

  • Product: Claude apps
  • Date: September 25, 2026
  • Reading time: 4 min

Every day, millions of people connect Claude to their apps, work tools, and data. Today, we're making it easier for developers to reach them.

Plugins package Model Context Protocol (MCP) connectors, Agent Skills, or both, and are the main way to build third-party extensions for Claude. Build a plugin, submit it through the new directory submission portal, and once it's approved, it's listed in the Claude directory.

Submit and track plugins in the directory submission portal

The directory submission portal is open to developers on paid Claude plans. There are two ways to submit a plugin for publication in the Claude directory:

  • Single MCP connector: point to your remote MCP server.
  • Plugin bundle: combine MCP servers and skills, host them on GitHub, and submit the repo. In Claude Code, plugins can also include language server (LSP) integrations, commands, hooks, and agents.
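
To make the bundle option concrete, here is a minimal sketch that writes one MCP server entry and one skill into a folder you could push to GitHub. The file locations and JSON fields are assumptions based on the Claude Code plugin layout, so check them against the docs before you submit. The plugin name, the server URL, the "triage" skill, and the scaffold_bundle helper are all hypothetical.

```python
import json
import tempfile
from pathlib import Path


def scaffold_bundle(root: Path, name: str, mcp_url: str) -> list[str]:
    """Hypothetical helper: write a minimal bundle and return the paths created."""
    manifest = {"name": name, "version": "0.1.0", "description": "Example plugin"}
    # Assumption: a remote server is declared with a transport type and a URL.
    servers = {"mcpServers": {name: {"type": "http", "url": mcp_url}}}
    # Hypothetical skill: YAML front matter followed by instructions.
    skill = (
        "---\n"
        "name: triage\n"
        "description: Sort incoming tickets by urgency.\n"
        "---\n\n"
        "Read each ticket and label it high, medium, or low."
    )
    # Assumption: these paths follow the Claude Code plugin layout.
    files = {
        ".claude-plugin/plugin.json": json.dumps(manifest, indent=2),
        ".mcp.json": json.dumps(servers, indent=2),
        "skills/triage/SKILL.md": skill,
    }
    for relative, text in files.items():
        path = root / relative
        path.parent.mkdir(parents=True, exist_ok=True)
        path.write_text(text + "\n", encoding="utf-8")
    return sorted(files)


if __name__ == "__main__":
    with tempfile.TemporaryDirectory() as tmp:
        # Placeholder name and URL; replace them with your own.
        print(scaffold_bundle(Path(tmp), "example-plugin", "https://example.com/mcp"))
```

In this sketch the server supplies the tools and the skill describes how to use them, which is why bundling the two in one repo can be useful.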

Whichever path you choose, the portal will guide you from submission to launch. You can:

  • Auto-validate your plugin. Each submission is checked and safety-scanned as soon as you send it, so you catch issues early.
  • Review status and feedback. See where your plugin is in the review process, what the safety scan found, and which changes are recommended.
  • Publish when you’re ready. Once your plugin is approved, you decide when to publish it in Claude.

Stylized view of review status and recommended changes for a plugin. Data is illustrative.

Monitor and improve your plugin once it's published

Once your plugin is live, usage analytics show installs by product surface and version, so you can prioritize fixes and features for your users. On the discovery side, you’ll see how often your listing is viewed and which searches lead people to it, so you can refine the listing to reach new users.

Stylized view of usage metrics for a published plugin. Data is illustrative.
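
As one way to turn those numbers into priorities, the sketch below computes each version's and each surface's share of installs. It assumes you copy the counts from the portal by hand. The row format, the surface names, the counts, and the install_share helper are made up for illustration and do not reflect an export format or real data.

```python
from collections import Counter


def install_share(rows: list[dict], key: str) -> list[tuple[str, float]]:
    """Hypothetical helper: share of installs per value of `key`, largest first."""
    totals = Counter()
    for row in rows:
        totals[row[key]] += row["installs"]
    overall = sum(totals.values())
    if overall == 0:
        return []  # Nothing to rank, and this avoids dividing by zero.
    return [(value, count / overall) for value, count in totals.most_common()]


# Made-up rows; the field names and values are assumptions.
ROWS = [
    {"surface": "surface-a", "version": "1.0.0", "installs": 10},
    {"surface": "surface-a", "version": "1.1.0", "installs": 60},
    {"surface": "surface-b", "version": "1.0.0", "installs": 30},
]

print(install_share(ROWS, "version"))  # [('1.1.0', 0.6), ('1.0.0', 0.4)]
print(install_share(ROWS, "surface"))  # [('surface-a', 0.7), ('surface-b', 0.3)]
```

With numbers like these, a bug in the older version would still affect 40% of installs, which could justify fixing it ahead of a new feature.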

Bring a rich experience to users with MCP 2.0 and its extensions

Claude supports the latest MCP spec, commonly referred to as MCP 2.0, which includes a stateless core. You can improve your plugin's user experience with two MCP extensions: MCP Apps, which adds interactive UI inside chat, and Enterprise Managed Auth, which gives enterprise users zero-touch OAuth. Support for more MCP features and extensions is coming soon.
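
To show what "stateless" can mean in practice, here is a minimal sketch of a request handler whose reply depends only on the incoming JSON-RPC message. It is not a complete MCP server: transport, authentication, and version handling are left out, and the message shapes are assumed from the MCP tools/list and tools/call methods, so confirm them against the current spec. The word_count tool and the handle function are hypothetical.

```python
import json

# Hypothetical tool, described with a JSON Schema for its input.
TOOL = {
    "name": "word_count",
    "description": "Count the words in a piece of text.",
    "inputSchema": {
        "type": "object",
        "properties": {"text": {"type": "string"}},
        "required": ["text"],
    },
}


def handle(request: dict) -> dict:
    """Build a reply from the request alone; nothing is kept between calls."""
    reply = {"jsonrpc": "2.0", "id": request.get("id")}
    method = request.get("method")
    params = request.get("params") or {}

    if method == "tools/list":
        reply["result"] = {"tools": [TOOL]}
    elif method == "tools/call":
        text = (params.get("arguments") or {}).get("text")
        if params.get("name") != TOOL["name"] or not isinstance(text, str):
            # -32602 is the JSON-RPC 2.0 code for invalid parameters.
            reply["error"] = {"code": -32602, "message": "Invalid params"}
        else:
            # Assumed result shape: a list of typed content items.
            count = str(len(text.split()))
            reply["result"] = {"content": [{"type": "text", "text": count}]}
    else:
        # -32601 is the JSON-RPC 2.0 code for an unknown method.
        reply["error"] = {"code": -32601, "message": "Method not found"}
    return reply


call = {
    "jsonrpc": "2.0",
    "id": 1,
    "method": "tools/call",
    "params": {"name": "word_count", "arguments": {"text": "build plugins for Claude"}},
}
print(json.dumps(handle(call)))
```

Because the handler stores no session data, any replica behind a load balancer could answer any request.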

Start building plugins for Claude

Plugins are the main way for third-party developers to create extensions for Claude. Over the coming weeks, a single discovery experience will roll out across Claude and Claude Code.

Skills and MCP connectors remain building blocks, and the Claude directory will continue to list them. In the future, developers will be able to turn a connector listing into a plugin. If you already have a skill, connector, or plugin in the Claude directory, you do not need to make any changes.

To get started, read our docs on how to build a plugin, then submit it through the directory submission portal.
