Build responsive web layouts

Generate responsive designs that work across all devices, without the trial and error.

  • Product: Claude apps, Claude Code
  • Date: October 10, 2025
  • Reading time: 11 min

Responsive layouts often behave unpredictably across viewport sizes. A three-column card grid that displays perfectly on desktop can become illegible on tablets, with text overflowing containers and navigation elements colliding. These layout failures typically surface during late-stage testing or, worse, in production.

The challenge isn't just making layouts work across different screen sizes. Predicting how flexbox, grid, and media queries interact across the full spectrum of devices requires experience that takes years to develop. Most developers handle responsive design through iteration: write base styles, add media queries for common breakpoints, test manually across devices, fix what breaks, then repeat. The process works but consumes significant time, and edge cases still slip through.

How developers typically build responsive layouts

Most responsive design workflows rely on manual media query authoring, extensive device testing, and framework utilities that provide shortcuts but don't eliminate the underlying complexity.

Write media queries manually

You typically start with base styles, then add breakpoints at common device widths: 768px for tablets, 1024px for desktop, maybe 1440px for large screens. CSS media queries override properties at each breakpoint to adjust layouts, typography, and spacing.

1.container {
2  width: 100%;
3  padding: 1rem;
4}
5
6@media (min-width: 768px) {
7  .container {
8    padding: 2rem;
9  }
10}
11
12@media (min-width: 1024px) {
13  .container {
14    max-width: 1200px;
15    margin: 0 auto;
16  }
17}

This approach gives you precise control over layout behavior at specific viewport widths. However, choosing the right breakpoints requires understanding your specific content, not just generic device categories. A navigation menu might need a breakpoint at 920px because that's where menu items wrap, not because any device specification suggests it. Manual media queries also mean maintaining duplicate or overridden styles that become difficult to track across large stylesheets.
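
A minimal sketch of a content-driven breakpoint might look like this. The site-nav class and link labels are hypothetical, and 920px stands in for whatever width you measure as the point where your full menu fits on one line.

```html
<!DOCTYPE html>
<html lang="en">
<head>
  <meta charset="utf-8">
  <meta name="viewport" content="width=device-width, initial-scale=1.0">
  <title>Content-driven breakpoint</title>
  <style>
    /* Base (narrow) layout: links stack vertically. Class name is hypothetical. */
    .site-nav ul {
      display: flex;
      flex-direction: column;
      gap: 0.5rem;
      margin: 0;
      padding: 0;
      list-style: none;
    }

    /* Assumption: 920px is the measured width at which the real menu fits in one row */
    @media (min-width: 920px) {
      .site-nav ul {
        flex-direction: row;
        gap: 2rem;
      }

      .site-nav a {
        white-space: nowrap; /* keep multi-word labels on a single line */
      }
    }
  </style>
</head>
<body>
  <nav class="site-nav" aria-label="Main">
    <ul>
      <li><a href="#products">Products</a></li>
      <li><a href="#stories">Customer stories</a></li>
      <li><a href="#pricing">Pricing</a></li>
      <li><a href="#contact">Contact sales</a></li>
    </ul>
  </nav>
</body>
</html>
```

Because the number comes from the content, adding or renaming a menu item means measuring it again.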

Test across physical devices and simulators

After implementing media queries, developers open browser dev tools and cycle through preset device sizes. Chrome DevTools offers responsive design mode with common device dimensions. Many teams also maintain collections of actual phones and tablets for real device testing, checking how layouts render across iOS Safari, Android Chrome, and various screen densities.

Browser simulators provide a useful approximation but don't perfectly replicate actual device behavior. Touch targets that seem adequate in desktop dev tools often feel cramped on real phones. Viewport height variations introduced by notches, dynamic toolbars, and soft keyboards can cause layout issues that simulators miss entirely. A fixed-position footer that looks fine in Chrome's device emulator might cover important content when the iOS Safari address bar expands.
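
One way to reduce these surprises is to write defensively for them up front. The sketch below swaps the fixed-position footer for one that stays in normal flow, so it can't cover content. The page-footer class and the 44px minimum target size are assumptions for illustration.

```html
<!DOCTYPE html>
<html lang="en">
<head>
  <meta charset="utf-8">
  <!-- viewport-fit=cover lets the page extend under notches; env() insets then report the unsafe areas -->
  <meta name="viewport" content="width=device-width, initial-scale=1.0, viewport-fit=cover">
  <title>Defensive footer</title>
  <style>
    body {
      margin: 0;
      /* Keep content clear of side notches in landscape */
      padding: 0 env(safe-area-inset-right, 0px) 0 env(safe-area-inset-left, 0px);
      display: grid;
      grid-template-rows: 1fr auto; /* main grows, footer sits below it */
      min-height: 100vh;  /* fallback for browsers without dvh */
      min-height: 100dvh; /* tracks dynamic toolbars as they expand and collapse */
    }

    /* Hypothetical class name */
    .page-footer {
      padding: 1rem;
      padding-bottom: calc(1rem + env(safe-area-inset-bottom, 0px));
    }

    .page-footer a {
      display: inline-flex;
      align-items: center;
      min-width: 44px;  /* assumption: 44px as the minimum touch target */
      min-height: 44px;
    }
  </style>
</head>
<body>
  <main>Page content</main>
  <footer class="page-footer"><a href="#help">Help</a></footer>
</body>
</html>
```

Soft keyboard behavior differs between browsers, so this pattern still deserves a check on real hardware.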

Device testing catches many real-world rendering issues, but the process is time-consuming. Testing every layout change across six or eight devices adds friction to the development cycle, and it still can't catch every edge case across the hundreds of device and browser combinations users actually have.

Use framework-specific responsive utilities

Modern CSS frameworks like Bootstrap and Tailwind provide responsive class systems that abstract away media query logic. Developers add classes like col-md-6 or lg:flex-row that automatically apply styles at predefined breakpoints.

1<div class="grid grid-cols-1 lg:grid-cols-3 gap-4">
2  <div class="card">...</div>
3  <div class="card">...</div>
4  <div class="card">...</div>
5</div>

‍

Framework utilities speed up development by providing consistent breakpoint conventions and pre-tested responsive patterns. However, they lock you into predefined breakpoint systems that may not align with specific design needs. A framework's tablet breakpoint might trigger at 768px when content actually needs adjustment at 850px. Customizing these breakpoints usually requires project-wide configuration changes that affect every responsive utility across the codebase.
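
For a single component, some frameworks offer an escape hatch. A minimal sketch, assuming a page already built with Tailwind 3.2 or later and its default screen configuration, uses an arbitrary min-width variant to switch at 850px without touching the project-wide breakpoints:

```html
<!-- Assumption: Tailwind 3.2+ with default screens is already set up for this page -->
<!-- One column below 850px, three columns at 850px and above -->
<div class="grid grid-cols-1 min-[850px]:grid-cols-3 gap-4">
  <div class="card">First card</div>
  <div class="card">Second card</div>
  <div class="card">Third card</div>
</div>
```

The trade-off is that one-off values scattered through markup erode the consistency that made the framework attractive.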

Frameworks also hide the underlying CSS, which can make layout issues harder to debug. When a Tailwind layout breaks at a specific viewport width, you have to translate the utility classes back into CSS properties and then work out how those properties interact.
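
As a rough illustration of that translation, the classes grid grid-cols-1 lg:grid-cols-3 gap-4 correspond to approximately the CSS below. This sketch assumes Tailwind's default theme (lg at 1024px, gap-4 at 1rem), and card-grid is a hypothetical class standing in for the four utilities.

```html
<style>
  /* Hypothetical class combining the four utilities; values assume the default theme */
  .card-grid {
    display: grid;                                    /* grid */
    grid-template-columns: repeat(1, minmax(0, 1fr)); /* grid-cols-1 */
    gap: 1rem;                                        /* gap-4 */
  }

  @media (min-width: 1024px) {
    .card-grid {
      grid-template-columns: repeat(3, minmax(0, 1fr)); /* lg:grid-cols-3 */
    }
  }
</style>

<div class="card-grid">
  <div class="card">First card</div>
  <div class="card">Second card</div>
  <div class="card">Third card</div>
</div>
```

The minmax(0, 1fr) detail matters when debugging: columns can shrink below their content's width, so a long unbroken string spills out of its card instead of widening the column.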

Debug in browser responsive mode

When layouts break, you open browser dev tools, switch to responsive design mode, and drag the viewport width to find the exact pixel where things go wrong. You then inspect elements, examine computed styles, and trace how parent container constraints affect child elements.
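
A small temporary script can shorten the search by logging suspects while you drag. This is a minimal sketch, assuming a left-to-right page; the logOverflowingElements helper and the 1px rounding tolerance are illustrative choices.

```html
<script>
  // Hypothetical debugging helper: warn about elements extending past the viewport's right edge.
  function logOverflowingElements() {
    const viewportWidth = document.documentElement.clientWidth;
    for (const el of document.body.querySelectorAll("*")) {
      // getBoundingClientRect is viewport-relative, so add the horizontal scroll offset
      const rightEdge = el.getBoundingClientRect().right + window.scrollX;
      // Assumption: ignore differences of 1px or less caused by subpixel rounding
      if (rightEdge > viewportWidth + 1) {
        console.warn(`Overflow at ${viewportWidth}px viewport:`, el);
      }
    }
  }

  window.addEventListener("load", logOverflowingElements);
  window.addEventListener("resize", logOverflowingElements);
</script>
```

Expect some false positives, such as items inside an intentionally scrollable carousel, and remove the script before shipping.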

Browser dev tools are essential for responsive debugging, but finding the root cause of layout issues requires deep understanding of CSS specificity, the box model, and how flexbox or grid behaves under different constraints. A layout that overflows at 843px might not result from a single CSS rule but from the interplay of parent container widths, child element padding, and font-size calculations that only surface in combination.
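
To see how individually reasonable rules can add up to an odd number like 843px, consider this contrived sketch. The class names and sizes are hypothetical, and the arithmetic assumes a 16px root font size and no vertical scrollbar.

```html
<!DOCTYPE html>
<html lang="en">
<head>
  <meta charset="utf-8">
  <meta name="viewport" content="width=device-width, initial-scale=1.0">
  <title>Overflow from combined rules</title>
  <style>
    body { margin: 0; }

    /* Hypothetical values; px equivalents assume 1rem = 16px */
    .row {
      display: flex;
      gap: 1.25rem;      /* 2 gaps x 20px = 40px */
      padding: 0 1.5rem; /* 2 sides x 24px = 48px */
    }

    .card {
      flex: 0 0 220px; /* never shrinks below a 220px content box */
      padding: 1rem;   /* default content-box sizing adds 32px, so each card is 252px wide */
      outline: 1px solid; /* makes card edges visible without affecting layout */
    }
  </style>
</head>
<body>
  <div class="row">
    <div class="card">One</div>
    <div class="card">Two</div>
    <div class="card">Three</div>
  </div>
</body>
</html>
```

The row needs 3 × 252 + 40 + 48 = 844px, so at 843px the cards start spilling out of the container's content box. If a user's default font size is 20px, the same rules need 890px. No single declaration contains either number.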

This debugging process is iterative and can be tedious. Each fix requires re-testing across multiple viewport widths to ensure it doesn't introduce new issues elsewhere in the responsive range.

Generate and refine responsive layouts with Claude

You can integrate AI into your responsive design workflow for immediate layout generation and systematic refactoring. Claude works in two ways depending on your needs:

  • Claude.ai: Browser-based interface where you paste layout requirements and receive complete responsive HTML/CSS with proper viewport configuration and media queries. Accessible from any browser, no installation required. Good for learning responsive patterns and generating boilerplate.
  • Claude Code: Command-line tool that analyzes existing stylesheets across your codebase, identifies viewport-specific issues, and implements fixes directly in your files. Requires npm installation and API access. Built for refactoring responsive layouts in large codebases.

Start with Claude.ai

Before spending hours hand-coding media queries or restructuring layouts, you can check whether a design pattern adapts well across devices. Claude.ai gives you immediate feedback, so you can make responsive design decisions during development instead of discovering broken layouts during testing or after release.

Generate responsive foundations quickly

The Claude.ai web interface lets you describe layout requirements and receive working code with proper viewport meta tags, mobile-first CSS, and semantic HTML structure. This gives you a working starting point to customize for your project.

Common layout generation requests:

  • "Create a three-column card layout that becomes single-column on mobile"
  • "Build a navigation that collapses to hamburger menu under 768px"
  • "Generate a dashboard with responsive sidebar that hides on tablets"

Each request returns an example of a responsive technique you can adapt to your own projects.

Example request: "Create a product landing page with fixed header, hero section, three feature cards, and footer. Cards should display in a row on desktop and stack on mobile."

Claude.ai returns semantic HTML5 with responsive CSS that handles multiple viewport sizes. The generated code includes comments explaining breakpoint choices and layout decisions:

1<head>
2  <meta name="viewport" content="width=device-width, initial-scale=1.0">
3  <style>
4    .header {
5      position: fixed;
6      top: 0;
7      width: 100%;
8      background: #fff;
9      box-shadow: 0 2px 4px rgba(0,0,0,0.1);
10      z-index: 100;
11    }
12
13    .feature-grid {
14      display: grid;
15      grid-template-columns: 1fr;
16      gap: 2rem;
17      padding: 2rem 1rem;
18    }
19
20    /* Tablet and up: 2 columns */
21    @media (min-width: 768px) {
22      .feature-grid {
23        grid-template-columns: repeat(2, 1fr);
24        padding: 3rem 2rem;
25      }
26    }
27
28    /* Desktop: 3 columns */
29    @media (min-width: 1024px) {
30      .feature-grid {
31        grid-template-columns: repeat(3, 1fr);
32        padding: 4rem 2rem;
33      }
34    }
35  </style>
36</head>

‍

Understand responsive design decisions

Beyond code generation, you can ask Claude.ai to explain why specific approaches work for responsive layouts.

Try: "Why use flexbox with flex-wrap instead of CSS Grid for this navigation?"

Claude.ai breaks down trade-offs between different layout methods, explaining browser support considerations, layout flexibility, and when each approach makes sense for specific use cases. This builds understanding of the underlying principles rather than just copying patterns.
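
The trade-off behind that question is easier to see side by side. This is an illustrative sketch rather than Claude's output; the nav-flex and nav-grid classes, the labels, and the 8rem minimum track size are assumptions.

```html
<!DOCTYPE html>
<html lang="en">
<head>
  <meta charset="utf-8">
  <meta name="viewport" content="width=device-width, initial-scale=1.0">
  <title>Flexbox vs. Grid navigation</title>
  <style>
    /* Flexbox: each link is sized by its own label and wraps when the row is full */
    .nav-flex {
      display: flex;
      flex-wrap: wrap;
      gap: 1rem;
      margin-bottom: 2rem;
    }

    /* Grid: links sit in equal-width tracks that line up across rows */
    .nav-grid {
      display: grid;
      grid-template-columns: repeat(auto-fill, minmax(8rem, 1fr)); /* 8rem is an assumed minimum */
      gap: 1rem;
    }
  </style>
</head>
<body>
  <nav class="nav-flex" aria-label="Flexbox example">
    <a href="#home">Home</a>
    <a href="#docs">Developer documentation</a>
    <a href="#faq">FAQ</a>
    <a href="#contact">Contact sales</a>
  </nav>

  <nav class="nav-grid" aria-label="Grid example">
    <a href="#home">Home</a>
    <a href="#docs">Developer documentation</a>
    <a href="#faq">FAQ</a>
    <a href="#contact">Contact sales</a>
  </nav>
</body>
</html>
```

With labels of uneven length, the flexbox version packs links tightly, while the Grid version gives short labels extra space and may wrap long ones inside their track.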

Scale up with Claude Code for existing codebases

When responsive issues span multiple stylesheets or affect an entire application, Claude Code acts as a systematic refactoring partner. Unlike browser-based tools, Claude Code explores project file structure, identifies viewport-specific problems across multiple files, and proposes fixes that maintain existing architecture.

Installation:

npm install -g @anthropic-ai/claude-code

Launch in your project:

claude

Refactor layouts systematically

Consider a product dashboard that breaks on tablet viewports. Navigation overlaps content, cards don't reflow properly, and the sidebar pushes main content off-screen. Here's how Claude Code works through the problem, from audit to regression tests:

Audit existing layouts

Claude Code scans layout.css for fixed-width styles and layout patterns that cause overflow on smaller screens, then reports three specific issues with line numbers and recommendations.

Implement targeted fixes

It then updates the CSS, replacing fixed widths with responsive alternatives (max-width, flex-basis, grid-template-columns with auto-fit) and adding media queries for breakpoint-specific adjustments.
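
Changes of that kind might look like the following sketch. It is not actual Claude Code output: the class names, the "was" values in the comments, and the 1024px breakpoint are all hypothetical.

```html
<!DOCTYPE html>
<html lang="en">
<head>
  <meta charset="utf-8">
  <meta name="viewport" content="width=device-width, initial-scale=1.0">
  <title>Dashboard refactor</title>
  <style>
    /* All selectors and values are hypothetical */
    .dashboard {
      max-width: 1280px; /* was: width: 1280px */
      margin: 0 auto;
      display: flex;
      flex-direction: column; /* sidebar stacks above content on phones and tablets */
      gap: 1.5rem;
    }

    .cards {
      display: grid;
      /* was: repeat(4, 240px); min() lets a single column shrink on very narrow screens */
      grid-template-columns: repeat(auto-fit, minmax(min(240px, 100%), 1fr));
      gap: 1rem;
    }

    /* Desktop: sidebar beside content */
    @media (min-width: 1024px) {
      .dashboard { flex-direction: row; }
      .sidebar { flex: 0 0 240px; } /* flex-basis applies only in the row layout */
      .content {
        flex: 1 1 0;
        min-width: 0; /* allow shrinking instead of being pushed off-screen by wide children */
      }
    }
  </style>
</head>
<body>
  <div class="dashboard">
    <aside class="sidebar">Filters</aside>
    <main class="content">
      <div class="cards">
        <section>Revenue</section>
        <section>Orders</section>
        <section>Customers</section>
        <section>Returns</section>
      </div>
    </main>
  </div>
</body>
</html>
```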

Verify the fixes work

Claude Code then tests the updated styles at 320px and 512px viewport widths to confirm there's no horizontal overflow and that the layout responds correctly at each breakpoint.
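
You can approximate the overflow check yourself with a small harness page. This sketch uses iframes, which is a simple stand-in rather than how Claude Code runs its tests; the /dashboard.html path is hypothetical and must be served from the same origin as the harness.

```html
<!DOCTYPE html>
<html lang="en">
<head>
  <meta charset="utf-8">
  <title>Overflow check</title>
</head>
<body>
  <script>
    const PAGE_URL = "/dashboard.html"; // hypothetical same-origin page under test
    const WIDTHS = [320, 512];

    for (const width of WIDTHS) {
      const frame = document.createElement("iframe");
      // Media queries inside an iframe evaluate against the iframe's size
      frame.style.cssText = `width: ${width}px; height: 800px; border: 0;`;
      frame.addEventListener("load", () => {
        const root = frame.contentDocument.documentElement;
        // Content wider than the visible area means horizontal overflow
        const overflows = root.scrollWidth > root.clientWidth;
        console.log(`${width}px: ${overflows ? "overflow" : "ok"}`);
      });
      frame.src = PAGE_URL;
      document.body.append(frame);
    }
  </script>
</body>
</html>
```

Content rendered after the load event won't be measured, so pages that fetch data may need a later check.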

Test across viewport ranges

Finally, Claude Code generates a comprehensive Playwright test suite that validates responsive behavior across real device sizes (iPhone SE, iPhone 12, iPad, iPad Pro, Desktop) to prevent future regressions.

Get started

Quick prototyping: Visit Claude.ai to generate responsive layouts and learn design patterns without any setup. Describe your layout requirements, such as a three-column card grid that stacks on mobile, and receive complete HTML and CSS with proper viewport configuration and media queries. It's ideal for learning responsive techniques and creating boilerplate you can adapt to your projects.

Codebase refactoring: When responsive issues span multiple stylesheets or affect your entire application, install Claude Code to systematically analyze and fix layout problems across your project:

npm install -g @anthropic-ai/claude-code

Once installed, describe the layout issues you're facing and Claude Code scans your stylesheets, identifies viewport-specific problems, and implements targeted fixes directly in your files. It handles the systematic refactoring work while you focus on building features.

Stop guessing at breakpoints and testing layouts manually across dozens of devices. Whether you're learning responsive patterns or refactoring an existing codebase, Claude helps you build layouts that work predictably across every viewport.

FAQ

For card layouts, CSS Grid works better than flexbox when you need two-dimensional control over both rows and columns. Use Grid when cards need to align in both directions or when you want items to fill available space automatically with auto-fit and minmax(). Flexbox excels at one-dimensional layouts where cards should wrap naturally based on available width. For most card grids, grid-template-columns: repeat(auto-fit, minmax(300px, 1fr)) provides flexible responsive behavior without media queries. Claude can analyze your layout requirements and recommend the approach that fits your design constraints.
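
A minimal sketch of both approaches follows, with hypothetical class names and an assumed 16px gap. Wrapping the 300px minimum in min() is an addition that keeps the Grid version from overflowing containers narrower than 300px.

```html
<!DOCTYPE html>
<html lang="en">
<head>
  <meta charset="utf-8">
  <meta name="viewport" content="width=device-width, initial-scale=1.0">
  <title>Card layouts</title>
  <style>
    /* Grid: cards in a partly filled last row keep the same width as the columns above */
    .cards-grid {
      display: grid;
      grid-template-columns: repeat(auto-fit, minmax(min(300px, 100%), 1fr));
      gap: 16px; /* assumed gap */
      margin-bottom: 32px;
    }

    /* Flexbox: each row is laid out independently, so last-row cards stretch to fill it */
    .cards-flex {
      display: flex;
      flex-wrap: wrap;
      gap: 16px;
    }

    .cards-flex > * {
      flex: 1 1 300px;
    }

    article { outline: 1px solid; } /* show card edges */
  </style>
</head>
<body>
  <div class="cards-grid">
    <article>A</article><article>B</article><article>C</article><article>D</article>
  </div>
  <div class="cards-flex">
    <article>A</article><article>B</article><article>C</article><article>D</article>
  </div>
</body>
</html>
```

In a 1000px container, three columns fit (3 × 300 + 2 × 16 = 932px) but four don't (1248px). The fourth card stays one column wide in the Grid version and spans the full row in the flexbox version.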

Layouts break on narrower screens when fixed-width elements, inflexible grid configurations, or rigid container constraints can't adapt to the available space. Common culprits include containers with fixed pixel widths instead of max-width values, CSS Grid configurations using repeat() with fixed pixel columns, and absolute positioning that assumes specific viewport dimensions. Claude Code can analyze your stylesheets to identify these patterns and suggest fluid alternatives, such as percentage widths capped by max-width or auto-fit Grid columns sized with minmax().
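
The three culprits and one possible fluid replacement for each can be sketched as follows. The selectors and pixel values are hypothetical.

```html
<style>
  /* Rigid: width: 1200px; */
  .page {
    width: 90%;        /* follows the viewport on small screens */
    max-width: 1200px; /* stops growing on large ones */
    margin: 0 auto;
  }

  /* Rigid: grid-template-columns: repeat(3, 380px); */
  .gallery {
    display: grid;
    grid-template-columns: repeat(auto-fit, minmax(min(280px, 100%), 1fr));
    gap: 1rem;
  }

  /* Rigid: position: absolute; left: 1100px; */
  .banner {
    position: relative; /* becomes the containing block for the badge */
    padding: 2rem 6rem 2rem 1rem; /* reserve room so text doesn't run under the badge */
  }

  .badge {
    position: absolute;
    top: 1rem;
    right: 1rem; /* anchored to the banner's edge, whatever its width */
  }
</style>

<div class="page">
  <div class="banner">Seasonal collection <span class="badge">New</span></div>
  <div class="gallery">
    <div>Item one</div>
    <div>Item two</div>
    <div>Item three</div>
  </div>
</div>
```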

To fix navigation that breaks at certain widths, start by using your browser's responsive mode to find the exact viewport width where it fails. Common issues include navigation items wrapping unexpectedly, insufficient space for menu text, and dropdown menus extending beyond the viewport. Ask Claude to analyze your navigation structure, and it can suggest approaches like collapsing to a hamburger menu below a breakpoint, adjusting padding and font sizes to prevent wrapping, or restructuring the navigation hierarchy to need less horizontal space. The right fix depends on whether your navigation has too many items, items that are too wide, or containers that don't flex properly.
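
For the hamburger option, a minimal sketch might look like this. The class names and links are hypothetical, and 768px is an assumed breakpoint to replace with the width where your own menu stops fitting.

```html
<!DOCTYPE html>
<html lang="en">
<head>
  <meta charset="utf-8">
  <meta name="viewport" content="width=device-width, initial-scale=1.0">
  <title>Collapsible navigation</title>
  <style>
    /* Narrow screens: links stay hidden until the toggle is expanded */
    .nav-links {
      display: none;
      margin: 0;
      padding: 0;
      list-style: none;
    }

    .nav-toggle[aria-expanded="true"] + .nav-links {
      display: block;
    }

    /* Assumption: the full menu fits in one row from 768px up */
    @media (min-width: 768px) {
      .nav-toggle { display: none; }

      /* The second selector matches the expanded rule's specificity so the row layout always wins */
      .nav-links,
      .nav-toggle[aria-expanded="true"] + .nav-links {
        display: flex;
        gap: 1.5rem;
      }
    }
  </style>
</head>
<body>
  <nav aria-label="Main">
    <button class="nav-toggle" type="button" aria-expanded="false" aria-controls="nav-links">Menu</button>
    <ul id="nav-links" class="nav-links">
      <li><a href="#products">Products</a></li>
      <li><a href="#pricing">Pricing</a></li>
      <li><a href="#contact">Contact</a></li>
    </ul>
  </nav>

  <script>
    // Flip aria-expanded on click; the CSS above reads it to show or hide the links
    const toggle = document.querySelector(".nav-toggle");
    toggle.addEventListener("click", () => {
      const isOpen = toggle.getAttribute("aria-expanded") === "true";
      toggle.setAttribute("aria-expanded", String(!isOpen));
    });
  </script>
</body>
</html>
```

Driving the styles from aria-expanded keeps the visual state and the state announced to screen readers in sync.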

To improve an existing responsive layout, start by auditing your breakpoints to ensure they match your content rather than generic device widths. Many layouts use standard breakpoints (768px, 1024px) but need adjustments at other widths, where specific content wraps or overflows. For codebases with multiple stylesheets, Claude Code can systematically audit your responsive patterns and identify improvements. Ask it to "find rigid layouts and suggest flexible alternatives," and it examines grid configurations, fixed-width containers, and inflexible flexbox patterns across your project.
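
For a quick manual inventory of the breakpoints a page already uses, a temporary script along these lines could help. It is a sketch that assumes your stylesheets are same-origin; the visit helper is hypothetical, and stylesheets pulled in through @import are not followed.

```html
<script>
  window.addEventListener("load", () => {
    const counts = new Map(); // media query text -> number of @media blocks using it

    // Hypothetical helper: walk rules recursively so nested @media blocks are counted too
    function visit(rules) {
      for (const rule of rules) {
        if (rule instanceof CSSMediaRule) {
          const query = rule.media.mediaText;
          counts.set(query, (counts.get(query) ?? 0) + 1);
        }
        if (rule.cssRules) visit(rule.cssRules);
      }
    }

    for (const sheet of document.styleSheets) {
      try {
        visit(sheet.cssRules);
      } catch {
        // Reading rules from a cross-origin stylesheet throws, so skip it
        console.warn("Skipped unreadable stylesheet:", sheet.href);
      }
    }

    console.table(Object.fromEntries(counts));
  });
</script>
```

Comparing that list with the widths where content actually wraps or overflows shows which breakpoints are worth moving.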
