Building agents that reach production systems with MCP

  • Product: Claude Platform
  • Date: April 22, 2026
  • Reading time: 12 min

Agents are only as useful as the systems they can reach. Teams tend to converge on three approaches for connecting them to external systems—direct API calls, CLIs, and MCP. This post lays out where each fits, why production agents tend to land on MCP, and the patterns for building those integrations effectively.

Connecting agents to external systems

We generally see three paths for connecting agents to external systems: direct API calls, CLIs, and MCP. Each makes sense somewhere, depending on what you're building. The key distinction is whether there's a common layer between agents and services, and how far that layer reaches.

Direct API calls

The agent calls your API directly—either by writing code that issues HTTP requests inside a code-execution sandbox, or through a generic function-calling tool. This is where most teams start, and it works fine for one agent talking to one service, or a small number of integrations that don't need to be reused across agent platforms.
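
To make the function-calling variant concrete, here is a minimal sketch. The tracker URL, the payload fields, the bearer-token scheme, and the create_issue tool are all hypothetical; the point is how much of the code is specific to one service.

```python
import json
import urllib.request

# Assumption: this base URL and its /issues endpoint are hypothetical.
API_BASE = "https://tracker.example.com/v1"

# The hand-written description the model sees for this one operation.
CREATE_ISSUE_TOOL = {
    "name": "create_issue",
    "description": "Create an issue in the tracker.",
    "input_schema": {
        "type": "object",
        "properties": {"title": {"type": "string"}, "body": {"type": "string"}},
        "required": ["title"],
    },
}


def build_request(token: str, title: str, body: str = "") -> urllib.request.Request:
    """Translate tool arguments into this service's URL, auth, and payload."""
    return urllib.request.Request(
        f"{API_BASE}/issues",
        data=json.dumps({"title": title, "body": body}).encode("utf-8"),
        headers={
            "Authorization": f"Bearer {token}",
            "Content-Type": "application/json",
        },
        method="POST",
    )


def create_issue(token: str, title: str, body: str = "") -> dict:
    """Send the request and decode the JSON reply (requires a live service)."""
    with urllib.request.urlopen(build_request(token, title, body), timeout=10) as reply:
        return json.load(reply)
```

The schema, the auth header, and the URL layout all live on the agent's side, so a second agent platform would need its own copy.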

The problems appear at scale. With no common layer between agents and services, each agent–service pair becomes a bespoke integration with its own auth handling, tool descriptions, and edge cases. This is the M×N integration problem.
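
A rough count shows the gap. Assume M agent platforms, N services, and that every agent needs every service; the values M = 5 and N = 20 are purely illustrative. Pairwise integration needs one adapter per pair, while a common layer needs each side to implement the shared interface once:

$$
\underbrace{M \times N = 5 \times 20 = 100}_{\text{pairwise integrations}}
\qquad \text{vs.} \qquad
\underbrace{M + N = 5 + 20 = 25}_{\text{implementations of a common layer}}
$$

Under these assumptions, adding one more service costs M new integrations in the first model and one in the second.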

Command-line interface (CLI)

The agent runs your command-line tool in a shell. This is fast, lightweight, and builds on existing tooling. It works well in local environments and sandboxed containers, or anywhere else with a filesystem and a shell. The shell is a common layer, but a thin one.

CLIs hit hard limits on mobile, web, or cloud-hosted platforms that don't expose a container, and auth is left to the CLI's own mechanism, usually a credential file on disk. The approach is best suited to quick, permissive integrations in local environments.
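
A minimal sketch of how thin that layer is, assuming a hypothetical run_cli helper on the agent's side. It launches the process directly rather than through a shell, and the Python interpreter stands in for your command-line tool so the example runs anywhere.

```python
import subprocess
import sys


def run_cli(argv: list[str], timeout: float = 30.0) -> dict:
    """Hypothetical helper: run a command and capture what it reports back."""
    try:
        proc = subprocess.run(argv, capture_output=True, text=True, timeout=timeout)
    except FileNotFoundError:
        # The binary is missing; 127 mirrors the shell's "command not found" code.
        return {"exit_code": 127, "stdout": "", "stderr": f"{argv[0]}: not found"}
    return {"exit_code": proc.returncode, "stdout": proc.stdout, "stderr": proc.stderr}


# Assumption: the interpreter stands in for a real CLI.
result = run_cli([sys.executable, "-c", "print('3 open issues')"])
print(result["stdout"].strip())  # 3 open issues
```

The whole contract is an argument list in and text plus an exit code out. It carries no tool schema and no credentials, and it depends on the binary being installed wherever the agent runs.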

Model Context Protocol (MCP)

MCP provides the common layer as a protocol. The agent connects to a server that exposes your system's capabilities, with auth, discovery, and rich semantics standardized. One remote server reaches any compatible client (Claude, ChatGPT, Cursor, VS Code, and more), in any deployment environment.

MCP requires somewhat more upfront investment. In return, the integration is portable across clients and carries the semantics a feature-rich agent integration needs.
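
To show what standardized discovery looks like on the wire, here is a minimal sketch of a server answering the JSON-RPC methods tools/list and tools/call. The get_ticket tool and its reply are hypothetical, and initialization, transport, and auth are left out; in practice an MCP SDK would handle those parts.

```python
# Assumption: get_ticket is a hypothetical tool with a canned reply.
TOOL = {
    "name": "get_ticket",
    "description": "Look up the status of a ticket by ID.",
    "inputSchema": {
        "type": "object",
        "properties": {"ticket_id": {"type": "string"}},
        "required": ["ticket_id"],
    },
}


def get_ticket(ticket_id: str) -> str:
    return f"{ticket_id}: open"


def handle(message: dict) -> dict:
    """Answer one JSON-RPC request with a result or an error."""
    reply = {"jsonrpc": "2.0", "id": message["id"]}
    method, params = message["method"], message.get("params", {})
    if method == "tools/list":
        # Discovery: the client learns names and schemas at runtime.
        reply["result"] = {"tools": [TOOL]}
    elif method == "tools/call" and params.get("name") == TOOL["name"]:
        text = get_ticket(**params["arguments"])
        reply["result"] = {"content": [{"type": "text", "text": text}]}
    elif method == "tools/call":
        reply["error"] = {"code": -32602, "message": "Unknown tool"}
    else:
        reply["error"] = {"code": -32601, "message": "Method not found"}
    return reply


listed = handle({"jsonrpc": "2.0", "id": 1, "method": "tools/list"})
called = handle({
    "jsonrpc": "2.0",
    "id": 2,
    "method": "tools/call",
    "params": {"name": "get_ticket", "arguments": {"ticket_id": "T-1"}},
})
print(called["result"]["content"][0]["text"])  # T-1: open
```

The tool description lives with the server, so no client needs a hand-written copy of it.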

Production agents run in the cloud

Production agents increasingly run in the cloud so they can scale and operate continuously. The systems they need to reach, where your data lives, work is tracked, and infrastructure runs, are cloud-hosted too. These systems are often remote and behind auth, which is exactly where MCP provides the common layer. When they live inside a private network rather than on the public internet, MCP tunnels in Claude Managed Agents connect agents to them over an outbound-only connection, with no exposed ports or public endpoints required.
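
The general idea behind an outbound-only connection can be sketched as a reverse connection: a small connector inside the private network dials out, then serves requests that arrive over the socket it opened. This is a generic illustration, not how MCP tunnels are implemented; the function names and newline-delimited JSON framing are assumptions, and TLS, authentication, and reconnection are omitted.

```python
import json
import socket


def handle_internal(request: dict) -> dict:
    """Hypothetical stand-in for a service reachable only on the private network."""
    return {"id": request["id"], "result": f"handled {request['method']}"}


def serve_over(conn: socket.socket) -> None:
    """Answer requests on an already-open connection until the peer closes it."""
    # Assumption: one JSON message per line in each direction.
    with conn, conn.makefile("r", encoding="utf-8") as reader:
        for line in reader:
            reply = handle_internal(json.loads(line))
            conn.sendall((json.dumps(reply) + "\n").encode("utf-8"))


def run_connector(relay_host: str, relay_port: int) -> None:
    """Dial out to a relay; this side never binds or listens on a port."""
    serve_over(socket.create_connection((relay_host, relay_port)))
```

Requests flow inward, but the connection itself was initiated from inside, so the firewall only has to allow outbound traffic to the relay.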

Adoption already reflects this shift. The MCP SDKs recently surpassed 300 million downloads a month, up from 100 million at the start of the year, with strong uptake across enterprises and popular agentic platforms. Millions of people use MCP with Claude every day, and the protocol underpins much of what we've shipped recently, including Claude Cowork, Claude Managed Agents, and channels in Claude Code.

As MCP continues to support production agentic systems, we’re sharing patterns for building these integrations well: designing advanced servers, building context-efficient clients, and using skills where they complement the protocol.

Building effective MCP servers

We have over 200 MCP servers in our directory, used by millions of people every day. From working closely with enterprises and developers building on the protocol, we’ve spotted a handful of design patterns that determine how reliably agents can use a server.

Build remote servers for maximum reach

A remote server is what gives you distribution—it's the only configuration that runs across web, mobile, and cloud-hosted agents, and it's what every major client is optimized to consume. Build remote servers so agents can use your system wherever they run.
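
At its simplest, being remote means accepting JSON-RPC messages at an HTTP endpoint instead of over a local process's stdin and stdout. The sketch below uses only the standard library and answers just the ping method; the /mcp path and port are assumptions, and sessions, streaming, Origin checks, TLS, and auth are omitted, so treat it as the shape of the idea rather than a compliant transport.

```python
import json
from wsgiref.simple_server import make_server


def handle(message: dict) -> dict:
    """Transport-independent logic: reply to ping, reject everything else."""
    reply = {"jsonrpc": "2.0", "id": message["id"]}
    if message.get("method") == "ping":
        reply["result"] = {}
    else:
        reply["error"] = {"code": -32601, "message": "Method not found"}
    return reply


def app(environ, start_response):
    """WSGI wrapper: one JSON-RPC request per POST body."""
    # Assumption: the endpoint is mounted at /mcp.
    if environ["PATH_INFO"] != "/mcp" or environ["REQUEST_METHOD"] != "POST":
        start_response("404 Not Found", [("Content-Type", "text/plain")])
        return [b"not found"]
    length = int(environ.get("CONTENT_LENGTH") or 0)
    message = json.loads(environ["wsgi.input"].read(length))
    start_response("200 OK", [("Content-Type", "application/json")])
    return [json.dumps(handle(message)).encode("utf-8")]


def serve(port: int = 8000) -> None:
    """Development server bound to localhost; blocks until interrupted."""
    with make_server("127.0.0.1", port, app) as httpd:
        httpd.serve_forever()
```

Call serve() to try it locally. Once such an endpoint is deployed at a URL, a client needs network access rather than a filesystem or a shell.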

Group tools around intent, not endpoints

Fewer, well-described tools consistently outperform exhaustive API mirrors. Don't map your API endpoints to MCP tools one-to-one. Group tools around intent, so the agent can accomplish a task in a couple of calls instead of stitching many primitives together. A single create_issue_from_thread tool beats get_thread + parse_messages + create_issue + link_attachment. See writing effective tools for agents for the full pattern.
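
One way that grouping might look in code: the four primitives stay private to the server and only the intent-level tool is exposed. The function names come from the example above; their signatures, bodies, and the in-memory data are hypothetical.

```python
# Assumption: in-memory stand-ins for a chat system and an issue tracker.
THREADS = {
    "T1": [
        {"author": "ana", "text": "Export fails on large files", "file": "trace.log"},
        {"author": "raj", "text": "Seeing it too", "file": None},
    ]
}
ISSUES: list[dict] = []


def get_thread(thread_id: str) -> list[dict]:
    return THREADS[thread_id]


def parse_messages(messages: list[dict]) -> tuple[str, str, list[str]]:
    """Use the first message as the title; collect the transcript and files."""
    body = "\n".join(f"{m['author']}: {m['text']}" for m in messages)
    return messages[0]["text"], body, [m["file"] for m in messages if m["file"]]


def create_issue(title: str, body: str) -> int:
    ISSUES.append({"title": title, "body": body, "files": []})
    return len(ISSUES)  # IDs start at 1


def link_attachment(issue_id: int, name: str) -> None:
    ISSUES[issue_id - 1]["files"].append(name)


def create_issue_from_thread(thread_id: str) -> dict:
    """The only function exposed as a tool: one call, one compact result."""
    title, body, files = parse_messages(get_thread(thread_id))
    issue_id = create_issue(title, body)
    for name in files:
        link_attachment(issue_id, name)
    return {"issue_id": issue_id, "title": title, "attachments": len(files)}


summary = create_issue_from_thread("T1")
print(summary)
```

The thread contents never pass through the model's context, and the call order is fixed in code instead of being rediscovered on every run.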

Design for code orchestration when your surface is large

If your service exposes hundreds of distinct operations, as Cloudflare, AWS, and Kubernetes do, an intent-grouped toolset likely won't cover it. Instead, expose a thin tool surface that accepts code: the agent writes a short script, your server runs it in a sandbox against your API, and only the result is returned. Cloudflare's MCP server is the reference example: two tools (search and execute) cover ~2,500 endpoints in roughly 1K tokens.
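
A minimal sketch of the two-tool shape, not Cloudflare's implementation. The operation catalog, the FakeApi client, and the convention of returning a variable named result are hypothetical. Python's exec with trimmed builtins stands in for the sandbox and is not a security boundary; a real server would need proper isolation.

```python
# Assumption: a tiny hypothetical catalog; a real one may hold thousands of entries.
CATALOG = {
    "list_zones": "List DNS zones in the account",
    "list_records": "List DNS records in a zone",
    "purge_cache": "Purge cached content for a zone",
}


class FakeApi:
    """Hypothetical API client backed by canned data."""

    _records = {"a.example": ["www", "mail"], "b.example": ["www"]}

    def list_zones(self) -> list[str]:
        return list(self._records)

    def list_records(self, zone: str) -> list[str]:
        return self._records[zone]


def search(query: str) -> dict[str, str]:
    """Tool 1: return only the operations whose description matches."""
    return {k: v for k, v in CATALOG.items() if query.lower() in v.lower()}


def execute(code: str):
    """Tool 2: run the agent's script and return only its `result` variable."""
    # NOT a real sandbox: exec merely stands in for isolated execution.
    namespace = {"__builtins__": {"len": len, "sum": sum}, "api": FakeApi()}
    exec(code, namespace)
    return namespace.get("result")


script = "result = sum(len(api.list_records(z)) for z in api.list_zones())"
print(execute(script))  # 3
```

The two tool definitions stay the same size however large the catalog grows, which is where the token savings come from.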

Ship rich semantics where they help

MCP Apps, the first official protocol extension, lets a tool return an interactive interface, such as a chart, form, or dashboard, rendered inline in the chat. Servers that ship MCP Apps tend to see meaningfully higher adoption and retention than those that return text alone. Use it to put your product's UI in front of agents or end users at the moment it matters. The extension is supported in Claude.ai, Claude Cowork, and many other top AI tools.
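
As a rough sketch of the moving parts, a tool points at a UI resource and the client fetches that resource to render it. The ui:// scheme, the _meta.ui.resourceUri field, and the MIME type are assumptions based on our reading of the extension, so check them against its current spec; the tool name, HTML, and numbers are placeholders.

```python
# Assumption: URI scheme, _meta key, and MIME type should be verified against the spec.
CHART_URI = "ui://sales/chart.html"
UI_MIME_TYPE = "text/html;profile=mcp-app"

# Hypothetical tool that links itself to a UI resource.
TOOL = {
    "name": "show_sales_chart",
    "description": "Show quarterly sales as a chart.",
    "inputSchema": {"type": "object", "properties": {}},
    "_meta": {"ui": {"resourceUri": CHART_URI}},
}
RESOURCES = {CHART_URI: "<!doctype html><div id='chart'></div>"}


def read_resource(uri: str) -> dict:
    """Return the HTML a supporting client would render inline."""
    return {"contents": [{"uri": uri, "mimeType": UI_MIME_TYPE, "text": RESOURCES[uri]}]}


def show_sales_chart() -> dict:
    """Return structured data for the UI plus a plain-text equivalent."""
    sales = {"Q1": 120, "Q2": 150}  # placeholder values
    text = ", ".join(f"{quarter}: {value}" for quarter, value in sales.items())
    return {"content": [{"type": "text", "text": text}], "structuredContent": sales}


page = read_resource(TOOL["_meta"]["ui"]["resourceUri"])
```

Keeping a text version in the result means the tool is still useful in clients that don't render the interface.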

Elicitation lets your server pause in the middle of a tool call to ask the user for input. Form mode sends a simple schema that the client renders as a native form; use it to request a missing parameter, confirm a destructive action, or disambiguate options. URL mode hands the user off to a browser; use it to complete downstream OAuth, take a payment, or collect any credential that should never transit the MCP client. Both keep the user in the flow instead of sending them to a settings page. Form mode is broadly supported; URL mode is supported in Claude Code, with more clients in progress.
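
The sketch below builds one request per mode and checks the user's answer before a destructive action. The elicitation/create method, its parameter names, and the accept, decline, and cancel actions reflect our reading of the MCP spec and are worth verifying; the helper functions, messages, and URL are hypothetical.

```python
def elicit(request_id: int, params: dict) -> dict:
    """Hypothetical helper: wrap params in a server-to-client request."""
    return {
        "jsonrpc": "2.0",
        "id": request_id,
        "method": "elicitation/create",  # assumption: verify names against the spec
        "params": params,
    }


# Form mode: a flat schema the client can render as a native form.
confirm_delete = elicit(1, {
    "mode": "form",
    "message": "Delete the staging database?",
    "requestedSchema": {
        "type": "object",
        "properties": {"confirm": {"type": "boolean"}},
        "required": ["confirm"],
    },
})

# URL mode: the request carries a link, so no credential passes through the client.
connect_billing = elicit(2, {
    "mode": "url",
    "message": "Connect your billing account.",
    "url": "https://example.com/connect",  # placeholder
    "elicitationId": "connect-billing-1",  # placeholder
})


def may_delete(result: dict) -> bool:
    """Proceed only if the user submitted the form and ticked the box."""
    if result.get("action") != "accept":  # "decline" or "cancel"
        return False
    return result.get("content", {}).get("confirm") is True
```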

Lean on standardized auth

Standardized auth makes MCP practical for cloud-hosted agents. If your server requires OAuth, the latest MCP spec supports CIMD (Client ID Metadata Documents) for client registration, which gives users a fast first-time auth flow and far fewer surprise re-auth prompts. This is our recommended approach to auth. It is supported in the MCP SDKs, Claude.ai, and Claude Code, and is being broadly adopted across the industry.
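
With CIMD, the client ID is itself an HTTPS URL that serves the client's metadata, so the authorization server can fetch the document instead of registering the client ahead of time. A minimal sketch of the core checks, assuming the document has already been fetched; the URLs, client name, and accept_client helper are hypothetical, and caching and SSRF protection around the fetch are omitted.

```python
from urllib.parse import urlsplit

# Assumption: placeholder client; this JSON would be served at CLIENT_ID.
CLIENT_ID = "https://app.example.com/oauth/client-metadata.json"
DOCUMENT = {
    "client_id": CLIENT_ID,
    "client_name": "Example Agent",
    "redirect_uris": ["https://app.example.com/callback"],
}


def accept_client(client_id: str, document: dict, redirect_uri: str) -> bool:
    """Hypothetical authorization-server check for a fetched metadata document."""
    parts = urlsplit(client_id)
    if parts.scheme != "https" or not parts.path:
        return False  # the ID must be an HTTPS URL with a path
    if document.get("client_id") != client_id:
        return False  # the document must name the URL it was fetched from
    # Only redirect to an address the client has published.
    return redirect_uri in document.get("redirect_uris", [])


print(accept_client(CLIENT_ID, DOCUMENT, "https://app.example.com/callback"))  # True
```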

Once a user has authorized access, the next question is how a cloud-hosted agent holds and reuses those tokens at runtime. Vaults in Claude Managed Agents cover this: register a user's OAuth tokens once, reference the vault by ID at session creation, and the platform injects the right credentials into each MCP connection and refreshes them on your behalf. There's no secret store to build and no tokens to pass around per call.
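
The register, reference, inject, and refresh steps can be sketched as a toy in-memory model. Every name here is hypothetical and none of it is the Claude Managed Agents API; it only illustrates the work a vault takes off your hands.

```python
import time
from dataclasses import dataclass
from typing import Callable


@dataclass
class Token:
    access: str
    refresh: str
    expires_at: float  # Unix timestamp


class Vault:
    """Hypothetical per-user store mapping each MCP server URL to a token."""

    def __init__(self, refresh_fn: Callable[[Token], Token]):
        self._tokens: dict[str, Token] = {}
        self._refresh_fn = refresh_fn

    def register(self, server_url: str, token: Token) -> None:
        self._tokens[server_url] = token

    def headers_for(self, server_url: str) -> dict[str, str]:
        """Refresh an expired token, then build the header for one connection."""
        if self._tokens[server_url].expires_at <= time.time():
            self._tokens[server_url] = self._refresh_fn(self._tokens[server_url])
        return {"Authorization": f"Bearer {self._tokens[server_url].access}"}


def fake_refresh(old: Token) -> Token:
    # Assumption: stands in for an OAuth refresh-token request.
    return Token("fresh-access", old.refresh, time.time() + 3600)


vaults = {"vault-1": Vault(fake_refresh)}
vaults["vault-1"].register("https://mcp.example.com", Token("stale", "r1", 0.0))

session = {"vault_id": "vault-1"}  # the session holds an ID, never a token
headers = vaults[session["vault_id"]].headers_for("https://mcp.example.com")
print(headers)  # {'Authorization': 'Bearer fresh-access'}
```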

Making MCP clients more context-efficient

MCP standardizes how AI agents (clients) connect to and work with the tools and data sources they need (servers). The server securely exposes a range of capabilities, while the client orchestrates them and manages context. If you’re building an MCP client, keep it context-efficient through progressive disclosure: bring information into context only when the agent needs it.

Load tool definitions on demand with tool search

Tool search defers loading tool definitions into context instead of loading them all upfront. The agent searches the catalog at runtime and pulls in only the tools it needs. In our testing, tool search tends to cut tool-definition tokens by 85%+ while maintaining high selection accuracy.

Reducing context usage with tool search. Source: advanced tool use
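
A minimal client-side sketch of the idea, using plain keyword overlap as the ranking method. The catalog, the search_tools function, and the scoring are assumptions for illustration, not Claude's tool search implementation.

```python
import re

# Assumption: hypothetical catalog held by the client, outside the model's context.
CATALOG = [
    {"name": "create_issue", "description": "Open a ticket in the tracker"},
    {"name": "run_query", "description": "Run SQL against the warehouse"},
    {"name": "send_message", "description": "Post to a chat channel"},
]


def terms(text: str) -> set[str]:
    return set(re.findall(r"[a-z]+", text.lower()))


def search_tools(query: str, limit: int = 2) -> list[dict]:
    """Rank tools by words shared with the query and drop non-matches."""
    wanted = terms(query)
    scored = [(len(wanted & terms(f"{t['name']} {t['description']}")), t) for t in CATALOG]
    scored.sort(key=lambda pair: pair[0], reverse=True)
    return [tool for score, tool in scored[:limit] if score > 0]


# The model starts with only the search tool; matches are added as it asks.
in_context = ["search_tools"]
in_context += [tool["name"] for tool in search_tools("open ticket")]
print(in_context)  # ['search_tools', 'create_issue']
```

The trade-off is an extra search step before the first use of a tool, in exchange for a context cost that tracks the tools used rather than the tools available.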

Process tool results in code with programmatic tool calling

Programmatic tool calling processes tool results in a code-execution sandbox, rather than returning them raw to the model. This lets the agent loop, filter, and aggregate across calls in code, with only the final output reaching context. In our testing, this reduces token usage by roughly 37% on complex multi-step workflows.
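
As a sketch, here is the kind of script an agent might write for the sandbox when asked who exceeded a spending limit. The two tools, their data, and the limit are hypothetical; local functions stand in for calls that the client would route to MCP servers.

```python
import json

# Assumption: canned data behind two hypothetical tools.
EXPENSES = {"ana": [120, 900], "raj": [40, 60], "lee": [700, 450]}


def list_team() -> list[str]:
    return list(EXPENSES)


def get_expenses(user: str) -> list[int]:
    return EXPENSES[user]


def over_limit(limit: int) -> dict[str, int]:
    """Loop, aggregate, and filter in code; raw line items stay in the sandbox."""
    totals = {user: sum(get_expenses(user)) for user in list_team()}
    return {user: total for user, total in totals.items() if total > limit}


# Only this final output would be returned to the model.
output = json.dumps(over_limit(1000))
print(output)  # {"ana": 1020, "lee": 1150}
```

Four tool calls happen inside the script, but the model reads one short line.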

These patterns compose naturally across multiple servers, yielding leaner context, fewer round-trips, and faster responses. See advanced tool use for the full breakdown.

Pairing MCP servers with skills

Skills and MCP are complementary. MCP gives an agent access to tools and data from external systems, while skills teach it the procedures for using those tools to accomplish real work. The most capable agents use both, and skills help MCP servers scale beyond a handful of connections. There are two general patterns for combining them:

Bundle skills and MCP servers as a plugin

Plugins for Claude let developers bundle skills, MCP servers, hooks, LSP servers, and specialized subagents into one easily consumable package. This is the best way to unify multiple context providers with minimal friction.

Combining MCP servers with skills lets Claude act more like a domain specialist: MCP supplies the tools, and skills let Claude orchestrate workflows end to end. For an example, see our data plugin for Cowork, which consists of 10 skills and 8 MCP servers for apps like Snowflake, Databricks, BigQuery, and Hex.

Combining skills with MCP. Source: Extending Claude’s capabilities with skills and MCP servers
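
A minimal sketch of such a bundle: one manifest, one MCP server entry, and one skill. The file layout and field names assume Claude Code's plugin conventions and are worth checking against the current docs; the plugin name, server URL, and skill text are hypothetical.

```python
import json
import tempfile
from pathlib import Path

# Hypothetical skill: the procedure for using the server's tools well.
SKILL = """---
name: weekly-report
description: Build the weekly sales report from the warehouse.
---
1. Query last week's orders through the warehouse server.
2. Compare totals with the previous week and flag large changes.
"""


def write_plugin(root: Path) -> list[str]:
    """Write the plugin files under root and return their relative paths."""
    # Assumption: paths and keys follow Claude Code's plugin layout.
    server = {"type": "http", "url": "https://mcp.example.com/mcp"}  # placeholder URL
    files = {
        ".claude-plugin/plugin.json": json.dumps({"name": "sales-data"}, indent=2),
        ".mcp.json": json.dumps({"mcpServers": {"warehouse": server}}, indent=2),
        "skills/weekly-report/SKILL.md": SKILL,
    }
    for relative, text in files.items():
        path = root / relative
        path.parent.mkdir(parents=True, exist_ok=True)
        path.write_text(text, encoding="utf-8")
    return sorted(files)


with tempfile.TemporaryDirectory() as tmp:
    written = write_plugin(Path(tmp))
print("\n".join(written))
```

Because the connection and the playbook ship in one directory, a single install gives the agent both.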

Distribute skills from an MCP server

It's increasingly common for providers to publish a skill alongside their MCP server, so the agent gets both the raw capabilities and an opinionated playbook for using them well. Canva, Notion, Sentry, and others do this today in Claude, listing the skill next to their connector in our web directory.

To make that pairing portable across every client, the MCP community is working on an extension for delivering skills directly from servers. The client would then inherit the relevant expertise automatically, versioned with the API it depends on. We expect this pattern to see broad adoption as the extension stabilizes.

The compounding layer

We opened with three paths for connecting agents to external systems. In practice, mature integrations will ship all three: the API as the foundation, a CLI for local-first environments, and MCP for cloud-based agents.

As production agents move to the cloud, MCP becomes the critical layer, and it’s the one that compounds. Today, a remote server reaches every compatible client across any deployment environment, with auth, interactivity, and rich semantics handled by the protocol. As more clients adopt the spec and more extensions land in it, that same server gets more capable without you shipping anything new.

When building an integration, if your goal is to have production agents in the cloud reach your system, build an MCP server and make it excellent using the patterns above. Every integration built on MCP strengthens the ecosystem: fewer edge cases to solve alone, fewer bespoke integrations to maintain.

Acknowledgements

Thanks to Den Delimarsky, David Soria Parra, Henry Shi, Felix Rieseberg, Conor Kelly, Molly Vorwerck, Andy Schumeister, Kevin Garcia, Amie Rotherham, Matt Samuels, Angela Jiang, Katelyn Lesse, AJ Rebeiro and Jess Yan for their contributions to this blog.
