Building agents: When to fold subagents into your main agent loop

When building agents in Claude Platform, replacing some subagents with progressively disclosed context and tools can improve quality while reducing cost and latency. Here’s when and how to migrate.

  • Product: Claude Platform
  • Author: Diane Sarkis
  • Date: October 22, 2026
  • Reading time: 18 min

If you’ve built an agent in Claude Platform that includes multiple subagents, our migration kit can help you see which ones may make sense to fold into the main agent loop. It runs a guided workflow to identify your patterns, evaluate alternatives, and verify the best approach. It also includes a demo you can try on a mock system before running it on your own agent.

Subagents (agents with their own context window, tools, and instructions, orchestrated by a coordinator) are a core component of agent design. They are effective for verification, parallel work, and modular permissioning. We use them in many of the agents we build on Claude Platform, such as our multi-agent research system.

Recently, however, the Applied AI team has seen a pattern: enterprise agent deployments often benefit from folding routers, planners, and domain subagents into the main agent loop. In our comparisons across several enterprise deployments, a single agent with skills frequently outperformed both the one-prompt-for-everything design and the subagent design on quality, often at lower cost and latency per task.

For example, one company found that the dozen specialist subagents inside its customer-facing agent made it difficult to maintain a consistent, on-brand experience and added latency that hurt the user experience.

We also often see proposed agent designs that follow a familiar progression: an intent classifier, a fixed multi-step reasoning pipeline, user-segment buckets, separate recommendation branches, and a multi-agent orchestrator on top.

In these cases, the feedback is often the same: most of this structure does work the model can now handle on its own, and one clear system prompt, 4-5 thin data tools, and firm output guardrails would cover most of the use case.

[Figure: subagent design]

To be clear, subagents still have their place, including at the research frontier. Use them when:

  • A single agent loop hits measurable performance degradation from context bloat, or
  • Multiple tasks need to be tackled in parallel with fresh context windows that can be discarded once the task is done, or
  • A single agent struggles to select appropriate tools or there are conflicting instructions in the system prompt.
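
The second condition is the easiest to see in code. Here is a minimal sketch, assuming a hypothetical run_subagent function that stands in for a nested model loop. Each task fills its own context, and only a one-line result reaches the main agent.

```python
from concurrent.futures import ThreadPoolExecutor


def run_subagent(task: str) -> str:
    """Hypothetical subagent: works in a private context, returns a short result."""
    context = [f"task: {task}"]  # fresh context, never shared with other tasks
    # Stand-in for the many raw tool results a real subagent would collect.
    context += [f"raw result {i} for {task}" for i in range(50)]
    return f"{task}: reviewed {len(context) - 1} results"  # context is discarded here


def fan_out(tasks: list[str], main_context: list[str]) -> None:
    """Run independent tasks in parallel and keep only their summaries."""
    with ThreadPoolExecutor() as pool:
        main_context.extend(pool.map(run_subagent, tasks))  # map keeps task order


main_context = ["user: compare three vendors"]
fan_out(["vendor A", "vendor B", "vendor C"], main_context)
print(len(main_context))  # 4
```

This pays off because the tasks need nothing from each other and the raw results are safe to throw away.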

But too often we see enterprises give each team or problem type its own subagent, with the agent architecture becoming a copy of their org chart (Conway’s law at work).

This post explains when to consider folding subagents into your main agent loop and shares best practices we’ve learned from building agents in large organizations.

Agent-building failure modes for large organizations

Companies often want to build an agent that unites multiple products and capabilities into a single customer interface.

Typically, each capability is owned by a separate team, so companies start by letting each team build its own agent and then have a central platform team build an orchestrator on top. This can take several forms, including an orchestrator-subagent setup or a single agent that calls other agents exposed as MCP tools.

This looks like the simplest solution but introduces immediate complexity around:

  • Context management: You need to decide what context is exchanged between agents and often lose details in the back and forth.
  • Subagent sprawl: Every team ships its own subagent, so companies end up with hundreds of overlapping subagents with no enforced standards and no specific owner.
  • The Frankenprompt: Every team adds a sentence to the system prompt, resulting in conflicting rules and no consistent voice.
  • Unvetted, overly localized evals: Every team adds evals tuned to its own subtask. No one owns or maintains the whole set, and leadership makes decisions based on watered-down, local scores.
  • Latency: Multi-agent architectural complexity adds latency. One customer that evaluated its multi-agent harness against a single agent loop found the single loop ran roughly 2x faster.

Using an agent loop with progressive disclosure

The orchestrator-subagent design described above is a reasonable way to coordinate specialists built across teams, but it is often more effective to progressively disclose context via skills and tools via tool search. In other words, the agent sees short descriptions of the skills and tools and loads them in full only when needed.
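
A minimal sketch of the idea follows. The skill names, tool definitions, load_skill, and search_tools are all hypothetical, and keyword matching stands in for real tool search; this is not the platform's implementation. Only the one-line skill descriptions go into the prompt up front.

```python
# Hypothetical skill library: name -> (short description, full instructions).
SKILLS = {
    "refunds": ("Handle refund requests.",
                "1. Look up the order. 2. Check the return window. 3. Refund or decline."),
    "shipping": ("Answer delivery questions.",
                 "1. Look up the order. 2. Fetch tracking. 3. Report the delivery date."),
}

# Hypothetical deferred tools, kept out of context until a search finds them.
ORDER_ARGS = {"type": "object", "properties": {"order_id": {"type": "string"}}}
DEFERRED_TOOLS = [
    {"name": "get_tracking", "input_schema": ORDER_ARGS,
     "description": "Fetch tracking and the delivery date for an order"},
    {"name": "issue_refund", "input_schema": ORDER_ARGS,
     "description": "Issue a refund for an order"},
]


def build_system_prompt() -> str:
    """Include only the one-line description of each skill."""
    lines = ["Call load_skill(name) before using a skill. Available skills:"]
    lines += [f"- {name}: {desc}" for name, (desc, _) in SKILLS.items()]
    return "\n".join(lines)


def load_skill(name: str) -> str:
    """Tool the model calls to pull a skill's full instructions into context."""
    if name not in SKILLS:
        return f"Unknown skill '{name}'. Options: {', '.join(SKILLS)}"
    return SKILLS[name][1]


def search_tools(query: str) -> list[dict]:
    """Return full definitions whose description contains any query word."""
    words = query.lower().split()
    return [tool for tool in DEFERRED_TOOLS
            if any(word in tool["description"].lower() for word in words)]


print([tool["name"] for tool in search_tools("delivery date")])  # ['get_tracking']
```

Adding a skill costs one line of prompt, so the short descriptions have to be precise enough for the model to know when to load more.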

There are three reasons why this approach can make sense:

  • Shared context produces better answers: for longer-running agents, we want the context from several different tasks to sit in the main context window. An agent that has seen the result of each earlier step can connect them, which leads to richer outputs and better insights than a set of summaries handed back by subagents. It also means fewer context windows and fewer lossy handoffs.
  • Progressive disclosure prevents context bloat: this technique lets teams build single agents that handle a wide variety of tasks without loading all of the context into one long system prompt up front. This removes the main reason teams previously split work across subagents. In fact, we reduced Claude Code’s system prompt for more advanced models by over 80%, partly by progressively disclosing skills and tools.
  • Models are more capable: starting with Opus 4.5, models could manage far more in a single loop than most teams expected. You cannot turn off thinking on Opus 5.5 or Fable 5.1, and recent models increasingly narrate their progress and check their work as they go, which makes some harness elements redundant. Each new model lets you move more of the decision-making out of the harness and into the model itself. A simpler loop is also easier to move to the next model; in migrations we have helped customers with, rigid multi-agent structures were often what stopped the new model from doing more of the work.

The single agent loop design requires discipline: a carefully managed system prompt, skill and tool descriptions that trigger at the right times, and deliberate handling of context windows, memory, and note-taking. The sections below go deeper into migration and design considerations.

One central team should own end-to-end quality and the system prompt, vetting every new tool and eval before it ships. Keeping that central team small helps iteration move quickly and lowers coordination cost across a large org.

If you go the multi-agent route, start with the simplest pattern that could work (generator-verifier, orchestrator-subagent, or another). Draw the boundaries by context: give each subagent a piece of work that needs little from the rest of the system and have it hand back a compact result (good candidates are independent research paths, separate components with clean interfaces, or black-box verification). When agents are split by problem type instead, they play a "telephone game," passing information back and forth and losing fidelity with each handoff.

[Figure: subagents split by problem]
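
As one example of dividing by context, here is a sketch of the generator-verifier pattern. Both generate and verify are hypothetical stand-ins for model calls, and substring matching replaces a real verifier's judgment. The verifier sees only the draft and the requirements, and it hands back a compact verdict.

```python
from dataclasses import dataclass
from typing import Optional


@dataclass
class Verdict:
    passed: bool
    feedback: str  # compact result, not a transcript


def verify(draft: str, requirements: list[str]) -> Verdict:
    """Hypothetical black-box verifier: needs nothing beyond its two arguments."""
    missing = [r for r in requirements if r not in draft.lower()]
    return Verdict(not missing, ("Missing: " + ", ".join(missing)) if missing else "ok")


def generate(task: str, feedback: str) -> str:
    """Scripted stand-in for the main agent: ignores the task, reacts to feedback."""
    draft = "Your order ships Monday."
    if "tracking number" in feedback:
        draft += " Your tracking number is in your confirmation email."
    return draft


def generate_and_verify(task: str, requirements: list[str],
                        max_rounds: int = 3) -> Optional[str]:
    feedback = ""
    for _ in range(max_rounds):  # assumed retry limit
        draft = generate(task, feedback)
        verdict = verify(draft, requirements)
        if verdict.passed:
            return draft
        feedback = verdict.feedback
    return None  # let the caller escalate instead of shipping a failing draft


print(generate_and_verify("When does my order ship?", ["monday", "tracking number"]))
```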

How to fold subagents into the main agent loop

Many teams already have an orchestrator and a set of specialist agents in production. Here is the single-loop design we'd suggest working toward:

  • One model and one context window running an open-ended tool loop, with limits (turn and cost budgets, write gates) set in the harness.
  • Each turn, the model emits a batch of tool calls. The harness runs them in parallel and returns raw results to the same model, which decides the next step: another batch, a question to the user, or an answer.
  • The loop stops when the model answers or hits a budget. A goal or verifier check can optionally run after the answer.
  • The model writes its plan in context on the first turn and revises it as results arrive. This is the main change from the orchestrator-and-specialists setup: the model that writes the plan is also the one carrying it out, so it can change the plan partway through the task.
  • Context still gets loaded, but the agent manages it itself:
    • A code step that rewrites the plan from a catalog of rules is no longer needed, since the model decides each step.
    • Ordering and domain procedure move into skills.
    • Hard limits (validation, approval gates) and anything else that comes up mid-conversation (e.g. memory lookup) move into the tools.
    • Code can still be used to load anything cheap and almost always relevant (e.g. an entity resolution step), and to handle any mechanical parts (payload construction, stream parsing, resuming a clarification) inside tools the loop calls.
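
The design above can be sketched as follows. The tools, the budget values, the message format, and fake_model are all assumptions for illustration; a real harness would call the model API where fake_model appears and follow its message format.

```python
from concurrent.futures import ThreadPoolExecutor

MAX_TURNS, MAX_COST = 8, 1.00  # assumed budgets, set in the harness

# Hypothetical tools returning placeholder data.
TOOLS = {
    "get_order": lambda order_id: {"status": "shipped"},
    "get_tracking": lambda order_id: {"eta": "Monday"},
    "cancel_order": lambda order_id: {"cancelled": order_id},
}
WRITE_TOOLS = {"cancel_order"}


def run_tool(call, approve):
    """Apply the write gate, then return the raw result (or error) to the model."""
    if call["name"] in WRITE_TOOLS and not approve(call):
        return "Refused: this action needs approval."
    try:
        return TOOLS[call["name"]](**call["args"])
    except Exception as exc:  # surface errors as text so the model can recover
        return f"Error: {exc!r}"


def agent_loop(model, user_message, approve):
    context = [{"role": "user", "content": user_message}]  # one context window
    cost = 0.0
    with ThreadPoolExecutor() as pool:
        for _ in range(MAX_TURNS):
            step = model(context)
            cost += step["cost"]
            context.append({"role": "assistant", "content": step})
            if not step["tool_calls"]:
                return step["text"]  # an answer or a question for the user
            if cost >= MAX_COST:
                break
            # Run the whole batch in parallel and keep the raw results.
            results = list(pool.map(lambda c: run_tool(c, approve), step["tool_calls"]))
            context.append({"role": "tool", "content": results})
    return "Stopped: budget reached."


def fake_model(context):
    """Scripted stand-in: plan and batch two calls, then answer from the results."""
    if context[-1]["role"] == "user":
        calls = [{"name": name, "args": {"order_id": "A1"}}
                 for name in ("get_order", "get_tracking")]
        return {"text": "Plan: check order and tracking.", "cost": 0.01, "tool_calls": calls}
    order, tracking = context[-1]["content"]
    answer = f"Order {order['status']}, arriving {tracking['eta']}."
    return {"text": answer, "cost": 0.01, "tool_calls": []}


print(agent_loop(fake_model, "Where is order A1?", approve=lambda call: False))
# Order shipped, arriving Monday.
```

The harness contains no routing or planning logic. It only enforces limits and executes whatever the model asks for.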

This single-loop design also supports the end state many teams are working toward (an agent that understands a user's high-level goals and acts on their behalf), since it keeps everything the agent has learned in one context.

The suggestions below show how a team can move from a multi-agent system to a single agent loop in stages, and how several teams can keep contributing to that agent along the way.

Task-completion evals

The first step is to create an eval set that tells you whether to fold a subagent into the main agent loop. The structure we’ve seen work is one shared end-to-end set owned by a central team, plus smaller eval sets that each skill's owning team ships with that skill. Even 10 golden examples are enough to start.

Grading the agent's final message against a rubric is a good starting point for tracking answer quality. While you still have an orchestrator, you should also track routing accuracy (did it pick the right subagent?). Once a subagent is folded in, check instead whether the agent loaded the right skill or called the right tool. Over time, work toward task-completion evals, because whether the task actually got done matters most when comparing architectures.
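
A minimal grader covering all three signals might look like this. The Case and Trace shapes are assumptions, and substring matching stands in for a real rubric grader. The routes field can hold the subagents picked before a fold, or the skills loaded and tools called after it.

```python
from dataclasses import dataclass


@dataclass
class Case:  # hypothetical golden example
    rubric: list[str]     # lowercase phrases the answer should contain
    expected_route: str   # subagent, skill, or tool that should be used
    expected_state: dict  # what the system should look like afterward


@dataclass
class Trace:  # hypothetical record of one agent run
    final_message: str
    routes: list[str]
    final_state: dict


def grade(case: Case, trace: Trace) -> dict:
    message = trace.final_message.lower()
    hits = sum(item in message for item in case.rubric)
    return {
        "answer_quality": hits / len(case.rubric),
        "routed_correctly": case.expected_route in trace.routes,
        # Task completion checks the system state, not the wording of the reply.
        "task_completed": all(trace.final_state.get(key) == value
                              for key, value in case.expected_state.items()),
    }


case = Case(["refund", "confirmation email"], "refunds", {"order_A1": "refunded"})
trace = Trace("Your refund is on its way.", ["refunds"], {"order_A1": "open"})
print(grade(case, trace))
# {'answer_quality': 0.5, 'routed_correctly': True, 'task_completed': False}
```

In this made-up run the reply sounds right and the routing is correct, but the refund was never issued, and only the task-completion check flags that.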

Measuring task completion can be complex in environments where internal systems are difficult to replay and user engagement is difficult to simulate. One approach that has worked for us internally is to record timestamps on important events so they can be replayed later as targeted evals.
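
One way to use those timestamps, sketched here under the assumption that each event sets a single key to a value, is to rebuild the state as of the moment the user asked. The Event shape and the sample log are hypothetical.

```python
from dataclasses import dataclass
from datetime import datetime


@dataclass
class Event:  # hypothetical event format
    ts: datetime
    key: str
    value: str


def state_at(log: list[Event], cutoff: datetime) -> dict:
    """Replay events in time order and stop at the cutoff."""
    state = {}
    for event in sorted(log, key=lambda e: e.ts):
        if event.ts > cutoff:
            break  # hide anything that happened after the user's question
        state[event.key] = event.value
    return state


log = [
    Event(datetime(2026, 1, 5, 9), "order_A1", "placed"),
    Event(datetime(2026, 1, 8, 14), "order_A1", "delivered"),
    Event(datetime(2026, 1, 6, 11), "order_A1", "shipped"),
]
print(state_at(log, datetime(2026, 1, 7)))  # {'order_A1': 'shipped'}
```

The eval's mock tools can then read from this snapshot, so the agent under test can't see the outcome it is being graded on.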

Reducing subagents over time

Evolving toward a single agent loop means gradually turning subagents into tools and skills. You can get there by merging domain subagents, calling them as tools, or replacing them outright with skills and tools.

[Figure: folding in subagents]

Combining domain agents

Build a small end-to-end eval before the first merge. Then merge subagents that share context, starting with the most heavily used ones.

Merge specialists that chain on each other's output, touch the same data, or are often called together. For example, if a significant share of production traffic is one specialist followed by a second, that is a tightly coupled pair, which makes it a candidate to merge into one domain agent.
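
A quick way to find those pairs, assuming you can export each request as an ordered list of the specialists it called, is to measure how often one directly follows another. The traces and the 30% threshold below are placeholders.

```python
from collections import Counter


def handoff_share(traces: list[list[str]]) -> dict:
    """Fraction of requests in which specialist A is directly followed by B."""
    counts = Counter()
    for trace in traces:
        counts.update(set(zip(trace, trace[1:])))  # count each pair once per request
    return {pair: n / len(traces) for pair, n in counts.items()}


def merge_candidates(traces: list[list[str]], threshold: float = 0.3) -> list:
    """Pairs at or above the (assumed) threshold, most frequent first."""
    shares = handoff_share(traces)
    pairs = [p for p, share in shares.items() if share >= threshold and p[0] != p[1]]
    return sorted(pairs, key=shares.get, reverse=True)


traces = [  # hypothetical production traffic
    ["orders", "shipping"],
    ["orders", "shipping", "billing"],
    ["billing"],
    ["orders", "billing"],
]
print(merge_candidates(traces))  # [('orders', 'shipping')]
```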

Subagents called as tools

When one of the three conditions above applies and you keep a subagent, it can be effective to have the main agent call it as a tool, so the main agent continues to hold the conversation with the user.

We’d only recommend a full handoff, where the subagent takes over the conversation, when it needs to talk to the user directly. Everything else can be a skill plus tools in the main loop.

Calling subagents as tools lets you define a shared response schema for them, have the main agent verify their conclusions against real data, and trim the input to any final synthesis step. It is a good first step because you don’t need to rewrite the subagents. It also gives you a baseline on the task-completion eval before you decide to fold any subagents into the main agent.

However, some failure modes will remain:

  • Each specialist has its own prompt, context, owner team, and evals
  • Each call still hands back a lossy summary
  • Every call is a nested model loop that adds latency
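
With those limits in mind, here is a rough sketch of the pattern. The response schema, the scripted shipping specialist, the order data, and both tool functions are hypothetical. Listing checkable claims next to the conclusion gives the main agent something concrete to verify.

```python
from dataclasses import asdict, dataclass


@dataclass
class SubagentResponse:  # assumed schema shared by every subagent
    conclusion: str
    order_id: str
    claims: dict  # facts the conclusion depends on


ORDERS = {"A1": {"status": "shipped", "eta": "Monday"}}  # placeholder source of truth


def shipping_subagent(request: str) -> SubagentResponse:
    """Scripted stand-in for a nested model loop, with one wrong claim."""
    return SubagentResponse("Order A1 arrives Friday.", "A1",
                            {"status": "shipped", "eta": "Friday"})


SUBAGENTS = {"shipping": shipping_subagent}


def ask_subagent(name: str, request: str) -> dict:
    """Tool: run a subagent and return only its compact, structured response."""
    return asdict(SUBAGENTS[name](request))


def check_claims(order_id: str, claims: dict) -> list[str]:
    """Tool: list the claims that disagree with live data."""
    record = ORDERS.get(order_id, {})
    return [key for key, value in claims.items() if record.get(key) != value]


response = ask_subagent("shipping", "When does order A1 arrive?")
print(check_claims(response["order_id"], response["claims"]))  # ['eta']
```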

Folding subagents into the main agent via skills and tools

Fold subagents into the main agent one at a time by turning each one’s prompts into skills and its API calls into MCP tools. Compare eval performance with and without the subagent, then decide which version to keep.

When you compare, don’t stop at the final score; look at which tasks flipped. When we tested this on a sample support agent, folding one subagent into another lowered latency but also broke a task that had been passing. The main agent now held the order lookup tool and answered on its own, without asking the shipping specialist for the delivery date.

Before each change, make sure your eval has a task for every chain of agents that runs together in production and for every rule the agent must not break. Run each task more than once: the break described above showed up in only one run out of two.
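
A small comparison script makes flips visible. This sketch assumes a task passes only if every run passes; the task names and results are made up.

```python
def compare(kept: dict, folded: dict) -> dict:
    """Each input maps a task name to a list of pass/fail results, one per run."""
    passed_kept = {task for task, runs in kept.items() if all(runs)}
    passed_folded = {task for task, runs in folded.items() if all(runs)}
    return {
        "score_kept": len(passed_kept) / len(kept),
        "score_folded": len(passed_folded) / len(folded),
        "broke": sorted(passed_kept - passed_folded),  # passing before, failing now
        "fixed": sorted(passed_folded - passed_kept),  # failing before, passing now
    }


# Hypothetical results, two runs per task.
kept = {"order_status": [True, True], "delivery_date": [True, True],
        "refund": [False, False]}
folded = {"order_status": [True, True], "delivery_date": [True, False],
          "refund": [True, True]}

report = compare(kept, folded)
print(report["broke"], report["fixed"])  # ['delivery_date'] ['refund']
```

Both versions pass two of three tasks here, so the aggregate score alone would hide the intermittent regression.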

How several teams can contribute to a single agent

The agent can draw domain reasoning from knowledge bases, skills, and MCP tools. Individual teams can shift their ownership from agents to skills and tools, while one small central team keeps ownership of the system prompt and end-to-end quality, including vetting new skills, tools, and evals before they ship.

MCP tools

Tools are the right fit when the agent needs to take an action, read live data from a system, or return a result in a fixed shape. You can also use tools to keep calling subagents while you migrate. We recommend grouping tools by user intent (not one tool per API), because tool choice tends to degrade once you exceed 30-50 tool definitions in the system prompt.
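
For instance, one intent-level tool can wrap two backend calls, as in this sketch. The tool name, both backend functions, and their data are hypothetical.

```python
# Hypothetical internal APIs. The model never sees these directly.
def _orders_api(order_id: str) -> dict:
    return {"status": "shipped", "tracking_id": "T-9"}


def _carrier_api(tracking_id: str) -> dict:
    return {"eta": "Monday"}


# One definition for the user's intent instead of one per API.
WHERE_IS_MY_ORDER = {
    "name": "where_is_my_order",
    "description": "Get an order's status and, once shipped, its delivery date.",
    "input_schema": {
        "type": "object",
        "properties": {"order_id": {"type": "string"}},
        "required": ["order_id"],
    },
}


def where_is_my_order(order_id: str) -> dict:
    """Chain the backend calls and return a fixed-shape result."""
    order = _orders_api(order_id)
    eta = None
    if order["status"] == "shipped":  # only shipped orders have carrier data
        eta = _carrier_api(order["tracking_id"])["eta"]
    return {"order_id": order_id, "status": order["status"], "eta": eta}


print(where_is_my_order("A1"))  # {'order_id': 'A1', 'status': 'shipped', 'eta': 'Monday'}
```

Besides shrinking the tool list, this keeps the model from reporting an order's status while skipping the delivery date lookup.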

Use tool search with deferred loading, limit hard preconditions, and move any needed ones into the tools. For example, if Y needs X's output, Y's tool checks for it and returns an instruction the model can act on. Per-user permissions work the same way. Each tool checks what the calling user may see or do and returns a plain refusal the model can read, so one loop can serve users with different access without a separate agent per permission level.
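
Here is a minimal sketch of both checks inside one tool. The Session object, the permission string, and the tool names are assumptions; the harness, not the model, would supply the session.

```python
from dataclasses import dataclass, field


@dataclass
class Session:  # hypothetical per-user state, injected by the harness
    permissions: set[str]
    looked_up: set[str] = field(default_factory=set)


def lookup_order(session: Session, order_id: str) -> str:
    """Tool X: read the order and record that the lookup happened."""
    session.looked_up.add(order_id)
    return f"Order {order_id} is eligible for a refund."  # placeholder data


def issue_refund(session: Session, order_id: str) -> str:
    """Tool Y: enforce its own permission and precondition."""
    if "refunds:write" not in session.permissions:
        return "Refused: this user is not allowed to issue refunds."
    if order_id not in session.looked_up:
        return f"Call lookup_order for {order_id} first, then retry."
    return f"Refund issued for {order_id}."


session = Session(permissions={"refunds:write"})
print(issue_refund(session, "A1"))  # Call lookup_order for A1 first, then retry.
lookup_order(session, "A1")
print(issue_refund(session, "A1"))  # Refund issued for A1.
```

Returning plain text rather than raising an exception lets the model correct course or explain the refusal to the user.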

Skills

Skills are the right fit when the agent needs to know how a team does work, like the steps, rules, and judgment calls a specialist subagent's prompt used to hold.

Our approach to growing skill libraries is to give the maintenance work back to the people writing the skills. Claude can do the heavy lifting with skills that can build, test, and prune other skills.

To prevent skill sprawl, give each team a directly responsible individual (DRI) who owns its skills and makes sure they are well crafted, distinct, and shipped with appropriate evals. Two commands help with this upkeep:

  • /skill-creator allows you to author new skills that start well-formed, and audit existing ones to trim, deduplicate, and restructure them.
  • /skill-doctor allows you to see what each skill in your library costs and how often it’s actually used, and delete dead weight.
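
A simple pre-ship check can complement these commands by enforcing ownership, evals, and distinct descriptions. This sketch is not how either command works: the metadata fields and the 0.6 threshold are assumptions, and word overlap (Jaccard similarity) is a rough proxy for distinctness.

```python
from itertools import combinations


def overlap(a: str, b: str) -> float:
    """Jaccard similarity between the word sets of two descriptions."""
    words_a, words_b = set(a.lower().split()), set(b.lower().split())
    union = words_a | words_b
    return len(words_a & words_b) / len(union) if union else 0.0


def lint_skills(skills: dict, max_overlap: float = 0.6) -> list[str]:
    problems = []
    for name, meta in skills.items():
        if not meta["owner"]:
            problems.append(f"{name}: no owner")
        if meta["eval_count"] == 0:
            problems.append(f"{name}: no evals")
    # Similar descriptions make it harder for the model to load the right skill.
    for a, b in combinations(skills, 2):
        if overlap(skills[a]["description"], skills[b]["description"]) > max_overlap:
            problems.append(f"{a}/{b}: descriptions overlap")
    return problems


skills = {  # hypothetical skill metadata
    "refunds": {"owner": "payments", "eval_count": 3,
                "description": "Handle customer refund requests"},
    "returns": {"owner": "", "eval_count": 0,
                "description": "Handle customer return and refund requests"},
}
print(lint_skills(skills))
# ['returns: no owner', 'returns: no evals', 'refunds/returns: descriptions overlap']
```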

Knowledge bases

Knowledge bases are the right fit for reference material the agent only needs some of the time. Facts and reference material (policies, metric definitions, product specs) can sit behind a search or lookup tool the model calls, or ship as reference files inside a skill. Avoid having code retrieve and paste this context into prompts.
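
A minimal lookup tool might look like the following. The documents are placeholders, search_knowledge is a hypothetical name, and keyword overlap stands in for whatever search backend you already run.

```python
import re

DOCS = {  # placeholder reference material
    "return policy": "The return window is 30 days from delivery.",
    "active user metric": "A user who signed in at least once in the past week.",
}


def _tokens(text: str) -> set[str]:
    return set(re.findall(r"[a-z0-9]+", text.lower()))


def search_knowledge(query: str, limit: int = 2) -> list[dict]:
    """Tool the model calls when it decides it needs reference material."""
    wanted = _tokens(query)
    scored = [(len(wanted & _tokens(f"{title} {body}")), title)
              for title, body in DOCS.items()]
    best = sorted(scored, reverse=True)[:limit]
    # Drop documents with no matching words so irrelevant text stays out of context.
    return [{"title": title, "text": DOCS[title]} for score, title in best if score > 0]


print([hit["title"] for hit in search_knowledge("return window")])  # ['return policy']
```

Because the model chooses when to search and what to search for, requests that don't need a policy never pay for it in tokens.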

Tools to accelerate this work

We recently released a set of Claude API skills that can help with most of the work described above. Our migration kit chains them into one guided workflow for assessing multi-agent systems and moving them to a single agent loop, and it includes a demo you can try before running it on your own agent. The skills are:

  • /claude-api build-eval: can help create the first end-to-end set owned by the central team, or the small evals each team ships with its skill.
  • /claude-api prompt-audit: can flag instructions written for older models in your prompts, skills, and tool descriptions and propose fixes as a diff. This can be run on your system prompts to find any rules that were added for an earlier model and are now making the agent slower or more rigid. Each team's DRI can also run it on their own skills and tool descriptions.
  • /claude-api hillclimb: can iteratively improve an app against an existing eval. Use it for the "folded in vs kept" comparison (after folding one subagent into a skill plus tools, let it iterate on the skill and tool descriptions and see if the folded version matches or beats the subagent), and use it to tune your system prompt.
  • /claude-api cost-optimize: profiles where your calls go and proposes savings from options such as prompt caching, trimming unneeded input and output tokens, effort, and model choice, one change at a time. This can help bring cost and latency down on a given design.

As models evolve, so do our understanding of how best to use them and our guidance on best practices. That makes any one architecture less important than the principle behind it: measure, change one thing at a time, and keep what holds up.

This is one of those cases. As models get more capable and agents run longer, more of your subagents can become skills and tools. You don’t have to make that move in one step, though. Build a small end-to-end eval, fold in one subagent, and keep it as a subagent only if the folded version scores worse. Then repeat with the next one.
