Building agents with Agent Skills: Equipping agents for specialized work

Skills package domain expertise in files that agents can access and apply, turning general-purpose agents into knowledgeable specialists for real work.

  • Product: Claude Code
  • Date: January 22, 2026
  • Reading time: 15 min

Agent Skills are organized folders of instructions, scripts, and resources, built around a SKILL.md file, that agents discover and load on demand to do specialized work.

A lot has changed since late 2024. MCP became the standard for agent connectivity with rapid adoption from industry leaders and the developer community. Claude Code launched as a general-purpose coding agent. And we launched the Claude Agent SDK, which now provides a production-ready agent out of the box.

But as we've built and deployed these agents, we've kept running into the same gap: agents have intelligence and capabilities, but not always the expertise to tackle real work effectively. This led us to create Agent Skills. Skills are organized collections of files that package domain expertise (workflows, best practices, scripts) in a format agents can access and apply. They turn a capable generalist into a knowledgeable specialist.

In this post, we'll explain why we stopped building specialized agents and started building skills instead, and how this shift is changing how we think about extending agent capabilities.

The new paradigm: code is all you need

Code has become a general-purpose interface for agents, so instead of building a separate agent for every domain, we now build general agents that work through code.

We used to think agents in different domains would look very different. A coding agent, a research agent, a finance agent, and a marketing agent each seemed to need their own tools and scaffolding. The industry initially embraced this model of domain-specific agents. But as models grew more intelligent and agents more capable, we converged on a different approach.

We came to see code not just as a use case but as an interface through which agents can do almost any digital work. Claude Code is a coding agent, but it is also a general-purpose agent that happens to work through code.

Consider working with Claude Code to generate a financial report. It can call APIs for research, store data in the filesystem, analyze it with Python, and synthesize insights. All of that happens through code. The scaffolding becomes as simple as bash and a filesystem.
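As a rough illustration, here is the kind of script an agent might write for that report. It's a minimal sketch, not actual Claude Code output: fetch_revenue is a hypothetical stand-in for an API call, and the file names and revenue figures are made up.

```python
import csv
import tempfile
from pathlib import Path


def fetch_revenue():
    # Hypothetical stand-in for an API call; the figures are made up.
    return [("Q1", 100.0), ("Q2", 110.0), ("Q3", 132.0)]


def build_report(workdir):
    # Store: save the raw data to disk so later steps can reread it.
    data_file = Path(workdir) / "revenue.csv"
    with data_file.open("w", newline="") as f:
        csv.writer(f).writerows(fetch_revenue())

    # Analyze: compute quarter-over-quarter growth from the saved file.
    with data_file.open(newline="") as f:
        rows = [(quarter, float(value)) for quarter, value in csv.reader(f)]
    lines = [
        f"{quarter}: {(cur - prev) / prev:+.1%}"
        for (_, prev), (quarter, cur) in zip(rows, rows[1:])
    ]

    # Synthesize: write the findings to a report file and return its text.
    report_file = Path(workdir) / "report.txt"
    report_file.write_text("\n".join(lines))
    return report_file.read_text()


with tempfile.TemporaryDirectory() as tmp:
    report = build_report(tmp)
print(report)
# Q2: +10.0%
# Q3: +20.0%
```

Nothing here is specific to finance except the data. The same fetch, store, and analyze pattern carries over to research or marketing tasks.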

But general capability isn't the same as expertise. When we started using Claude Code for real work, a gap emerged.

The missing piece: domain expertise

General-purpose agents are missing domain expertise: they reason well through new problems, but they can lack the accumulated, organization-specific knowledge a seasoned professional brings to real work.

Ask yourself who you would want filing your taxes: a math genius figuring it out from first principles, or an experienced tax professional who has filed thousands of returns. Most people would choose the tax professional, not because they're smarter, but because they have the right expertise.

Agents today are like that math genius: brilliant at reasoning through novel situations, but short on accumulated expertise. With proper guidance they do excellent work. However, they often lack important context, can't easily absorb your organization's expertise, and don't automatically learn from repeated tasks.

Skills bridge this gap by packaging domain expertise in a format that agents can progressively access and apply.

What are Agent Skills?

Agent Skills are folders that package domain expertise and procedural knowledge (instructions, scripts, and reference files) in a format any compatible agent can discover and load when a task calls for it.

brand-style-guidelines/
├── SKILL.md
├── docs.md
├── slide-decks.md
└── apply_template.py

The simplicity of skills is deliberate. Files are a universal primitive that works with what you already have. You can version them with Git, store them in Google Drive, and share them with your team. This simplicity also means skill creation isn't limited to engineers. Product managers, analysts, and domain experts are already building skills to codify their workflows.

For the full reference, see the Agent Skills documentation.

What is a SKILL.md file?

A SKILL.md file is the one required file in every skill: YAML frontmatter with a name and description, followed by Markdown instructions the agent follows.

The frontmatter has two required fields, name and description:

  • Name: Maximum 64 characters, using lowercase letters, numbers, and hyphens only. It can't contain XML tags or the reserved words "Anthropic" or "Claude."
  • Description: Non-empty, with a maximum of 1,024 characters and no XML tags. It must say what the skill does and when to use it, because the agent matches requests against it.
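The mechanical rules above can be checked in a few lines. This is a sketch rather than an official validator: validate_frontmatter is a hypothetical helper, the XML check is a rough regex heuristic, and we assume reserved words are rejected anywhere inside the name.

```python
import re

RESERVED = ("anthropic", "claude")
# Assumption: a rough heuristic for spotting XML tags, not a real parser.
XML_TAG = re.compile(r"</?[A-Za-z][^>]*>")


def validate_frontmatter(name, description):
    """Hypothetical helper: return a list of problems (empty if none are found)."""
    errors = []
    # The character class also rules out XML tags in the name.
    if not re.fullmatch(r"[a-z0-9-]{1,64}", name):
        errors.append("name: use 1-64 lowercase letters, numbers, or hyphens")
    # Assumption: a reserved word counts even as part of a longer name.
    if any(word in name.lower() for word in RESERVED):
        errors.append("name: contains a reserved word")
    if not description.strip():
        errors.append("description: must not be empty")
    if len(description) > 1024:
        errors.append("description: longer than 1,024 characters")
    if XML_TAG.search(description):
        errors.append("description: contains an XML tag")
    return errors


print(validate_frontmatter("brand-style-guidelines", "Applies brand colors. Use for slides."))
# []
print(validate_frontmatter("claude-helper", "Formats reports."))
# ['name: contains a reserved word']
```

A check like this can't tell you whether the description explains what the skill does and when to use it. That part still needs a human read.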

The next section shows a minimal frontmatter example.

Beyond SKILL.md, the open specification defines three optional folders: scripts/ for executable code, references/ for documentation the agent loads on demand, and assets/ for templates and other resources. For the complete format, see the Agent Skills specification.
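To make the layout concrete, here's a small sketch that requires SKILL.md and lists whatever it finds in the three optional folders. The inventory function and the sample file names are hypothetical, not part of the specification.

```python
import tempfile
from pathlib import Path

OPTIONAL_FOLDERS = ("scripts", "references", "assets")


def inventory(skill_dir):
    """Hypothetical helper: map each optional folder that exists to its files."""
    root = Path(skill_dir)
    if not (root / "SKILL.md").is_file():
        raise FileNotFoundError("SKILL.md is required")
    return {
        folder: sorted(
            path.relative_to(root).as_posix()
            for path in (root / folder).rglob("*")
            if path.is_file()
        )
        for folder in OPTIONAL_FOLDERS
        if (root / folder).is_dir()
    }


with tempfile.TemporaryDirectory() as tmp:
    # Made-up skill with a script but no references/ or assets/ folder.
    (Path(tmp) / "SKILL.md").write_text("---\nname: demo\ndescription: Demo.\n---\n")
    (Path(tmp) / "scripts").mkdir()
    (Path(tmp) / "scripts" / "run.py").write_text("print('hi')\n")
    found = inventory(tmp)
print(found)
# {'scripts': ['scripts/run.py']}
```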

How do Agent Skills work? Progressive disclosure

Skills can contain extensive information. To protect the context window and keep skills composable, they use progressive disclosure: at startup, the model sees only each skill's metadata (the name and description from the YAML frontmatter).

---
name: brand-style-guidelines
description: Anthropic's official brand colors and typography…
---

If Claude determines a skill is needed, it reads the full SKILL.md file. For additional detail, skills can include a references/ directory with supporting documentation loaded only on demand.
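One way to picture the three loading stages is as three separate reads. The sketch below is not how Claude implements them: SkillLibrary and split_skill are hypothetical names, the sample skill is made up, and we assume flat "key: value" frontmatter instead of using a full YAML parser.

```python
import tempfile
from pathlib import Path


def split_skill(path):
    # Assumption: flat "key: value" frontmatter between two "---" lines.
    _, front, body = path.read_text().split("---\n", 2)
    meta = dict(line.split(": ", 1) for line in front.strip().splitlines())
    return meta, body.strip()


class SkillLibrary:
    """Hypothetical host-side loader that exposes a skill one tier at a time."""

    def __init__(self, root):
        self._dirs = {}
        self.metadata = {}
        for skill_md in sorted(Path(root).glob("*/SKILL.md")):
            meta, _ = split_skill(skill_md)
            self._dirs[meta["name"]] = skill_md.parent
            # Tier 1: keep only the name and description for the model.
            self.metadata[meta["name"]] = meta["description"]

    def instructions(self, name):
        # Tier 2: return the SKILL.md body once the skill is triggered.
        return split_skill(self._dirs[name] / "SKILL.md")[1]

    def reference(self, name, filename):
        # Tier 3: return one supporting file when the instructions call for it.
        return (self._dirs[name] / "references" / filename).read_text()


with tempfile.TemporaryDirectory() as tmp:
    skill = Path(tmp) / "status-report"  # Made-up skill for illustration.
    (skill / "references").mkdir(parents=True)
    (skill / "SKILL.md").write_text(
        "---\nname: status-report\n"
        "description: Writes weekly status reports.\n---\n"
        "Follow references/format.md.\n"
    )
    (skill / "references" / "format.md").write_text("Wins, risks, next steps.")

    library = SkillLibrary(tmp)
    tier1 = library.metadata
    tier2 = library.instructions("status-report")
    tier3 = library.reference("status-report", "format.md")

print(tier1)  # {'status-report': 'Writes weekly status reports.'}
print(tier2)  # Follow references/format.md.
print(tier3)  # Wins, risks, next steps.
```

Only the first tier is always in context. The other two stay on disk until a task needs them.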

This three-tier approach means you can equip an agent with hundreds of skills without overwhelming its context window:

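| Level              | When it loads               | Approximate token cost                                | What it contains                    |
|--------------------|-----------------------------|-------------------------------------------------------|-------------------------------------|
| Metadata           | At startup                  | About 100 tokens per skill                            | Name and description                |
| Instructions       | When the skill is triggered | Under 5k tokens                                       | The SKILL.md body                   |
| Resources and code | As needed                   | None until accessed; scripts return only their output | Reference files, scripts, templates |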
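A quick back-of-the-envelope calculation shows why this matters. It uses the approximate costs above and treats 5k tokens as a ceiling for every SKILL.md body; the counts of 200 installed and 2 triggered skills are assumptions for illustration, and reference files are ignored.

```python
METADATA_TOKENS = 100  # Approximate cost per installed skill.
BODY_TOKENS = 5_000    # Assumption: every body sits at the 5k ceiling.


def context_cost(installed, triggered):
    """Hypothetical estimate: metadata for every skill, bodies for triggered ones."""
    return installed * METADATA_TOKENS + triggered * BODY_TOKENS


progressive = context_cost(installed=200, triggered=2)  # Load bodies on demand.
eager = context_cost(installed=200, triggered=200)      # Load every body up front.
print(progressive, eager)  # 30000 1020000
```

Under these assumptions, loading on demand uses 30,000 tokens instead of roughly a million.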

Skills can include scripts as tools

Traditional tools have problems: some have poorly written instructions, the model can't always modify or extend them, and they often bloat the context window. Code, on the other hand, is self-documenting, modifiable, and doesn't need to be in context at all times.

Here's a real example: we kept seeing Claude write the same script to apply Anthropic styling to slides. So we asked Claude to save it as a tool for itself:

# anthropic/brand_styling/apply_template.py
import sys
from pptx import Presentation

if len(sys.argv) != 2:
    print("USAGE: apply_template.py <pptx>")
    sys.exit(1)

prs = Presentation(sys.argv[1])
for slide in prs.slides:
    ...

The corresponding documentation in slide-decks.md simply references this script:

## Anthropic Slide Decks
- Intro/outro slides
  - background color: `#141413`
  - foreground color: oat
- Section slides:
  - background color: `#da7857`
  - foreground color: `#141413`

Use the `./apply_template.py` script to update a pptx file in-place.
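The payoff is that the agent runs the script instead of reading it, so only the output reaches the context window. Here's a minimal sketch of that idea. The run_script helper is hypothetical, and the script it runs is a stand-in that mimics the argument check without touching a real deck.

```python
import subprocess
import sys
import tempfile
from pathlib import Path

# Stand-in script (assumption): same usage check, no real slide styling.
SCRIPT = """\
import sys
if len(sys.argv) != 2:
    print("USAGE: apply_template.py <pptx>")
    sys.exit(1)
print(f"styled {sys.argv[1]}")
"""


def run_script(script, *args):
    """Hypothetical helper: run a script and return only its exit code and stdout."""
    result = subprocess.run(
        [sys.executable, str(script), *args], capture_output=True, text=True
    )
    return result.returncode, result.stdout.strip()


with tempfile.TemporaryDirectory() as tmp:
    script = Path(tmp) / "apply_template.py"
    script.write_text(SCRIPT)
    misuse = run_script(script)
    success = run_script(script, "deck.pptx")

print(misuse)   # (1, 'USAGE: apply_template.py <pptx>')
print(success)  # (0, 'styled deck.pptx')
```

The usage message doubles as documentation: if the agent calls the script incorrectly, the output tells it how to retry.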

Agent Skills vs. MCP: what's the difference?

Agent Skills and MCP solve different problems: MCP servers connect an agent to external tools and data, while skills give it the procedural knowledge to use those connections well.

Skills and MCP servers work together naturally. A competitive analysis skill might coordinate web search, internal databases via MCP, Slack message history, and Notion pages to synthesize a comprehensive report.
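The split can be sketched in a few lines. The functions in connections are hypothetical stand-ins for tool calls, not the MCP SDK, and their results are made up. A real skill would express the procedure as Markdown instructions; here it's encoded as data so the example runs.

```python
# Access: hypothetical stand-ins for web search and MCP-backed tools.
connections = {
    "web_search": lambda company: f"{company} launched a new pricing tier",
    "internal_db": lambda company: f"3 deals lost to {company}",
    "slack": lambda company: f"sales team asked about {company} twice",
}

# Know-how (assumption): which sources to use, in what order, under what heading.
competitive_analysis = [
    ("Public signals", "web_search"),
    ("Pipeline impact", "internal_db"),
    ("Team context", "slack"),
]


def run_skill(steps, tools, company):
    # Follow the skill's order and label each tool result with its heading.
    return "\n".join(f"{heading}: {tools[tool](company)}" for heading, tool in steps)


report = run_skill(competitive_analysis, connections, "ExampleCo")
print(report)
```

Swapping a data source changes only connections, while changing the report's structure changes only the skill.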

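| Option            | What it provides                                  | When it loads                          | Context cost                               | Trade-off                                            |
|-------------------|---------------------------------------------------|----------------------------------------|--------------------------------------------|------------------------------------------------------|
| Agent Skills      | Procedural knowledge and scripts                  | On demand                              | About 100 tokens per skill until triggered | Depends on a well-written description to trigger     |
| MCP servers       | Connections to external tools and data            | When the agent calls them              | Varies                                     | Provide access, not know-how                         |
| Prompts           | Conversation-level instructions for one-off tasks | Every conversation they're included in | Always in context                          | The same guidance gets repeated across conversations |
| Traditional tools | Fixed functions                                   | Always available                       | Descriptions in context                    | The model can't always modify or extend them         |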

The skills ecosystem

The skills ecosystem has emerged quickly, and so far we've seen three major types of skills being built:

Foundational skills

These provide core capabilities everyone needs, such as working with documents, spreadsheets, and presentations. They encode best practices for generating and manipulating these files. To see what this looks like in practice, explore the foundational skills in our public repository.

Partner skills

As skills standardize how agents interact with specialized capabilities, companies are building skills to make their services agent-accessible. K-Dense, Browserbase, Notion, and many others are creating skills that integrate their services directly, extending Claude's capabilities in specific domains while maintaining the simplicity of the skills format.

Enterprise skills

Organizations build proprietary skills encoding their internal processes and domain expertise. Skills help capture the specific workflows, compliance requirements, and institutional knowledge that make an agent useful for enterprise work.

As skills adoption grows, three trends stand out: skills are getting more complex, they work alongside MCP (covered in "Agent Skills vs. MCP: what's the difference?" above), and non-developers are building them. These trends shape how we think about skill design and the tooling we're building to support skill developers.

Increasing complexity

Early skills were simple documentation references. Now we're seeing sophisticated multi-step workflows that coordinate data retrieval, complex calculations, and formatted output across multiple tools.

  • Simple: "Status report writer" (~100 lines) - Templates and formatting
  • Intermediate: "Financial model builder" (~800 lines) - Data retrieval, Excel modeling with Python
  • Complex: "RNA sequencing pipeline" (2,500+ lines) - Coordinates HISAT2, StringTie, DESeq2 analysis

Non-developer adoption

Skill creation is expanding beyond engineers to product managers, analysts, and domain experts across disciplines. They can create and test their first skill in under 30 minutes using the skill-creator tool, which guides them through the process interactively. We're working to make skill creation even more accessible, with improved tooling and templates that let anyone capture and share expertise.

The complete architecture

Putting it all together, the emerging agent architecture combines four layers:

  1. Agent loop: The core reasoning system that decides what to do next
  2. Agent runtime: Execution environment (code, filesystem)
  3. MCP servers: Connections to external tools and data sources
  4. Skills library: Domain expertise and procedural knowledge

Each layer has a clear purpose: the loop reasons, the runtime executes, MCP connects, and skills guide. This separation makes the system comprehensible and allows each piece to evolve independently.
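Here's a toy sketch of how the four layers might fit together. Every name is hypothetical: scripted_model replaces the real model with a fixed sequence of decisions, the tickets tool stands in for an MCP server, and its data is made up. A production runtime would also sandbox the code it runs.

```python
import subprocess
import sys

# Skills library: a made-up skill that supplies the output format.
skills = {"status-report": "Closed this week: {total}"}

# MCP servers: a hypothetical stand-in that returns made-up ticket counts.
tools = {"tickets": lambda: [3, 4, 5]}


def run_code(source):
    # Agent runtime: execute Python in a subprocess and return its stdout.
    result = subprocess.run(
        [sys.executable, "-c", source], capture_output=True, text=True, check=True
    )
    return result.stdout.strip()


def scripted_model(history):
    # Assumption: a fixed script in place of real model reasoning.
    if len(history) == 0:
        return "load_skill", "status-report"
    if len(history) == 1:
        return "call_tool", "tickets"
    if len(history) == 2:
        return "run_code", f"print(sum({history[1]}))"
    return "finish", history[0].format(total=history[2])


def agent_loop(model, max_steps=10):
    # Agent loop: ask for the next action, dispatch it, record the result.
    handlers = {
        "load_skill": lambda name: skills[name],
        "call_tool": lambda name: tools[name](),
        "run_code": run_code,
    }
    history = []
    for _ in range(max_steps):
        action, argument = model(history)
        if action == "finish":
            return argument
        history.append(handlers[action](argument))
    raise RuntimeError("step limit reached")


answer = agent_loop(scripted_model)
print(answer)  # Closed this week: 12
```

Registering another skill or tool means adding a dictionary entry; agent_loop and run_code stay the same.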

Consider what happens when you add a single skill to this architecture. The frontend design skill gives Claude specialized guidance on typography, color theory, and animation. Thanks to progressive disclosure, it loads only when Claude is building a web interface. Adding the capability takes one new folder, with no changes to the loop, the runtime, or the MCP servers.

Deploying skills to new verticals

This emerging pattern of general agents equipped with MCP servers and skills is already helping us deploy Claude to new verticals.

Financial Services

Just after launching skills, we enhanced Claude for the financial services sector with skills that make Claude more useful for finance professionals:

  • DCF model builder: Constructs discounted cash flow models with proper WACC calculations and sensitivity analysis
  • Comparable company analysis: Generates comps tables with relevant multiples and benchmarking
  • Earnings analysis: Processes quarterly results and creates investment update reports
  • Initiation coverage: Builds comprehensive research reports with financial models
  • Due diligence: Structures M&A analysis with standardized frameworks
  • Pitch materials: Creates client presentations following industry standards

Healthcare & Life Sciences

We've also enhanced our healthcare and life sciences offerings with skills that make Claude more useful for researchers, clinicians, and healthcare developers:

  • Bioinformatics bundles: Skills for scVI-tools and Nextflow deployments, essential for managing genomic pipelines and single-cell RNA sequencing
  • Clinical trial protocol generation: Accelerates protocol development for clinical research
  • Scientific problem selection: Helps researchers identify and frame impactful research questions
  • FHIR development: Helps developers write more accurate code for health data interoperability, connecting healthcare systems faster with fewer errors
  • Prior authorization review: Cuts administrative burden and accelerates patient access to needed care by cross-referencing coverage requirements, clinical guidelines, and patient records

Where can you use Agent Skills?

You can use Agent Skills in Claude and in any agent product that supports the open standard. More than 70 agent platforms have integrated it.

In Claude, skills are available in claude.ai, Claude Code, the Claude API, and Claude Managed Agents.

We published Agent Skills as an open standard in December 2025, and on October 22, 2026, we donated it to the Agentic AI Foundation under the Linux Foundation, where MCP also sits. We believe skills, like MCP, should be portable across tools and platforms: the same skill should work whether you're using Claude or another AI platform. As of September 2026, 1 million skills have been published, with nearly 280 million installs.

When you start using an AI agent for the first time, it should already know what you and your team care about, because skills capture and transfer that expertise. As this ecosystem grows, a skill built by someone else in the community can make your agent more useful, reliable, and capable, regardless of which AI platform it was built on.

How to create an Agent Skill

To create an Agent Skill, write a SKILL.md file with a name, a description of what the skill does and when to use it, and step-by-step instructions, then add any scripts or reference files and install the folder where your agent can find it.

  1. Identify a task you repeat.
  2. Write SKILL.md, following the field rules in "What is a SKILL.md file?" above.
  3. Add scripts and reference files that the instructions point to.
  4. Install it. In Claude Code, place the folder in ~/.claude/skills/ (personal) or .claude/skills/ (project); see Use Skills in Claude Code. In claude.ai, upload it as a zip; see how to create custom skills in claude.ai. On the API, upload it through the Skills API.
  5. Test it on real tasks, and refine the description if it doesn't trigger.
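Steps 2 through 4 can be sketched as a short script. The skill name, description, and template are made up, create_skill is a hypothetical helper, and a temporary folder stands in for your project. We assume the zip should contain the skill folder at its top level; check the claude.ai upload guide before relying on that.

```python
import shutil
import tempfile
import zipfile
from pathlib import Path


def create_skill(parent, name, description, instructions):
    """Hypothetical helper: write SKILL.md into a new folder named after the skill."""
    folder = Path(parent) / name
    folder.mkdir(parents=True)
    (folder / "SKILL.md").write_text(
        f"---\nname: {name}\ndescription: {description}\n---\n\n{instructions}\n"
    )
    return folder


with tempfile.TemporaryDirectory() as tmp:
    root = Path(tmp)

    # Step 2: write SKILL.md (made-up content).
    skill = create_skill(
        root / "src",
        "status-report-writer",
        "Writes weekly status reports. Use when asked for a team update.",
        "1. Fill in assets/template.md.\n2. Keep it under one page.",
    )

    # Step 3: add the file the instructions point to.
    (skill / "assets").mkdir()
    (skill / "assets" / "template.md").write_text("Wins:\nRisks:\nNext steps:\n")

    # Step 4, Claude Code: copy the folder into the project's .claude/skills/.
    target = root / "project" / ".claude" / "skills" / skill.name
    shutil.copytree(skill, target)
    installed = (target / "SKILL.md").is_file()

    # Step 4, claude.ai: zip it (assumption: skill folder at the top level).
    archive = shutil.make_archive(
        str(root / skill.name), "zip", root_dir=skill.parent, base_dir=skill.name
    )
    with zipfile.ZipFile(archive) as zf:
        names = zf.namelist()

print(installed)  # True
```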

The skill-creator skill in our public repository can guide you through these steps, and Skill authoring best practices covers what makes a skill work well.

Getting started

To get started with Agent Skills, pick the surface you build on (claude.ai, the Claude API, or Claude Code) and start from the resources below.

We're converging on an architecture for general agents, and skills provide a paradigm for shipping and sharing new capabilities. The real value emerges from the collective knowledge base we build together: capturing expertise, transferring it across teams, and making every agent more capable than the last.

Resources:

Acknowledgments:

Barry Zhang, Mahesh Murag, Keith Lazuka, Ryan Whitehead
