Building agents with the Claude Agent SDK

The Claude Agent SDK is a collection of tools that helps developers build powerful agents on top of Claude Code. In this article, we walk through how to get started and share our best practices.

  • Product: Claude Code, Claude Platform
  • Date: September 29, 2025
  • Reading time: 14 min

Last year, we shared lessons in building effective agents alongside our customers. Since then, we've released Claude Code, an agentic coding solution that we originally built to support developer productivity at Anthropic.

Over the past several months, Claude Code has become far more than a coding tool. At Anthropic, we’ve been using it for deep research, video creation, and note-taking, among countless other non-coding applications. In fact, it has begun to power almost all of our major agent loops.

In other words, the agent harness that powers Claude Code (the Claude Code SDK) can power many other types of agents, too. To reflect this broader vision, we're renaming the Claude Code SDK to the Claude Agent SDK.

In this post, we'll explain why we built the Claude Agent SDK, show how to build your own agents with it, and share the best practices that have emerged from our team’s own deployments.

Giving Claude a computer

The key design principle behind Claude Code is that Claude needs the same tools that programmers use every day. It needs to be able to find the appropriate files in a codebase, write and edit files, lint the code, run it, debug it, and sometimes repeat these steps until the code works.

We found that once Claude had access to the user’s computer (via the terminal), it had what it needed to write code the way programmers do.

But this access has also made Claude in Claude Code effective at non-coding tasks. With tools to run bash commands and to edit, create, and search files, Claude can read CSV files, search the web, build visualizations, interpret metrics, and do all sorts of other digital work. In short, it becomes a general-purpose agent with a computer. The key design principle behind the Claude Agent SDK is to give your agents a computer, allowing them to work like humans do.

Creating new types of agents

We believe giving Claude a computer unlocks the ability to build agents that are more effective than before. For example, with our SDK, developers can build:

  • Finance agents: Build agents that can understand your portfolio and goals, as well as help you evaluate investments by accessing external APIs, storing data and running code to make calculations.
  • Personal assistant agents: Build agents that can help you book travel and manage your calendar, as well as schedule appointments, put together briefs, and more by connecting to your internal data sources and tracking context across applications.
  • Customer support agents: Build agents that can handle highly ambiguous user requests, like customer service tickets, by collecting and reviewing user data, connecting to external APIs, messaging users back, and escalating to humans when needed.
  • Deep research agents: Build agents that can conduct comprehensive research across large document collections by searching through file systems, analyzing and synthesizing information from multiple sources, cross-referencing data across files, and generating detailed reports.

And much more. At its core, the SDK gives you the primitives to build agents for whatever workflow you're trying to automate.

Building your agent loop

In Claude Code, Claude often operates in a specific feedback loop: gather context -> take action -> verify work -> repeat.

[Figure: Agent feedback loop. Agents often operate in a specific feedback loop: gather context -> take action -> verify work -> repeat.]

This loop offers a useful way to think about other agents and the capabilities they should be given. To illustrate it, we’ll walk through how we might build an email agent with the Claude Agent SDK.
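
As a mental model, the loop fits in a few lines of Python. This is a minimal sketch, not the SDK's implementation: Verdict, run_agent_loop, max_turns, and the three stub steps are hypothetical names, and the stubs stand in for real model and tool calls.

```python
from dataclasses import dataclass
from typing import Callable


@dataclass
class Verdict:
    """Hypothetical result of the verify step."""
    ok: bool
    feedback: str = ""


def run_agent_loop(
    task: str,
    gather: Callable[[str, list[str]], str],
    act: Callable[[str, str], str],
    verify: Callable[[str], Verdict],
    max_turns: int = 5,  # assumed safety cap so the loop always ends
) -> str:
    """Gather context -> take action -> verify work -> repeat."""
    feedback: list[str] = []
    for _ in range(max_turns):
        context = gather(task, feedback)
        output = act(task, context)
        verdict = verify(output)
        if verdict.ok:
            return output
        # Failed checks become context for the next attempt.
        feedback.append(verdict.feedback)
    raise RuntimeError(f"No verified result after {max_turns} turns")


# Hypothetical stubs standing in for model and tool calls.
def gather(task: str, feedback: list[str]) -> str:
    return "\n".join(feedback)


def act(task: str, context: str) -> str:
    body = "Thanks for the update."
    return f"Hi Sam,\n{body}" if "greeting" in context else body


def verify(draft: str) -> Verdict:
    if draft.startswith("Hi "):
        return Verdict(ok=True)
    return Verdict(ok=False, feedback="Missing a greeting.")


print(run_agent_loop("Reply to Sam", gather, act, verify))
```

The first draft fails verification, the feedback flows into the next round of context, and the second draft passes.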

Gather context

When developing an agent, you want to give it more than just a prompt: it needs to be able to fetch and update its own context. Here’s how features in the SDK can help.

Agentic search and the file system

The file system represents information that could be pulled into the model's context.

When Claude encounters large files, like logs or user uploads, it decides how to load them into its context by using bash commands like grep and tail. In essence, an agent’s folder and file structure becomes a form of context engineering.

Our email agent might store previous conversations in a folder called ‘Conversations’, which it could then search for context whenever the user asks about them.
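
The sketch below shows roughly what those lookups amount to, assuming a Unix-like machine with grep and tail installed and conversations saved as plain-text files. The helper names and line limits are our own illustrative choices; in practice Claude composes these commands itself.

```python
import subprocess


def grep_conversations(
    term: str, folder: str = "Conversations", max_lines: int = 20
) -> list[str]:
    """Hypothetical helper: return matches as 'path:line:text' strings."""
    # -r recurse, -n line numbers, -i ignore case, -F literal, -H file names
    result = subprocess.run(
        ["grep", "-rniFH", "--", term, folder], capture_output=True, text=True
    )
    # grep exits with 1 when nothing matches and above 1 on a real error.
    if result.returncode > 1:
        raise RuntimeError(result.stderr.strip())
    # Cap the output (assumed limit) so one search cannot flood the context.
    return result.stdout.splitlines()[:max_lines]


def tail_file(path: str, lines: int = 20) -> str:
    """Hypothetical helper: load only the end of a long file."""
    result = subprocess.run(
        ["tail", "-n", str(lines), "--", path],
        capture_output=True, text=True, check=True,
    )
    return result.stdout
```

Because each match carries its path and line number, the agent can decide which file deserves a closer read instead of loading the whole folder.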

Semantic search

Semantic search is usually faster than agentic search, but it is less accurate, more difficult to maintain, and less transparent. It involves ‘chunking’ the relevant context, embedding these chunks as vectors, and then searching for concepts by querying those vectors. Given these limitations, we suggest starting with agentic search and adding semantic search only if you need faster results or a wider variety of matches.
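
Here is a minimal sketch of the chunk, embed, and query pipeline. To stay self-contained, it swaps the embedding model for a simple word-count vector, which matches shared words rather than meaning; a real system would call an embedding model inside embed. All function names and the chunk size are hypothetical.

```python
import math
import re
from collections import Counter


def chunk(text: str, size: int = 40) -> list[str]:
    """Split text into pieces of at most `size` words (assumed size)."""
    words = text.split()
    return [" ".join(words[i:i + size]) for i in range(0, len(words), size)]


def embed(text: str) -> Counter:
    """Stand-in for an embedding model: a sparse word-count vector."""
    return Counter(re.findall(r"[a-z0-9]+", text.lower()))


def cosine(a: Counter, b: Counter) -> float:
    """Cosine similarity; a Counter returns 0 for missing words."""
    dot = sum(count * b[word] for word, count in a.items())
    norm_a = math.sqrt(sum(v * v for v in a.values()))
    norm_b = math.sqrt(sum(v * v for v in b.values()))
    return dot / (norm_a * norm_b) if norm_a and norm_b else 0.0


def build_index(docs: list[str], size: int = 40) -> list[tuple[str, Counter]]:
    """Embed every chunk once, ahead of query time."""
    return [(piece, embed(piece)) for doc in docs for piece in chunk(doc, size)]


def search(index: list[tuple[str, Counter]], query: str, k: int = 3) -> list[str]:
    """Return the k chunks whose vectors are closest to the query vector."""
    target = embed(query)
    ranked = sorted(index, key=lambda item: cosine(target, item[1]), reverse=True)
    return [piece for piece, _ in ranked[:k]]
```

The tradeoff is visible in build_index: the work is done up front, so queries are fast, but the index has to be refreshed whenever the underlying documents change.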

Subagents

The Claude Agent SDK supports subagents by default. Subagents are useful for two main reasons. First, they enable parallelization: you can spin up multiple subagents to work on different tasks simultaneously. Second, they help manage context: each subagent uses its own isolated context window and sends only the relevant information back to the orchestrator, rather than its full context. This makes them ideal for tasks that require sifting through large amounts of information, most of which won't be useful.

When designing our email agent, we might give it a ‘search subagent’ capability. The email agent could then spin off multiple search subagents in parallel, each running a different query against the user’s email history, and have them return only the relevant excerpts rather than full email threads.
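
The fan-out pattern can be sketched with a thread pool. This is not the SDK's subagent API: search_subagent is a hypothetical keyword filter standing in for a model working in its own context window, and the sample mailbox is made up for illustration.

```python
from concurrent.futures import ThreadPoolExecutor


def search_subagent(query: str, mailbox: dict[str, str]) -> list[str]:
    """Hypothetical subagent: reads every thread, returns only matching lines."""
    needle = query.lower()
    return [
        f"{thread_id}: {line.strip()}"
        for thread_id, body in mailbox.items()
        for line in body.splitlines()
        if needle in line.lower()
    ]


def orchestrate(queries: list[str], mailbox: dict[str, str]) -> dict[str, list[str]]:
    """Run one subagent per query concurrently and collect their excerpts."""
    with ThreadPoolExecutor(max_workers=4) as pool:  # assumed worker count
        # map() yields results in the same order as the queries.
        results = pool.map(lambda q: search_subagent(q, mailbox), queries)
        return dict(zip(queries, results))


# Illustrative data only.
MAILBOX = {
    "t1": "Hi all,\nThe budget review moved to Monday.\nThanks",
    "t2": "Hello,\nYour flight is confirmed.\nSafe travels",
}
print(orchestrate(["budget", "flight"], MAILBOX))
```

The orchestrator's context grows by a few excerpts per query, while the full thread bodies stay with the subagents.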

Compaction

When agents run for long periods, context maintenance becomes critical. The Claude Agent SDK’s compact feature automatically summarizes previous messages as the conversation approaches the context limit, so your agent won’t run out of context. It is built on Claude Code’s /compact slash command.
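
The SDK handles this for you, but a rough sketch helps show the idea. Everything specific here is an assumption rather than the SDK's behavior: the four-characters-per-token estimate, the 80% trigger, the number of recent messages kept verbatim, and the summarize callback that stands in for a model call.

```python
from typing import Callable


def estimate_tokens(messages: list[str]) -> int:
    """Crude assumed heuristic: about four characters per token."""
    return sum(len(message) for message in messages) // 4


def maybe_compact(
    messages: list[str],
    summarize: Callable[[list[str]], str],  # hypothetical model call
    limit: int,
    threshold: float = 0.8,  # assumed: compact at 80% of the limit
    keep_recent: int = 2,    # assumed: newest messages kept verbatim
) -> list[str]:
    """Replace older messages with one summary as the limit approaches."""
    if estimate_tokens(messages) < limit * threshold:
        return messages
    if len(messages) <= keep_recent:
        return messages  # nothing old enough to summarize
    split = len(messages) - keep_recent
    summary = summarize(messages[:split])
    return [f"Summary of earlier messages: {summary}"] + messages[split:]
```

Triggering below the hard limit leaves room for the summarization request and the agent's next step.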

Take action

Once you’ve gathered context, you’ll want to give your agent flexible ways of taking action.

Tools

Tools are the primary building blocks of execution for your agent. Because they are prominent in Claude's context window, they are the first actions Claude will consider when deciding how to complete a task. This means you should be deliberate about designing your tools to maximize context efficiency. You can find more best practices in our blog post, Writing effective tools for agents – with agents.

As such, your tools should represent the primary actions you want your agent to take. Learn how to make custom tools in the Claude Agent SDK.

For our email agent, we might define tools like “fetchInbox” or “searchEmails” as the agent’s primary, most frequent actions.
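
One way to picture those two tools is a name, a description, a JSON Schema for the inputs, and a handler. This sketch uses a plain dictionary instead of the SDK's custom tool API; the parameters, the preview length, and the sample inbox are all hypothetical.

```python
import json

# Illustrative data only.
INBOX = [
    {"id": 1, "sender": "sam@example.com", "subject": "Invoice", "body": "Payment is due Friday."},
    {"id": 2, "sender": "ana@example.com", "subject": "Lunch", "body": "Are you free on Tuesday?"},
]


def preview(message: dict) -> dict:
    """Trim the body (assumed 80 characters) to keep results context-efficient."""
    return {**message, "body": message["body"][:80]}


def fetch_inbox(limit: int = 10) -> list[dict]:
    return [preview(m) for m in INBOX[:limit]]


def search_emails(query: str, limit: int = 5) -> list[dict]:
    needle = query.lower()
    hits = [m for m in INBOX if needle in f"{m['subject']} {m['body']}".lower()]
    return [preview(m) for m in hits[:limit]]


# Hypothetical registry: the model sees the description and schema, not the handler.
TOOLS = {
    "fetchInbox": {
        "description": "List inbox messages with short body previews.",
        "input_schema": {
            "type": "object",
            "properties": {"limit": {"type": "integer"}},
        },
        "handler": fetch_inbox,
    },
    "searchEmails": {
        "description": "Find messages whose subject or body contains the query.",
        "input_schema": {
            "type": "object",
            "properties": {"query": {"type": "string"}, "limit": {"type": "integer"}},
            "required": ["query"],
        },
        "handler": search_emails,
    },
}


def call_tool(name: str, arguments: dict) -> str:
    """Dispatch a tool call and serialize the result for the model."""
    if name not in TOOLS:
        return json.dumps({"error": f"Unknown tool: {name}"})
    return json.dumps(TOOLS[name]["handler"](**arguments))
```

Returning previews with a result limit keeps each call small, and the message id lets the agent refer back to a specific email later.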

Bash & scripts

Bash is a useful general-purpose tool that lets the agent do flexible work on a computer.

In our email agent, the user might have important information stored in their attachments. Claude could write code to download a PDF attachment, convert it to text, and search that text for useful information.
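
A script Claude might write for this could look like the sketch below. It assumes the raw message bytes have already been fetched and that the pdftotext command from Poppler is installed; the function names are hypothetical.

```python
import subprocess
from email import policy
from email.parser import BytesParser
from pathlib import Path


def save_pdf_attachments(raw_message: bytes, out_dir: Path) -> list[Path]:
    """Hypothetical helper: write each PDF attachment to out_dir."""
    message = BytesParser(policy=policy.default).parsebytes(raw_message)
    out_dir.mkdir(parents=True, exist_ok=True)
    saved = []
    for index, part in enumerate(message.iter_attachments()):
        if part.get_content_type() != "application/pdf":
            continue
        # Drop any directory parts, since the sender controls the file name.
        name = Path(part.get_filename() or "attachment.pdf").name
        target = out_dir / f"{index}-{name}"  # the index avoids name collisions
        target.write_bytes(part.get_content())
        saved.append(target)
    return saved


def pdf_to_text(path: Path) -> str:
    """Assumes pdftotext is on PATH; the final '-' sends text to stdout."""
    result = subprocess.run(
        ["pdftotext", "-layout", str(path), "-"],
        capture_output=True, text=True, check=True,
    )
    return result.stdout


def find_lines(text: str, term: str) -> list[str]:
    """Return the lines that mention the term, ignoring case."""
    return [line.strip() for line in text.splitlines() if term.lower() in line.lower()]
```

Chaining the three steps, for example find_lines(pdf_to_text(path), "total") for each saved path, brings only the matching lines into the context rather than the whole document.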

Code generation

The Claude Agent SDK excels at code generation, and for good reason. Code is precise, composable, and reusable, making it an ideal output for agents that need to perform complex operations reliably.

When building agents, consider: which tasks would benefit from being expressed as code? Often, the answer unlocks significant capabilities.

For example, the file creation feature we recently launched in Claude.ai relies entirely on code generation. Claude writes Python scripts to create Excel spreadsheets, PowerPoint presentations, and Word documents, delivering consistent formatting and complex functionality that would be difficult to achieve any other way.

In our email agent, we might want to let users create rules for inbound emails. To achieve this, we could write code that runs each time an email arrives.
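
Suppose a user asks, “Label invoices from vendor.example as Finance and forward them to accounting.” A minimal sketch of the resulting rule follows. The Email type, the rule registry, the on_email_received hook, and the addresses are all hypothetical.

```python
from dataclasses import dataclass, field
from typing import Callable


@dataclass
class Email:
    """Hypothetical inbound message plus the actions rules have queued."""
    sender: str
    subject: str
    labels: set[str] = field(default_factory=set)
    forward_to: list[str] = field(default_factory=list)


RULES: list[Callable[[Email], None]] = []


def rule(func: Callable[[Email], None]) -> Callable[[Email], None]:
    """Register a function to run on every inbound email."""
    RULES.append(func)
    return func


@rule
def file_vendor_invoices(email: Email) -> None:
    """The kind of function generated from the user's plain-language request."""
    from_vendor = email.sender.lower().endswith("@vendor.example")
    if from_vendor and "invoice" in email.subject.lower():
        email.labels.add("Finance")
        email.forward_to.append("accounting@example.com")  # assumed address


def on_email_received(email: Email) -> Email:
    """Hypothetical event hook: apply every registered rule in order."""
    for apply_rule in RULES:
        apply_rule(email)
    return email
```

Once written, the rule behaves the same way on every message without another model call.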

MCPs

The Model Context Protocol (MCP) provides standardized integrations to external services, handling authentication and API calls automatically. This means you can connect your agent to tools like Slack, GitHub, Google Drive, or Asana without writing custom integration code or managing OAuth flows yourself.

For our email agent, we might want to search Slack messages to understand team context, or check Asana tasks to see if someone has already been assigned to a customer request. With MCP servers, these integrations work out of the box: your agent simply calls tools like search_slack_messages or get_asana_tasks, and the MCP server handles the rest.
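
Under the hood, MCP messages use JSON-RPC 2.0, and a tool invocation is a tools/call request. You won't normally build these by hand, but the sketch below shows the shape of the exchange. It leaves out the transport and the initialization handshake, and the query argument, the helper names, and the sample reply are assumptions.

```python
import json


def make_tool_call(request_id: int, name: str, arguments: dict) -> str:
    """Hypothetical helper: serialize an MCP tools/call request."""
    return json.dumps({
        "jsonrpc": "2.0",
        "id": request_id,
        "method": "tools/call",
        "params": {"name": name, "arguments": arguments},
    })


def read_tool_result(raw: str) -> str:
    """Hypothetical helper: join the text blocks of a tools/call response."""
    response = json.loads(raw)
    if "error" in response:  # protocol-level failure
        raise RuntimeError(response["error"]["message"])
    result = response["result"]
    text = "\n".join(b["text"] for b in result["content"] if b["type"] == "text")
    if result.get("isError"):  # the tool ran but reported a failure
        raise RuntimeError(text)
    return text


# "query" is an assumed argument name; each server publishes its own schema.
request = make_tool_call(1, "search_slack_messages", {"query": "refund"})

# Illustrative reply, not output from a real server.
reply = json.dumps({
    "jsonrpc": "2.0",
    "id": 1,
    "result": {"content": [{"type": "text", "text": "Ana is handling the refund."}]},
})
print(read_tool_result(reply))
```

Because every server speaks this same format, swapping Slack for Asana changes the tool name and arguments, not the client code.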

The growing MCP ecosystem means you can quickly add new capabilities to your agents as pre-built integrations become available, letting you focus on agent behavior.

Verify your work

An agent built on the Claude Agent SDK closes the loop by evaluating its own work. Agents that can check and improve their output are fundamentally more reliable: they catch mistakes before they compound, self-correct when they drift, and get better as they iterate.

The key is giving Claude concrete ways to evaluate its work. Here are three approaches we've found effective:

Defining rules

The best form of feedback defines clear rules for an output, then explains which rules failed and why.

Code linting is an excellent form of rules-based feedback, and the more in-depth the feedback, the better. For instance, it is usually better to generate TypeScript and lint it than to generate plain JavaScript, because TypeScript gives you additional layers of feedback, such as type errors.
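
The same layering can be sketched for generated Python using only the standard ast module in place of a real linter or type checker. The review_code helper and its two style rules are our own illustrative choices.

```python
import ast


def review_code(source: str) -> list[str]:
    """Hypothetical reviewer: report which rule failed, where, and why."""
    # Layer 1: the code must parse before any other rule can run.
    try:
        tree = ast.parse(source)
    except SyntaxError as error:
        return [f"line {error.lineno}: syntax error: {error.msg}"]

    # Layer 2: assumed style rules applied to the syntax tree.
    problems = []
    for node in ast.walk(tree):
        if isinstance(node, (ast.FunctionDef, ast.AsyncFunctionDef)):
            if node.returns is None:
                problems.append(
                    f"line {node.lineno}: annotate the return type of {node.name}()"
                )
        elif isinstance(node, ast.ExceptHandler) and node.type is None:
            problems.append(
                f"line {node.lineno}: bare except hides errors; name the exception"
            )
    return problems
```

Each message points to a line and suggests a fix, which gives the agent something concrete to act on in its next turn.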

When generating an email, you may want Claude to check that the email address is valid (if not, throw an error) and that the user has sent an email to them before (if so, throw a warning).
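
Those two recipient checks might be written as below. This sketch raises the warning for addresses the user has emailed before, and it uses a deliberately loose pattern rather than full address validation. Finding and check_recipient are hypothetical names.

```python
import re
from dataclasses import dataclass

# Assumed loose shape check (name@domain.tld), not full RFC validation.
ADDRESS = re.compile(r"[^@\s]+@[^@\s]+\.[^@\s]+")


@dataclass(frozen=True)
class Finding:
    """Hypothetical rule result: how serious it is, which rule, and why."""
    level: str
    rule: str
    reason: str


def check_recipient(address: str, previously_emailed: set[str]) -> list[Finding]:
    """An error should block sending; a warning asks for a second look."""
    if not ADDRESS.fullmatch(address):
        reason = f"'{address}' does not look like an email address."
        return [Finding("error", "valid-address", reason)]
    known = {contact.lower() for contact in previously_emailed}
    if address.lower() in known:
        reason = f"The user has emailed {address} before."
        return [Finding("warning", "known-recipient", reason)]
    return []
```

Splitting errors from warnings lets the agent stop on a clear mistake while still allowing legitimate repeat emails.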

Visual feedback

When using an agent to complete visual tasks, like UI generation or testing, visual feedback (in the form of screenshots or renders) can be helpful. For example, if sending an email with HTML formatting, you could screenshot the generated email and provide it back to the model for visual verification and iterative refinement. The model would then check whether the visual output matches what was requested.

For instance:

  • Layout - Are elements positioned correctly? Is spacing appropriate?
  • Styling - Do colors, fonts, and formatting appear as intended?
  • Content hierarchy - Is information presented in the right order with proper emphasis?
  • Responsiveness - Does it look broken or cramped? (though a single screenshot has limited viewport info)

With a tool like the Playwright MCP server, you can automate this visual feedback loop entirely within your agent's workflow: taking screenshots of rendered HTML, capturing different viewport sizes, and even testing interactive elements.

[Figure: Claude provides visual feedback on the body of an email generated by an agent. Visual feedback from a large language model (LLM) can provide helpful guidance to your agent.]
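
A render, review, and revise cycle could be sketched as follows. For brevity it calls Playwright's Python library directly instead of going through an MCP server, and it assumes Playwright and Chromium are installed. The review and revise callbacks stand in for model calls; they, the viewport sizes, and the round limit are hypothetical.

```python
from typing import Callable


def screenshot_html(html: str, width: int) -> bytes:
    """Render HTML in headless Chromium and return a PNG screenshot."""
    # Imported here so Playwright is only needed when this renderer is used.
    from playwright.sync_api import sync_playwright

    with sync_playwright() as playwright:
        browser = playwright.chromium.launch()
        page = browser.new_page(viewport={"width": width, "height": 800})
        page.set_content(html)
        image = page.screenshot(full_page=True)
        browser.close()
    return image


def refine_visually(
    html: str,
    review: Callable[[bytes], list[str]],     # hypothetical: model lists issues
    revise: Callable[[str, list[str]], str],  # hypothetical: model fixes the HTML
    render: Callable[[str, int], bytes] = screenshot_html,
    widths: tuple[int, ...] = (375, 1280),    # assumed phone and desktop widths
    max_rounds: int = 3,
) -> str:
    """Revise the HTML until no viewport shows a visual issue."""
    for _ in range(max_rounds):
        issues = [
            f"{width}px: {issue}"
            for width in widths
            for issue in review(render(html, width))
        ]
        if not issues:
            return html
        html = revise(html, issues)
    raise RuntimeError(f"No clean review after {max_rounds} rounds")
```

Capturing more than one width addresses the limited viewport information in a single screenshot.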

LLM as a judge

You can also have another language model “judge” the output of your agent based on fuzzy rules. This method is generally not very robust and can add significant latency, but it can be helpful for applications where any boost in performance is worth the cost.

Our email agent might have a separate subagent judge the tone of its drafts, to see if they fit well with the user’s previous messages.
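
A minimal sketch of such a tone judge, assuming a complete callback that sends a prompt to a model and returns its text reply. The prompt wording, the 1 to 5 scale, and the passing score are our assumptions.

```python
import json
from typing import Callable


def judge_tone(
    draft: str,
    previous_messages: list[str],
    complete: Callable[[str], str],  # hypothetical model call
    min_score: int = 4,              # assumed passing score on a 1-5 scale
) -> tuple[bool, str]:
    """Ask a second model whether the draft matches the user's usual tone."""
    prompt = (
        "Rate from 1 to 5 how well the draft matches the tone of the examples. "
        'Reply with JSON only: {"score": 1-5, "reason": "one sentence"}\n\n'
        "Examples:\n" + "\n---\n".join(previous_messages) + "\n\nDraft:\n" + draft
    )
    reply = complete(prompt)
    try:
        verdict = json.loads(reply)
        score, reason = int(verdict["score"]), str(verdict["reason"])
    except (ValueError, KeyError, TypeError):
        # The judge may ignore the format, so treat a malformed reply as a fail.
        return False, "The judge's reply could not be parsed."
    return score >= min_score, reason
```

Returning the reason along with the verdict gives the drafting agent something to revise against.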

Testing and improving your agent

After you’ve gone through the agent loop a few times, we recommend testing your agent to confirm that it’s well-equipped for its tasks. The best way to improve an agent is to look carefully at its output, especially the cases where it fails, and to put yourself in its shoes: does it have the right tools for the job?

Here are some other questions to ask as you evaluate your agent:

  • If your agent misunderstands the task, it might be missing key information. Can you alter the structure of your search APIs to make it easier to find what it needs to know?
  • If your agent fails at a task repeatedly, can you add a formal rule in your tool calls to identify and fix the failure?
  • If your agent can’t fix its errors, can you give it more useful or creative tools to approach the problem differently?
  • If your agent’s performance varies as you add features, can you build a representative test set for programmatic evaluations (or evals) based on customer usage?
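
A programmatic eval can start as small as the sketch below: a list of prompts, each paired with a check. EvalCase, run_evals, the toy agent, and the sample cases are hypothetical; real cases would come from customer usage.

```python
from dataclasses import dataclass
from typing import Callable


@dataclass
class EvalCase:
    """Hypothetical test case: a prompt plus a programmatic check."""
    name: str
    prompt: str
    check: Callable[[str], bool]


def run_evals(
    agent: Callable[[str], str], cases: list[EvalCase]
) -> tuple[float, list[str]]:
    """Return the pass rate and the names of the failing cases."""
    failures = []
    for case in cases:
        try:
            passed = case.check(agent(case.prompt))
        except Exception:
            passed = False  # count a crash as a failure and keep going
        if not passed:
            failures.append(case.name)
    rate = (len(cases) - len(failures)) / len(cases) if cases else 0.0
    return rate, failures


def toy_agent(prompt: str) -> str:
    """Stand-in for the email agent."""
    return f"Hi Sam,\nRe: {prompt}"


# Illustrative cases only.
CASES = [
    EvalCase("has-greeting", "invoice", lambda out: out.startswith("Hi ")),
    EvalCase("has-sign-off", "invoice", lambda out: out.endswith("Thanks")),
]
print(run_evals(toy_agent, CASES))
```

Rerunning the same set after each change makes regressions visible, and the failing names tell you which outputs to read first.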

Getting started

The Claude Agent SDK makes it easier to build autonomous agents by giving Claude access to a computer where it can write files, run commands, and iterate on its work.

With the agent loop in mind (gathering context, taking action, and verifying work), you can build reliable agents that are easy to deploy and iterate on.

You can get started with the Claude Agent SDK today. For developers who are already building on the SDK, we recommend migrating to the latest version by following this guide.

Acknowledgements

Written by Thariq Shihipar with notes and editing from Molly Vorwerck, Suzanne Wang, Alex Isken, Cat Wu, Keir Bradwell, Alexander Bricken & Ashwin Bhat.
