Building AI agents for startups

For resource-constrained startups, AI agents autonomously handle complex processes, reclaiming founder time, providing expert-level capabilities, and maintaining quality while moving fast.

  • Product: Claude Platform
  • Date: November 3, 2025
  • Reading time: 12 min

Ask any founder: building a startup requires wearing multiple hats, making difficult tradeoffs with limited resources, and constantly prioritizing what will move the business forward. There is endless work to be done and never enough hands to do it all.

AI agents are changing this calculus. Unlike traditional AI tools that require constant human direction to translate information into action, agents can manage business processes autonomously, with human-in-the-loop oversight. For resource-constrained startups, this shift is transformative.

This article explores how startups are deploying AI agents to reclaim founder time, access expert-level capabilities, and maintain quality while moving at startup speed.

Three ways agents drive value for startups

Agents directly address three resource constraints every startup faces: time, expertise, and quality. They reclaim time spent on repetitive work, provide specialized expertise that isn't available in-house, and maintain quality while operating at startup speed.

Eliminating busywork

Every hour a founder or early hire spends on operational busywork is an hour not spent on strategy, fundraising, or building the product.

The obvious solution is to hire someone to handle these tasks, but that's not always possible for early-stage startups. Finding the right person takes time the team doesn't have, and the wrong hire creates setbacks a lean operation can't easily absorb. AI agents can automate repetitive work, giving startups their time back without adding headcount.

Campfire, a modern accounting software provider, uses Claude to help accounting teams accelerate their monthly close. Teams cut 3 days off the timeline, spend 90% less time on bank reconciliation, and report 50% faster through Campfire's Ember AI chat interface.

Armanino, one of the largest accounting firms in the US, deployed Claude in Amazon Bedrock to reduce time spent on manual writing tasks by 65% while cutting follow-up clarifications by 60%.

ClassDojo, the education platform serving 45 million users across 90% of US elementary schools, uses Claude to power its Sidekick AI teaching assistant. It compresses admin work that used to take teachers 20-30 minutes per class roster down to seconds.

When repetitive tasks that used to consume hours take minutes, you can focus on the work that moves the business forward instead of drowning in administrative overhead.

Accessing expertise that's hard to hire

Startups need world-class work across every function, but finding that talent is difficult. AI agents provide expert-level analysis and decision-making that could otherwise take months to hire for.

eSentire, the managed detection and response provider protecting critical infrastructure in 80+ countries, uses Claude to replicate the investigative processes of its elite security operations center (SOC) analysts. The company achieves 95% accuracy while compressing analysis from 5 hours to 7 minutes, with a 99.3% threat suppression rate.

Gradient Labs, an AI-powered customer support platform for financial institutions, maintains 80-90% resolution rates in complex financial support with 98% customer satisfaction. Small teams now deliver analysis quality that previously required hiring PhD-level specialists with years of domain experience.

The speed vs. quality tradeoff

Moving fast enough to stay ahead while maintaining quality standards has always been a struggle, regardless of company size. Ship too fast and quality suffers. Hold out for the perfect product and competitors outpace you. AI agents break this tradeoff by maintaining high standards while dramatically accelerating execution.

Brex hits a 94% compliance rate, compared to the 70% industry standard, while automating 75% of transactions and saving customers $56.5M annually. StackBlitz went from zero to $4M ARR in just 4 weeks after integrating Claude into Bolt, and its users saw a 99% reduction in application development costs while maintaining production-ready quality.

When you can move at startup speed without the quality compromises that traditionally came with it, you get the best of both worlds. The work ships faster and the results hold up under scrutiny.

Startups are putting agents to work on operational challenges that once required dedicated staff they often didn’t have. The results: lower costs, faster execution, and capabilities beyond what their team size would suggest.

Scaling operations

Micro1 transformed technical hiring by using Claude to conduct 3,000+ AI-powered interviews daily, reducing recruitment costs by 85% compared to traditional methods. The talent sourcing platform achieved 5x higher pass rates when AI-screened candidates reached human interviews.

Micro1’s Claude-powered technical interview platform let Legal Soft streamline its interviewing team from 33 to 12 staff members while maintaining 10,000 monthly candidate screenings. The change saved over $400,000 annually in recruitment costs and improved EBITDA margins by 30%.

Inscribe reduced fraud review cycles from 30 minutes to 90 seconds using Claude-powered AI Risk Agents. By automating document verification, fraud detection, and risk analysis (while maintaining strict data privacy standards), Inscribe saw a 70x increase in review output for its financial institution customers.

Turning days or weeks into minutes

BlueFlame compressed document analysis time from 4+ hours to minutes for lean investment teams by using Claude's vision capabilities to process financial documents rich with charts and graphs. The platform enables small teams to perform institutional-scale analysis that previously required large technical departments, supporting an average of 30 client queries daily and automating simultaneous comparison of hundreds of companies.

Biomni compressed scientific research analysis from three weeks to 35 minutes (800x faster) while maintaining human-level performance on biomedical benchmarks. The Stanford-developed platform automates literature reviews, bioinformatics analysis, and experimental protocol design. Researchers who previously spent 80% of their time on repetitive tasks can now pursue multiple research threads simultaneously, and the platform's cloning experiments were validated as equivalent to the work of experts with 5+ years of experience.

Accelerating product development cycles

Lovable reached $40M ARR in under six months by enabling both non-engineers and developers to build production-ready web applications 20x faster than traditional coding through natural conversation with Claude. The platform serves over one million active users monthly who create everything from SaaS products to internal tools without writing code.

Genspark built a multi-agent task automation system using Claude as the master coordinator for eight specialized AI models, reaching $36M ARR within 45 days of launching its Super Agent platform. The AI-powered search engine serves over five million users with dynamic workflows that adapt to query complexity. Its AI slides feature turns five minutes of automated research into results equivalent to three hours of manual effort, enabling users to tackle research projects whose scope and complexity were previously impossible to handle manually.

Implementing AI agents in startups

The examples above show what's possible, but getting there requires making smart choices about implementation from day one. Start in the wrong place and you'll burn time and credibility. Start small with the right problems and you build the foundation for tackling increasingly ambitious applications.

Finding the right starting point

We suggest kicking off your agentic initiatives in areas where human oversight already exists and imperfect automation won't create major problems. That way, agents reduce workloads immediately while humans verify results.

These starter deployments teach your team how agents work, where they struggle, and how to integrate them effectively, all without mission-critical pressure. That experience is the foundation for more ambitious applications, where getting it right matters more and oversight is harder.
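
One way a starter deployment like this could look is a review queue: the agent drafts, a person verifies, and you track how often drafts survive review unchanged. This is a minimal sketch, not a prescribed design. `ReviewQueue`, `Draft`, `stub_agent`, and the task names are hypothetical, and the stub stands in for a real model call.

```python
from collections import Counter, deque
from dataclasses import dataclass
from typing import Callable


@dataclass
class Draft:  # hypothetical record for one piece of agent output
    task_type: str
    text: str


class ReviewQueue:
    """Hypothetical helper: output is released only after human review."""

    def __init__(self, agent: Callable[[str, str], str]):
        self.agent = agent
        self.pending: deque[Draft] = deque()
        self.reviewed: Counter[str] = Counter()
        self.unchanged: Counter[str] = Counter()

    def submit(self, task_type: str, request: str) -> None:
        # The agent does the first pass; the draft waits for a reviewer.
        self.pending.append(Draft(task_type, self.agent(task_type, request)))

    def review_next(self, reviewer: Callable[[Draft], str]) -> str:
        # The reviewer returns the final text, edited or not.
        draft = self.pending.popleft()
        final = reviewer(draft)
        self.reviewed[draft.task_type] += 1
        if final == draft.text:
            self.unchanged[draft.task_type] += 1
        return final

    def acceptance_rate(self, task_type: str) -> float:
        # Share of reviewed drafts that needed no edits.
        total = self.reviewed[task_type]
        return self.unchanged[task_type] / total if total else 0.0


def stub_agent(task_type: str, request: str) -> str:
    # Assumption: replace this stub with your model call.
    return f"[{task_type}] draft for: {request}"


queue = ReviewQueue(stub_agent)
queue.submit("support_reply", "refund status")
queue.submit("support_reply", "password reset")
queue.review_next(lambda d: d.text)                # approved as written
queue.review_next(lambda d: d.text + " (edited)")  # reviewer changed it
print(queue.acceptance_rate("support_reply"))      # 0.5
```

Tracking the rate per task type gives you a rough signal of where the agent is already reliable and where it still struggles.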

Scaling from initial wins

Once agents are handling real work and your team trusts them, you can build something bigger: shared systems that work across multiple functions and eventually handle the complex, high-stakes processes that truly drive business outcomes.

Developing multi-purpose capabilities

Build foundational agent capabilities that tackle multiple problems rather than creating separate solutions for each need. An agent that handles personalized outreach can send HR screening questions to candidates, draft customized marketing emails to potential customers, and follow up with investors. Each use case improves how the agent writes contextually appropriate messages.
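
As a rough sketch of that idea, one outreach capability can serve all three audiences by keeping the shared logic in one place and treating each use case as configuration. The names (`OutreachProfile`, `PROFILES`, `SHARED_RULES`, `build_prompt`, `draft_outreach`) and the prompt wording are hypothetical, and `generate` is assumed to be whatever function calls your model.

```python
from dataclasses import dataclass
from typing import Callable


@dataclass(frozen=True)
class OutreachProfile:  # hypothetical per-use-case configuration
    audience: str
    goal: str
    tone: str


# Hypothetical profiles: adding a use case means adding an entry here.
PROFILES = {
    "candidate": OutreachProfile("job candidate", "ask screening questions", "warm"),
    "prospect": OutreachProfile("potential customer", "introduce the product", "concise"),
    "investor": OutreachProfile("investor", "follow up on a meeting", "direct"),
}

# Hypothetical rules applied to every use case.
SHARED_RULES = "Use only the facts provided. Keep it under 150 words."


def build_prompt(use_case: str, name: str, facts: list[str]) -> str:
    # Combine the use-case profile, shared rules, and recipient facts.
    profile = PROFILES[use_case]
    fact_lines = "\n".join(f"- {fact}" for fact in facts)
    return (
        f"Write a {profile.tone} message to {name}. Audience: {profile.audience}.\n"
        f"Goal: {profile.goal}.\n{SHARED_RULES}\nFacts:\n{fact_lines}"
    )


def draft_outreach(
    use_case: str, name: str, facts: list[str], generate: Callable[[str], str]
) -> str:
    # Assumption: generate() sends the prompt to a model and returns its text.
    return generate(build_prompt(use_case, name, facts))


# Echo the prompt back so the example runs without a model.
print(draft_outreach("candidate", "Sam", ["Applied for backend role"], lambda p: p))
```

Because every use case passes through the same rules and prompt builder, a fix learned from candidate emails also reaches prospect and investor emails.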

Tackling the bigger challenges

At this stage, you have AI agents handling real work across different parts of your business. You've built and refined core capabilities that multiple people are using regularly, proving that agents can deliver meaningful wins. Your technical team has gained real experience, with practical lessons learned from getting agents up and running.

This is when you're ready to pursue larger challenges. Building agents that can handle them means incorporating these capabilities from the start:

  • Build with modularity. Your needs will evolve, and redesigning from scratch wastes the progress you've made. Modular systems let you swap components and add capabilities without rebuilding everything.
  • Make agent decisions visible. When something goes wrong or a decision seems off, you need to trace exactly how the agent reached that conclusion. Build observability into your systems from day one, because retrofitting it into complex agents is painful.
  • Keep humans in the loop where it matters. Autonomy is powerful, but some decisions require human judgment. Design your agents to flag specific situations for approval rather than automating either everything or nothing.
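
The three capabilities above can be sketched together in one small runner: tools are swappable entries in a registry, every decision is written to a trace, and a policy function decides which actions wait for a person. This is one possible shape under stated assumptions. `Action`, `AgentRunner`, the `refund` tool, and the $100 threshold are all hypothetical, and the actions are assumed to be proposed by your model.

```python
from dataclasses import dataclass
from typing import Any, Callable


@dataclass
class Action:  # hypothetical: one step proposed by the agent
    tool: str
    args: dict[str, Any]
    reason: str  # the agent's stated rationale, kept for the trace


class AgentRunner:
    """Hypothetical runner combining modularity, tracing, and approvals."""

    def __init__(
        self,
        tools: dict[str, Callable[..., Any]],
        needs_approval: Callable[[Action], bool],
    ):
        self.tools = tools                    # modular: swap or add entries
        self.needs_approval = needs_approval  # policy for human sign-off
        self.trace: list[dict[str, Any]] = []
        self.awaiting: list[Action] = []

    def _log(self, action: Action, status: str, result: Any = None) -> None:
        # Record what was attempted, why, and what happened.
        self.trace.append({
            "tool": action.tool, "args": action.args,
            "reason": action.reason, "status": status, "result": result,
        })

    def _execute(self, action: Action, status: str) -> Any:
        result = self.tools[action.tool](**action.args)
        self._log(action, status, result)
        return result

    def run(self, action: Action) -> Any:
        # Flagged actions are held without executing; the rest run now.
        if self.needs_approval(action):
            self.awaiting.append(action)
            self._log(action, "held")
            return None
        return self._execute(action, "auto")

    def approve_next(self) -> Any:
        # Called when a person signs off on the oldest held action.
        return self._execute(self.awaiting.pop(0), "approved")


runner = AgentRunner(
    tools={"refund": lambda amount: f"refunded ${amount}"},  # hypothetical tool
    needs_approval=lambda a: a.args.get("amount", 0) > 100,  # hypothetical threshold
)
runner.run(Action("refund", {"amount": 20}, "duplicate charge"))
runner.run(Action("refund", {"amount": 500}, "outage credit"))
runner.approve_next()
print([entry["status"] for entry in runner.trace])  # ['auto', 'held', 'approved']
```

Keeping the approval policy separate from the tools means you can loosen it as trust grows without rewriting the agent.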

These capabilities separate agents that earn more responsibility from agents that stay stuck handling simple tasks. Building them takes time and experience, which is why starting small matters so much.

Taking the first step

The pattern among startups getting early wins is consistent: they pick one high-impact problem where automation would free up their most stretched resource, such as candidate screening that consumes founder time, support requests that pile up, or lead qualification that keeps sales teams from real prospects.

These first deployments do more than deliver immediate wins. They teach startups what matters for their specific context: how their data integrates with agents, what prompting works for their use cases, how workflows need to adapt. These insights become the playbook for scaling.
