Building AI agents for the enterprise

In this guide, we share how leading organizations are using agents to transform their work today, and how Claude Cowork brings these capabilities to every team.

  • Product: Claude Cowork
  • Date: April 30, 2026
  • Reading time: 3 min

Our September 2025 Anthropic Economic Index found that 40 percent of U.S. employees report using AI at work, up from 20 percent in 2023. That growth is significant, but a question remains: will AI produce lasting advantages, or incremental gains that plateau within a quarter?

The enterprises pulling ahead are doing something different. They're embedding agentic AI into how employees work, how processes run, and what products are possible. They're encoding institutional knowledge into systems that compound over time, and they're seeing returns that are difficult for competitors to replicate.

To help leaders chart this path, we put together a guide on the three pillars of enterprise AI transformation, with examples from organizations doing this work today: L'Oreal, Lyft, and Rakuten. The guide also covers how to bring these capabilities to every team in your organization with Claude Cowork, without requiring a custom build for each one.

In this guide, we share:

  • How to overcome the "agentic thinking divide" and why some AI deployments compound while others stall
  • Best practices for upskilling employees with AI that reflects how your organization actually works
  • Examples of how organizations can compress information-dense processes without sacrificing human-in-the-loop judgment and expertise
  • Guidance for building new product capabilities that generate revenue, not just reduce cost
  • A six-month deployment framework for rolling out Claude Cowork
  • Customer stories from L'Oreal, Lyft, and Rakuten

The companies getting the biggest returns from AI are deliberate about how they teach employees to use it, where they apply it, and what they build next.

Check out the guide here.

Get started with Claude Cowork today.
