Building AI agents for financial services

Financial institutions are deploying autonomous AI systems to improve operations while navigating regulatory complexity and risk. Here's how.

  • Product: Claude Platform
  • Date: October 30, 2025
  • Reading time: 16 min
Guide: Building AI agents for financial services

Learn how teams at NBIM, Brex, and more build reliable AI agents with Claude on AWS Bedrock.

In financial services, AI agents are moving beyond pilot programs to deliver concrete business value.

In banking, wealth management, and insurance, autonomous AI agents are transforming how customers understand spending patterns and find savings opportunities. Among other use cases, these tools spot potential overdraft fees, suggest better savings strategies, and guide financial decisions.

The gains extend to internal operations. McKinsey research shows that financial institutions adopting AI agent workflows in fraud detection could see productivity gains of 200% to 2,000%, while Norges Bank Investment Management (NBIM) employees save hundreds of cumulative hours per week on analytical and operational tasks using Claude.

For most organizations, the real challenge isn't adopting AI agents. It's building systems that navigate complex regulations, manage real-time risk, and protect customer assets while improving business outcomes.

Moving beyond analysis: how agents change the game

Agents represent a fundamental shift in enterprise AI: generative AI tools that depend on constant human input and oversight give way to autonomous systems that handle long-running, context-heavy tasks with little or no intervention.

This evolution is especially welcome in financial services, where data often lives in fragmented systems that don't talk to each other, making it harder to see the complete picture of a customer's financial health. Agentic systems can understand financial context, ingest information from multiple unrelated sources, process many kinds of data (transaction records, market data, regulatory documents), and combine these capabilities to take meaningful action within your customers' existing financial workflows.

What does this look like in practice? Instead of an analyst manually pulling data from five different systems, reviewing it, and then updating a risk assessment, an agent can monitor transaction patterns across those systems, recognize concerning trends, draft updated risk recommendations based on current regulations, and route them to the right analyst for approval. The agent handles the coordination and analysis, while the analyst makes the final decision.
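
Here's a minimal sketch of that division of labor. The system names, thresholds, and queue names are all hypothetical, and a simple rule stands in for the analysis a model would perform in a real agent. The point is the shape of the workflow: the code gathers, detects, drafts, and routes, but it never approves.

```python
from dataclasses import dataclass
from statistics import mean


@dataclass
class Recommendation:
    customer_id: str
    proposed_risk: str
    rationale: str
    assignee: str
    status: str = "pending_approval"  # left for a human analyst to change


def assess(customer_id, sources, growth_limit=1.5, senior_limit=2.5):
    """Merge weekly outflows from every system and draft a recommendation."""
    # Assumption: each source lists totals for the same weeks, oldest first.
    weekly = [sum(week) for week in zip(*sources.values())]
    baseline, latest = mean(weekly[:-1]), weekly[-1]
    if latest <= growth_limit * baseline:
        return None  # no concerning trend, so there is nothing to route

    # Hypothetical routing rule: larger jumps go to a senior queue.
    is_large = latest >= senior_limit * baseline
    return Recommendation(
        customer_id=customer_id,
        proposed_risk="elevated",
        rationale=(
            f"Latest weekly outflow {latest} vs. baseline {baseline:.0f} "
            f"across {len(sources)} systems"
        ),
        assignee="senior-analysts" if is_large else "analysts",
    )


# Hypothetical data from two systems that don't share a view of the customer.
draft = assess(
    "C-1",
    {"core_banking": [100, 110, 90, 300], "cards": [50, 40, 60, 150]},
)
print(draft.rationale)
# Latest weekly outflow 450 vs. baseline 150 across 2 systems
```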

This shift from traditional AI to AI agents is particularly significant for financial services because it tackles the process completion problem. Financial workflows need more than information: completing a transaction and staying compliant require actions across multiple systems. Agents can bridge those gaps.

Real-world results from AI agents in finance

AI-powered financial agents are already delivering real-world results in areas such as customer service, fraud detection, and workforce empowerment.

Transforming customer interactions

Customer service is a natural starting point because AI already has a track record there. Financial institutions implementing AI-powered customer service are seeing measurable improvements:

  • Multilingual virtual assistants now handle hundreds of millions of interactions annually, serving millions of users across different language groups.
  • Customer service agents automate routine tasks like balance inquiries and card replacements, reducing wait times and responding 24/7. They also suggest relevant products, turning support interactions into opportunities to help people manage their finances.

Intuit TurboTax, for example, built an AI financial assistant powered by Claude that generates clear and accurate tax explanations for millions of customers. The agentic implementation was so successful that the AI-powered experiences achieved higher customer ratings compared to non-Claude experiences in the previous tax season.

Combating fraud and financial crime

In fraud detection and cybercrime prevention, AI agents excel at spotting patterns that may slip past human analysts due to sheer volume. When you consider that financial institutions currently catch only about 2% of global financial crime, you can see why this matters.

AI agents monitor millions of transactions in real time, working around the clock without the fatigue or cognitive limitations that affect human teams. McKinsey found that a single team member can effectively supervise more than 20 AI agents in financial crime detection workflows.

At Brex, a modern financial platform, Claude powers AI anomaly detection that reviews 100% of transactions. It gives financial professionals critical air cover by proactively grouping related expenses, flagging policy concerns, and explaining each finding with recommended actions.
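
To see why grouping comes before flagging, consider the small rule-based sketch below. It is not Brex's implementation; the field names, policy limits, and recommended action are assumptions chosen for illustration.

```python
from collections import defaultdict

# Assumption: hypothetical per-day policy limits by category, in cents.
DAILY_LIMITS = {"meals": 7_500, "lodging": 30_000}


def review(expenses):
    """Group related expenses, then flag groups that exceed a policy limit."""
    groups = defaultdict(list)
    for expense in expenses:
        key = (expense["employee"], expense["date"], expense["category"])
        groups[key].append(expense)

    flags = []
    for (employee, day, category), items in sorted(groups.items()):
        total = sum(item["cents"] for item in items)
        limit = DAILY_LIMITS.get(category)
        if limit is not None and total > limit:
            flags.append({
                "ids": [item["id"] for item in items],
                "explanation": (
                    f"{employee} spent ${total / 100:.2f} on {category} on {day} "
                    f"across {len(items)} charges (limit ${limit / 100:.2f})"
                ),
                "action": "request justification",  # hypothetical next step
            })
    return flags


flags = review([
    {"id": 1, "employee": "ana", "date": "2025-10-01", "category": "meals", "cents": 5_000},
    {"id": 2, "employee": "ana", "date": "2025-10-01", "category": "meals", "cents": 4_000},
    {"id": 3, "employee": "ana", "date": "2025-10-01", "category": "lodging", "cents": 25_000},
])
print(flags[0]["explanation"])
# ana spent $90.00 on meals on 2025-10-01 across 2 charges (limit $75.00)
```

Neither meal charge breaks the limit on its own, so a check that looked at one transaction at a time would have missed the concern.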

Amplifying team capabilities

AI agents deliver tangible benefits right where your teams need them most. When implemented thoughtfully, these tools don't replace your workforce but rather amplify what they can accomplish and let them focus on the high-value work that requires their knowledge and expertise. Here's how financial services organizations like Block and Campfire are doing this:

  • Design teams turn ideas into working prototypes without coding barriers
  • Operations teams automate case ticket closure
  • Accounting teams query financial data through natural language, perform flux analyses, and access audit support
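
A flux analysis compares account balances across periods and surfaces the movements that need an explanation. Here's a minimal sketch of the calculation an agent might run before drafting commentary, assuming hypothetical accounts and materiality thresholds of 10% and 5,000 currency units.

```python
from decimal import Decimal


def flux(prior, current, pct_limit=Decimal("0.10"), abs_limit=Decimal("5000")):
    """Return (account, change, pct_change) for material movements."""
    # Assumption: both default thresholds are illustrative, not a standard.
    rows = []
    for account in sorted(prior.keys() | current.keys()):
        before = prior.get(account, Decimal(0))
        change = current.get(account, Decimal(0)) - before
        # Percentage change is undefined when the prior balance is zero.
        pct = change / abs(before) if before else None
        if abs(change) >= abs_limit and (pct is None or abs(pct) >= pct_limit):
            rows.append((account, change, pct))
    return rows


# Hypothetical balances for two consecutive periods.
prior = {"payroll": Decimal("500000"), "travel": Decimal("20000")}
current = {"payroll": Decimal("510000"), "travel": Decimal("31000"), "legal": Decimal("8000")}

material = flux(prior, current)
for account, change, pct in material:
    label = "no prior balance" if pct is None else f"{pct:.0%}"
    print(f"{account}: {change:+} ({label})")
# legal: +8000 (no prior balance)
# travel: +11000 (55%)
```

Requiring both thresholds keeps payroll off the list: it moved by 10,000, but that is only 2% of its prior balance.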

Unique challenges in financial services

Banks and financial institutions face unique challenges that make AI agent implementation more complex than typical enterprise deployments. When every decision potentially impacts customer finances, regulatory compliance, and institutional risk, the stakes are at a different level altogether.

The combination of complex financial contexts, regulatory requirements, and direct impact on customer outcomes creates an implementation environment where thoroughness trumps speed. These are some of the challenges you can expect to encounter.

Integrating with legacy infrastructure

Financial institutions typically run on decades-old core banking systems that weren't designed for real-time AI integration. Your loan origination system, trading platforms, and compliance databases often use different protocols, data formats, and security models.

Legacy integration problems often show up as:

  • Core banking platform incompatibilities across vendors
  • Departmental data silos requiring cross-system orchestration
  • Legacy mainframe integration challenges
  • Real-time synchronization needs for time-sensitive trading decisions

When tackling these challenges, the first question is connectivity: can the AI agent integrate directly with the systems it needs? If not, teams have two practical options: build custom connectors, typically through APIs or the Model Context Protocol (MCP), or implement middleware to bridge the communication gaps.
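
A custom connector usually has two halves: a tool description the model can read and a handler that calls the underlying system. In the sketch below, the tool definition is modeled on the name, description, and JSON Schema format used for Claude tool use. The tool itself, the banking client, and the account IDs are hypothetical, and no model call is made.

```python
import json

# Hypothetical tool exposed to the agent.
GET_BALANCE_TOOL = {
    "name": "get_balance",
    "description": "Return the current balance, in cents, of one account.",
    "input_schema": {
        "type": "object",
        "properties": {"account_id": {"type": "string"}},
        "required": ["account_id"],
    },
}


class FakeCoreBankingClient:
    """Hypothetical stand-in for a vendor API client."""

    _balances = {"ACC-1": 125_050, "ACC-2": 9_900}

    def fetch_balance_cents(self, account_id):
        return self._balances[account_id]


def handle_tool_call(name, args, client, allowed_accounts):
    """Validate the agent's request, call the backend, and return JSON text."""
    if name != GET_BALANCE_TOOL["name"]:
        return json.dumps({"error": "unknown tool"})
    account_id = args.get("account_id")
    # Authorization is enforced here, in code, rather than left to the prompt.
    if not isinstance(account_id, str) or account_id not in allowed_accounts:
        return json.dumps({"error": "account not permitted"})
    try:
        cents = client.fetch_balance_cents(account_id)
    except KeyError:
        return json.dumps({"error": "account not found"})
    return json.dumps({"account_id": account_id, "balance_cents": cents})


client = FakeCoreBankingClient()
print(handle_tool_call("get_balance", {"account_id": "ACC-1"}, client, {"ACC-1"}))
# {"account_id": "ACC-1", "balance_cents": 125050}
print(handle_tool_call("get_balance", {"account_id": "ACC-2"}, client, {"ACC-1"}))
# {"error": "account not permitted"}
```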

For early agentic solutions, integrate with modern platforms that offer APIs and standard protocols. If you do need to connect to legacy systems, you'll have to develop middleware that translates between them and the agent while maintaining transaction integrity and audit trails.
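
One way such middleware might look is sketched below: it translates a request into a fixed-width record, uses an idempotency key so a retry can't post the same transfer twice, and logs each step. The record layout, status values, and fake mainframe are assumptions, and a production version would keep its state in durable storage rather than memory.

```python
class LegacyBridge:
    """Hypothetical middleware between an agent and a legacy system."""

    def __init__(self, send):
        self._send = send    # callable that delivers one record
        self._results = {}   # idempotency key -> last known result
        self.audit = []      # ordered trail of (key, event, detail)

    @staticmethod
    def encode(source, target, cents):
        # Assumed layout: 10-char source, 10-char target, 12-digit amount.
        if len(source) > 10 or len(target) > 10 or not 0 < cents < 10**12:
            raise ValueError("request does not fit the legacy record layout")
        return f"{source:<10}{target:<10}{cents:012d}"

    def submit(self, key, source, target, cents):
        if key in self._results:
            self.audit.append((key, "duplicate_ignored", self._results[key]))
            return self._results[key]
        record = self.encode(source, target, cents)
        # Mark the key first: if send() raises, a retry reports IN_DOUBT
        # instead of resending a transfer that may already have posted.
        self._results[key] = "IN_DOUBT"
        self.audit.append((key, "sending", record))
        reply = self._send(record)
        self._results[key] = reply
        self.audit.append((key, "acknowledged", reply))
        return reply


sent = []


def fake_mainframe(record):
    """Hypothetical endpoint that accepts every record."""
    sent.append(record)
    return "OK"


bridge = LegacyBridge(fake_mainframe)
bridge.submit("req-1", "ACC-1", "ACC-2", 12_345)
bridge.submit("req-1", "ACC-1", "ACC-2", 12_345)  # retry of the same request
print(len(sent))  # 1
```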

Navigating regulatory complexity

A single transaction might trigger compliance requirements from multiple regulators, including the SEC, the FDIC, state banking authorities, and, for cross-border payments, international bodies. AI agents must understand not just which actions to take, but also which regulatory frameworks apply to each decision and how to document actions for different audit requirements.
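
One option is to keep that mapping in a rule table your compliance team owns and have the agent consult it for every action. The review names, conditions, and documents in this sketch are placeholders, not real regulatory requirements.

```python
# Hypothetical rules: (review name, condition, documents to retain).
RULES = [
    ("securities_review", lambda t: t["product"] == "securities", ["trade_confirmation"]),
    ("deposit_review", lambda t: t["product"] == "deposit", ["account_statement"]),
    ("cross_border_review", lambda t: t["origin"] != t["destination"], ["screening_result"]),
]


def obligations(txn):
    """Collect every matching rule, since one transaction can trigger several."""
    matched = {name: docs for name, applies, docs in RULES if applies(txn)}
    # A transaction no rule covers goes to a person instead of passing silently.
    return matched or {"manual_compliance_review": []}


txn = {"product": "securities", "origin": "US", "destination": "DE"}
print(sorted(obligations(txn)))
# ['cross_border_review', 'securities_review']
```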

Some regulatory considerations that need to be part of your agent architecture include:

  • SOC 2 and PCI DSS compliance for AI data processing workflows
  • Evidence-based validation of risk assessment accuracy
  • Documentation requirements for AI decision audit trails

Build observability and traceability into your agentic solutions from day one. You'll want them for troubleshooting, and you'll need them to satisfy regulators.
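
As a starting point, here's a minimal sketch of a hash-chained decision log, one common technique for making edits to past records detectable. The fields recorded for each decision are assumptions; your auditors will determine what you actually need to capture.

```python
import hashlib
import json
from datetime import datetime, timezone


class AuditLog:
    """Hypothetical append-only log in which each entry commits to the last."""

    def __init__(self):
        self.entries = []

    @staticmethod
    def _digest(body):
        # sort_keys gives a stable serialization for hashing.
        return hashlib.sha256(json.dumps(body, sort_keys=True).encode()).hexdigest()

    def record(self, action, sources, rationale):
        body = {
            "time": datetime.now(timezone.utc).isoformat(),
            "action": action,
            "sources": sources,      # data the agent relied on
            "rationale": rationale,  # explanation a reviewer can check
            "prev": self.entries[-1]["hash"] if self.entries else None,
        }
        self.entries.append({"body": body, "hash": self._digest(body)})

    def verify(self):
        """Return False if an entry was edited or the chain was broken."""
        prev = None
        for entry in self.entries:
            body = entry["body"]
            if body["prev"] != prev or self._digest(body) != entry["hash"]:
                return False
            prev = entry["hash"]
        return True


log = AuditLog()
log.record("flag_transaction", ["core_banking"], "amount far above history")
log.record("escalate", ["case_queue"], "needs analyst review")
intact = log.verify()
log.entries[0]["body"]["rationale"] = "edited later"
print(intact, log.verify())  # True False
```

The chain alone won't reveal a truncated tail or a complete rewrite, so it's worth copying the latest hash to separate, write-once storage.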

Managing real-time risk

Unlike other industries where decisions can be reviewed later, financial agents often make choices that immediately impact customer accounts, market positions, or regulatory standing. This demands fail-safe architectures where agents can act quickly but always within predefined risk parameters that protect both customers and the institution.
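
Those parameters are most dependable when deterministic code enforces them outside the model. The sketch below assumes two hypothetical limits, one per action and one per day, and omits the locking and daily reset a concurrent production system would need.

```python
from dataclasses import dataclass


@dataclass
class RiskLimits:
    # Assumption: illustrative limits, in cents.
    max_single_cents: int = 100_000
    max_daily_cents: int = 250_000
    used_today_cents: int = 0

    def try_reserve(self, cents):
        """Approve and count the amount only if every limit still holds."""
        if not 0 < cents <= self.max_single_cents:
            return False
        if self.used_today_cents + cents > self.max_daily_cents:
            return False
        self.used_today_cents += cents
        return True


limits = RiskLimits()
results = [limits.try_reserve(c) for c in (90_000, 150_000, 90_000, 90_000)]
print(results)  # [True, False, True, False]
```

The second request breaks the per-action limit, and the fourth would push the day's total past the daily cap.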

Implementation requires:

  • Transparent reasoning that financial professionals can validate and explain to clients
  • Clear escalation pathways for complex or ambiguous financial situations
  • Override capabilities allowing advisors to reject AI recommendations when client circumstances warrant
  • Fail-safe defaults that prioritize customer protection over operational efficiency

Identify which actions require human-in-the-loop authorization, whether for risk or regulatory reasons. For high-risk actions, consider how the system, agentic or otherwise, can fail into a known safe state.
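
Here's a minimal sketch of such an approval gate. The action names and the two callbacks are hypothetical, and it assumes that holding the action without executing it is the safe state.

```python
from enum import Enum


class Outcome(Enum):
    EXECUTED = "executed"
    REJECTED = "rejected"
    HELD = "held"


# Assumption: only these hypothetical actions may run without approval.
LOW_RISK = {"lookup_balance", "categorize_expense"}


def run_action(action, execute, ask_human):
    """Run low-risk actions directly; gate everything else on a human."""
    if action not in LOW_RISK:
        try:
            decision = ask_human(action)
        except Exception:
            return Outcome.HELD  # approval channel failed, so do nothing
        if decision is False:
            return Outcome.REJECTED  # the reviewer overrode the agent
        if decision is not True:
            return Outcome.HELD  # anything short of an explicit yes is held
    execute(action)
    return Outcome.EXECUTED


def unreachable_reviewer(action):
    raise TimeoutError("no reviewer responded")


executed = []
first = run_action("lookup_balance", executed.append, unreachable_reviewer)
second = run_action("wire_transfer", executed.append, unreachable_reviewer)
print(first.value, second.value, executed)
# executed held ['lookup_balance']
```

Listing the low-risk actions, rather than the high-risk ones, means any action nobody has classified yet requires approval by default.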

Practical deployment strategies

AI agents are already transforming financial operations at some companies, with many in production and delivering measurable impact on fraud detection, customer satisfaction, and operational efficiency. So how do you build and deploy agents that address your specific operational challenges while meeting regulatory requirements and risk management standards?

Finding your starting point

The best agent initiatives begin by targeting the things that everyone already agrees need fixing. Clear metrics make all the difference here, because they show whether the solution actually works and help build momentum for wider adoption.

Choose high-impact, low-risk targets

Introduce agents first in areas of your organization where the stakes are manageable but the potential impact is meaningful.

Look for processes where human oversight already exists or where the consequences of imperfect automation are minimal: these suit early adoption without introducing excessive organizational risk. Customer service triage, internal knowledge retrieval, and routine data validation are natural entry points where AI agents can immediately reduce workloads while humans remain in the verification loop.

Beyond immediate productivity gains, these initial deployments are valuable learning experiences. Each low-risk implementation helps your teams develop a practical understanding of agent capabilities, recurring limitations, and integration requirements without the pressure of mission-critical deadlines. Your technical staff learns to refine prompts and tune monitoring systems in environments where mistakes are learning opportunities rather than costly errors.

Start simple, learn fast

Start with agents that handle one straightforward task, like flagging unusual transaction patterns, monitoring compliance deadlines, or automating document classification.
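
For the first of those tasks, a simple statistical check can serve as the tool an agent calls or as a baseline to measure it against. This sketch uses a modified z-score based on the median absolute deviation (MAD); the 3.5 cutoff is a common rule of thumb, and the spending history is made up.

```python
from statistics import median


def is_unusual(amount, history, cutoff=3.5):
    """Flag an amount that sits far from this customer's typical spending."""
    center = median(history)
    mad = median(abs(x - center) for x in history)
    if mad == 0:
        # The MAD gives no scale here, so flag any departure for review.
        return amount != center
    # 0.6745 makes the score comparable to a z-score for normal data.
    score = 0.6745 * (amount - center) / mad
    return abs(score) > cutoff


history = [42, 38, 45, 40, 41, 39, 44]  # hypothetical past amounts
print(is_unusual(43, history), is_unusual(400, history))  # False True
```

The median and MAD are less distorted by past outliers than the mean and standard deviation, which helps when the history itself contains an odd charge or two.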

You'll get tangible operational improvements, keep human judgment firmly in the loop, and build the organizational muscle memory needed for more ambitious agent applications. When you eventually tackle higher-risk use cases, your technical capabilities and confidence will rest on experience rather than theoretical assumptions about how agents might perform in your specific environment.

Scaling across the organization

Success with initial implementations opens the door to enterprise-wide capabilities. The key is moving from point solutions to shared infrastructure that serves multiple departments.

Building reusable foundations

Your organization will get better results when you build foundational AI agent capabilities that serve multiple departments rather than deploying one-off solutions for individual problems.

For example, you might implement a document processing capability that could be used across your organization. The same AI system that automates bank reconciliations and invoice processing can help compliance teams analyze regulatory documents and support various departments with financial data extraction. Each department contributes use cases that strengthen the core capability while benefiting from improvements driven by other teams.
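
In code, that might look like one shared extraction routine plus a schema per document type. The document types and fields below are hypothetical, and regular expressions stand in for the model call that would handle messier real-world documents.

```python
import re

SCHEMAS = {}  # document type -> {field name: compiled pattern}


def register(doc_type, fields):
    """Let a department describe the fields it needs."""
    SCHEMAS[doc_type] = {name: re.compile(p) for name, p in fields.items()}


def extract(doc_type, text):
    """Shared core: pull each field and list the ones a person must check."""
    values, needs_review = {}, []
    for name, pattern in SCHEMAS[doc_type].items():
        match = pattern.search(text)
        if match:
            values[name] = match.group(1)
        else:
            needs_review.append(name)
    return {"values": values, "needs_review": needs_review}


# Hypothetical schemas contributed by accounting and compliance.
register("invoice", {"number": r"Invoice #(\w+)", "total": r"Total: \$([\d,.]+)"})
register("regulatory_notice", {"effective": r"Effective (\d{4}-\d{2}-\d{2})"})

print(extract("invoice", "Invoice #A17 Total: $1,250.00"))
# {'values': {'number': 'A17', 'total': '1,250.00'}, 'needs_review': []}
print(extract("regulatory_notice", "Effective date to be announced"))
# {'values': {}, 'needs_review': ['effective']}
```

Because every team goes through the same extract function, an improvement to its validation or logging reaches all of them at once.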

Earning trust with stakeholders

Agents interact with both your workforce and your customers, and each group will respond differently to AI-assisted processes. Trust-building matters as much as technical deployment.

For customers, transparency matters. Make it clear when they're interacting with an AI agent versus a human, explain what the agent can and cannot do, and provide straightforward pathways to human specialists when needed. This clarity builds confidence and encourages broader adoption of AI-assisted services.

Internal adoption follows similar principles. Your organization already has change management processes for new systems. Apply them here. Staff need to understand how agents work, when to trust their recommendations, and how to escalate concerns.

Frame the conversation around enhancement rather than replacement. For example, Block's internal AI agent reached 4,000 active users out of 10,000 employees across 15 job profiles, including sales, design, product, customer success, and operations. Adoption doubled in one month, and user engagement grew 40-50% weekly as employees found new ways to use it.

The most successful implementations emphasize how AI enhances human capabilities rather than replacing them.

Advancing to complex use cases

At this stage, your organization has an augmented workforce, refined core capabilities, demonstrated wins, and experienced teams ready for larger challenges. The lessons learned from early implementations provide the foundation for more complex agent deployments.

The observability and human-in-the-loop mechanisms you built for simpler use cases become even more critical as complexity increases. More than ever, your implementation needs:

  • Comprehensive audit trails that track every agent decision and data source used, enabling review and regulatory compliance
  • Real-time monitoring systems that detect when agents encounter edge cases or uncertain scenarios requiring human judgment
  • Escalation protocols that automatically route complex cases to appropriate specialists based on clear criteria
  • Performance metrics that measure not just technical accuracy but business outcomes and workflow integration success
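
The escalation and metrics requirements can share the same case data, as in this minimal sketch. The criteria, queue names, and case fields are assumptions, including a confidence score that you would need to calibrate against past outcomes before relying on it.

```python
from collections import Counter


def route(case):
    """Apply hypothetical escalation criteria, most serious first."""
    if case["sanctions_hit"]:
        return "compliance"
    if case["amount"] >= 50_000:
        return "senior_risk"
    if case["confidence"] < 0.8:
        return "analyst"
    return "auto"


def summarize(cases):
    """Report workflow metrics for a non-empty batch of cases."""
    escalated = [c for c in cases if route(c) != "auto"]
    overridden = sum(c["overridden"] for c in escalated)
    return {
        "routes": dict(Counter(route(c) for c in cases)),
        "escalation_rate": len(escalated) / len(cases),
        # Share of escalated cases where the specialist rejected the draft.
        "override_rate": overridden / len(escalated) if escalated else 0.0,
    }


cases = [
    {"sanctions_hit": False, "amount": 200, "confidence": 0.95, "overridden": False},
    {"sanctions_hit": False, "amount": 900, "confidence": 0.91, "overridden": False},
    {"sanctions_hit": True, "amount": 700, "confidence": 0.97, "overridden": False},
    {"sanctions_hit": False, "amount": 400, "confidence": 0.55, "overridden": True},
]
report = summarize(cases)
print(report["escalation_rate"], report["override_rate"])  # 0.5 0.5
```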

Taking action

AI agents represent a significant opportunity to address persistent challenges in financial services. Success requires thoughtful implementation that balances technological capability with industry-specific requirements. Starting with low-risk use cases and scaling in stages delivers quick wins that build confidence while establishing the foundation for more sophisticated initiatives.

The path forward demands partnership between technology and business teams. Financial services leaders who prioritize customer protection through robust testing and escalation pathways, and build modular systems that evolve with advancing AI capabilities, will lead the way.

Learn more about how organizations like Visa, Citi, and NBIM are transforming their industries with Claude for Financial Services.
