Building always-on agents

Always-on agents run indefinitely, deciding how and when to act across many sessions. This guide walks through their core primitives and how they fit together.

  • Product: Claude Platform
  • Author: William Hu
  • Date: November 13, 2026
  • Reading time: 14 min

Over the past few months, we’ve seen a resurgence of always-on agents.

Always-on agents are stateful and proactive, meaning they manage context across sessions and take actions without direct supervision. Underneath, they run on the same core loop as other agents.

The difference is the surrounding architecture, which is built from primitives that control when the agents wake up, what carries over between runs, and how their work reaches the user.

The resurgence is largely due to recent model advancements, which have made always-on agents more practical to run. First, the latest models have better judgment: they’re more reliable at understanding user intent and knowing when to check in. Second, the cost of getting a task solved is falling, and long-horizon tasks benefit the most. For example, on one long-horizon coding benchmark, Opus 5.5 cost 78% less per solved task than Opus 5, compared with 40% less on typical workloads.

Customers have started to ask us how to integrate this type of experience into their own products. Some companies want to make their existing agents more proactive, while others are looking to build them from the ground up.

This post breaks down the primitives behind always-on agents and walks through how they fit together.

The cycle behind the always-on agent

An always-on agent is not actually “always on”; the name describes the user experience. In practice, the agent follows a repeating cycle of brief runs separated by long stretches asleep.

Each period of work is called a run: the agent receives an event, completes its task, and then saves information about what happened. A run works inside a session, which is the transcript of messages and tool calls. Once the run is finished, the agent goes back to sleep, and the cycle repeats indefinitely.

Animated diagram of an always-on agent’s timeline: long stretches asleep with no tokens spent, broken by brief runs. Each run has four steps: an event arrives, a session starts, the agent loop runs, and the run writes back to stored state that carries over between runs.
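
Here is a minimal sketch of that cycle. It assumes an in-process queue as the event source and a dictionary as the stored state, both of which would be durable in a real system. The names (Session, run, serve) are hypothetical, and the agent loop is replaced with a stub.

```python
import queue
from dataclasses import dataclass, field


@dataclass
class Session:
    """Hypothetical shape: the transcript of messages and tool calls."""
    transcript: list = field(default_factory=list)


def run(event, session, state):
    """One run: receive an event, do the work, save what happened."""
    session.transcript.append(("event", event))
    result = f"handled {event}"  # stub standing in for the agent loop
    session.transcript.append(("agent", result))
    state.setdefault("history", []).append(result)  # carries over between runs


def serve(events, state):
    """Sleep until an event arrives, run, and repeat."""
    while True:
        event = events.get()  # asleep: blocks without calling the model
        if event is None:  # sentinel, only here so the demo terminates
            return
        run(event, Session(), state)


events = queue.Queue()
for item in ("webhook", "timer", None):
    events.put(item)

state = {}
serve(events, state)
print(state["history"])  # ['handled webhook', 'handled timer']
```

Each session here is discarded after its run, so only what was written to the state survives.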

The core primitives

The surrounding architecture of an always-on agent has five core primitives: an event inbox, timers, memory, permissions, and an outbox.

Let’s take a look at each component.

Event inbox

The event inbox is a durable list that every event source writes to, so a single worker can start runs without losing or duplicating events. Most AI agents only run when the user sends a message. In contrast, always-on agents can be triggered by many types of events, including webhooks, scheduled tasks, and background jobs.

One tempting approach is to have each event source call the agent directly, but that has a few failure modes. For example, two events arriving at the same time can start competing runs, and a crash can lose an event entirely.

This is where the event inbox comes in. Instead of calling the agent, every source sends an event to an inbox, where a worker picks it up.

The simplest version has three components:

  • A durable list of events, usually a database table;
  • A handler, usually an HTTP endpoint, that writes events to the list; and
  • A worker, usually a background service, that reads from the list.

The inbox should track the status of each event, and events can be deduplicated based on unique identifiers from the source. A relational database works well for the inbox, with every event appended as a new row. We recommend starting with one inbox per user, but you can split this further if you need more parallelism.

Diagram of the event inbox. A handler (an HTTP endpoint) writes each event to the inbox, a database table that tracks status and drops duplicates, and wakes the worker. The worker reads what’s pending, starts the run, waits for it to finish, and marks the events done.
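
As a rough sketch, the table and the write path of the handler might look like this. SQLite stands in for the relational database, and a threading.Event stands in for the wake-up signal. The column names, status values, and handle_event function are assumptions for illustration.

```python
import json
import sqlite3
import threading

db = sqlite3.connect(":memory:")  # assumption: a file or server DB in production
db.execute("""
    CREATE TABLE inbox (
        id              INTEGER PRIMARY KEY,
        user_id         TEXT NOT NULL,  -- one logical inbox per user
        source          TEXT NOT NULL,
        source_event_id TEXT NOT NULL,  -- unique identifier from the source
        payload         TEXT NOT NULL,
        status          TEXT NOT NULL DEFAULT 'pending',
        UNIQUE (user_id, source, source_event_id)
    )
""")
wake_worker = threading.Event()  # hypothetical wake-up signal


def handle_event(user_id, source, source_event_id, payload):
    """Append an event to the inbox. Returns False for a duplicate."""
    with db:  # commit before acknowledging the sender
        cursor = db.execute(
            "INSERT INTO inbox (user_id, source, source_event_id, payload) "
            "VALUES (?, ?, ?, ?) "
            "ON CONFLICT (user_id, source, source_event_id) DO NOTHING",
            (user_id, source, source_event_id, json.dumps(payload)),
        )
    is_new = cursor.rowcount == 1
    if is_new:
        wake_worker.set()
    return is_new


print(handle_event("u1", "webhook", "evt-1", {"kind": "issue_opened"}))  # True
print(handle_event("u1", "webhook", "evt-1", {"kind": "issue_opened"}))  # False
```

Letting the unique constraint reject duplicates avoids a check-then-insert race when a source delivers the same event twice at once.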

When a new event comes in, the handler writes the event to the inbox and wakes the worker. The worker reads whatever is pending and starts a run. Events that continue earlier work, such as a reply from the user, resume an existing session, while everything else starts a new session.
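
One way to sketch that routing decision is to group pending events by the session they belong to. The reply_to_session field and the route function are hypothetical, and giving each unrelated event its own new session is an assumption rather than a requirement.

```python
import itertools


def route(events, sessions, new_session_id):
    """Group pending events by the session their run should use."""
    batches = {}
    for event in events:
        session_id = event.get("reply_to_session")  # hypothetical field
        if session_id not in sessions:
            # Not a continuation of known work, so start a new session.
            session_id = new_session_id()
            sessions[session_id] = []
        batches.setdefault(session_id, []).append(event)
    return batches


counter = itertools.count(1)
sessions = {"trip": ["earlier transcript"]}
pending = [
    {"body": "Book the later flight", "reply_to_session": "trip"},
    {"body": "Build failed"},
    {"body": "Aisle seat, please", "reply_to_session": "trip"},
]
batches = route(pending, sessions, lambda: f"new-{next(counter)}")
print({sid: len(batch) for sid, batch in batches.items()})  # {'trip': 2, 'new-1': 1}
```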

From there, the worker passes the events to the agent loop, waits for the run to finish, and marks the corresponding events as done. The implementation details can get tricky, so here are a few best practices:

  • The handler should acknowledge events quickly. Some sources, such as webhook providers, treat slow responses as failures. The handler can still run lightweight checks, but any deeper verification, such as checking for prompt injection, should be done during the run.
  • The inbox should be the source of truth. When the worker wakes up, it should first pull the latest events from the inbox. Because events are marked as done only after the run finishes, a new worker can pick up the same event and retry if the first one dies mid-run.
  • An inbox should have only one active worker at a time. This prevents two runs from duplicating work or overwriting each other. When a new event shows up mid-run, you can push it to the next run, fold it into the current run, or interrupt and restart.
  • The worker should batch pending events. For example, if the user sends several messages in a row, the worker can merge them into a single run, so the agent only needs to reply once.
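
The last three practices can be sketched together. This version uses an expiring lease to keep a single worker active, which is one option among several. The schema, the lease length, and the function names are assumptions, and events that arrive mid-run are simply left for the next run.

```python
import sqlite3
import time

LEASE_SECONDS = 300  # assumption: longer than a typical run

db = sqlite3.connect(":memory:")
db.executescript("""
    CREATE TABLE inbox (
        id INTEGER PRIMARY KEY,
        body TEXT NOT NULL,
        status TEXT NOT NULL DEFAULT 'pending'
    );
    CREATE TABLE lease (owner TEXT, expires_at REAL NOT NULL);
    INSERT INTO lease VALUES (NULL, 0);
""")


def acquire(worker_id, now):
    """Take the lease only if it is free or its holder let it expire."""
    with db:
        cursor = db.execute(
            "UPDATE lease SET owner = ?, expires_at = ? WHERE expires_at <= ?",
            (worker_id, now + LEASE_SECONDS, now),
        )
    return cursor.rowcount == 1


def release(worker_id):
    with db:
        db.execute(
            "UPDATE lease SET owner = NULL, expires_at = 0 WHERE owner = ?",
            (worker_id,),
        )


def work_once(worker_id, run_agent):
    """Run one batch. Returns the number of events completed."""
    if not acquire(worker_id, time.time()):
        return 0  # another worker is active
    try:
        rows = db.execute(
            "SELECT id, body FROM inbox WHERE status = 'pending' ORDER BY id"
        ).fetchall()
        if rows:
            run_agent([body for _, body in rows])  # one run for the whole batch
            with db:  # mark done only after the run succeeds
                db.executemany(
                    "UPDATE inbox SET status = 'done' WHERE id = ?",
                    [(event_id,) for event_id, _ in rows],
                )
        return len(rows)
    finally:
        release(worker_id)


with db:
    db.executemany("INSERT INTO inbox (body) VALUES (?)", [("hi",), ("any news?",)])
runs = []
work_once("worker-a", runs.append)
print(runs)  # [['hi', 'any news?']]
```

Retrying means an event can be processed more than once, so actions with side effects should be safe to repeat. A run that can outlast the lease also needs to renew it.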

Timers

Together with the event inbox, timers let always-on agents be proactive. Timers generally fall into two categories: follow-ups and schedules. A follow-up is a one-time deadline that the agent sets for itself, such as checking in on a reply. A schedule is a recurring task that happens on a known cadence, such as a daily newsletter.

Timers live in their own durable store, usually another database table. They stay separate from the inbox because the inbox should only hold events that are ready to be worked on. Follow-ups and schedules can share a similar schema, but a schedule also needs to track its recurrence.

Diagram of timers. A run sets a timer in a database table, either a follow-up set by the agent or a schedule set by the user. A scheduler finds what’s due and adds an event to the event inbox, which starts the next run.

A timer doesn’t initiate a run on its own. Instead, a scheduler, usually a background service, polls the store at a fixed interval and fires anything that’s due. On each pass, the scheduler:

  1. Scans the store and finds timers that are due.
  2. Updates each timer based on its category.
    1. A follow-up should be marked as done.
    2. A schedule should have its due time moved to the next occurrence.
  3. Adds an event to the inbox and wakes the worker.
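
A single pass over these steps might look like the sketch below. It assumes both tables share one SQLite database, models recurrence as a fixed interval in seconds, and collapses missed occurrences into one event. The schema and the scheduler_pass name are hypothetical.

```python
import sqlite3

db = sqlite3.connect(":memory:")
db.executescript("""
    CREATE TABLE timers (
        id INTEGER PRIMARY KEY,
        label TEXT NOT NULL,
        due_at INTEGER NOT NULL,
        interval_s INTEGER,  -- NULL for a follow-up, set for a schedule
        status TEXT NOT NULL DEFAULT 'active'
    );
    CREATE TABLE inbox (
        id INTEGER PRIMARY KEY,
        dedupe_key TEXT NOT NULL UNIQUE,
        body TEXT NOT NULL
    );
""")


def scheduler_pass(now, wake_worker):
    """Fire every timer that is due. Returns how many fired."""
    due = db.execute(
        "SELECT id, label, due_at, interval_s FROM timers "
        "WHERE status = 'active' AND due_at <= ?",
        (now,),
    ).fetchall()
    with db:  # timer updates and inbox rows commit together
        for timer_id, label, due_at, interval_s in due:
            if interval_s is None:
                db.execute("UPDATE timers SET status = 'done' WHERE id = ?", (timer_id,))
            else:
                # Assumption: skip missed occurrences and jump to the next future one.
                steps = (now - due_at) // interval_s + 1
                db.execute(
                    "UPDATE timers SET due_at = ? WHERE id = ?",
                    (due_at + steps * interval_s, timer_id),
                )
            db.execute(
                "INSERT INTO inbox (dedupe_key, body) VALUES (?, ?) "
                "ON CONFLICT (dedupe_key) DO NOTHING",
                (f"timer:{timer_id}:{due_at}", label),
            )
    if due:
        wake_worker()
    return len(due)


with db:
    db.executemany(
        "INSERT INTO timers (label, due_at, interval_s) VALUES (?, ?, ?)",
        [("check for reply", 100, None), ("send digest", 50, 60)],
    )
print(scheduler_pass(120, lambda: None))  # 2
print(scheduler_pass(120, lambda: None))  # 0
```

Committing the timer update and the inbox row together matters: if the scheduler crashed between two separate commits, a follow-up could be marked as done without ever producing an event. Calendar schedules such as “every weekday at 9am” also need time zone handling that a fixed interval doesn’t cover.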

For the scheduler, you can either build your own service or use a durable execution engine.

Memory

Always-on agents work across many separate runs and rely on memory to maintain continuity.

Like the event inbox and timers, memory should have its own store. In our products, such as Claude Code’s auto memory and the Messages API’s memory tool, this is implemented as a directory of files. For an always-on agent, the directories should map to durable storage, usually a database or an object store, so that memories outlive the worker.

As a rule of thumb, memory should only hold what the agent can’t look up again. If something already lives in another system, such as an issue tracker, you should save a pointer instead. Here is a breakdown of the types of memory an always-on agent should store:

  • User instructions: Any instructions from the user about agent behavior should be saved in their own file and loaded at the start of every run. The user won’t always be around to steer the agent, so the instructions have to carry over between runs.
  • User notes: The agent should save what it’s learned about the user, such as their role, their preferences, or any corrections they’ve given. You can start with one file and move to several small files as the notes grow. In the latter case, only an index is loaded at the start of each run, but the agent can pull the individual files into context when it needs more details.
  • Past messages: The agent should keep track of what it’s already told the user so nothing is repeated. It can either store this in a separate file that’s loaded at the start of each run, or have the worker load the agent’s last few messages with the user.
  • Task progress: For each ongoing task, the agent should keep a progress file that covers what’s been done and what’s left. Any new run can then read that file and pick up where the previous run left off. As with user notes, only an index is loaded at the start of each run, and the agent pulls in individual files when it needs them.

The diagram below shows one example setup.

Diagram of an example memory setup as a directory of files. instructions.md, index.md, and reported.md are loaded at the start of every run, while the notes/ and progress/ folders are read when needed. The agent writes to memory during the run.
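
A minimal sketch of this layout follows, using the file and folder names from the example setup. The Memory class, its methods, the one-line-per-file index format, and the ticket ID are hypothetical, and a temporary directory stands in for durable storage.

```python
import tempfile
from pathlib import Path

ALWAYS_LOADED = ("instructions.md", "index.md", "reported.md")
ON_DEMAND = ("notes", "progress")


class Memory:
    """Hypothetical wrapper around the memory directory."""

    def __init__(self, root):
        self.root = Path(root)

    def startup_context(self):
        """Text loaded at the start of every run."""
        paths = (self.root / name for name in ALWAYS_LOADED)
        return "\n\n".join(
            f"[{path.name}]\n{path.read_text(encoding='utf-8')}"
            for path in paths
            if path.exists()
        )

    def _detail_path(self, folder, name):
        # Reject unknown folders and names that contain a directory part.
        if folder not in ON_DEMAND or Path(name).name != name or not name.endswith(".md"):
            raise ValueError(f"invalid memory path: {folder}/{name}")
        return self.root / folder / name

    def read(self, folder, name):
        """Pull one detail file into context when it is needed."""
        return self._detail_path(folder, name).read_text(encoding="utf-8")

    def write(self, folder, name, summary, text):
        """Save a detail file and refresh its one-line index entry."""
        path = self._detail_path(folder, name)
        path.parent.mkdir(exist_ok=True)
        path.write_text(text, encoding="utf-8")
        index = self.root / "index.md"
        prefix = f"{folder}/{name}:"
        lines = index.read_text(encoding="utf-8").splitlines() if index.exists() else []
        lines = [line for line in lines if not line.startswith(prefix)]
        index.write_text("\n".join([*lines, f"{prefix} {summary}"]), encoding="utf-8")


memory = Memory(tempfile.mkdtemp())
# Store a pointer to the tracker (hypothetical ID) rather than a copy of the issue.
memory.write("progress", "migration.md", "step 2 of 3",
             "Done: schema. Left: backfill. See OPS-12.")
print(memory.startup_context())
```

The startup context contains only the index line, so the cost paid on every run grows by one line per file rather than by the size of each file.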

All of the above describes memory that’s saved during a run. You can also add dreaming, which reviews past sessions to curate memories. Dreaming can replace outdated entries and find patterns that only show up across many runs. Our post on agent memory covers this in more detail.

Inside the context window

Before doing any work, the agent loads the system prompt, tool definitions, and memory files. This initial context “overhead” is included in every run, so we recommend keeping it lean and using prompt caching to lower costs.

A new session starts with only this overhead and the events that triggered the run. An existing session also brings back the messages and tool calls from its earlier runs.
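
As a sketch, both cases can be assembled by one function. It builds a partial request body in the Messages API shape, with a cache_control breakpoint after the system prompt, and makes no network call. The build_request name, the event fields, and the choice to leave memory outside the cached prefix are assumptions.

```python
def build_request(system_prompt, tools, memory, events, transcript=()):
    """Partial request body: model and max_tokens are omitted here."""
    # Hypothetical event fields: source and body.
    event_text = "\n".join(f"[{e['source']}] {e['body']}" for e in events)
    return {
        "tools": tools,
        "system": [
            # Stable prefix: the breakpoint marks the end of the cacheable part.
            {"type": "text", "text": system_prompt,
             "cache_control": {"type": "ephemeral"}},
            # Assumption: memory changes often, so it goes after the breakpoint.
            {"type": "text", "text": memory},
        ],
        # An existing session replays its transcript before the new events.
        "messages": [*transcript, {"role": "user", "content": event_text}],
    }


events = [{"source": "timer", "body": "check for reply"}]
earlier = [
    {"role": "user", "content": "Email the vendor"},
    {"role": "assistant", "content": "Sent."},
]
new = build_request("You are an assistant.", [], "index: empty", events)
resumed = build_request("You are an assistant.", [], "index: empty", events, earlier)
print(len(new["messages"]), len(resumed["messages"]))  # 1 3
```

Cached prefixes expire and have a minimum length, so runs spaced far apart may not reuse the cache from the previous run. Check the current prompt caching documentation for the limits.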

If a session becomes too long, you can either compact the older messages or start a new session. Both approaches lose detail, so anything that needs to persist should be saved to memory along the way.

Animated chart of context used over time. A fixed band for the system prompt, tools, and memory is present on every run. An existing session brings back its whole transcript and grows until compaction turns the older transcript into a summary.
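
A simple form of compaction keeps the most recent messages verbatim and replaces the rest with a summary. In this sketch, the token estimate uses roughly 2.5 characters per token, the ratio on the current tokenizer, while the parameter names and the summarize callback (normally a model call) are assumptions.

```python
def estimate_tokens(messages):
    """Roughly 2.5 characters per token on the current tokenizer."""
    return int(sum(len(message["content"]) for message in messages) / 2.5)


def compact(messages, budget, keep_last, summarize):
    """Replace older messages with a summary once the budget is exceeded."""
    split = len(messages) - keep_last
    if estimate_tokens(messages) <= budget or split <= 0:
        return messages  # under budget, or nothing old enough to compact
    summary = summarize(messages[:split])  # hypothetical callback
    return [{"role": "user", "content": f"Summary: {summary}"}, *messages[split:]]


history = [
    {"role": "user" if i % 2 == 0 else "assistant", "content": "x" * 400}
    for i in range(10)
]
compacted = compact(history, budget=500, keep_last=3,
                    summarize=lambda old: f"{len(old)} earlier messages")
print(len(compacted), compacted[0]["content"])  # 4 Summary: 7 earlier messages
```

With real transcripts, the split point should not separate a tool call from its result.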

Permissions

Permissions are where always-on agents carry the most risk. A run holds the user’s access and, by design, operates unattended. Each tool call therefore needs a decision: let it proceed without asking, block it, or wait for approval.
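
That three-way decision can be sketched as a small policy function. The tool names, the two tiers, and the looks_dangerous callback (a stand-in for whatever reviews higher-risk calls) are hypothetical.

```python
from enum import Enum


class Decision(Enum):
    PROCEED = "proceed"
    BLOCK = "block"
    ASK = "wait for approval"


# Hypothetical tool names and tiers.
LOW_RISK = {"read_calendar", "search_email"}
REVIEWED = {"edit_document", "run_command"}


def decide(tool, args, looks_dangerous):
    """Return the decision for one tool call."""
    if tool in LOW_RISK:
        return Decision.PROCEED
    if looks_dangerous(tool, args):
        return Decision.BLOCK
    if tool in REVIEWED:
        return Decision.PROCEED
    return Decision.ASK  # anything unlisted goes to the user


def toy_review(tool, args):
    """Placeholder check for the demo, not a real safety mechanism."""
    return "rm -rf" in args.get("command", "")


print(decide("run_command", {"command": "ls"}, toy_review).name)        # PROCEED
print(decide("run_command", {"command": "rm -rf /"}, toy_review).name)  # BLOCK
print(decide("send_payment", {}, toy_review).name)                      # ASK
```

Defaulting to approval for unlisted tools means a newly added tool can’t act unattended until someone assigns it a tier.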

The components for permissions are the same ones other agents use:

  • Credential store: Always-on agents often need sensitive user credentials like passwords or access tokens to be useful. The recommended pattern is a proxy outside the agent’s environment that adds credentials to outgoing requests. The agent sends requests without credentials, and the proxy injects the real credentials before forwarding.
  • Auto mode: An always-on agent should be able to work without constant user input. We’ve already tackled a version of this problem with auto mode in Claude Code. Auto mode uses classifiers to review higher-risk actions and block the ones they identify as dangerous so Claude can find a safer approach. User review, however, is still necessary for the most important decisions.
  • Deferred tool calls: In Claude Code, a hook can defer a tool call and wait for additional input from the user. The same pattern applies to always-on agents, which may need clarification or approval before taking certain actions. When a call is deferred, the run ends and the session is saved mid-call. The request is shown to the user (e.g., through an interactive card built with MCP Apps), and their answer comes back as an event in the inbox. That event starts a new run, which resumes the saved session with the user’s input. While the deferred call waits for a response, the worker can pick up other events, so the agent isn’t blocked.
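
The sketch below combines the credential proxy and the deferred call. Everything runs in one process for brevity, whereas a real proxy and its credentials would sit outside the agent’s environment. The function names, the host, the token, and the event fields are all hypothetical, and this is not the Claude Code hook interface.

```python
from urllib.parse import urlsplit

# Proxy side (assumption: a separate process the agent can't read).
VAULT = {"api.example.com": "token-123"}  # hypothetical host and token
forwarded = []  # stand-in for the network


def proxy_forward(request):
    """Inject the credential for the target host, then forward a copy."""
    headers = dict(request.get("headers", {}))
    token = VAULT.get(urlsplit(request["url"]).hostname)
    if token:
        headers["Authorization"] = f"Bearer {token}"
    forwarded.append({**request, "headers": headers})
    return {"status": 200}  # stubbed response


# Agent side (assumption: this dictionary is durable storage).
saved_sessions = {}


def defer(session_id, transcript, request):
    """End the run, save the session mid-call, and return the user prompt."""
    saved_sessions[session_id] = {"transcript": transcript, "pending": request}
    return f"Allow {request['method']} {request['url']}?"


def resume(event):
    """Start a new run from the user's answer, which arrived as an inbox event."""
    saved = saved_sessions[event["session_id"]]
    request = saved.pop("pending", None)
    if request is not None:  # a repeated answer finds nothing left to run
        result = proxy_forward(request) if event["approved"] else {"error": "denied"}
        saved["transcript"].append({"tool_result": result})
    return saved["transcript"]


call = {"method": "POST", "url": "https://api.example.com/refunds"}
print(defer("s1", [{"tool_call": call}], call))
print(resume({"session_id": "s1", "approved": True})[-1])  # {'tool_result': {'status': 200}}
```

The token appears only in the forwarded copy of the request, never in the saved session.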

Outbox

The outbox is where an always-on agent’s finished work waits to be delivered. Most AI agents stream their response as it’s generated, so the user can follow along as Claude reasons through the problem, calls tools, and writes its answer.

Always-on agents, on the other hand, do most of their work in the background. The user gets the outcome and a few details rather than a live stream of every step.

Diagram of the outbox. A run ends with nothing to say, a send tool call, or a deferred tool call that asks the user. Messages go to the outbox, a database table, and a dispatcher delivers them to the user. A deferred request can go through the outbox or be shown in your own interface.

A run can end in one of three ways:

  • The agent sends a message to the outbox,
  • The agent decides that nothing needs to be sent, or
  • The agent uses a deferred tool call to request permission or additional input.
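
One way to keep these endings explicit is to give each its own type. The class names and finish_run are hypothetical, and routing deferred requests through the outbox is an assumption made for this sketch.

```python
from dataclasses import dataclass


@dataclass
class Send:
    text: str


@dataclass
class Silent:
    """Nothing needs to be sent."""


@dataclass
class Deferred:
    session_id: str
    question: str


def finish_run(outcome, outbox, waiting):
    """Record how a run ended (hypothetical helper)."""
    if isinstance(outcome, Send):
        outbox.append(outcome.text)
    elif isinstance(outcome, Deferred):
        waiting.add(outcome.session_id)  # session to resume when the user answers
        outbox.append(outcome.question)  # assumption: ask through the outbox
    elif not isinstance(outcome, Silent):
        raise TypeError(f"unknown outcome: {outcome!r}")


outbox, waiting = [], set()
for outcome in (Send("Report ready"), Silent(), Deferred("s1", "Approve refund?")):
    finish_run(outcome, outbox, waiting)
print(outbox, waiting)  # ['Report ready', 'Approve refund?'] {'s1'}
```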

Most always-on agents can get by with a “send” tool that delivers the message directly to the user. You only need a formal outbox when you want to pace your agent’s messages or allow your agent to recover from errors.

The outbox is a separate table of outgoing messages, analogous to the event inbox. There’s also a dispatcher, usually a background service, that’s analogous to the worker. The dispatcher reads the pending messages, decides what to deliver, and sends those to the user. A request from a deferred tool call can either go through the outbox or be shown directly in the interface.
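
A minimal dispatcher might cover both pacing and error recovery as follows. The schema, the per-pass limit, the retry count, and the send callback are assumptions, with SQLite standing in for the database.

```python
import sqlite3

MAX_ATTEMPTS = 3  # assumption

db = sqlite3.connect(":memory:")
db.execute("""
    CREATE TABLE outbox (
        id INTEGER PRIMARY KEY,
        body TEXT NOT NULL,
        status TEXT NOT NULL DEFAULT 'pending',
        attempts INTEGER NOT NULL DEFAULT 0
    )
""")


def dispatch(send, max_per_pass=1):
    """Try to deliver up to max_per_pass messages. Returns how many were sent."""
    rows = db.execute(
        "SELECT id, body, attempts FROM outbox "
        "WHERE status = 'pending' ORDER BY id LIMIT ?",
        (max_per_pass,),  # pacing: the rest wait for a later pass
    ).fetchall()
    sent = 0
    for message_id, body, attempts in rows:
        attempts += 1
        try:
            send(body)  # hypothetical delivery callback
            status = "sent"
            sent += 1
        except OSError:  # includes ConnectionError
            status = "failed" if attempts >= MAX_ATTEMPTS else "pending"
        with db:
            db.execute(
                "UPDATE outbox SET status = ?, attempts = ? WHERE id = ?",
                (status, attempts, message_id),
            )
    return sent


with db:
    db.executemany("INSERT INTO outbox (body) VALUES (?)", [("first",), ("second",)])
delivered = []
dispatch(delivered.append)
print(delivered)  # ['first']
```

If the dispatcher crashes after sending but before updating the row, the message goes out again on the next pass. Passing the row ID along as an idempotency key, where the channel supports one, avoids the duplicate.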

Beyond delivery, it’s important to tune how many messages the agent sends. An agent that sends too many becomes noisy, while an agent that sends too few leaves out things the user needs to know. We recommend building evals to find the right balance. In practice, it’s better for the agent to start quiet and earn more of the user’s attention over time.
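
One possible starting point for such an eval is to label past runs with whether a message was needed and then measure both failure modes. The two metric names are our own shorthand (they equal one minus precision and one minus recall), and the cases are made-up inputs, not results.

```python
def score(cases):
    """cases: (needed, sent) pairs of booleans, one per labeled run."""
    sent = [needed for needed, was_sent in cases if was_sent]
    needed = [was_sent for was_needed, was_sent in cases if was_needed]
    return {
        # Share of sent messages the user didn't need.
        "noise_rate": sent.count(False) / len(sent) if sent else 0.0,
        # Share of needed messages the agent didn't send.
        "miss_rate": needed.count(False) / len(needed) if needed else 0.0,
    }


# Toy inputs for illustration only.
cases = 3 * [(True, True)] + [(False, True)] + 3 * [(True, False)] + [(False, False)]
print(score(cases))  # {'noise_rate': 0.25, 'miss_rate': 0.5}
```

Starting quiet corresponds to keeping the noise rate low first and then working the miss rate down.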

| Primitive | What it does | Where it lives | What runs it |
| --- | --- | --- | --- |
| Event inbox | Holds events that are ready to start a run. | A durable list, usually a database table. | Read by a worker. |
| Timers | Hold follow-ups and schedules until they are due. | Stored separately from the inbox. | Polled by a scheduler. |
| Memory | Carries what the agent can’t look up again across runs. | A directory of files on durable storage, usually a database or object store. | Used by the agent during each run. |
| Permissions | Decide whether each tool call proceeds, is blocked, or waits for approval. | A credential proxy, auto mode classifiers, and deferred tool calls. | Applied during the run. |
| Outbox | Holds outgoing messages until they are delivered. | A database table. | Delivered by a dispatcher. |

How everything fits together

Here is how the five primitives fit together for a custom build:

Animated diagram of how the five primitives fit together. Timers and the event inbox start a run, the run works with memory and permissions inside a session, and the outbox delivers messages to the user, whose answer comes back as an event.

Every run starts with an event from the inbox, whether it’s a user message, a webhook, or a timer. When the worker picks up an event, it kicks off a run and wakes the agent in a new or existing session. The agent reads its memory to get a baseline, takes actions within its permissions, and then updates its memory with anything it has learned. If the run has something to report, the agent pushes a row to the outbox, and the dispatcher delivers the message to the user.

Together, these form a cycle. A run can set a timer that wakes the agent again later, and when the user replies to a message, their answer comes back as an event in the inbox. Each run is brief, but the cycle keeps going indefinitely, and that’s what makes the agent feel like it’s always on.
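
To make the wiring concrete, here is a toy simulation of the cycle with all five primitives held in memory and time advanced in integer ticks. The scripted agent, the allowlist, and every name are hypothetical stand-ins for the durable, model-driven versions.

```python
import heapq
from collections import deque

inbox, outbox = deque(), deque()
timers = []  # min-heap of (due_at, event)
memory = {}
ALLOWED = {"set_timer", "send"}  # stand-in for permissions
delivered = []


def act(action, effect):
    """Apply an effect only if the action is permitted."""
    if action in ALLOWED:
        effect()


def run(event, now):
    """Scripted stand-in for the agent loop."""
    kind, body = event
    if kind == "user":
        memory["watching"] = body  # saved for a later run
        act("set_timer", lambda: heapq.heappush(timers, (now + 2, ("timer", "recheck"))))
    elif kind == "timer":
        act("send", lambda: outbox.append(f"Update on {memory['watching']}"))


def tick(now):
    while timers and timers[0][0] <= now:  # scheduler
        inbox.append(heapq.heappop(timers)[1])
    while inbox:  # worker
        run(inbox.popleft(), now)
    while outbox:  # dispatcher
        delivered.append((now, outbox.popleft()))


inbox.append(("user", "the invoice"))
for now in range(4):
    tick(now)
print(delivered)  # [(2, 'Update on the invoice')]
```

The first run sends nothing and the second has no user message to go on. Memory and the timer are what connect them.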

Animated diagram of an always-on agent built with Claude Managed Agents. Schedules, memory, permissions, and the session and run are built in; follow-up timers, the event inbox, and the outbox are parts you build. A scheduled deployment starts a session directly, without going through the inbox.

Acknowledgements

Written by William Hu. Special thanks to Rodrigo Olivares and Michael Segner for their contributions.
