How three YC startups built their companies with Claude Code

From non-technical founders winning government contracts to solo devs building at scale, here’s how agentic coding is rewriting the startup playbook.

  • Product: Claude Code
  • Date: November 17, 2025
  • Reading time: 16 min

Since 2005, the startup accelerator Y Combinator (YC) has launched over 5,000 companies with a combined valuation of over $800B, including household names like Airbnb, Stripe, and DoorDash.

Today, agentic coding tools like Claude Code are fundamentally changing how YC startups build and scale. Founders can now ship products directly from the terminal, compressing development cycles from weeks to hours and enabling even non-technical founders to compete with established players from day one.

We spoke with three YC startups that demonstrate this transformation in action:

  • HumanLayer (F24) built their entire platform and pioneered context engineering practices with Claude Code
  • Ambral (W25) is scaling AI-powered account management with subagent-powered workflows built with Claude Code and the Claude Agent SDK
  • Vulcan Technologies (S25) is using Claude Code to tackle regulatory complexity for government and industry

Let’s dive in.

HumanLayer: From SQL agents to scaling AI-first engineering teams

Dexter Horthy was building autonomous AI agents to manage SQL warehouses when he noticed a fundamental (but understandable) challenge to agentic adoption: companies weren’t comfortable giving AI applications unsupervised access to sensitive operations like dropping database tables.

The product pivot that started it all

That realization became HumanLayer's core insight: the most useful functions in any software are often also the riskiest, especially for non-deterministic, LLM-powered systems.

"Our MVP was an agent that would coordinate with humans in Slack and could do basic cleanup, like dropping any table that hadn't been queried in 90+ days," Horthy explained. "We weren't comfortable with an AI application running raw SQL unsupervised, so we wired in some basic human approval steps."
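
To make the approval pattern concrete, here is a minimal sketch of a cleanup agent that proposes a drop but never runs it without a human "yes". Only the 90-day rule comes from Horthy's description. The Table type, clean_up, and the ask_human and run_sql callbacks are hypothetical stand-ins for a Slack prompt and a warehouse connection, not HumanLayer's API.

```python
from dataclasses import dataclass
from datetime import date, timedelta
from typing import Callable, Iterable

STALE_AFTER = timedelta(days=90)  # the 90+ day rule from the quote


@dataclass(frozen=True)
class Table:  # hypothetical record of warehouse metadata
    name: str
    last_queried: date


def clean_up(
    tables: Iterable[Table],
    today: date,
    ask_human: Callable[[str], bool],  # hypothetical: e.g. a Slack approval prompt
    run_sql: Callable[[str], None],  # hypothetical: executes SQL in the warehouse
) -> list[str]:
    """Drop stale tables, but only those a human explicitly approves."""
    dropped = []
    for table in tables:
        if today - table.last_queried < STALE_AFTER:
            continue  # recently queried, so no drop is proposed
        quoted = table.name.replace('"', '""')  # escape the SQL identifier
        statement = f'DROP TABLE "{quoted}"'
        if ask_human(statement):  # the reviewer sees the exact SQL to be run
            run_sql(statement)
            dropped.append(table.name)
    return dropped


# Illustrative data: the reviewer approves only temporary tables.
tables = [
    Table("orders", date(2024, 7, 30)),
    Table("tmp_export", date(2024, 1, 15)),
    Table("legacy_billing", date(2024, 3, 1)),
]
executed: list[str] = []
dropped = clean_up(tables, date(2024, 8, 1), lambda sql: "tmp_" in sql, executed.append)
print(dropped)  # ['tmp_export']
```

Because the approval check is ordinary code that wraps the database call, a non-deterministic model can suggest the wrong table without being able to drop it.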

In August 2024, Horthy built an MVP, demoed it to startups across SF, and landed his first paying customers.

This progress landed HumanLayer in the YC F24 batch, and the team went all in on providing an API and SDK that lets AI agents contact humans for feedback, input, and approvals across Slack, email, SMS, and other channels.

Through Q1 2025, the HumanLayer team conducted extensive customer discovery. After talking to dozens of engineering teams building AI agents, they realized there was a gap in the agentic development loop they hadn’t accounted for.

"Every team had rolled their own agent architecture," Horthy explained. "We realized we couldn't just build a better API; we needed to help establish the patterns and principles that would let the ecosystem mature."

This led Horthy to document the team's learnings in "12-Factor Agents: Patterns of reliable LLM applications." Published in April 2025, the guide synthesized their experience building production agent systems, highlighted best practices for the emerging discipline of context engineering, and went viral.

Building everything with Claude Code

With these learnings in hand, the HumanLayer team started exploring alternative product ideas and pivot angles.

When Anthropic launched Claude Code, Horthy and his team were already strong proponents of Claude models for coding. They immediately began using it to build these experiments.

"We just wrote everything with Claude Code," Horthy said. "When the Claude Agent SDK launched with Opus 4 and Sonnet 4, enabling headless agent execution, we knew this was going to be a big deal."

After months of refining their Claude Code workflows internally, Horthy began sharing them with close founder friends.

"The moment that told me we needed to go all in on this was an all-day pairing session with Vaibhav from BoundaryML (YC W23)," Horthy recalled. "Vaibhav was skeptical at first, but after we spent 7 hours shipping what would normally be 1-2 weeks of work, he was sold. I realized this workflow could work for other teams and other codebases."

Building CodeLayer: Scaling AI-first engineering

Today, HumanLayer's product CodeLayer helps teams run multiple Claude agent sessions in parallel using worktrees and remote cloud workers. The team has noticed a recurring pattern: once an engineer masters Claude Code, the productivity gains are so substantial that the real challenge becomes organizational, namely scaling these workflows across entire teams.
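
The worktree half of that idea can be sketched in a few lines: each task gets its own branch and directory, so parallel sessions don't overwrite each other's files. This is a rough local illustration, not CodeLayer's implementation. It assumes git and the claude CLI are installed and uses claude -p (non-interactive print mode). The run_parallel function and the directory naming scheme are hypothetical.

```python
import subprocess
from concurrent.futures import ThreadPoolExecutor
from pathlib import Path


def run_parallel(repo: Path, tasks: dict[str, str], run=subprocess.run) -> dict[str, str]:
    """Hypothetical helper: run one Claude session per {branch: prompt} entry."""
    repo = repo.resolve()
    paths = {}
    for branch in tasks:
        # Assumed naming scheme: a sibling directory such as app-fix-login.
        path = repo.parent / f"{repo.name}-{branch.replace('/', '-')}"
        # Create the worktrees one at a time, each on a new branch.
        run(["git", "-C", str(repo), "worktree", "add", "-b", branch, str(path)], check=True)
        paths[branch] = path

    # Start the sessions concurrently, each in its own worktree directory.
    with ThreadPoolExecutor() as pool:
        futures = {
            branch: pool.submit(
                run, ["claude", "-p", prompt],
                cwd=paths[branch], capture_output=True, text=True,
            )
            for branch, prompt in tasks.items()
        }
        return {branch: future.result().stdout for branch, future in futures.items()}
```

A call such as run_parallel(Path("app"), {"fix-login": "Fix the login redirect bug"}) leaves each result on its own branch for review. Unattended sessions also need tool permissions configured ahead of time, which this sketch leaves out.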

"Once you have multiple people on your team shipping AI-written code, you have a completely different type of problem," Horthy explained. "It's a communication, collaboration, tooling, and management problem. You have to rewire everything about how your team builds software."

Since the start of Q4 2025, HumanLayer has closed several large pilots across engineering teams of all sizes to deploy these tools and workflows, all built with Claude Code.

Ambral: Building production systems with subagents

Jack Stettner and Sam Brickman founded Ambral to solve a problem familiar to every B2B startup founder and CRO: as companies scale, the founder-level customer intimacy that drives early growth becomes impossible to maintain.

Transforming account management with the Claude Agent SDK

Whether at early-stage companies in hypergrowth or at established enterprises, account managers routinely juggle 50 to 100 accounts at once. "You can't give an effective account management experience with 1/50th of someone's attention," Stettner explained. Customer context that once fit in a founder's head scatters across systems, logs, Slack messages, meeting transcripts, and product usage data.

Ambral synthesizes signals from customer activity and interactions into AI-powered models of every account. The system pinpoints who needs attention and why, autonomously driving or recommending expansions while catching early signs of dissatisfaction to prevent churn.
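
As a toy picture of "who needs attention and why", the sketch below rolls signals up per account and ranks the results. It swaps in a plain weighted sum for Ambral's AI-powered account models, and the Signal type, weights, account names, and triage function are all hypothetical.

```python
from collections import defaultdict
from dataclasses import dataclass


@dataclass(frozen=True)
class Signal:  # hypothetical: one observation about one account
    account: str
    weight: int  # assumed scale: positive = expansion, negative = churn risk
    note: str


def triage(signals: list[Signal]) -> list[tuple[str, str, str]]:
    """Return (account, action, reason), strongest net score first."""
    by_account: dict[str, list[Signal]] = defaultdict(list)
    for signal in signals:
        by_account[signal.account].append(signal)

    ranked = []
    for account, items in by_account.items():
        score = sum(s.weight for s in items)
        # The reason is the strongest signal in the direction of the score.
        pick = max if score > 0 else min
        driver = pick(items, key=lambda s: s.weight)
        action = "expand" if score > 0 else "retain"
        ranked.append((abs(score), account, action, driver.note))

    ranked.sort(key=lambda row: row[0], reverse=True)
    return [row[1:] for row in ranked]


# Illustrative signals only.
queue = triage([
    Signal("acme", -3, "usage fell this month"),
    Signal("acme", -2, "frustrated Slack thread"),
    Signal("globex", 2, "asked about more seats"),
])
print(queue[0])  # ('acme', 'retain', 'usage fell this month')
```

Returning the reason alongside the ranking is what makes the output actionable for someone juggling dozens of accounts.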

"We're trying to provide the experience of every customer having a one-to-one account manager," Stettner said.

As CTO and sole engineer at this young startup, Stettner relies heavily on Claude Code for development and on the Claude Agent SDK to power the product itself. His setup matches each kind of work to the Claude model best suited for it.

Delegated workflow: Opus for thinking, Sonnet for building, and subagents all around

Stettner has adopted a precise workflow that pairs the strengths of different Claude models with subagents:

"I use Opus 4.1 to do research and planning. Sonnet 4.5 has been absolutely killer in terms of being able to then go and implement these plans that I create in Markdown," Stettner explained.

His development process follows three discrete phases:

  1. Research phase (Opus 4.1): Perform deep research on whatever background is needed for a feature implementation. "I think the most important thing is doing research before you plan," Stettner emphasized. "Have Claude do research for you and create a large, long research document." He uses a series of subagents to research multiple areas of the codebase in parallel.
  2. Planning phase (Opus 4.1): Create a plan with discrete phases on how to implement the feature. "I'll have Opus create a plan with phases, discrete phases on how to actually go about implementing it, and I'll go revise that plan. Maybe I'll chat with Opus about questions about certain details, or I'll manually update this markdown file."
  3. Implementation phase (Sonnet 4.5): Execute each phase of the plan systematically. "Then I'll use Sonnet 4.5 to go and implement each phase."
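
Those three phases can be sketched as a small pipeline: parallel research, a plan a human revises, then one implementation call per plan phase. This is an illustration under assumptions, not Stettner's tooling. The ask and revise callbacks, the model labels, the prompts, and the "## Phase" heading convention are hypothetical.

```python
import re
from concurrent.futures import ThreadPoolExecutor
from typing import Callable

# Hypothetical labels, not real model IDs.
PLANNER, BUILDER = "opus", "sonnet"


def split_phases(plan: str) -> list[str]:
    """Split a Markdown plan at its (assumed) '## Phase' headings."""
    parts = re.split(r"(?m)^(?=## Phase )", plan)
    return [part.strip() for part in parts if part.startswith("## Phase ")]


def build_feature(
    feature: str,
    areas: list[str],
    ask: Callable[[str, str], str],  # hypothetical: (model, prompt) -> reply
    revise: Callable[[str], str],  # hypothetical: the human edits the plan
) -> list[str]:
    # 1. Research: one parallel request per area of the codebase.
    with ThreadPoolExecutor() as pool:
        notes = pool.map(lambda area: ask(PLANNER, f"Research {area} for: {feature}"), areas)
        research = "\n\n".join(notes)

    # 2. Planning: draft a phased plan, then let a person revise it.
    draft = ask(PLANNER, f"Plan '{feature}' using '## Phase N' headings.\n\n{research}")
    plan = revise(draft)

    # 3. Implementation: execute the phases one at a time, in order.
    return [ask(BUILDER, f"Implement:\n\n{phase}") for phase in split_phases(plan)]
```

Research can fan out because the areas are independent, while implementation stays sequential because later phases usually build on earlier ones.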

This three-phase approach, influenced by some of the work Horthy is doing at HumanLayer, won out over the other workflows Stettner tried: "I tried every coding tool, and I experimented with basically every model. I just think Anthropic's models are the best at tool use right now, and that translates to code."

Building a robust research engine

The product itself mirrors this multi-agent approach. Stettner built Ambral's core research engine on the Claude Agent SDK, with a dedicated subagent for each data type.

"I spent a lot of time using the Claude Agent SDK to basically build a very robust research engine that can operate across all of this data," Stettner explained. "It's based around Claude sub-agents, and for every type of data we have a dedicated sub-agent which is an expert in understanding that data."

Whether users chat with the system or Ambral builds automations for customers, everything is backed by the Claude Agent SDK and a series of subagents that retrieve and reason across usage data, Slack messages, meeting transcripts, and product interactions.
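
One way to picture the one-expert-per-data-type design is a fan-out followed by a synthesis step. The sketch below uses plain asyncio rather than the Claude Agent SDK and is not Ambral's engine. The four data types come from the description above, while the prompts, the research function, and the call_model callback are hypothetical.

```python
import asyncio
from typing import Awaitable, Callable

# Hypothetical system prompts: one specialist per data type.
SUBAGENTS = {
    "usage": "You are an expert in usage data.",
    "slack": "You are an expert in Slack messages.",
    "meetings": "You are an expert in meeting transcripts.",
    "product": "You are an expert in product interactions.",
}
LEAD = "Combine the specialists' findings into one answer."


async def research(
    question: str,
    data: dict[str, str],
    call_model: Callable[[str, str], Awaitable[str]],  # hypothetical: (system, user) -> reply
) -> str:
    # Only consult specialists that have data for this account.
    sources = [name for name in SUBAGENTS if data.get(name)]
    # Each specialist sees only its own data, and all of them run concurrently.
    findings = await asyncio.gather(
        *(call_model(SUBAGENTS[name], f"{question}\n\n{data[name]}") for name in sources)
    )
    # The lead agent receives labeled findings, not the raw data.
    briefing = "\n".join(f"[{name}] {text}" for name, text in zip(sources, findings))
    return await call_model(LEAD, f"{question}\n\n{briefing}")
```

Keeping raw transcripts and logs inside the specialists leaves the lead agent's context free for reasoning across sources.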

The architectural inspiration came directly from Stettner's development experience: "I think how well Claude Code subagents were doing and helping me do development is what inspired me to basically want to take those same sub-agents and use it for the research engine in the product itself."

Vulcan Technologies: Empowering non-technical founders to launch products

For Tanner Jones, CEO and co-founder of Vulcan, Claude Code's impact extends far beyond productivity: it democratizes company building. The Vulcan team founded their startup believing there had to be a product that could make government work better for citizens. Because neither founder had an engineering background, that vision would have stayed out of reach without Claude Code.

Shipping a product without dedicated engineers

Vulcan tackles a problem that's been accumulating for centuries: regulatory code complexity. Virginia's House of Burgesses, the oldest continuous democratic institution in the world, exemplifies this challenge. Regulatory buildup over 400+ years has created one of the most nuanced and complex codes in the U.S.

When Aleksander Mekhanik and Tanner Jones co-founded Vulcan in April 2025, neither had a traditional engineering background. Mekhanik studied ML and mathematics in college, and Jones' last programming experience was a high school AP JavaScript class where students wrote code with pen and paper. Yet by May 1st the duo had built a prototype of their first product for Virginia's governor's office, and they won the contract over established consulting firms.

"The entire prototype was made using Claude," Jones explained. "This was pre-Claude Code. It was literally copy-pasting scripts into the web app, swapping out methods." After building the prototype, they hired their CTO, Christopher Minge, who had experience working at Google on Gemini and Waymo. Then, when Claude Code launched in June, the trio’s velocity multiplied again.

Vulcan's AI-powered regulatory analysis helped reduce the average price of a new home in Virginia by $24,000, saving Virginians over a billion dollars annually by identifying redundant and duplicative regulatory requirements. Virginia’s governor loved Vulcan’s work so much that he signed Executive Order 51, mandating that all state agencies use “agentic AI regulatory review.”

Democratizing company building

For Jones, Claude Code's impact goes beyond productivity metrics.

"If you understand language and you understand critical thinking, you can use Claude Code well," he said. "I actually think there might be some marginal benefit for people who studied humanities, because the medium by which we're communicating with AI is language. If you have a great command of language and are good at constructing well-organized ordinal lists, nested bullet points and well-thought-out processes, your prompts may execute better."

Jones credits Claude Code as a major component of Vulcan’s success: “In four months, with three founders, only one of whom was properly technical, we secured state and federal government contracts and raised an $11m seed round from some of the top VCs. None of this would have been possible without Anthropic’s unbelievable tools.”

Christopher Minge, Vulcan’s CTO with “properly technical” training, experienced his own shift in how he thinks about engineering.

"It feels a little bit like I have a co-worker at Google who I'm giving all of my ideas and tasks to, and they make mistakes frequently, but my role is delegating to several Claude Code instances and getting good at checking for common mistakes and communicating ideas effectively," Minge explained.

Best practices from YC founders

These three startups have developed battle-tested approaches to getting the most out of Claude Code:

1. Separate research, planning, and implementation into discrete sessions

"Don't make Claude do research while it's trying to plan, while it's trying to implement," Stettner advised. "Use discrete prompts and make those into discrete steps."

This pattern prevents context contamination and allows each phase to focus on its core objective. Start a new Claude Code session for each major phase, passing only the distilled conclusions forward rather than dragging the entire context history.
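
A minimal sketch of that handoff, assuming the claude CLI is installed: each claude -p call starts a new session and reads piped input, so only the text you pass in carries over. The phase prompts, the "## Conclusions" marker, the output filenames, and both helper functions are hypothetical.

```python
import subprocess
from pathlib import Path

MARKER = "## Conclusions"  # hypothetical convention for the distilled handoff
PHASES = {  # hypothetical prompts
    "research": "Research this task. Do not plan or write code.",
    "plan": "Write a phased plan. Do not write code.",
    "implement": "Implement the plan.",
}


def distill(output: str) -> str:
    """Keep only the text after the last conclusions marker."""
    _, marker, tail = output.rpartition(MARKER)
    if not marker:
        raise ValueError("phase produced no conclusions section")
    return tail.strip()


def run_phases(task: str, out_dir: Path, run=subprocess.run) -> str:
    handoff = task
    for name, prompt in PHASES.items():
        # A new process per phase: no earlier conversation is carried over.
        result = run(
            ["claude", "-p", f"{prompt} End with a '{MARKER}' section."],
            input=handoff, capture_output=True, text=True, check=True,
        )
        # Save the full output for humans, but forward only the conclusions.
        (out_dir / f"{name}.md").write_text(result.stdout, encoding="utf-8")
        handoff = f"{task}\n\n{distill(result.stdout)}"
    return handoff
```

Failing loudly when the conclusions are missing keeps a long, unfiltered transcript from leaking into the next phase.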

2. Be deliberate about context management

Stettner's advice for other founders centers on deliberate context management:

"Context is critical. When I've seen output that was unexpected or low quality, it's generally due to a contradiction that I have in a prompt somewhere," he explained. "Be very deliberate in terms of what information you're putting into a system prompt or when you choose to start a new conversation, because you don't want to cloud your context. If there's any contradictions in your prompt, you're going to receive lower quality output."
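
Contradictions often creep in when a prompt is assembled from several pieces. As a deliberately naive sketch, the hypothetical check below flags instructions that appear under both "always" and "never". It relies on exact string matching, which is our simplification rather than anything Stettner described, and the sample prompts are invented.

```python
import re

# Matches "always <action>" or "never <action>" up to a period or line break.
RULE = re.compile(r"\b(always|never)\s+([^.\n]+)", re.IGNORECASE)


def find_contradictions(*parts: str) -> list[str]:
    """Hypothetical lint: actions that are both required and forbidden."""
    seen: dict[str, set[str]] = {"always": set(), "never": set()}
    for part in parts:
        for polarity, action in RULE.findall(part):
            # Normalize case and spacing before comparing.
            seen[polarity.lower()].add(" ".join(action.lower().split()))
    return sorted(seen["always"] & seen["never"])


# Illustrative prompt fragments.
system_prompt = "Always run the tests. Never edit generated files."
task_prompt = "This is a quick prototype, so never run the tests."
print(find_contradictions(system_prompt, task_prompt))  # ['run the tests']
```

A check like this misses paraphrased conflicts, so reading the assembled prompt end to end remains the more reliable habit.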

3. Monitor and interrupt the chain of thought

"Try to scrutinize the chain of thought and watch what it's doing," Jones suggested. "Have your finger on the trigger to escape and interrupt any bad behavior."

This becomes especially important when running multiple instances. Catching a wrong direction within the first few tool calls saves significantly more time than letting Claude Code finish an entire misguided approach.
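
Jones is describing a human watching the terminal, but simple tripwires can back that up when several instances are running. Here is a rough sketch that interrupts on the first write outside the directory a task should touch. The ToolCall type, tool names, watch function, and interrupt callback are hypothetical and do not reflect Claude Code's event format.

```python
import posixpath
from dataclasses import dataclass
from pathlib import PurePosixPath
from typing import Callable, Iterable, Optional

WRITE_TOOLS = {"edit", "write"}  # hypothetical tool names


@dataclass(frozen=True)
class ToolCall:  # hypothetical event emitted by a running session
    tool: str
    path: str


def watch(
    calls: Iterable[ToolCall],
    allowed_dir: str,
    interrupt: Callable[[str], None],  # hypothetical: stops the session
) -> Optional[int]:
    """Return the step that triggered an interrupt, or None if none did."""
    for step, call in enumerate(calls, start=1):
        # Collapse ".." segments so a path cannot slip out of the directory.
        path = PurePosixPath(posixpath.normpath(call.path))
        if call.tool in WRITE_TOOLS and not path.is_relative_to(allowed_dir):
            interrupt(f"step {step}: {call.tool} touched {path}")
            return step
    return None


# Illustrative session: the task is scoped to src/billing.
session = [
    ToolCall("read", "README.md"),
    ToolCall("edit", "src/billing/invoice.py"),
    ToolCall("edit", "src/auth/session.py"),
    ToolCall("write", "src/auth/tokens.py"),
]
stopped_at = watch(session, "src/billing", print)  # stops at step 3
```

A rule like this catches scope drift, but spotting flawed reasoning still takes a person reading along.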

The new builder advantage

These three startups demonstrate a fundamental shift in how companies are built with tools like Claude Code. HumanLayer pivoted and scaled while codifying context engineering practices that are now used across the YC ecosystem. Ambral is tackling customer success at massive scale with a lean founding team. Vulcan's founders won government contracts as non-engineers.

Traditional barriers to building software, such as technical expertise, team size, and development time, are giving way to new competitive advantages: clear thinking, structured problem decomposition, and the ability to collaborate effectively with AI.

Ready to build with Claude Code? Get started.
