Building effective human-agent teams

The way we work with AI is evolving from a single-player to a multiplayer experience, where humans and agents work together as a team to achieve shared goals. We share examples of this new way of working in action.

  • Category: Perspectives
  • Product: Claude Tag
  • Date: June 24, 2026
  • Reading time: 16 min

Working with AI used to mean one person interfacing with a single chat window. Over time, AI has become increasingly capable of handling complex, long-running work like coding, research, and financial analysis. That progress has brought AI to many new surfaces, from the terminal and IDE to spreadsheets and decks, but the work has remained a “single-player” experience: one human working with one agent to accomplish individual tasks.

This is changing with the release of tools like Claude Tag. Humans and agents can now work together in the same workspace, collaborating on goals shared by a team. Work looks a lot more like a multiplayer game, with teams of humans setting the strategy and Claude executing the work.

This shift calls for new ways of working. For the last several months at Anthropic, we’ve been testing the technology required to make human-agent teams successful. In this article, we explain what multiplayer agents are and share the lessons we’ve learned building with them.

What are multiplayer agents?

We use the term “multiplayer agents” for AI models that work with many different humans at the same time. Like regular agents, they have their own memory and skills. Unlike regular agents, they also have their own credentials, and they live in the places where work happens. At Anthropic, that's inside team collaboration tools like Slack.
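
One way to picture the difference is as a data structure. The minimal sketch below assumes a hypothetical MultiplayerAgent class (the class, its fields, and the sample names are illustrative, not how Claude Tag is built). It shows a single agent with its own credential and one memory that many humans contribute to.

```python
from dataclasses import dataclass, field


@dataclass
class MultiplayerAgent:
    """Hypothetical model of one agent shared by a whole team."""
    name: str
    credential_id: str  # assumption: the agent's own identity, not borrowed from a user
    skills: set[str]
    memory: list[tuple[str, str]] = field(default_factory=list)  # (author, note)

    def observe(self, author: str, note: str) -> None:
        # Notes from every teammate land in the same memory.
        self.memory.append((author, note))

    def recall(self, keyword: str) -> list[tuple[str, str]]:
        # Case-insensitive substring match, standing in for real retrieval.
        return [(a, n) for a, n in self.memory if keyword.lower() in n.lower()]


agent = MultiplayerAgent("analyst", "svc-analyst", {"data-analysis"})
agent.observe("alice", "Exclude test accounts from the signup dataset")
agent.observe("bob", "Use UTC for all timestamps")

# A third teammate asking about the dataset benefits from Alice's note.
print(agent.recall("dataset"))
# [('alice', 'Exclude test accounts from the signup dataset')]
```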

[Image: an example of a human-agent team analyzing a dataset together in Slack]

For agents to productively participate in a team channel, they need specific capabilities:

These capabilities are the technical foundation an agent needs to work across a team of many humans. Making human-agent teams successful takes more than that, though: teams also need specific ways of working and shared norms.

Lesson 1: Work in public and give agents broad context

Teams at Anthropic share information proactively and openly. This is especially true when agents are on the team, because agents build their understanding entirely from the text a team makes searchable: Slack, code, docs, and meeting notes. Private messages, hallway conversations, and restricted documents can’t provide agents with context. For an agent, if it’s not written down and accessible, it doesn’t exist.

Instead of deciding which information agents can see one doc or Slack channel at a time, we use clearly defined security boundaries that apply to entire Slack workspaces, as well as to meeting transcripts and doc libraries. Within a security boundary, context flows to every teammate, human or AI. This gives agents and humans access to more information, and it reduces confusion about what can be shared and with whom. Humans and agents alike find it difficult to navigate the soft boundaries of per-item sharing: should this channel be public or private? Can I share this doc with that person? Is this agent allowed to see that thread? A small number of clear, workspace-level boundaries removes decision fatigue from day-to-day work.
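
As a rough illustration, workspace-level boundaries reduce every sharing question to one lookup. This sketch assumes made-up workspace, boundary, and teammate names, and a hypothetical can_read helper; real permissions would live in your collaboration tools' own settings.

```python
from dataclasses import dataclass

# Hypothetical configuration: each workspace belongs to exactly one boundary.
WORKSPACE_BOUNDARY = {
    "eng-slack": "company",
    "product-docs": "company",
    "hr-docs": "people-ops",
}

# Membership is granted per boundary, to humans and agents alike.
BOUNDARY_MEMBERS = {
    "company": {"alice", "bob", "analyst-agent"},
    "people-ops": {"bob"},
}


@dataclass(frozen=True)
class Item:
    title: str
    workspace: str  # note: no per-item access list


def can_read(teammate: str, item: Item) -> bool:
    """Allow access if the teammate is inside the item's boundary."""
    boundary = WORKSPACE_BOUNDARY.get(item.workspace)
    # Unknown workspaces map to no boundary, so access is denied.
    return teammate in BOUNDARY_MEMBERS.get(boundary, set())


print(can_read("analyst-agent", Item("Q3 spec", "product-docs")))  # True
print(can_read("analyst-agent", Item("Review notes", "hr-docs")))  # False
```

Because items carry no access list of their own, publishing a new doc or thread requires no new sharing decision.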

A high degree of transparency pays off. For instance, agents that can read decisions from team meetings won't suggest tasks or projects that were deprioritized. Agents with access to product specs beyond their own team can recommend patterns that have succeeded for others. And because agents read enormous volumes of text far faster than humans can, they routinely surface relevant work that humans would otherwise have missed. We lean heavily on our agents to stay informed and coordinated in a busy, fast-moving industry.
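
The deprioritization case can be sketched as a filter over written decisions. The structured decision log, dates, and project names here are assumptions for illustration; in practice an agent would read these decisions from meeting notes rather than from tidy tuples.

```python
from datetime import date

# Hypothetical log of (date, project, decision) entries taken from meeting notes.
DECISIONS = [
    (date(2026, 3, 2), "dark-mode", "prioritized"),
    (date(2026, 4, 6), "dark-mode", "deprioritized"),
    (date(2026, 4, 6), "search", "prioritized"),
]


def latest_status(log: list[tuple[date, str, str]]) -> dict[str, str]:
    """Replay decisions in date order so the most recent one wins."""
    status: dict[str, str] = {}
    for _, project, decision in sorted(log, key=lambda entry: entry[0]):
        status[project] = decision
    return status


def filter_suggestions(candidates: list[str], log: list[tuple[date, str, str]]) -> list[str]:
    """Drop candidates whose latest recorded decision is 'deprioritized'."""
    status = latest_status(log)
    return [c for c in candidates if status.get(c) != "deprioritized"]


print(filter_suggestions(["dark-mode", "search", "export"], DECISIONS))
# ['search', 'export']
```

If the April decision had only been made in a hallway, it would be missing from the log and the agent would keep suggesting the dropped project.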

At Anthropic, working in public looks like:

  • Choosing a handful of security boundaries at the company and creating workspaces and document sharing settings that match each security boundary
  • Defaulting new communication channels to public within the organization, and ensuring decisions land in channels, docs, and meeting notes every time
  • Writing artifacts and meeting notes so that agents can find them, since agents are now a primary consumer of team documentation
  • Making sure agents have access to the tools and information they need to get their jobs done

Making information internally public by default can require a cultural shift. However, the difference between human-agent teams with context and those without it is too stark to ignore.

Of course, some interactions are sensitive and need to stay private between one human and the AI. For those, you can send @Claude a direct message in Claude Tag, or use the existing Claude.ai and Claude Cowork applications. These tools give Claude access to private information via your personal MCP connectors, and both your conversation and what you share with the agent remain private.

Lesson 2: Every human and agent gets a defined role with the right tools for the job

Human-agent teams share one roster, one set of artifacts, and one working space. Agents have their own credentials, skills, and tool access. Different agents also hold different roles: for instance, one might own the data analysis for a project, another might maintain and enforce the design standard, and a third might run research synthesis.

When a project kicks off, humans chat with the agents to figure out which roles to assign and how everyone will work together.

Once the jobs for humans and agents are clear, an agent might spin up other agents so that each task is handled by an agent with the right memory and appropriate access. Importantly, each agent needs every tool its job requires: one that handles data analysis might need access to BigQuery, and one that performs QA might need access to the Playwright MCP.
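
A minimal sketch of that matching step, assuming roles and tools are plain string labels. The Agent class, the assign helper, and the agent names are hypothetical, and the tool labels are just tags (nothing here calls BigQuery or Playwright).

```python
from dataclasses import dataclass


@dataclass(frozen=True)
class Agent:
    """Hypothetical record of an agent's role and tool access."""
    name: str
    role: str
    tools: frozenset[str]


TEAM = [
    Agent("analyst", "data-analysis", frozenset({"bigquery"})),
    Agent("tester", "qa", frozenset({"playwright-mcp"})),
]


def assign(role: str, required_tools: set[str], team: list[Agent]) -> Agent:
    """Return the first agent that holds the role and has every required tool."""
    for agent in team:
        if agent.role == role and required_tools <= agent.tools:
            return agent
    # Fail loudly so a human can grant access or add an agent.
    raise LookupError(f"no {role} agent has {sorted(required_tools)}")


print(assign("qa", {"playwright-mcp"}, TEAM).name)  # tester
```

Raising an error when no agent qualifies surfaces a missing permission at kickoff rather than halfway through the task.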

Clearly defined roles and responsibilities set human-agent teams up for success. Humans often work in the same threads the agents do, but they hold the roles only humans can hold. This keeps the team's work coordinated and ensures human judgment is applied to the most important decisions. Without clear roles, people end up running fleets of personal AIs on the side, duplicating work and fracturing the team's context. Metrics tracking is a common case: a multiplayer agent can do the job once so that everyone sees the same numbers.

At Anthropic, having clearly defined roles on human-agent teams looks like:

  • An agreed-upon task set: the team's humans and its agents agree on who does what
  • Humans and agents working in the same shared threads, so anyone can pick up where anyone left off
  • Humans and agents having access to the right tools for their respective jobs
  • Written descriptions of each agent’s role and scope

Claude agents share the day-to-day maintenance of a codebase: triaging feedback, planning, writing code, reviewing changes, and reporting status. Each owns a clear task and works on its own schedule; people set the goals and review output.

An engineering team at Anthropic started creating rosters to codify human and agent roles, which made directing the work easier and more concrete. Some things that clicked for them early on:

  • Specific roles help humans track where responsibility lies, whether for an individual task or for the team’s entire set of responsibilities
  • Writing skill files to define agents’ roles makes specialization easy and lets people across the company quickly stand up other agents of the same type
  • As projects get more complex, the team adds agents to cover new areas, such as a release manager agent to handle new software releases

These methods let humans' mental model of a human-agent team scale as the number of agents grows.
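
A written roster can also be checked mechanically. The sketch below assumes a hypothetical Member record, made-up names and skill file paths, and a simple rule that each responsibility should have exactly one owner; it is one possible shape for a roster, not the format that team uses.

```python
from collections import defaultdict
from dataclasses import dataclass
from typing import Optional


@dataclass(frozen=True)
class Member:
    """Hypothetical roster entry for a human or an agent."""
    name: str
    kind: str  # "human" or "agent"
    owns: tuple[str, ...]
    skill_file: Optional[str] = None  # illustrative path, agents only


def audit(roster: list[Member], duties: list[str]) -> tuple[list[str], list[str]]:
    """Return (duties nobody owns, duties with more than one owner)."""
    owners: dict[str, list[str]] = defaultdict(list)
    for member in roster:
        for duty in member.owns:
            owners[duty].append(member.name)
    unowned = [d for d in duties if not owners[d]]
    contested = [d for d in duties if len(owners[d]) > 1]
    return unowned, contested


DUTIES = ["goals", "final-review", "triage", "write-code", "releases"]
roster = [
    Member("dana", "human", ("goals", "final-review")),
    Member("triager", "agent", ("triage",), "skills/triage.md"),
    Member("coder", "agent", ("write-code",), "skills/coding.md"),
]
before = audit(roster, DUTIES)
print(before)  # (['releases'], [])

# Adding a release manager agent closes the gap.
roster.append(Member("releaser", "agent", ("releases",), "skills/release.md"))
after = audit(roster, DUTIES)
print(after)  # ([], [])
```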

Lesson 3: Set a north star to make agents more proactive

Although some agents at Anthropic simply complete assigned tasks, the most important ones proactively suggest new projects and workstreams. This often happens when a team that has already given its agents rich context and clear roles adds another guide: a north star.

North stars are ambitious, wide-reaching goals that help teams decide which tasks and workstreams are the right ones. At Anthropic, humans always set the north star, grounding it in the mission and goals of the business.

Once a north star is clearly articulated in writing, humans share it with the agents on their team. Then, importantly, humans choose which agents should proactively suggest new workstreams toward this long-term goal. (It’s unlikely that every agent on the team will have the skills and earned trust needed to suggest work well.)

For example, on an internal tools team with a north star to “make product onboarding more helpful,” an agent proactively recommended copy revisions to the onboarding flow's error messages. These changes measurably increased onboarding success the following week.
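
The gating idea can be sketched as an allowlist that humans control. The Team class, the agent names, and the rule that each proposal must include a rationale are assumptions added for illustration; only the north star text comes from the onboarding example.

```python
from dataclasses import dataclass, field


@dataclass
class Team:
    """Hypothetical holder for a human-written north star."""
    north_star: str
    proposers: set[str]  # agents that humans explicitly allowed to suggest work
    review_queue: list[dict[str, str]] = field(default_factory=list)

    def propose(self, agent: str, idea: str, rationale: str) -> bool:
        # Assumption: a proposal must say how it serves the north star.
        if agent not in self.proposers or not rationale.strip():
            return False
        # Accepted proposals are queued for humans, not executed.
        self.review_queue.append(
            {"agent": agent, "idea": idea, "rationale": rationale}
        )
        return True


team = Team("make product onboarding more helpful", proposers={"ux-agent"})
accepted = team.propose(
    "ux-agent", "Revise error message copy", "Clearer errors help users finish onboarding"
)
rejected = team.propose("new-agent", "Rewrite the flow", "It could be faster")
print(accepted, rejected, len(team.review_queue))  # True False 1
```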

At Anthropic, setting a north star looks like:

  • Having humans discuss, debate, and document an ambitious north star for their human-agent team, rooted in the company’s mission and business goals
  • Sharing the north star with agents on the team and explicitly naming which agents can proactively recommend new workstreams
  • Protecting high-quality human time on the calendar, with meetings focused on the most important work

A clear north star gives agents a consistent direction to work toward and meaningful opportunities to proactively support a team’s work.

Lesson 4: Build trust over time

Teams at Anthropic grant agents autonomy in proportion to demonstrated reliability, then expand it deliberately. Engineers have successfully dispatched agents on their team to handle 500 bug fixes independently, but things certainly didn’t start off that way.

When a new human colleague joins the team, it takes time to assess their capabilities and develop strong working routines. It usually takes multiple feedback cycles to externalize all the tacit knowledge about how tasks are best completed. The same is true for agents. Users have to give an agent many different tasks to learn what it is capable of, how to describe the goal clearly, which skill files it needs, and which prompts best elicit the desired behavior. It’s also important to retest tasks as models change and improve. Prompts may need rewording, and guardrails that used to be helpful may keep a smarter model from pursuing more creative solutions.
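
Retesting is easier with a small, fixed set of tasks and checks. In this sketch the task names, checks, and canned outputs are all invented, and the two stub "models" stand in for real agent calls.

```python
from typing import Callable

Agent = Callable[[str], str]  # takes a task name, returns the agent's output

# Hypothetical suite: task name -> pass/fail check on the output.
SUITE: dict[str, Callable[[str], bool]] = {
    "changelog": lambda out: "## Fixed" in out,
    "summary": lambda out: len(out.split()) <= 5,
}


def compare(old: Agent, new: Agent) -> dict[str, list[str]]:
    """Run every task on both agents and report changes in pass/fail status."""
    report: dict[str, list[str]] = {"regressed": [], "improved": []}
    for task, check in SUITE.items():
        before, after = check(old(task)), check(new(task))
        if before and not after:
            report["regressed"].append(task)
        elif after and not before:
            report["improved"].append(task)
    return report


# Canned outputs standing in for an older and a newer model.
OLD = {"changelog": "## Fixed\n- crash on login",
       "summary": "a long rambling summary of the whole release"}
NEW = {"changelog": "Fixed a crash on login",
       "summary": "One login crash fixed"}

result = compare(lambda task: OLD[task], lambda task: NEW[task])
print(result)  # {'regressed': ['changelog'], 'improved': ['summary']}
```

A regression points to a prompt that may need rewording; an improvement suggests a guardrail that may be worth revisiting.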

Notably, we’ve found that the best long-running agents have many ways to verify their work before a human looks at it. Code has tests, of course, but most other work can be verified as well; technical docs, for example, can be checked against rubrics and style guides. When humans set the bar and ensure all work assigned to an agent can be vetted, quality stays high and doesn’t drift from the original intention. Separately, as with humans, it helps to have one agent do the task and another agent check the first agent’s work. This is often called the “Doer-Verifier” agent harness.
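
A minimal sketch of a Doer-Verifier loop for a technical doc, assuming a two-item rubric and a cap on revision rounds. The rubric, the round limit, and both functions are hypothetical stubs; in a real harness each role would be a separate agent.

```python
from typing import Callable

# Hypothetical rubric written by humans: criterion -> check.
RUBRIC: dict[str, Callable[[str], bool]] = {
    "has a title": lambda doc: doc.startswith("# "),
    "has an example": lambda doc: "Example:" in doc,
}


def verifier(doc: str) -> list[str]:
    """Return the rubric criteria the draft fails."""
    return [name for name, check in RUBRIC.items() if not check(doc)]


def doer(task: str, draft: str, failures: list[str]) -> str:
    """Stub: write a first draft, then fix whatever the verifier flagged."""
    if not draft:
        return f"Notes on {task}."
    if "has a title" in failures:
        draft = f"# {task}\n{draft}"
    if "has an example" in failures:
        draft += "\nExample: retry twice, then report the error."
    return draft


def run(task: str, max_rounds: int = 3) -> tuple[str, int, list[str]]:
    """Alternate doer and verifier; return (status, rounds used, open failures)."""
    draft, failures = "", []
    for round_no in range(1, max_rounds + 1):
        draft = doer(task, draft, failures)
        failures = verifier(draft)
        if not failures:
            return "ready for review", round_no, []
    # Out of rounds: hand the open failures to a human.
    return "escalate", max_rounds, failures


print(run("retries"))  # ('ready for review', 2, [])
```

The round limit keeps the two roles from looping forever on a criterion the doer cannot meet.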

At Anthropic, building trust with agents over time looks like:

  • Reviewing agent work manually in the beginning to vet quality, provide feedback, and design task verification checklists
  • Telling the agent to use a “verifier” agent to check its work as part of the task
  • Building reflection into the cycle and asking agents to review their own misses so work improves over time
  • Tracking which kinds of tasks each agent has earned autonomy on and expanding scope per task type after repeated successes
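
Tracking autonomy per task type might look like the sketch below. The TrustLedger class, the threshold of three consecutive successes, and the reset after a miss are assumptions chosen for illustration; each team would set its own bar.

```python
class TrustLedger:
    """Hypothetical record of earned autonomy per (agent, task type)."""

    def __init__(self, threshold: int = 3) -> None:
        self.threshold = threshold  # assumed number of consecutive successes
        self.streaks: dict[tuple[str, str], int] = {}

    def record(self, agent: str, task_type: str, passed: bool) -> None:
        key = (agent, task_type)
        # A miss resets the streak, which brings back manual review.
        self.streaks[key] = self.streaks.get(key, 0) + 1 if passed else 0

    def needs_review(self, agent: str, task_type: str) -> bool:
        return self.streaks.get((agent, task_type), 0) < self.threshold


ledger = TrustLedger()
for _ in range(3):
    ledger.record("coder", "bug-fix", passed=True)

print(ledger.needs_review("coder", "bug-fix"))    # False
print(ledger.needs_review("coder", "migration"))  # True
```

Keying on the task type matters: a strong record on bug fixes says little about how the same agent handles a different kind of work.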

One engineering leader at Anthropic took on a new team with a big backlog. To get a handle on it, he invited a few humans and a few agents to help him sort through the items and prioritize the most important ones. One set of agents read every item in the backlog, figured out whether anyone was working on it, and assigned a complexity score to anything unowned. The other set read that scored list, filtered it to the medium- and low-complexity items, and created code changes. At the beginning, humans reviewed every decision an agent made and marked any that required human input. Then the humans taught the agents to surface those decisions directly, ensuring that decisions with hard tradeoffs always had a human in the loop.
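
The two-stage split can be sketched as follows. The Item fields, the scoring heuristic (files touched), its cutoffs, and the sample backlog are all assumptions; the team's agents may well have judged complexity and tradeoffs very differently.

```python
from dataclasses import dataclass
from typing import Optional


@dataclass(frozen=True)
class Item:
    """Hypothetical backlog item."""
    id: int
    owner: Optional[str]
    files_touched: int    # assumed proxy for complexity
    hard_tradeoff: bool   # assumed flag for decisions that need a human


def score_unowned(backlog: list[Item]) -> list[tuple[Item, str]]:
    """Stage 1: skip owned items and score the rest."""
    def complexity(item: Item) -> str:
        if item.files_touched <= 2:
            return "low"
        return "medium" if item.files_touched <= 6 else "high"
    return [(item, complexity(item)) for item in backlog if item.owner is None]


def route(scored: list[tuple[Item, str]]) -> dict[str, list[int]]:
    """Stage 2: agents take low/medium items unless a human must decide."""
    routes: dict[str, list[int]] = {"agent": [], "human": [], "backlog": []}
    for item, level in scored:
        if item.hard_tradeoff:
            routes["human"].append(item.id)
        elif level in ("low", "medium"):
            routes["agent"].append(item.id)
        else:
            routes["backlog"].append(item.id)
    return routes


BACKLOG = [
    Item(1, "alice", 2, False),
    Item(2, None, 1, False),
    Item(3, None, 4, True),
    Item(4, None, 12, False),
    Item(5, None, 5, False),
]
print(route(score_unowned(BACKLOG)))
# {'agent': [2, 5], 'human': [3], 'backlog': [4]}
```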

Every week, the leader and his team asked the agents to compile a report that included “lessons & missteps,” so the agents would keep track of mistakes and avoid repeating them. Over time, the leader was able to give his agents increasingly complex code changes and spend less time guiding their day-to-day tasks.
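
One possible shape for such a report is sketched here, assuming missteps are logged with a week number and a category label. The Misstep record, the categories, and the sample lessons are invented for illustration.

```python
from dataclasses import dataclass


@dataclass(frozen=True)
class Misstep:
    """Hypothetical entry in a running lessons log."""
    week: int
    category: str
    lesson: str


def weekly_report(log: list[Misstep], week: int) -> dict[str, list[str]]:
    """List this week's lessons and flag categories already seen in earlier weeks."""
    current = [m for m in log if m.week == week]
    seen_before = {m.category for m in log if m.week < week}
    return {
        "lessons": [m.lesson for m in current],
        "repeats": sorted({m.category for m in current} & seen_before),
    }


LOG = [
    Misstep(1, "skipped-tests", "Run the tests before opening a change"),
    Misstep(2, "skipped-tests", "Attach test output to every change"),
    Misstep(2, "wrong-owner", "Check the roster before reassigning an item"),
]
print(weekly_report(LOG, 2)["repeats"])  # ['skipped-tests']
```

A repeated category is a hint that the earlier lesson did not stick and may belong in a skill file or verification checklist.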

And once the agents were more independent, the leader coached them to treat human attention as the scarce resource it is: to batch questions to be answered in a single pass, repeat key context to get a human up to speed quickly, and limit how many things each human sees at once.

Helping agents communicate well keeps them helpful and effective. Some people have agents on their team whose sole role is to batch communication and escalate only the most important items to human team members. Others set guardrails on how much work agents do per day, so that humans can meaningfully engage with it. Such guardrails help humans maintain the skills that matter to them and keep the number of items requiring human review sustainable.
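
A batching step along these lines could look like the following sketch. The Question record, the numeric priority, the limit of two items per person, and the sample questions are assumptions rather than settings from any Anthropic team.

```python
from collections import defaultdict
from dataclasses import dataclass


@dataclass(frozen=True)
class Question:
    """Hypothetical question an agent wants a human to answer."""
    human: str
    priority: int  # assumption: lower number means more important
    context: str   # repeated in the digest so the human can catch up quickly
    text: str


def build_digests(questions: list[Question], limit: int = 2) -> tuple[dict[str, str], list[Question]]:
    """Return one capped digest per human, plus the questions held for later."""
    by_human: dict[str, list[Question]] = defaultdict(list)
    for q in sorted(questions, key=lambda q: q.priority):
        by_human[q.human].append(q)
    digests, held = {}, []
    for human, items in by_human.items():
        digests[human] = "\n".join(f"[{q.context}] {q.text}" for q in items[:limit])
        held.extend(items[limit:])
    return digests, held


QUESTIONS = [
    Question("dana", 3, "docs", "Rename this heading?"),
    Question("dana", 1, "release", "Ship with the known bug?"),
    Question("dana", 2, "api", "Drop the old endpoint?"),
]
digests, held = build_digests(QUESTIONS)
print(digests["dana"])
# [release] Ship with the known bug?
# [api] Drop the old endpoint?
```

Lower-priority questions are held rather than dropped, so they can appear in a later digest.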

Questions to ask

As you’re laying the foundation for your human-agent teams, consider the following questions:

  1. Is all the information that agents and humans need internally public, accessible, and broadly searchable?
  2. Can you write down your team's roster (humans and agents), and say what each member owns?
  3. Does every human and agent on the team have access to the right tools to perform their job?
  4. Do you have rubrics or tests for humans and agents to verify key work products?
  5. Does your team have a clear north star that everyone can reference?

Moving forward

None of these patterns are new, at least not for humans. A strong north star, clear roles, thorough documentation, a shared bar for quality, and room to learn from mistakes are healthy team habits we’ve known about for decades. Agents just make it even more important not to skip them.

The teams getting the most from their agents are the ones who are most intentional about applying these fundamentals.

Acknowledgements

This article was written by Kristen Swanson, a member of the Education team at Anthropic. She’d like to thank Matt Bell, Erik Olesund, Hasnain Lakhani, Shale Craig, Nolan Caudill, Mike Schiraldi, Aleks Todorova, and Molly Vorwerck for their contributions to this piece.

Start building multiplayer agents with agent teams in Claude Code or with Claude Tag.
