Building verification loops in Claude Code with skills

How to turn your manual checks into skills, so Claude closes its own feedback loop.

  • Product: Claude Code
  • Author: Delba de Oliveira
  • Date: July 22, 2026
  • Reading time: 5 min

Most agentic coding sessions follow a loop: you ask for a change, Claude gathers context, takes action, verifies the results, and if needed, loops back to gather additional context.

Verification is how agents check their work before responding. Claude already does some of this by observing the deterministic signals in your codebase, including type checkers, linters, tests, and runtime errors. Whatever Claude can't infer from those signals is left for you to check by hand.

Those manual checks can be turned into verification loops. In Claude Code, a verification loop is an iterative process in which Claude checks its work and attempts to fix whatever fails.

Diagram: the agentic loop of 1. gathering context, 2. taking action, 3. verifying results.

In this article, we cover the most common types of verification loops and show you what we use inside Anthropic. Then we’ll show how to encode the manual checks you already do as skills, so Claude can close its own feedback loop and you can work on something else while it iterates.

New to agent loops? Read "Getting started with loops" first.

What is a verification loop?

A verification loop is a repeating cycle in which an AI agent checks its own work (by running tests, linters, or custom checks) and fixes what fails before moving on. In Claude Code, verification loops can be packaged as skills, so every session applies the same checks automatically instead of relying on a human to remember them.
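
To make the shape of that cycle concrete, here is a minimal sketch in Python. It is not how Claude Code is implemented: the function names, the three-round limit, and the toy whitespace check are all assumptions for illustration, and the fix function stands in for the agent editing its own work.

```python
from collections.abc import Callable

# Hypothetical types: a check returns failure messages (empty means it passed),
# and a fix takes the work plus those messages and returns revised work.
Check = Callable[[str], list[str]]
Fix = Callable[[str, list[str]], str]


def verification_loop(
    work: str, checks: list[Check], fix: Fix, max_rounds: int = 3
) -> tuple[str, list[str]]:
    """Check, fix, and repeat. Returns the work and any failures still open."""
    for _ in range(max_rounds):  # assumption: give up after a few rounds
        failures = [msg for check in checks for msg in check(work)]
        if not failures:
            return work, []
        work = fix(work, failures)
    # Out of rounds: re-check once more so the caller sees what is unresolved.
    return work, [msg for check in checks for msg in check(work)]


def no_trailing_whitespace(work: str) -> list[str]:
    """Toy check standing in for a linter."""
    return [
        f"line {n}: trailing whitespace"
        for n, line in enumerate(work.splitlines(), start=1)
        if line != line.rstrip()
    ]


def strip_trailing_whitespace(work: str, failures: list[str]) -> str:
    """Toy fix standing in for the agent's edit."""
    return "\n".join(line.rstrip() for line in work.splitlines())


result, remaining = verification_loop(
    "x = 1  \ny = 2", [no_trailing_whitespace], strip_trailing_whitespace
)
print(repr(result), remaining)  # 'x = 1\ny = 2' []
```

The round limit matters: a check the agent can't satisfy should come back to you as an open failure rather than spin forever.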

Built-in verification loops

Before designing your own, it helps to know which verification loops Claude already supports. Common features and approaches include:

  • /verify skill: Builds and runs your application and observes the changes.
  • Toolchain: Claude aims to catch and act on error codes and warnings from any tool you provide, such as a linter. A good practice is to list your exact build and test commands in CLAUDE.md so Claude doesn't have to infer them.
  • Code Review (research preview): A managed multi-agent service that runs an automated review pass on PRs in the repos you enable. You can fix a finding manually and push, or close the loop by commenting @claude on it (if you’ve already configured GitHub Actions, below).
  • GitHub Actions: Define a job that invokes Claude with a verification skill, and the same checks you run locally fire on every push or PR.
  • Spec validation: A skill that checks each change against a markdown spec in the repo and attempts to fix violations.
  • Rubrics in Claude Managed Agents (beta): A managed agentic service that verifies outcomes against a rubric using a separate grader agent. Failures loop back for rework automatically.
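
The toolchain item names error codes and warnings. An error code is a simple signal: a listed command either exits 0 or it doesn't. The sketch below shows that idea, assuming a hypothetical CLAUDE.md layout with one labeled command per bullet. The layout, the helper names, and the exit 0 / exit 1 stand-ins for real lint and test commands are illustrative, not a required format.

```python
import re
import subprocess

# Hypothetical CLAUDE.md excerpt; "exit 0" and "exit 1" stand in for real tools.
CLAUDE_MD = """\
# Commands
- Lint: `exit 0`
- Test: `exit 1`
"""


def listed_commands(claude_md: str) -> list[str]:
    """Assumption: each command is a bullet shaped like '- Label: `command`'."""
    return re.findall(r"^- [^:\n]+: `([^`]+)`$", claude_md, flags=re.MULTILINE)


def failing_commands(commands: list[str]) -> list[tuple[str, int, str]]:
    """Run each command and keep (command, exit code, output) for failures."""
    failures = []
    for command in commands:
        # shell=True runs the text as written, so only use a file you trust.
        proc = subprocess.run(command, shell=True, capture_output=True, text=True)
        if proc.returncode != 0:
            failures.append((command, proc.returncode, proc.stdout + proc.stderr))
    return failures


failures = failing_commands(listed_commands(CLAUDE_MD))
print(failures)  # [('exit 1', 1, '')]
```

Keeping the output alongside the exit code is the useful part, since the error text is what tells an agent what to fix.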

Writing verification loops

If you find yourself making the same small corrections every time Claude implements a feature in an existing project, it’s time to turn those steps into a custom verification loop. Start by writing down every correction you repeat.

The same goes if you're starting a new project and need to figure out how the project should behave. Write the best-practices version in plain English, the way you'd hand it to a new teammate on day one.

If you're struggling to articulate the verification check itself, ask Claude for best practices first and edit from there. Your version probably differs on a few specific points, and those differences are exactly what you want to capture.

Pro tip: The check doesn't have to be qualitative to belong here. "Reject any migration that drops a column without a backfill step" is a deterministic rule that no generic linter will catch but a project-specific one will. Anything you keep having to enforce by hand qualifies for capture as a loop.
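
As a rough sketch, that migration rule could be a small script a skill runs. It assumes plain SQL migrations and a hypothetical team convention of marking each backfill step with a "-- backfill: table.column" comment before the drop; the convention, table names, and function name are made up for illustration.

```python
import re

DROP = re.compile(
    r"ALTER\s+TABLE\s+(\w+)\s+DROP\s+COLUMN\s+(?:IF\s+EXISTS\s+)?(\w+)",
    re.IGNORECASE,
)
# Assumption: the team marks backfill steps with "-- backfill: table.column".
BACKFILL = re.compile(r"--\s*backfill:\s*(\w+)\.(\w+)", re.IGNORECASE)


def drops_without_backfill(sql: str) -> list[str]:
    """Return table.column for each drop with no backfill marker before it."""
    violations = []
    for drop in DROP.finditer(sql):
        # Only markers that appear earlier in the file count as coverage.
        earlier = sql[: drop.start()]
        covered = {(t.lower(), c.lower()) for t, c in BACKFILL.findall(earlier)}
        table, column = drop.group(1).lower(), drop.group(2).lower()
        if (table, column) not in covered:
            violations.append(f"{table}.{column}")
    return violations


# Hypothetical migration: one covered drop, one uncovered drop.
migration = """
-- backfill: users.full_name
UPDATE users SET display_name = full_name;
ALTER TABLE users DROP COLUMN full_name;
ALTER TABLE users DROP COLUMN nickname;
"""
print(drops_without_backfill(migration))  # ['users.nickname']
```

The regex ignores quoted identifiers and trusts the marker, so Claude would still need to judge whether the backfill itself is correct.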

Make it a skill

The most common way to encode repetitive steps as a verification loop is to write them as a skill, and the fastest way to create a skill is to install the skill-creator plugin and let Claude interview you.

Example:

/skill-creator Create a skill for verifying frontend changes end-to-end. Interview me about my workflow.

You can also hand-write a skill by adding a SKILL.md file in its own folder under .claude/skills/ inside your project. The simplest possible verification skill is a few lines of frontmatter plus a body (the first line below shows the file's path and is not part of the file):

# .claude/skills/verify-log-hygiene/SKILL.md
---
name: verify-log-hygiene
description: Check that error logs include the request ID and never
  include the request body. Use when the diff touches error handling
  or logging.
allowed-tools: [Read, Edit, Grep]
---
Read the error-handling paths in the current diff.

For each log call on an error path, confirm it includes the request ID
and does not pass the request body, headers, or any user-supplied payload.

Report each violation with file:line, then fix it: add the request ID
where it's missing and strip the payload from the log call.

The full schema and the philosophy behind it are in our complete guide to building skills.
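
Part of the log-hygiene check is mechanical enough to back with a script. Here is one possible sketch for a Python codebase, using the standard ast module. It assumes error paths are except blocks, the ID lives in a variable or attribute named request_id, and payloads are named body, headers, or payload; all of those names are assumptions to adapt to your project.

```python
import ast

# Assumptions: adjust these names to match your codebase.
REQUIRED = "request_id"
FORBIDDEN = {"body", "headers", "payload"}
LOG_METHODS = {"error", "exception", "warning"}


def log_violations(source: str, filename: str) -> list[str]:
    """Report file:line for log calls inside except blocks that break the rule."""
    found = set()  # a set avoids duplicates from nested handlers
    for handler in ast.walk(ast.parse(source)):
        if not isinstance(handler, ast.ExceptHandler):
            continue
        for call in ast.walk(handler):
            if not (
                isinstance(call, ast.Call)
                and isinstance(call.func, ast.Attribute)
                and call.func.attr in LOG_METHODS
            ):
                continue
            # Collect every variable and attribute name passed to the log call.
            names = set()
            for arg in call.args + [kw.value for kw in call.keywords]:
                for node in ast.walk(arg):
                    if isinstance(node, ast.Name):
                        names.add(node.id)
                    elif isinstance(node, ast.Attribute):
                        names.add(node.attr)
            if REQUIRED not in names:
                found.add((call.lineno, f"missing {REQUIRED}"))
            for leaked in names & FORBIDDEN:
                found.add((call.lineno, f"logs {leaked}"))
    return [f"{filename}:{line}: {msg}" for line, msg in sorted(found)]


# Hypothetical source under review; it is parsed, never executed.
source = """\
try:
    handle(request)
except ValueError:
    logger.error("bad input %s", request.body)
"""
print(log_violations(source, "app.py"))
# ['app.py:4: logs body', 'app.py:4: missing request_id']
```

A script like this catches the obvious cases the same way every time, and the skill's prose still covers the ones that need judgment, such as a payload renamed to another variable.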

Match the check to where it runs

Next, decide how the verification loop kicks off: standalone, embedded, chained, or on every PR.

Standalone

You invoke it deliberately, after the artifact exists. A standalone skill earns its place for cross-cutting checks that don't apply every time: a pre-commit security scan, a pre-PR accessibility audit, license-header verification across a repo. Use it for anything you want available across many workflows but don't want firing on every code change.
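
License-header verification is a good picture of a standalone check: it sweeps the whole repo rather than one diff. A minimal sketch that a standalone skill could run, assuming the project uses SPDX identifiers near the top of TypeScript files (the marker, suffixes, five-line window, and file names are assumptions):

```python
import tempfile
from pathlib import Path

# Assumptions: SPDX-style headers, TypeScript sources, header in the first 5 lines.
MARKER = "SPDX-License-Identifier:"
SUFFIXES = {".ts", ".tsx"}
HEAD_LINES = 5


def missing_headers(root: Path) -> list[str]:
    """List source files under root whose opening lines lack the marker."""
    missing = []
    for path in sorted(root.rglob("*")):
        relative = path.relative_to(root)
        if "node_modules" in relative.parts:
            continue  # skip third-party code
        if path.is_file() and path.suffix in SUFFIXES:
            head = path.read_text(encoding="utf-8").splitlines()[:HEAD_LINES]
            if not any(MARKER in line for line in head):
                missing.append(relative.as_posix())
    return missing


# Hypothetical two-file repo in a temporary directory.
with tempfile.TemporaryDirectory() as tmp:
    repo = Path(tmp)
    (repo / "good.ts").write_text("// SPDX-License-Identifier: MIT\n", encoding="utf-8")
    (repo / "bad.ts").write_text("export const x = 1;\n", encoding="utf-8")
    report = missing_headers(repo)

print(report)  # ['bad.ts']
```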

The cost is that each invocation is still a turn you have to remember to take. You've outgrown standalone once you're running it after every change. At that point, the procedure has earned a permanent home: embed it or chain it.

Embedded

An embedded check fires automatically as part of the producing skill. It belongs to one specific workflow, and that workflow now runs it without you asking.

The simplest version is a one-line append to the producing skill's body:

# .claude/skills/scaffold-component/SKILL.md
---
name: scaffold-component
description: Scaffold a new React component under src/components/, including the component file, its co-located test, and an index export. Use when the user asks to create a new component.
allowed-tools: [Read, Write, Edit, Bash, Glob]
---

# Scaffold a new React component

Given a component name (PascalCase), create the following under `src/components/<Name>/`:

1. `<Name>.tsx`: function component with a typed props interface and a default export.
2. `<Name>.test.tsx`: React Testing Library test that renders the component and asserts it mounts without throwing.
3. `index.ts`: re-export the default and any named exports.

Follow the patterns in `src/components/Button/` as the reference. Match the import alias style (`@/components/...`) used throughout the codebase.

# code continues...

After creating the component file, run eslint on it and
address any errors before reporting completion.

Verify the embed works by invoking the skill on a fresh task and confirming the new step runs as part of the output. If it doesn't, the skill's description or earlier instructions aren't pulling the appended check in.
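
Before that live run, a quick static pass can rule out simple mistakes. This sketch assumes the bracketed allowed-tools style used in this post and checks two things: that the tool the step needs is listed (eslint runs through Bash) and that the step sits in the final paragraph of the body. The function and its rules are hypothetical, and passing it doesn't replace the fresh-task test.

```python
import re


def embed_problems(skill_md: str, step: str, tool: str) -> list[str]:
    """Hypothetical preflight for a check appended to a SKILL.md file."""
    match = re.match(r"---\n(.*?)\n---\n(.*)", skill_md, flags=re.DOTALL)
    if match is None:
        return ["no frontmatter at the top of the file"]
    frontmatter, body = match.groups()

    problems = []
    # Assumption: allowed-tools is written as an inline [A, B, C] list.
    tools = re.search(r"^allowed-tools:\s*\[(.*)\]$", frontmatter, flags=re.MULTILINE)
    listed = {t.strip() for t in tools.group(1).split(",")} if tools else set()
    if tool not in listed:
        problems.append(f"{tool} is not in allowed-tools")

    # Collapse line wraps so a step split across lines still matches.
    last_paragraph = " ".join(body.strip().split("\n\n")[-1].split())
    if step not in last_paragraph:
        problems.append("step is not in the final paragraph")
    return problems


# Shortened variant of the scaffold skill with Bash deliberately left out.
skill = """\
---
name: scaffold-component
allowed-tools: [Read, Write, Edit, Glob]
---
Create the component files.

After creating the component file, run eslint on it and
address any errors before reporting completion.
"""
print(embed_problems(skill, "run eslint on it", "Bash"))
# ['Bash is not in allowed-tools']
```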

Embedded only works on skills you can edit: ones you wrote yourself, or ones installed at a project level where the SKILL.md file is under your control. Built-in skills and plugin-managed skills (the kind that get overwritten on update) are off-limits for this pattern; for those, chain instead.

Skip embedded for checks that span workflows; keep those standalone so you can invoke them from any context.

Chained

One skill calls another at its end, and several verified handoffs run end-to-end.

Members of Anthropic's Claude Code team use this pattern in their day-to-day: /code-review hunts for bugs, /simplify cleans up the diff, a /verify skill confirms end-to-end behavior, and a custom /design skill checks against guidelines in a DESIGN.md file if the change touched UI.

Chaining is also how you add verification to a skill you can't modify: build a custom wrapper skill that invokes the original, then invokes your verification skill, as depicted below:

# .claude/skills/safe-refactor/SKILL.md
Run /simplify on the current diff first.
When /simplify finishes, invoke /verify-no-public-api-changes.

What started as a habit ("I always run /verify after /simplify") becomes a contract ("/simplify always runs /verify when it finishes"). The chain runs the whole dev cycle on its own. You only step in when something escalates back to you.
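
In Claude Code the chain lives in the skill's prose, but its control flow can be modeled in a few lines. This sketch borrows the skill order described above; the invoke callback, the stop-on-first-failure rule, and treating .tsx and .css files as UI changes are assumptions for illustration, not the team's actual setup.

```python
from collections.abc import Callable
from typing import Optional


def build_chain(changed_files: list[str]) -> list[str]:
    """Order the skills, adding /design only when the change touched UI."""
    chain = ["/code-review", "/simplify", "/verify"]
    # Assumption: these extensions mark a UI change.
    if any(f.endswith((".tsx", ".css")) for f in changed_files):
        chain.append("/design")
    return chain


def run_chain(
    chain: list[str], invoke: Callable[[str], bool]
) -> tuple[list[str], Optional[str]]:
    """Return the skills that passed and the one to escalate, if any."""
    passed = []
    for skill in chain:
        # Hypothetical callback: True means the skill finished with its checks green.
        if not invoke(skill):
            return passed, skill  # assumption: stop here and hand back to a human
        passed.append(skill)
    return passed, None


# Simulate a run where /verify fails, so /design never starts.
chain = build_chain(["src/components/Card/Card.tsx"])
passed, escalated = run_chain(chain, lambda skill: skill != "/verify")
print(passed, escalated)  # ['/code-review', '/simplify'] /verify
```

Stopping at the first failure means each later step only ever sees work that cleared the earlier ones.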

You can skip chaining when the steps are independent enough that you sometimes want to run one without the others; chaining trades flexibility for automation. Chained verification loops can increase token spend, so it's best to test these loops before deploying them broadly.

On every PR

Once the chain is solid for your own changes, the same procedure can run on every PR. A teammate's change passes the same gates yours did, whether or not they remembered to invoke the chain. It's the chain you already wrote, taken one step further: the same skills, the same rubrics, the same standards, applied without depending on the author's diligence.
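
For the deterministic checks in a chain, a PR gate comes down to running them on the changed files and exiting non-zero on failure so the CI job goes red. A minimal sketch, assuming origin/main is the base branch; the function names and the example rule (a changed component needs a changed test) are hypothetical.

```python
import subprocess
from collections.abc import Callable


def changed_files(base: str = "origin/main") -> list[str]:
    """Files changed since this branch diverged from base (assumed origin/main)."""
    proc = subprocess.run(
        ["git", "diff", "--name-only", f"{base}...HEAD"],
        capture_output=True,
        text=True,
        check=True,
    )
    return proc.stdout.splitlines()


def component_has_test(files: list[str]) -> list[str]:
    """Hypothetical rule: a changed Name.tsx needs a changed Name.test.tsx."""
    return [
        f"{f}: no matching test change"
        for f in files
        if f.endswith(".tsx")
        and not f.endswith(".test.tsx")
        and f[: -len(".tsx")] + ".test.tsx" not in files
    ]


def gate(files: list[str], checks: list[Callable[[list[str]], list[str]]]) -> int:
    """Print every failure and return a process exit code."""
    failures = [msg for check in checks for msg in check(files)]
    for msg in failures:
        print(msg)
    return 1 if failures else 0


# A fixed file list keeps this demo independent of any git checkout.
code = gate(["src/components/Card/Card.tsx"], [component_has_test])
print(code)  # 1
```

In a CI job, the entry point would be sys.exit(gate(changed_files(), checks)), with enough git history fetched for the base branch to resolve.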

This is where verification stops being personal infrastructure and becomes team infrastructure. The check you wrote down to save yourself two minutes a week is now saving everyone two minutes a week, on every change. Hold off on PR-wide gates while the chain is still in flux; every adjustment becomes a team-visible event.
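
The four placements can be read as a short decision procedure. This is one interpretation of the guidance above, not an official rule set; the function and parameter names are made up, and real checks will sometimes fall between categories.

```python
def placement(
    runs_every_change: bool,
    single_workflow: bool,
    can_edit_skill: bool,
    stable_for_team: bool,
) -> str:
    """Hypothetical summary of where a verification check should run."""
    if stable_for_team:
        return "every PR"  # only once the chain has stopped changing
    if not runs_every_change or not single_workflow:
        return "standalone"  # occasional or cross-cutting checks
    if can_edit_skill:
        return "embedded"  # append the check to the producing skill
    return "chained"  # wrap a built-in or plugin-managed skill


# An every-change check on a skill you can't modify, still in flux.
print(placement(True, True, False, False))  # chained
```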

Once you have the process down, you’re ready to expand your loop engineering. The steps for creating a verification loop are the same no matter what you’re automating or where it runs:

  1. Pick the manual follow-up you did most often this week.
  2. Try out the built-in /verify skill first and see if it helps your process.
  3. Write the procedure in plain English, the way you'd hand it to a new teammate on day one.
  4. Hand it to skill-creator, or add the SKILL.md file under .claude/skills/ yourself.
  5. Invoke it on a new task, confirm the check runs as part of the output, and iterate if needed.
  6. Experiment with skill chaining to create an end-to-end verification flow.
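
If you take the do-it-yourself route in step 4, the mechanics are small. The sketch below writes a plain-English procedure to the folder layout used in this post, with only name and description frontmatter; the helper, the skill name, and its text are hypothetical examples.

```python
import json
import tempfile
from pathlib import Path


def write_skill(project: Path, name: str, description: str, procedure: str) -> Path:
    """Hypothetical helper: create .claude/skills/NAME/SKILL.md in a project."""
    path = project / ".claude" / "skills" / name / "SKILL.md"
    path.parent.mkdir(parents=True, exist_ok=True)
    # json.dumps double-quotes the description so colons don't break the YAML.
    text = (
        f"---\nname: {name}\ndescription: {json.dumps(description)}\n---\n"
        f"{procedure.strip()}\n"
    )
    # Mode "x" raises FileExistsError instead of overwriting an existing skill.
    with path.open("x", encoding="utf-8") as f:
        f.write(text)
    return path


# Hypothetical skill written into a temporary project directory.
with tempfile.TemporaryDirectory() as tmp:
    skill_path = write_skill(
        Path(tmp),
        "verify-changelog",
        "Check the changelog is updated. Use when the diff changes behavior.",
        "Confirm CHANGELOG.md has an entry for this change. Add one if missing.",
    )
    relative = skill_path.relative_to(tmp).as_posix()
    contents = skill_path.read_text(encoding="utf-8")

print(relative)  # .claude/skills/verify-changelog/SKILL.md
```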

The more you encode for Claude to follow, the more often its response will land close to what you want on the first try. Every correction you no longer make by hand frees your attention for the work that no skill can capture for you.

Get started with verification loops in Claude Code.

This article was written by Delba de Oliveira, a member of the Claude Code team.
