The evolution of agentic surfaces: building with Claude Managed Agents

As model intelligence and agentic harnesses evolve, Anthropic's Claude Managed Agents lets teams build agents and run them reliably in production at scale. Here’s why and how teams are using it.

Getting an agent into production takes more than a good prompt. The agent needs somewhere to run the code it writes, credentials to reach your data, observable sessions, and infrastructure that scales with usage. On the Applied AI team, we work at the intersection of product, research, and the customers building on Claude, and we see the same pattern repeatedly: infrastructure is what separates a prototype from a production agent. All too often, teams burn development cycles on security, state management, permissioning, and harness tuning.

Claude Managed Agents, our suite of composable APIs for building and deploying production-grade agents, pairs an agent harness tuned for performance with production infrastructure, allowing teams to go from prototype to launch in days rather than months. In this post, we'll cover the evolution of Anthropic’s agentic building blocks, why we built Claude Managed Agents, and how teams are using it in production today.

Evolving the agent architecture

When we opened up Claude to developers in 2023, the API was deliberately simple: tokens in, tokens out. You sent a prompt, Claude returned a completion, and you built the harness and underlying infrastructure.

The API grew steadily richer over the years, but the contract underneath never changed: one request, one model turn, and your application decides what happens next. For a long time, that was enough. Summarizing a document, classifying a support ticket, and rewriting a block of text all fit comfortably in a single turn.

Over time, however, the tasks people wanted to hand off stopped fitting in one turn. They wanted Claude to carry a task all the way through: look something up, act on it, see what changed, and decide what to do next. And they wanted it to operate in the systems their work already ran on, like a codebase, internal wiki, or ticketing system.

With the API, turning Claude into an agent meant building your own loop: ask the model what to do, run the tool, feed the result back, and repeat. You were responsible for building and deploying the agent scaffolding, and for retuning it as models evolved. For agents that require full customization, this approach makes sense. For more predictable, less complex workloads, re-optimizing the harness every time the model or product changed became tedious.
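To make that loop concrete, here is a minimal sketch. Every name in it (ToolCall, run_agent, lookup_ticket, the turn limit) is hypothetical, and a scripted function stands in for the model call, so it shows the shape of the loop rather than any Anthropic API.

```python
from dataclasses import dataclass


@dataclass
class ToolCall:
    """Hypothetical type: the model's request to run a tool."""
    name: str
    args: dict


def run_agent(model, tools, task, max_turns=10):
    """Ask the model, run the tool, feed the result back, repeat."""
    history = [("user", task)]
    for _ in range(max_turns):
        step = model(history)
        if not isinstance(step, ToolCall):
            return step  # anything that is not a tool call is the final answer
        history.append(("tool_call", step))
        try:
            result = tools[step.name](**step.args)
        except Exception as exc:
            result = f"error: {exc}"  # let the model see failures and react
        history.append(("tool_result", result))
    raise RuntimeError("turn limit reached")


def scripted_model(history):
    """Assumption: a fixed script in place of a real model call."""
    kind, value = history[-1]
    if kind == "user":
        return ToolCall("lookup_ticket", {"ticket_id": 7})
    return f"Ticket status: {value}"


tools = {"lookup_ticket": lambda ticket_id: "open" if ticket_id == 7 else "unknown"}
print(run_agent(scripted_model, tools, "Check ticket 7"))  # Ticket status: open
```

The loop itself is short. The decisions around it, such as turn limits, error handling, and what stays in the history, are the parts that tend to need retuning.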

Claude Code, the agentic coding tool we launched in 2025 that lets Claude interact directly with your codebase, contained our own version of that harness: the loop, tool execution, subagents, context management, and the other capabilities that made it an effective agent. Developers naturally wanted the same machinery for their own agents in other domains.

So that teams could build on top of the Claude Code harness, we released the Claude Agent SDK. It gives developers tools to build their own agents on the same machinery that runs Claude Code instead of maintaining a homegrown loop. For a lot of teams, this is when agents became practical: the harness arrived already tuned for Claude, came with infrastructure primitives, and kept improving as Claude Code did.

Even with a harness, though, deploying agents in production environments can be challenging for several reasons:

  • Hosting and scaling. Where does the agent run, how long can a process stay alive for a multi-hour task, and what scales it when usage grows?
  • Session management. Where do an agent's history and progress live? Can a run survive an interruption and resume where it left off? Can you go back and inspect what happened in previous sessions?
  • Filesystem management. Doing real work means producing artifacts: editing code, writing files, building outputs. Where does the agent get a workspace to act on, and what happens to that workspace between runs?
  • Execution isolation. The code Claude writes has to execute somewhere. What's the blast radius if it's wrong, and what boundary would you actually trust in production?
  • Credentials. The agent needs access to your systems. How does it get that access without exposing secrets or proprietary information to the code it generates?
  • Observability. When an agent works autonomously for an hour and does something surprising, can you reconstruct every step it took?

With the Agent SDK, Claude Code’s machinery provides much of this production infrastructure. The agent gets a real filesystem to work in, session state persists locally or on external storage, and observability data can be exported through OpenTelemetry into whatever monitoring stack you already run.

However, as more teams moved agents out of local development and into production, they needed a way to deploy them at scale on managed infrastructure. And as models and their harnesses became more advanced (running longer, executing more code, touching more systems, and taking more actions), scaling, security, and sandboxing became more challenging.

Several of these hurdles stem from a common architectural choice: the agent harness often runs inside the same container as the filesystem it works on. The container has to spin up (paying a startup cost) before Claude can think, the agent and the code it executes live right next to your credentials, and when the container dies, the run dies with it.

Managed Agents solves these problems by decoupling the brain from the hands. The harness that calls Claude runs separately from the sandbox where code executes, and the session (an append-only log of every model call, tool call, and result) connects the two. Claude can start reasoning before any container exists, the sandbox stays far away from your credentials, and a whole run can be reconstructed from its session at any point.
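One way to picture the split is the toy model below. The classes, event names, and scripted model are all assumptions made for illustration, not the Managed Agents implementation. It shows a harness that keeps no history of its own, so a replacement harness can continue from the session log alone.

```python
class Session:
    """Hypothetical append-only log that connects harness and sandbox."""

    def __init__(self):
        self._events = []

    def append(self, kind, payload):
        self._events.append((kind, payload))

    def events(self):
        return tuple(self._events)  # read-only snapshot


class Sandbox:
    """The hands. Assumption: a fake executor in place of a container."""

    def execute(self, command):
        return f"ran {command}"


class Harness:
    """The brain. It reads all prior context from the session."""

    def __init__(self, session, sandbox_factory):
        self.session = session
        self.sandbox_factory = sandbox_factory
        self.sandbox = None  # no container until a tool call needs one

    def step(self, model):
        action = model(self.session.events())
        self.session.append("model_call", action)
        if action["type"] == "tool":
            if self.sandbox is None:
                self.sandbox = self.sandbox_factory()
            self.session.append("tool_call", action["command"])
            self.session.append("tool_result", self.sandbox.execute(action["command"]))
        return action


def scripted_model(events):
    """Assumption: run one tool, then finish once a result is in the log."""
    if any(kind == "tool_result" for kind, _ in events):
        return {"type": "final", "text": "done"}
    return {"type": "tool", "command": "pytest"}


session = Session()
Harness(session, Sandbox).step(scripted_model)  # first harness is then discarded
replacement = Harness(session, Sandbox)
final = replacement.step(scripted_model)  # continues from the log
print([kind for kind, _ in session.events()])
# ['model_call', 'tool_call', 'tool_result', 'model_call']
```

The replacement harness finishes the run without ever creating a sandbox, because its only step needed no tool.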

When and why to use Claude Managed Agents

When you build with Managed Agents, you define the task, the tools, and the guardrails. Anthropic runs the agent on our infrastructure and handles the agentic loop underneath: providing an execution environment for tool calls, recovering when something fails, orchestrating multiple agents, and more.

When the harness doesn’t evolve alongside model intelligence, the agent breaks down. On Claude Sonnet 4.5, an agent would rush to finish as it neared the end of its context window, cutting work short rather than using the room it had left, a pattern called "context anxiety." Our fix was to add context resets to the harness, baking in an assumption that Claude needed help staying coherent near the limit. That assumption didn't survive the next model. On Claude Opus 4.5, the behavior was gone, and the resets we'd added were just overhead.
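A rough sketch of how such an assumption can end up in harness code. The names, the 80% threshold, the word-count proxy for tokens, and the choice to reset by replacing history with a summary are all hypothetical, not a description of our harness.

```python
from dataclasses import dataclass
from typing import Optional


@dataclass(frozen=True)
class HarnessPolicy:
    """Hypothetical per-model settings."""
    context_limit: int
    reset_fraction: Optional[float]  # None disables resets


def maybe_reset(messages, policy, summarize):
    """Replace the history with a summary once usage crosses the threshold."""
    if policy.reset_fraction is None:
        return messages
    used = sum(len(m.split()) for m in messages)  # assumption: words as tokens
    if used < policy.reset_fraction * policy.context_limit:
        return messages
    return [summarize(messages)]


def summarize(messages):
    """Assumption: a placeholder for a real handoff summary."""
    return f"summary of {len(messages)} messages"


history = ["read the spec"] * 30  # 90 words in total
with_resets = HarnessPolicy(context_limit=100, reset_fraction=0.8)
without_resets = HarnessPolicy(context_limit=100, reset_fraction=None)

print(len(maybe_reset(history, with_resets, summarize)))     # 1
print(len(maybe_reset(history, without_resets, summarize)))  # 30
```

For a model that stays coherent near the limit, the first policy pays for a summary and discards detail with nothing gained, so someone has to notice the change and switch it off.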

For most organizations, maintaining a harness is overhead that doesn't differentiate their product. Harnesses have to be tuned to specific model behaviors; primitives like compaction, tool execution, and caching work differently on Claude than on other models. With Claude Managed Agents, the harness evolves alongside the model, so teams can focus on what will differentiate their agents: context management and domain expertise.

To enable developers to configure the context and tools necessary to build effective agents, Managed Agents is built around three primary resources: agents, environments, and sessions. An agent is a configuration: a model, a prompt, a set of tools, and the guardrails around them. An environment is the execution context the agent runs in: the sandbox container, its networking rules, and the packages pre-installed in it, hosted on our cloud or on infrastructure you control. Each run is a session, which pairs an agent with an environment and gets its own isolated sandbox instance. Sessions persist their full event history, sandbox state, and outputs server-side, so long-running work can pause, resume cleanly, and be traced step by step after the fact. With Managed Agents, you can define an agent and an environment once, then run many sessions against the same configuration as your workload grows.
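The relationship among the three resources can be sketched as plain data types. The class and field names and the example values below are assumptions for illustration and do not mirror the actual API schema; the point is that configuration is shared while per-run state is not.

```python
from dataclasses import dataclass, field


@dataclass(frozen=True)
class Agent:
    """Hypothetical shape: what the agent is."""
    model: str
    prompt: str
    tools: tuple
    guardrails: tuple


@dataclass(frozen=True)
class Environment:
    """Hypothetical shape: where the agent runs."""
    packages: tuple
    allowed_hosts: tuple
    hosting: str  # assumed values: "managed" or "self-hosted"


@dataclass
class Session:
    """One run: shared configuration, private history and sandbox state."""
    agent: Agent
    environment: Environment
    events: list = field(default_factory=list)
    sandbox_files: dict = field(default_factory=dict)


# Define the agent and environment once (all values are placeholders).
agent = Agent("example-model", "Triage bug reports.", ("bash",), ("ask before deleting",))
env = Environment(("pytest",), ("example.com",), "managed")

# Run many sessions against the same configuration.
first, second = Session(agent, env), Session(agent, env)
first.sandbox_files["notes.txt"] = "draft"

print(first.agent is second.agent)  # True
print(second.sandbox_files)         # {}
```

Freezing the agent and environment makes them safe to reuse across runs, while each session gets its own mutable state.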

Building for production and scale on Managed Agents

Within Applied AI, we see agents go from prototype to production both inside Anthropic and in our customers’ systems, across coding, finance, support, legal, and a dozen other domains. This gives us a clear view of what separates a demo from a production-ready agent and where teams often get stuck.

Below, we share the most common reasons to build on a managed service like Claude Managed Agents:

1. Credentials are kept out of the sandbox. When everything runs in one container, the code Claude generates sits right next to your credentials, so a prompt injection could leak a token by convincing the model to read its own environment. Robust guardrails inside the container can protect against this, but a decoupled architecture is much more secure because it keeps credentials out of the sandbox entirely. Tokens for MCP servers, CLIs, and GitHub repos live in a separate vault, and a proxy fetches and decrypts them only on demand. Managed Agents provides Vaults that handle credentials out of the box, so you don’t need to run your own secret store or transmit tokens on every call, and you don't lose track of which end user an agent acted on behalf of. Vault credentials are protected with envelope encryption before storage, and retrieval requires a signed request token for verification.

2. Lower latency from eliminated sandbox overhead. Latency is top of mind for many enterprise teams, since users feel it acutely when they’re waiting for Claude to respond. Without the Managed Agents architecture, a container has to spin up for every session, even those where the agent only needs to think and never runs a tool. That setup time is wasted, and the user feels it as a delay before the first response. With Managed Agents, Claude begins reasoning immediately while the environment spins up in parallel, and sessions that never run a tool skip the container entirely. The user sees the first token without waiting on container startup, and the environment is ready by the time the agent needs to run something. In our testing, that cut time to first token by roughly 60% in the median case (p50) and by over 90% in the slowest cases (p95).

3. Reliable, persistent sessions that enable session management, observability, and memory. Instead of request/response, Managed Agents thinks in terms of events. A session is an ongoing stream of events: every model call, tool call, and result is appended to a log that lives outside the process running the agent. With this architecture, you get real-time updates as events stream in while the agent works, and you can resume any session later with no database or save points to manage. History is preserved between interactions unless you delete the session, and when a session goes idle, its container is checkpointed so you can pick up cleanly from where it paused. And because the whole run is already a record of events, observability and memory come with it: the Claude Developer Console offers a native visual timeline of your agent sessions and a debugging experience that lets you examine any transcript in depth. Features like Memory and Dreaming build on the same session durability. Dreaming is a scheduled process that reviews your agent's persistent session logs and memory stores between sessions, extracts patterns such as recurring mistakes and user preferences, and curates memories so your agents improve over time.

4. Flexibility between Anthropic-managed and self-hosted cloud containers. By default, Managed Agents lets you delegate both orchestration and tool execution to Anthropic-managed cloud containers, which simplifies hosting and scaling and shortens the path to production. Because the brain is decoupled from the hands, the hands can live anywhere, including inside your Virtual Private Cloud (VPC). We therefore also offer self-hosted sandboxes for teams that want control over tool execution, so the agent’s code, filesystem, and network egress never leave their environment. We also provide MCP tunnels, which let you connect Claude to Model Context Protocol (MCP) servers that run inside your private network. Self-hosted sandboxes control where the agent’s code executes, and MCP tunnels control how Anthropic reaches MCP servers in your network; together, they let you decide exactly what stays inside your boundary.
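The credential pattern in the first point can be sketched as follows. All names and values are hypothetical, HMAC-SHA256 is our stand-in for the signed request token (the actual scheme isn't described here), and envelope encryption is left out. In a real deployment the vault and proxy would sit in separate processes from the sandbox; a single script only shows the flow.

```python
import hashlib
import hmac
import json


def sign(key, user, service):
    """Assumption: HMAC-SHA256 over the (user, service) pair."""
    message = json.dumps([user, service]).encode()
    return hmac.new(key, message, hashlib.sha256).hexdigest()


class Vault:
    """Hypothetical store. Secrets are plaintext here for brevity only."""

    def __init__(self, key, secrets):
        self._key, self._secrets = key, secrets

    def fetch(self, user, service, signature):
        if not hmac.compare_digest(sign(self._key, user, service), signature):
            raise PermissionError("invalid request signature")
        return self._secrets[(user, service)]


class Proxy:
    """Attaches the token on demand and returns only the response."""

    def __init__(self, vault, key, user, send):
        self._vault, self._key, self._user, self._send = vault, key, user, send
        self.audit = []  # records which end user each call was made for

    def call(self, service, request):
        signature = sign(self._key, self._user, service)
        token = self._vault.fetch(self._user, service, signature)
        self.audit.append((self._user, service))
        return self._send(request, token)


def fake_upstream(request, token):
    """Assumption: a stand-in for the remote service."""
    return f"200 {request}" if token == "example-token" else "401"


key = b"example-signing-key"
vault = Vault(key, {("alice", "github"): "example-token"})
proxy = Proxy(vault, key, "alice", fake_upstream)

# The sandbox side names a service and a request; it never receives the token.
print(proxy.call("github", "list repos"))  # 200 list repos
```

Because only the request and response cross into the sandbox, an injected instruction to print the environment would find no token there.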
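The latency effect in the second point comes down to ordering, which this small sketch illustrates. The function names and delays are made up and unrelated to the measured numbers.

```python
import asyncio


async def start_sandbox(log):
    await asyncio.sleep(0.05)  # assumed container startup time
    log.append("sandbox ready")


async def first_token(log):
    await asyncio.sleep(0.01)  # assumed model time to first token
    log.append("first token")


async def coupled():
    """One container: the model waits for startup to finish."""
    log = []
    await start_sandbox(log)
    await first_token(log)
    return log


async def decoupled():
    """Startup runs concurrently while the model begins reasoning."""
    log = []
    boot = asyncio.create_task(start_sandbox(log))
    await first_token(log)
    await boot  # wait only for whatever startup time remains
    return log


print(asyncio.run(coupled()))    # ['sandbox ready', 'first token']
print(asyncio.run(decoupled()))  # ['first token', 'sandbox ready']
```

In the coupled version, time to first token is startup time plus model time. In the decoupled version it is model time alone.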

The built-in observability console for Claude Managed Agents records every event, so you can scrub the timeline, open any step, and read its raw payload.
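A minimal sketch of why an event log yields both a timeline and raw material for memory. The JSON Lines format, event kinds, and function names are assumptions, and the simple frequency count is a deliberately crude stand-in for pattern extraction, not how Dreaming works.

```python
import json
from collections import Counter
from io import StringIO


def append_event(log, kind, payload):
    """Assumption: one JSON object per line, written append-only."""
    log.write(json.dumps({"kind": kind, "payload": payload}) + "\n")


def read_events(log):
    return [json.loads(line) for line in log.getvalue().splitlines()]


def timeline(events):
    """One label per step; the index leads back to the raw payload."""
    return [f"{i}: {event['kind']}" for i, event in enumerate(events)]


def recurring_errors(sessions, min_sessions=2):
    """Return error messages seen in at least min_sessions distinct sessions."""
    counts = Counter()
    for events in sessions:
        # A set counts each message at most once per session.
        counts.update({e["payload"] for e in events if e["kind"] == "error"})
    return sorted(msg for msg, n in counts.items() if n >= min_sessions)


# In-memory buffers stand in for durable server-side storage.
log_a, log_b = StringIO(), StringIO()
append_event(log_a, "tool_call", "run tests")
append_event(log_a, "error", "missing fixture")
append_event(log_b, "error", "missing fixture")
append_event(log_b, "error", "timeout")

sessions = [read_events(log_a), read_events(log_b)]
print(timeline(sessions[0]))       # ['0: tool_call', '1: error']
print(recurring_errors(sessions))  # ['missing fixture']
```

Both views are derived by reading the same log, so neither needs extra instrumentation in the agent.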

Beyond these features, Managed Agents also offers outcomes (which let an agent grade its own work against a rubric), multi-agent orchestration, permission policies, and webhooks.
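As a rough illustration of grading against a rubric, the sketch below checks a draft and revises it until it passes or a round limit is hit. The names, the revise loop, and the string checks that replace model-based grading are all assumptions, not the outcomes API.

```python
def grade(draft, rubric):
    """Return the names of the criteria the draft fails."""
    return [name for name, check in rubric.items() if not check(draft)]


def work_until_pass(draft, revise, rubric, max_rounds=3):
    """Hypothetical loop: grade, revise, and stop on a pass or at the limit."""
    failed = grade(draft, rubric)
    for _ in range(max_rounds):
        if not failed:
            break
        draft = revise(draft, failed)
        failed = grade(draft, rubric)
    return draft, failed


# Assumption: substring checks stand in for a model judging each criterion.
rubric = {
    "has summary": lambda d: "Summary:" in d,
    "mentions tests": lambda d: "Tests:" in d,
}
fixes = {
    "has summary": "Summary: fix null check.",
    "mentions tests": "Tests: added one case.",
}


def revise(draft, failed):
    """Assumption: a scripted reviser that fixes one criterion per round."""
    return draft + "\n" + fixes[failed[0]]


result, remaining = work_until_pass("Patch notes", revise, rubric)
print(remaining)  # []
```

Returning the remaining failures lets the caller tell a pass from a run that simply ran out of rounds.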

How customers are building on Managed Agents today

Across industries, customers are already shipping agents in production with Claude Managed Agents. Here are a few examples:

  • Notion runs its Custom Agents on Managed Agents: teams assign work to Claude straight from a task board, Claude picks up the docs, meeting notes, and connected data around each task, and the finished code, decks, and sites land back in the workspace for review. Dozens of tasks run in parallel, and Notion's team has described an early prototype that turned roughly twelve hours of work into twenty minutes.
  • Rakuten used Managed Agents to ship specialist agents across product, sales, marketing, and finance, each live within about a week.
  • Sentry paired its Seer debugging agent with a Claude agent that writes the patch and opens the PR; a single engineer built it in weeks instead of months.
  • Asana built AI Teammates that pick up tasks inside projects, and Atlassian put developer agents into Jira workflows.

Getting started with Claude Managed Agents

We built Managed Agents to make it as easy as possible to spin up agents through Claude Code and the Claude Developer Console at platform.claude.com. The Console’s quickstart, for example, lets you start from an agent template or describe an agent in plain language, then turn it into a production-ready agent you can secure and deploy in minutes.

The agent quickstart at platform.claude.com: start from a template or describe what you want to build.
A few steps later: the agent is created, the environment is configured, and a session is live. The console streams the run as it happens.

In Claude Code, the /claude-api skill is included by default and gives Claude detailed, up-to-date reference material for building applications on Claude Managed Agents. We highly recommend using it for best practices when you set up your Managed Agents application. To get started, run /claude-api managed-agents-onboard for an interview-driven walkthrough of setting up a new Managed Agent from scratch.

The future of building managed agents

As teams share what they’re building with Managed Agents, we see that the time they used to spend on production infrastructure now goes to what differentiates their agents: managing context and tailoring the experience to users. Now, when a new model comes out, you update your agent to use it, rerun your evals, and ship the improvement without touching the architecture underneath.
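That upgrade flow might look something like the sketch below. The config type, model names, canned answers, and the rule of shipping only when the pass rate doesn't drop are all hypothetical.

```python
from dataclasses import dataclass, replace


@dataclass(frozen=True)
class AgentConfig:
    """Hypothetical agent configuration."""
    model: str
    prompt: str


def pass_rate(config, run, cases):
    """Fraction of eval cases where the output matches exactly."""
    return sum(run(config, question) == want for question, want in cases) / len(cases)


def upgrade(config, new_model, run, cases):
    """Swap only the model field; keep the change if evals do not regress."""
    candidate = replace(config, model=new_model)
    if pass_rate(candidate, run, cases) >= pass_rate(config, run, cases):
        return candidate
    return config


# Assumption: canned answers stand in for real agent sessions.
answers = {
    "model-a": {"q1": "yes", "q2": "yes"},
    "model-b": {"q1": "yes", "q2": "no"},
}
cases = [("q1", "yes"), ("q2", "no")]


def run(config, question):
    return answers[config.model][question]


current = AgentConfig("model-a", "Answer yes or no.")
print(upgrade(current, "model-b", run, cases).model)  # model-b
```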

We’re excited to see what you build.

This article was written by Gagan Bhat and Isabella He, Members of Technical Staff on Anthropic’s Applied AI team. They'd like to thank Hema Thanki, Jess Yan, and Molly Vorwerck for their contributions.
