How Carta Healthcare gets AI to reason like a clinical abstractor

Inside a clinical data abstraction platform processing 22,000 surgical cases a year—and how the team reached 99% accuracy by getting context engineering right.

  • Product: Claude Platform
  • Date: April 8, 2026
  • Reading time: 5 min

In our new series, How startups build with Claude, we highlight how hypergrowth organizations are transforming their industries with AI. In this article, we share engineering lessons from building Lighthouse, Carta Healthcare's clinical data abstraction platform, and explain why context engineering matters as much as model capability when you’re building AI-powered systems at scale.

The quick pitch
  • Name: Carta Healthcare
  • Founded: 2017
  • CEO: Brent Dover
  • Stack: Claude in Amazon Bedrock
  • Growth: 10x growth in the last 3 years, supporting 125+ hospitals

Clinical registries collect standardized data on patients who share a common diagnosis, procedure, or condition. Hospitals submit to registries to benchmark outcomes, identify gaps in care, and drive quality improvement, but registries are only as valuable as the data that feeds them, and producing that data is harder than it looks.

Turning patient records into registry-ready data is called clinical data abstraction. Trained abstractors read through charts, interpret physician notes, reconcile conflicting documentation, and apply clinical judgment where the record isn't clear. A routine case can take 60 minutes; a complex one can take five or six hours. For a large health system, that adds up to more than 11,000 hours of skilled labor annually for a single registry program.

Traditional automation tools haven't been able to close the gap. Rules-based systems and NLP can handle predictable documentation, but clinical language is rarely predictable. The same finding might appear as a structured field at one hospital and be buried in free text at another. Edge cases multiply, context matters, and the cost of getting it wrong isn't a bad recommendation. It's flawed quality data that undermines the registry entirely.

That gap is exactly what Carta Healthcare, a clinical data management company, built software to close at scale. Its platform, Lighthouse, uses Claude to reason across clinical documentation the way a trained abstractor would.

What the team discovered in the process reshaped its approach and offers a blueprint for any team trying to get AI from pilot to production.

From rules-based extraction to clinical reasoning

The questions registry abstractors answer aren't simple lookups in a database.

For example, answering "What was the most recent glucose before the procedure?" requires knowing the exact procedure start time, then finding the latest lab value that precedes it. "Was aspirin prescribed at discharge?" requires distinguishing a medication ordered for the patient to take home from one administered during their stay.
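
The aspirin question shows how far a lookup can drift from the right answer. Here is a minimal sketch, assuming a hypothetical `MedOrder` record with a clean `setting` label and an invented chart; none of it comes from Lighthouse.

```python
from dataclasses import dataclass


@dataclass
class MedOrder:
    """Hypothetical medication record; field names are illustrative."""
    drug: str
    setting: str  # assumed values: "inpatient" or "discharge"


def mentions_drug(orders: list[MedOrder], drug: str) -> bool:
    """Naive lookup: true if the drug appears anywhere in the chart."""
    return any(o.drug.lower() == drug.lower() for o in orders)


def prescribed_at_discharge(orders: list[MedOrder], drug: str) -> bool:
    """True only if the drug was ordered for the patient to take home."""
    return any(
        o.drug.lower() == drug.lower() and o.setting == "discharge"
        for o in orders
    )


# Invented chart: aspirin was given during the stay but not sent home.
chart = [MedOrder("Aspirin", "inpatient"), MedOrder("Atorvastatin", "discharge")]
print(mentions_drug(chart, "aspirin"))            # True
print(prescribed_at_discharge(chart, "aspirin"))  # False
```

The sketch is easy only because `setting` is handed to it. When a chart has no such label, someone has to infer it from the notes.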

The obvious approach is to automate those judgments with rules: map how clinicians document specific findings, build extraction logic around those patterns, and scale from there. But clinical documentation isn't consistent enough for that to work. The same finding is recorded in a structured field at one hospital and as free text in a clinical note at another.
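
A toy rule makes the failure concrete. This sketch assumes a hypothetical regular expression tuned to one hospital's format for left ventricular ejection fraction (LVEF); the three note snippets are invented for illustration.

```python
import re
from typing import Optional

# Hypothetical rule tuned to one hospital's "LVEF: <number>%" format.
EF_RULE = re.compile(r"LVEF:\s*(\d+)\s*%")


def extract_ef(text: str) -> Optional[int]:
    """Return the first value matching the rule, or None if nothing matches."""
    match = EF_RULE.search(text)
    return int(match.group(1)) if match else None


# Invented snippets: all three describe a current value of 35%.
structured = "LVEF: 35%"
free_text = "Echo shows an ejection fraction of roughly thirty-five percent."
with_history = "Prior LVEF: 55% (2019); now reduced to 35%."

print(extract_ef(structured))    # 35
print(extract_ef(free_text))     # None (finding missed)
print(extract_ef(with_history))  # 55 (historical value, wrong answer)
```

The third case is the more dangerous one: the rule returns a plausible number with no sign that it picked the wrong one.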

Carta Healthcare’s early systems used natural language processing (NLP) to extract registry data automatically. Pattern recognition, it turned out, can't replicate clinical judgment.

"That's where Carta Healthcare started years ago with NLP, and it's exactly why we moved to LLMs," says Hannah Glaser, Applied AI Applications Manager at Carta Healthcare.

Getting the reasoning right is critical because three abstractors can review the same cardiac case and reach different but defensible answers. Physician notes point one way, imaging studies another. The right answer requires weighing both, and that's not a problem you can rule your way out of.

"What an AI system needs to understand is what a trained clinical abstractor understands: how to read clinical language in context, weigh conflicting evidence across documents, apply temporal logic relative to specific procedure dates, and handle ambiguity," Glaser says. "If weight was assessed after the procedure, a skilled abstractor knows that doesn't count as a pre-procedure weight, and the system needs to know that too."

Carta Healthcare evaluated several models before settling on Claude.

“No other model we evaluated showed the same capability for understanding and interpreting clinical documentation,” says Glaser.

Building the right context

Every data point Lighthouse extracts needs different source documents, a different time window, and a different amount of context to answer correctly.

This is the core challenge of context engineering: an AI agent's performance isn't determined solely by the model. It's determined by what the model is given to work with. The best prompt in the world underperforms if it's fed incomplete, unordered, or poorly scoped information. Getting context right—what to include, what to exclude, and in what sequence—is the engineering work that separates a prototype from a production system.

Take pre-procedure weight. The requirement isn't "find a weight in the record." It's "find a weight documented before a specific procedure start time." The most recent weight may have been recorded two days after the operation. That value is inadmissible.
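
That time boundary can be sketched in a few lines. The `Observation` type, the `latest_before` helper, and the readings are assumptions for illustration, as is the choice to exclude a value recorded exactly at the start time.

```python
from datetime import datetime
from typing import NamedTuple, Optional


class Observation(NamedTuple):
    """Hypothetical timestamped measurement."""
    taken_at: datetime
    value: float


def latest_before(obs: list[Observation], cutoff: datetime) -> Optional[Observation]:
    """Return the newest observation strictly before cutoff, or None."""
    eligible = [o for o in obs if o.taken_at < cutoff]  # assumption: strict bound
    return max(eligible, key=lambda o: o.taken_at, default=None)


# Invented readings in kilograms.
procedure_start = datetime(2025, 3, 10, 8, 0)
weights = [
    Observation(datetime(2025, 3, 3, 9, 0), 82.0),
    Observation(datetime(2025, 3, 9, 18, 30), 81.4),
    Observation(datetime(2025, 3, 12, 7, 0), 84.1),  # two days after the operation
]

print(max(weights, key=lambda o: o.taken_at).value)   # 84.1 (inadmissible)
print(latest_before(weights, procedure_start).value)  # 81.4
```

Returning `None` when nothing qualifies matters: an empty answer is safer than silently falling back to a post-operative value.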

Carta Healthcare’s system incorporates patient-specific context at runtime so Claude has a precise time boundary for each question. The prompt for pre-procedure glucose specifies the procedure start time and asks for the most recent glucose before that moment. Without that specificity, even a strong model is working from incomplete information that any trained abstractor would catch immediately.
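
One way to inject that boundary at runtime is a template filled in per patient. This is a rough sketch, not Carta Healthcare's prompt: the wording, the `<labs>` tags, the function name, and the lab lines are all assumptions.

```python
from datetime import datetime

# Hypothetical prompt wording; only the idea of stating the start time is from the article.
TEMPLATE = (
    "The procedure started at {start}.\n"
    "Using only the lab results below, report the most recent glucose value "
    "collected before that time.\n"
    "If no value qualifies, answer \"not documented\".\n\n"
    "<labs>\n{labs}\n</labs>"
)


def build_glucose_prompt(procedure_start: datetime, lab_lines: list[str]) -> str:
    """Fill the template with one patient's start time and lab results."""
    return TEMPLATE.format(
        start=procedure_start.strftime("%Y-%m-%d %H:%M"),
        labs="\n".join(lab_lines),
    )


# Invented lab results on either side of the start time.
prompt = build_glucose_prompt(
    datetime(2025, 3, 10, 8, 0),
    ["2025-03-10 06:15 glucose 112 mg/dL", "2025-03-10 13:40 glucose 168 mg/dL"],
)
print(prompt.splitlines()[0])  # The procedure started at 2025-03-10 08:00.
```

The question stays fixed across patients; only the boundary and the evidence change.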

“The hardest problems we solved weren't about building a perfect prompt, they were about context construction,” says Matthew Mazzanti, Software Engineering Manager at Carta Healthcare. For Carta Healthcare’s team, the hard work was building the pipeline that assembles the right information at runtime—the right documentation, the right timeframe, the right priority order.

“Integrating, organizing, and surfacing the right data at the right time is the real work. A perfectly written prompt with bad context gives bad answers. A straightforward prompt with the right context delivers the results you need,” says Mazzanti.
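
A pipeline like that might be driven by a small spec per data point: which documents count, over what window, in what order, and up to what size. The sketch below is one possible shape; `Document`, `FieldSpec`, the document kinds, the 30-day window, and the character budget are all hypothetical.

```python
from dataclasses import dataclass
from datetime import datetime, timedelta


@dataclass(frozen=True)
class Document:
    """Hypothetical chart document."""
    kind: str
    written_at: datetime
    text: str


@dataclass(frozen=True)
class FieldSpec:
    """Hypothetical per-data-point context rules."""
    kinds: tuple[str, ...]  # allowed document kinds, highest priority first
    lookback: timedelta     # how far before the procedure to look
    max_chars: int          # simple stand-in for a token budget


def assemble_context(
    docs: list[Document], spec: FieldSpec, start: datetime
) -> list[Document]:
    """Filter by kind and time window, order by priority, then fit the budget."""
    eligible = [
        d for d in docs
        if d.kind in spec.kinds and start - spec.lookback <= d.written_at < start
    ]
    # Two stable sorts: priority order overall, newest first within each kind.
    eligible.sort(key=lambda d: d.written_at, reverse=True)
    eligible.sort(key=lambda d: spec.kinds.index(d.kind))

    selected, used = [], 0
    for doc in eligible:
        if used + len(doc.text) <= spec.max_chars:  # skip what does not fit
            selected.append(doc)
            used += len(doc.text)
    return selected


# Invented chart and spec for pre-procedure weight.
start = datetime(2025, 3, 10, 8, 0)
spec = FieldSpec(("anesthesia_note", "nursing_note"), timedelta(days=30), 500)
docs = [
    Document("nursing_note", datetime(2025, 3, 9), "Weight 81.4 kg"),
    Document("anesthesia_note", datetime(2025, 3, 8), "Pre-op weight 81.9 kg"),
    Document("nursing_note", datetime(2025, 3, 12), "Weight 84.1 kg"),   # too late
    Document("nursing_note", datetime(2024, 11, 2), "Weight 79.0 kg"),   # too old
    Document("billing", datetime(2025, 3, 9), "Claim submitted"),        # wrong kind
]
context = assemble_context(docs, spec, start)
print([d.kind for d in context])  # ['anesthesia_note', 'nursing_note']
```

Keeping these rules in data rather than code means each data point can have its own sources and window without a separate pipeline.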

Glaser's advice for teams in the same position? Start by asking whether you're giving the model what it needs to reason, or asking it to figure things out from whatever's available.

Mazzanti's advice is about evaluation: measure at a fine enough grain to see where a failure starts. "When something underperforms, you can trace it back to a specific prompt, a context issue, or a retrieval gap rather than staring at an aggregate score wondering what went wrong," he says. "Build your evaluation framework early, make it granular, and design it to isolate variables. Skip this, and you'll spend more time debugging than building."

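A granular evaluation of that kind could label each miss by the earliest stage where it went wrong. This is a minimal sketch, assuming each test case records which document holds the answer; `EvalCase`, the labels, and the cases are hypothetical.

```python
from collections import Counter
from dataclasses import dataclass


@dataclass
class EvalCase:
    """Hypothetical evaluation record for one data point on one chart."""
    data_point: str
    gold_doc: str         # id of the document that holds the answer (assumed known)
    retrieved: set[str]   # ids returned by retrieval
    in_context: set[str]  # ids that made it into the final prompt
    expected: str
    predicted: str


def diagnose(case: EvalCase) -> str:
    """Attribute a miss to the earliest pipeline stage that failed."""
    if case.predicted == case.expected:
        return "correct"
    if case.gold_doc not in case.retrieved:
        return "retrieval_gap"
    if case.gold_doc not in case.in_context:
        return "context_issue"
    return "prompt_issue"  # the evidence was present, yet the answer was wrong


# Invented cases, one per outcome.
cases = [
    EvalCase("weight", "d1", {"d1"}, {"d1"}, "81.4", "81.4"),
    EvalCase("weight", "d2", {"d9"}, {"d9"}, "77.0", "79.0"),
    EvalCase("glucose", "d3", {"d3", "d4"}, {"d4"}, "112", "168"),
    EvalCase("aspirin", "d5", {"d5"}, {"d5"}, "no", "yes"),
]
report = Counter((c.data_point, diagnose(c)) for c in cases)
for (data_point, outcome), count in sorted(report.items()):
    print(data_point, outcome, count)
```

An aggregate score would report one correct answer out of four; the breakdown points to three different fixes.
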
At one large health system, Lighthouse processed over 22,000 surgical cases annually across 14 hospitals. Inter-rater reliability, the industry's standard measure of abstraction accuracy, reached 98-99%.
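
Inter-rater reliability compares two independent abstractions of the same chart. How the figure above was calculated isn't specified, so this sketch assumes the simplest form, percent agreement across shared fields; the function name and values are invented.

```python
def percent_agreement(rater_a: dict[str, str], rater_b: dict[str, str]) -> float:
    """Share of commonly answered fields on which both raters agree.

    Assumption: simple percent agreement, with no correction for chance.
    """
    shared = rater_a.keys() & rater_b.keys()
    if not shared:
        raise ValueError("raters have no fields in common")
    matches = sum(rater_a[field] == rater_b[field] for field in shared)
    return 100 * matches / len(shared)


# Invented abstractions of one chart; they differ only on glucose.
system = {"weight": "81.4", "glucose": "168", "aspirin": "no", "lvef": "35"}
abstractor = {"weight": "81.4", "glucose": "112", "aspirin": "no", "lvef": "35"}
print(percent_agreement(system, abstractor))  # 75.0
```

Chance-corrected statistics such as Cohen's kappa are a common alternative when one answer dominates a field.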

Keeping clinical expertise in the loop

Once context construction is solid, the people who understand clinical documentation best can start shaping how the system behaves.

Building trust with abstractors came down to transparency. Lighthouse isn't a black box. For every data point it extracts, abstractors see the supporting evidence and Claude's rationale. They can validate findings and exercise clinical judgment rather than accepting outputs.
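
One way to support that review is to make evidence and rationale part of every extracted value. The record shape below is an assumption, not Lighthouse's schema, and the check that each quote appears in its source document is an illustrative addition.

```python
from dataclasses import dataclass


@dataclass
class Evidence:
    """Hypothetical pointer to supporting text in the chart."""
    doc_id: str
    quote: str


@dataclass
class Extraction:
    """Hypothetical reviewable output for one data point."""
    data_point: str
    value: str
    rationale: str
    evidence: list[Evidence]


def unsupported_quotes(result: Extraction, chart: dict[str, str]) -> list[Evidence]:
    """Return evidence whose quote is not found verbatim in the cited document."""
    return [e for e in result.evidence if e.quote not in chart.get(e.doc_id, "")]


# Invented chart text and model output.
chart = {"nursing-0309": "18:30 Weight 81.4 kg, standing scale."}
result = Extraction(
    data_point="pre_procedure_weight",
    value="81.4 kg",
    rationale="Latest weight recorded before the procedure start time.",
    evidence=[Evidence("nursing-0309", "Weight 81.4 kg")],
)
print(unsupported_quotes(result, chart))  # []
```

A check like this only confirms that the cited text exists. Whether it supports the answer is still the abstractor's call.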

From there, prompting becomes the mechanism through which clinical expertise directly shapes how Claude reasons. When an abstractor finds that a specific registry data point isn't being extracted correctly, her explanation of why—the edge cases, the documentation patterns, what the prompt is missing—becomes a direct input to how Claude handles that field.

Because it prioritized context engineering early on, Carta Healthcare can turn that explanation into a revised prompt and ship it the same day.
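
That loop can be short when each field's prompt is a piece of versioned data. A minimal sketch, assuming feedback is appended as plain-language guidance; `FieldPrompt`, its methods, and the sample note are hypothetical.

```python
from dataclasses import dataclass, replace


@dataclass(frozen=True)
class FieldPrompt:
    """Hypothetical versioned prompt for one registry data point."""
    question: str
    guidance: tuple[str, ...] = ()
    version: int = 1

    def with_feedback(self, note: str) -> "FieldPrompt":
        """Return a new version that includes the abstractor's note."""
        return replace(self, guidance=self.guidance + (note,), version=self.version + 1)

    def render(self) -> str:
        """Build the prompt text: the question, then any guidance as bullets."""
        lines = [self.question]
        if self.guidance:
            lines.append("Abstractor guidance:")
            lines.extend(f"- {note}" for note in self.guidance)
        return "\n".join(lines)


v1 = FieldPrompt("Was aspirin prescribed at discharge?")
# Invented feedback of the kind an abstractor might give.
v2 = v1.with_feedback("Doses administered during the stay do not count.")
print(v2.version)  # 2
print(v2.render())
```

Because `v1` is left unchanged, the old and new versions can be run against the same cases before the revision ships.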

"Our clinical abstractors regularly hand us long explanations of how a specific data point works in practice," Glaser says. "Instead of spending weeks translating that into data science models and custom code, we use that feedback directly in the prompts. What used to take months of engineering and QA per registry now ships in a week."

As one of Carta Healthcare’s abstractors put it: "Lighthouse doesn't replace my judgment. It enhances it."

To learn more, read Carta Healthcare's full story.
