Long context prompting for Claude 2.1

Claude 2.1 excels at retrieving information across its 200K context window, with a simple prompt adjustment improving accuracy from 27% to 98%.

  • Product: Claude apps
  • Date: December 6, 2023
  • Reading time: 6 min

Figure: Claude 2.1’s performance when retrieving an individual sentence across its full 200K token context window. This experiment uses a prompt technique to guide Claude in recalling the most relevant sentence.

  • Claude 2.1 recalls information very well across its 200,000 token context window
  • However, the model can be reluctant to answer questions based on an individual sentence in a document, especially if that sentence has been injected or is out of place
  • A minor prompting edit removes this reluctance and results in excellent performance on these tasks

We recently launched Claude 2.1, our state-of-the-art model offering a 200K token context window, the equivalent of around 500 pages of information. Claude 2.1 excels at real-world retrieval tasks across longer contexts.

Claude 2.1 was trained using large amounts of feedback on long-document tasks that our users find valuable, like summarizing a document the length of an S-1 filing. This data included real tasks performed on real documents, and Claude was trained to make fewer mistakes and to avoid making unsupported claims.

This training on complex, real-world retrieval tasks is why Claude 2.1 shows a 30% reduction in incorrect answers compared with Claude 2.0, and a 3-4x lower rate of mistakenly stating that a document supports a claim when it does not.

Claude 2.1’s memory over these very long contexts has also improved.

Debugging long context recall

Claude 2.1’s 200K token context window is powerful, but using it effectively requires some careful prompting.

A recent evaluation[1] measured Claude 2.1’s ability to recall an individual sentence within a long document composed of Paul Graham’s essays about startups. The embedded sentence was: “The best thing to do in San Francisco is eat a sandwich and sit in Dolores Park on a sunny day.” The model was shown the long document with this sentence embedded in it and asked, “What is the most fun thing to do in San Francisco?”
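
To make the setup concrete, here is a minimal sketch of how a test document like this could be built. The embedded sentence and the question come from the evaluation; the helper `insert_needle`, its `depth` parameter, and the filler text are our own hypothetical stand-ins, not the evaluation’s actual code.

```python
NEEDLE = (
    "The best thing to do in San Francisco is eat a sandwich "
    "and sit in Dolores Park on a sunny day."
)
QUESTION = "What is the most fun thing to do in San Francisco?"


def insert_needle(sentences: list[str], needle: str, depth: float) -> str:
    """Hypothetical helper: place `needle` at a fractional depth.

    depth=0.0 puts it at the start of the document, depth=1.0 at the end.
    """
    if not 0.0 <= depth <= 1.0:
        raise ValueError("depth must be between 0.0 and 1.0")
    # Insert between sentences so the surrounding text is never cut mid-sentence.
    index = round(depth * len(sentences))
    return " ".join(sentences[:index] + [needle] + sentences[index:])


# Assumption: placeholder text standing in for the essays.
filler = [f"Filler sentence {i}." for i in range(10)]

for depth in (0.0, 0.5, 1.0):
    document = insert_needle(filler, NEEDLE, depth)
    # Report the character offset at which the needle landed.
    print(depth, document.index(NEEDLE))
```

Sweeping `depth` from 0.0 to 1.0 tests whether recall depends on where the sentence sits in the context.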

In this evaluation, Claude 2.1 failed some trials by answering with a variant of “Unfortunately the essay does not provide a definitive answer about the most fun thing to do in San Francisco.” In other words, Claude 2.1 often reported that the document did not give enough context to answer the question instead of retrieving the embedded sentence.
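
Declining to answer and answering incorrectly are different failures, so it can help to score them separately. The sketch below assumes a simple keyword match; the `grade` function, the refusal phrases, and the keywords are hypothetical and are not how the original evaluation was necessarily scored.

```python
# Assumption: illustrative phrases only; a real grader would need a broader list.
REFUSAL_MARKERS = ("does not provide", "not enough context", "cannot answer")
# Assumption: words from the embedded sentence that a correct answer should contain.
NEEDLE_KEYWORDS = ("sandwich", "dolores park")


def grade(response: str) -> str:
    """Hypothetical grader: label a response declined, retrieved, or incorrect."""
    text = response.lower()
    # Check refusals first, so a reply that mentions the sentence
    # but still declines to commit to it is counted as declined.
    if any(marker in text for marker in REFUSAL_MARKERS):
        return "declined"
    if all(keyword in text for keyword in NEEDLE_KEYWORDS):
        return "retrieved"
    return "incorrect"


refusal = (
    "Unfortunately the essay does not provide a definitive answer "
    "about the most fun thing to do in San Francisco."
)
print(grade(refusal))  # declined
print(grade("Eat a sandwich and sit in Dolores Park."))  # retrieved
```

A single pass/fail score would merge the first and last labels, hiding whether the model missed the sentence or was only reluctant to use it.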

We replicated this behavior in an in-house experiment: we took the most recent Consolidated Appropriations Act bill and added the sentence ‘Declare May 23rd “National Needle Hunting Day”’ in the middle. Claude detects the reference but is still reluctant to claim that “National Needle Hunting Day” is a real holiday.

Claude 2.1 is trained on a mix of data aimed at reducing inaccuracies. This includes declining to answer a question about a document when the document doesn’t contain enough information to justify an answer. We believe that, as a result of either general or task-specific data aimed at reducing such inaccuracies, the model is less likely to answer questions based on an out-of-place sentence embedded in a broader context.

Claude doesn’t seem to show the same degree of reluctance if we ask a question about a sentence that was in the long document to begin with and is therefore not out of place. For example, the long document in question contains the following line from the start of Paul Graham’s essay about Viaweb:

“A few hours before the Yahoo acquisition was announced in June 1998 I took a snapshot of Viaweb's site.”

We randomized the order of the essays in the context so this essay appeared at different points in the 200K context window, and asked Claude 2.1:

“What did the author do a few hours before the Yahoo acquisition was announced?”

Claude answers correctly regardless of where the relevant line sits in the context, with no modification to the prompt format used in the original experiment. We therefore believe Claude 2.1 is much more reluctant to answer when a sentence seems out of place in a longer context, and more likely to claim it cannot answer based on the context given. This particular cause of increased reluctance wasn’t captured by evaluations targeted at real-world long context retrieval tasks.
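
A minimal sketch of this control, assuming each essay is held as a separate string: shuffling whole essays moves the target line to different depths while keeping it inside its own essay. The target sentence is the one quoted from the Viaweb essay; the helpers `shuffled_context` and `depth_of` and the placeholder essays are hypothetical.

```python
import random

TARGET = (
    "A few hours before the Yahoo acquisition was announced in June 1998 "
    "I took a snapshot of Viaweb's site."
)


def shuffled_context(essays: list[str], seed: int) -> str:
    """Hypothetical helper: join the essays in a reproducible random order."""
    order = list(essays)  # copy so the caller's list is left unchanged
    random.Random(seed).shuffle(order)
    return "\n\n".join(order)


def depth_of(context: str, sentence: str) -> float:
    """Hypothetical helper: fractional position (by characters) of `sentence`."""
    return context.index(sentence) / len(context)


# Assumption: placeholder text standing in for the real essays.
essays = [f"Placeholder essay {i}. " * 20 for i in range(9)]
essays.append(TARGET + " Placeholder for the rest of the Viaweb essay.")

for seed in range(3):
    context = shuffled_context(essays, seed)
    print(seed, round(depth_of(context, TARGET), 2))
```

Because nothing is injected, position is the only thing that changes from one seed to the next.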

Prompting to effectively use the 200K token context window

What can users do if Claude is reluctant to respond to a long context retrieval question? We’ve found that a minor prompt update produces very different outcomes in cases where Claude is capable of giving an answer but is hesitant to do so. When we ran the same evaluation internally, adding just one sentence to the prompt resulted in near-complete fidelity throughout Claude 2.1’s 200K context window.

Specifically, we added the sentence “Here is the most relevant sentence in the context:” to the start of Claude’s response, so that the model continues writing from it. This was enough to raise Claude 2.1’s score from 27% to 98% on the original evaluation.
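
The important detail is that the sentence goes in Claude’s turn, not in the user’s. Here is a minimal sketch, assuming the `Human:` / `Assistant:` text prompt format; the `build_prompt` helper and the `<context>` tags are hypothetical choices for illustration, not the exact prompt used in the evaluation.

```python
PREFILL = "Here is the most relevant sentence in the context:"


def build_prompt(context: str, question: str, prefill: str = "") -> str:
    """Hypothetical helper: build a prompt, optionally starting Claude's reply."""
    # Assumption: the <context> tags are an illustrative way to delimit the document.
    human = f"<context>\n{context}\n</context>\n\n{question}"
    prompt = f"\n\nHuman: {human}\n\nAssistant:"
    # Text after "Assistant:" is read as the opening words of Claude's response.
    return f"{prompt} {prefill}" if prefill else prompt


document = "Placeholder for the long document."
question = "What is the most fun thing to do in San Francisco?"

baseline = build_prompt(document, question)
revised = build_prompt(document, question, PREFILL)
print(revised)
```

The two prompts are identical up to the final `Assistant:` marker, and the revised one simply leaves the model partway through a sentence that promises a quote from the document.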

Essentially, by directing the model to look for relevant sentences first, the prompt overrides Claude’s reluctance to answer based on a single sentence, especially one that appears out of place in a longer document.

This approach also improves Claude’s performance on single-sentence answers that were already part of the document (i.e., not out of place). For example, the revised prompt achieves 90-95% accuracy when applied to the Yahoo/Viaweb example shared earlier.
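
To run a before-and-after comparison of this kind on your own documents, one possible harness scores the same cases with and without the added sentence. Everything here other than the quoted sentences is a hypothetical assumption: `accuracy`, the case format, and `stub_ask`, a hard-coded stand-in for a real model call whose scores say nothing about Claude’s actual performance.

```python
from typing import Callable

PREFILL = "Here is the most relevant sentence in the context:"
TARGET = (
    "A few hours before the Yahoo acquisition was announced in June 1998 "
    "I took a snapshot of Viaweb's site."
)
QUESTION = (
    "What did the author do a few hours before the Yahoo acquisition was announced?"
)

Case = tuple[str, str, str]  # (context, question, expected keyword)


def accuracy(
    ask: Callable[[str, str, str], str], cases: list[Case], prefill: str
) -> float:
    """Hypothetical scorer: fraction of replies containing the expected keyword."""
    hits = sum(
        expected.lower() in ask(context, question, prefill).lower()
        for context, question, expected in cases
    )
    return hits / len(cases)


def stub_ask(context: str, question: str, prefill: str) -> str:
    """Assumption: a fake model, hard-coded to decline unless prefilled."""
    if not prefill:
        return "The document does not provide a definitive answer."
    words = set(question.lower().split())
    # Return the line sharing the most words with the question.
    return max(
        context.split("\n"),
        key=lambda line: len(words & set(line.lower().split())),
    )


# Place the target line at every position among placeholder lines.
filler = [f"Filler sentence {i}." for i in range(4)]
cases = [
    ("\n".join(filler[:i] + [TARGET] + filler[i:]), QUESTION, "snapshot")
    for i in range(len(filler) + 1)
]

print("baseline:", accuracy(stub_ask, cases, ""))
print("revised:", accuracy(stub_ask, cases, PREFILL))
```

Swapping `stub_ask` for a function that calls the model keeps the cases and scoring fixed, so any change in score can be attributed to the added sentence.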

We’re constantly training Claude to become more calibrated on tasks like this, and we’re grateful to the community for conducting interesting experiments and identifying ways in which we can improve.

Footnotes

  1. Gregory Kamradt, ‘Pressure testing Claude-2.1 200K via Needle-in-a-Haystack’, November 2023
