Claude and Slack

Access Claude directly in Slack to get help in channels and threads, or connect your Slack workspace to Claude so it can search conversations and pull in context when you need it.

  • Product: Claude Enterprise
  • Date: October 1, 2025
  • Reading time: 5 min

Editor's note: Mentions of Max in this post from before October 30, 2026 include what are now the Max and Ultra plans.

Update: The Slack connector is now available for Claude Pro and Max subscribers. (January 26, 2026)

We're introducing two ways to use Claude with Slack. Add Claude directly to your Slack workspace, or connect Slack to the Claude apps so Claude can search and reference relevant Slack messages during conversations.

With Claude and Slack integrated in both directions, you can work wherever you’d like. Get Claude's help directly in Slack conversations, or have Claude search your Slack workspace when you need context for deeper research projects. Draft responses to critical messages, prep for meetings by pulling in relevant discussions, or analyze shared documents, all without leaving the tools you already work in.

Bringing Claude to Slack

When you work with Claude in Slack, you get all the capabilities you already use: web search, document analysis, and your existing connections. That means Claude can pull context from your docs, emails, and any other tools you've connected, right in Slack.

Claude searches only the public and private Slack channels you have access to. When you ask Claude to help in a public thread, it drafts its response privately first. You can review, edit, or regenerate the draft before sharing it with your team, so you stay in control throughout the process.
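
One way to picture the draft-then-share flow is as a private buffer that sits beside the public thread. The toy model below is a minimal sketch under that assumption, not how the Slack app is built: Thread, PrivateDraft, and the stand-in generate function are hypothetical names used only for illustration.

```python
from dataclasses import dataclass, field
from typing import Callable, List


@dataclass
class Thread:
    """Hypothetical public thread: everything in `messages` is visible to the team."""
    messages: List[str] = field(default_factory=list)


@dataclass
class PrivateDraft:
    """Hypothetical draft that only the requesting user can see."""
    thread: Thread
    generate: Callable[[List[str]], str]  # assumption: stands in for the model
    text: str = ""

    def regenerate(self) -> None:
        # Builds a new draft from a copy of the thread; the thread is not modified.
        self.text = self.generate(list(self.thread.messages))

    def edit(self, new_text: str) -> None:
        # Replaces the draft text; still nothing is posted.
        self.text = new_text

    def share(self) -> None:
        # The only step that writes to the public thread.
        self.thread.messages.append(self.text)


thread = Thread(["When does the launch review start?"])
draft = PrivateDraft(thread, lambda msgs: f"Draft based on {len(msgs)} message(s)")
draft.regenerate()
draft.edit("Let me confirm the time and get back to you.")
visible_before_share = len(thread.messages)  # still only the original question
draft.share()
```

In this sketch, regenerating and editing can happen any number of times, and the team sees nothing until share is called.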

There are three ways to use Claude in Slack:

  • Direct messages: Start a private conversation with @Claude for one-on-one assistance with research, writing, or analysis.
  • AI assistant panel: Click the Claude icon in Slack's AI assistant header from any channel to access Claude without interrupting ongoing conversations.
  • Thread participation: Add Claude to any thread by mentioning @Claude. Claude will draft a response based on the conversation context, which you can review before sharing.

Connecting Slack to Claude

When you connect Slack to Claude, Claude searches your workspace's channels, direct messages, and shared files to find the context you need for better responses and research.

Claude helps you prepare for meetings by pulling relevant Slack discussions, gathering project updates from multiple channels, or finding action items buried in team conversations. Use it for:

  • Meeting preparation: Review Slack discussions, pull relevant documents, and create briefings with recent updates and key decisions
  • Project coordination: Search across channels to gather status updates, identify blockers, and summarize progress
  • Onboarding support: Help new team members understand ongoing projects by reviewing channel history, shared documents, and related email threads
  • Documentation: Turn team discussions into formal documents, pulling context from conversations and relevant background materials

This integration represents a significant step toward more intelligent, AI-powered workflows:

“Every company is on its way to becoming an agentic enterprise, where AI agents work hand-in-hand with humans. Partnering with Anthropic to integrate Claude into Slack and Slack context into Claude accelerates that journey, bringing best-in-class AI directly into the flow of work,” shares Rob Seaman, Chief Product Officer of Slack at Salesforce. “By bridging the gap between Claude and Slack users, we're creating a seamless AI experience that makes work more productive, more enjoyable, and more intelligent than ever.”

Security and controls

Claude in Slack maintains the same security standards and privacy settings as the user’s Claude account. Workspace administrators control organization-wide app approval, and individual users authenticate with their existing Claude accounts.

In Slack, Claude respects all existing permissions and accesses only the channels and conversations you have permission to view. Slack conversations follow your organization's retention policies and security settings.
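
The permission rule can be illustrated with a small search that checks access before it reads any messages. This is a rough sketch with simplified assumptions (public channels are viewable by everyone in the workspace, private ones only by members); Channel, can_view, search, and the sample data are hypothetical and do not reflect Slack's or Anthropic's actual code.

```python
from dataclasses import dataclass
from typing import FrozenSet, List, Tuple


@dataclass(frozen=True)
class Channel:
    """Hypothetical channel record."""
    name: str
    is_private: bool
    members: FrozenSet[str]
    messages: Tuple[str, ...]


def can_view(user: str, channel: Channel) -> bool:
    # Assumption: public channels are open to all, private ones require membership.
    return not channel.is_private or user in channel.members


def search(user: str, channels: List[Channel], query: str) -> List[Tuple[str, str]]:
    """Case-insensitive substring search over channels the user can view."""
    needle = query.lower()
    return [
        (channel.name, message)
        for channel in channels
        if can_view(user, channel)  # access check comes before reading messages
        for message in channel.messages
        if needle in message.lower()
    ]


# Made-up sample workspace.
workspace = [
    Channel("general", False, frozenset(), ("Launch moved to Friday",)),
    Channel("leads", True, frozenset({"ana"}), ("Launch budget approved",)),
]
ana_hits = search("ana", workspace, "launch")  # matches in both channels
ben_hits = search("ben", workspace, "launch")  # match in "general" only
```

Because access in this sketch is scoped to the person asking, the same query can return different results for different users.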

Getting started

Claude in Slack is available today through the Slack Marketplace for teams on paid Slack plans. Workspace administrators must approve the Claude app before individual users can authenticate with their Claude accounts.

The Slack connector is available for Claude Team and Enterprise plan customers who have installed the Claude app in Slack. Admins must enable the connector for their organization before users can set it up in the “Connectors” tab of their Claude settings.
