Claude API skill now in CodeRabbit, JetBrains, Resolve AI, and Warp
Today, CodeRabbit, JetBrains, Resolve AI, and Warp are bundling the claude-api skill, giving developers production-ready Claude API code wherever they build. First introduced in Claude Code in March, the skill is now in more of the tools developers already use.
Building with the Claude API skill
The claude-api skill captures the details that make Claude API code work well, like which agent pattern fits a given job, what parameters change between model generations, and when to apply prompt caching. The result is fewer errors, better caching, cleaner agent patterns, and smoother model migrations.
The skill stays current as our SDKs change. When a new model is released or the API gains a feature, Claude already knows about it.
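
To make one of those details concrete, here is a minimal sketch of prompt caching: put the content that rarely changes first, mark it with a cache breakpoint, and measure how much input is read from the cache. This is an illustration, not the skill's own output. The model ID is an assumption, the helper names (build_request, cache_hit_rate) are hypothetical, and the cache_control and usage field names follow the public Messages API and are worth checking against the current docs.

```python
MODEL = "claude-opus-4-7"  # Assumption: confirm the current model ID in the docs.


def build_request(stable_context: str, question: str) -> dict:
    """Hypothetical helper: cacheable prefix first, per-call content last."""
    return {
        "model": MODEL,
        "max_tokens": 1024,
        "system": [
            {
                "type": "text",
                "text": stable_context,
                # Breakpoint: the prefix up to and including this block is cacheable.
                "cache_control": {"type": "ephemeral"},
            }
        ],
        # The question changes on every call, so it comes after the breakpoint.
        "messages": [{"role": "user", "content": question}],
    }


def cache_hit_rate(usage: dict) -> float:
    """Hypothetical helper: share of input tokens served from the cache."""
    # Assumption: usage carries the Messages API token-count fields below.
    read = usage.get("cache_read_input_tokens", 0)
    written = usage.get("cache_creation_input_tokens", 0)
    uncached = usage.get("input_tokens", 0)
    total = read + written + uncached
    return read / total if total else 0.0
```

Caching matches on the prefix, so anything that varies per call (a timestamp, a request ID) belongs after the breakpoint. Placing it earlier changes the prefix and causes a cache miss.
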
Anywhere the skill is available, try asking Claude:
- "Improve my cache hit rate." The skill applies prompt caching rules many developers miss.
- "Add context compaction to my agent." The skill walks you through the compaction primitives and agent patterns in our docs.
- "Upgrade me to the latest Claude model." Claude reviews your code and walks you through updating model names, prompts, and effort settings for a new model like Opus 4.7. In Claude Code, you can also run this directly with /claude-api migrate.
- "Build a deep research agent for my industry." Claude walks you through configuring Claude Managed Agents, so long-running research is a few prompts, not a custom project. In Claude Code, you can also run this directly with /claude-api managed-agents-onboard.
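
For a sense of what context compaction does, here is a minimal client-side sketch: once a conversation passes a size budget, older turns are replaced by a summary and recent turns are kept. It stands in for the compaction primitives in the docs rather than using them. The compact function, the summarize callback, and both thresholds are hypothetical, and it assumes text-only messages with character count as a rough proxy for tokens.

```python
from typing import Callable


def compact(
    messages: list[dict],
    summarize: Callable[[list[dict]], str],  # Hypothetical: e.g. a model call.
    max_chars: int = 20_000,  # Assumption: characters approximate tokens.
    keep_last: int = 4,  # Assumption: at least 1 recent message is kept.
) -> list[dict]:
    """Replace older turns with a summary once the history exceeds max_chars."""
    size = sum(len(m["content"]) for m in messages)  # Assumes text-only content.
    if size <= max_chars or len(messages) <= keep_last:
        return messages

    # Move the cut back until the kept portion starts on a user turn.
    cut = len(messages) - keep_last
    while cut > 0 and messages[cut]["role"] != "user":
        cut -= 1
    if cut == 0:
        return messages  # Nothing older is left to summarize.

    # Fold the summary into that user turn so roles keep alternating.
    summary = summarize(messages[:cut])
    first = {
        "role": "user",
        "content": f"Summary of earlier turns: {summary}\n\n{messages[cut]['content']}",
    }
    return [first, *messages[cut + 1:]]
```

An agent that uses tools would also need to keep each tool call together with its result when choosing the cut, which this sketch does not handle.
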
“At CodeRabbit, we review millions of PRs a week and see how often stale API knowledge causes production issues. The Claude API skill keeps Claude current as our SDKs change, so developers building agents run into fewer review-time surprises.”
“With the Claude API skill, developers on JetBrains IDEs and Junie can turn a Claude API upgrade into a guided IDE workflow. A good example is migrating to Claude Opus 4.7, where the skill can update model references, move manual thinking settings to adaptive thinking, clean up outdated parameters and beta headers, and suggest the right effort level inline. That gives teams a stronger first pass and helps avoid version-specific mistakes that normally show up in cleanup rounds.”
“The Claude API skill helps Resolve AI engineers adopt new model capabilities faster. Instead of manually parsing migration guides and chasing every small API change, our team can move from model release to implementation in a single guided pass.”
“Developers shouldn't have to leave Warp to look up Claude API parameters or caching rules. With the Claude API skill built in, that knowledge is already there, so engineers stay in flow and ship faster.”
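
The migration steps in the JetBrains example can be sketched as a transform over request parameters. This is a rough illustration, not how the skill performs a migration. The migrate_request helper is hypothetical; the model ID, the adaptive thinking value, and the output_config and betas keys are assumptions to verify against the migration guide. The lists of outdated parameters and beta headers are left to the caller because they differ by model.

```python
import copy
from collections.abc import Iterable


def migrate_request(
    params: dict,
    model: str = "claude-opus-4-7",  # Assumption: confirm the target model ID.
    effort: str = "high",  # Assumption: pick the level that suits the workload.
    drop_params: Iterable[str] = (),
    drop_betas: Iterable[str] = (),
) -> dict:
    """Hypothetical helper: return a migrated copy of the request parameters."""
    out = copy.deepcopy(params)

    # 1. Update the model reference.
    out["model"] = model

    # 2. Move manual thinking (a fixed token budget) to adaptive thinking.
    if out.get("thinking", {}).get("type") == "enabled":
        out["thinking"] = {"type": "adaptive"}  # Assumed shape.

    # 3. Remove outdated parameters and beta headers named by the caller.
    for name in drop_params:
        out.pop(name, None)
    retired = set(drop_betas)
    betas = [b for b in out.pop("betas", []) if b not in retired]
    if betas:
        out["betas"] = betas

    # 4. Set an effort level unless the request already has one (assumed key).
    out.setdefault("output_config", {}).setdefault("effort", effort)
    return out
```

Working on a copy leaves the original request intact, so the two versions can be compared before the change is accepted.
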
For Claude-powered coding agents
Any coding agent can bundle the claude-api skill to give its users Claude API expertise. If you are building a tool where developers write Claude API code, you can use the open-source skill at anthropics/skills. Our bundling guide walks through the setup in about 20 lines of CI, and the skill stays current automatically.
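
As a rough picture of what such a CI step might do, here is a minimal sketch that clones the repository and copies the skill into a tool's bundle. It is not taken from the bundling guide. The GitHub URL, the skills/claude-api path, and the SKILL.md check are assumptions, and the vendor_skill and sync helpers are hypothetical.

```python
import shutil
import subprocess
import tempfile
from pathlib import Path

REPO_URL = "https://github.com/anthropics/skills.git"  # Assumption: repo location.
SKILL_PATH = Path("skills/claude-api")  # Assumption: skill directory in the repo.


def vendor_skill(checkout: Path, dest: Path) -> None:
    """Hypothetical helper: replace dest with the skill from a local checkout."""
    src = checkout / SKILL_PATH
    # Assumption: a valid skill directory contains SKILL.md.
    if not (src / "SKILL.md").is_file():
        raise FileNotFoundError(f"no skill found at {src}")
    if dest.exists():
        shutil.rmtree(dest)  # Clear the old copy so files deleted upstream go away.
    shutil.copytree(src, dest)


def sync(dest: Path) -> None:
    """Hypothetical helper: shallow-clone the repo and vendor the latest skill."""
    with tempfile.TemporaryDirectory() as tmp:
        subprocess.run(["git", "clone", "--depth", "1", REPO_URL, tmp], check=True)
        vendor_skill(Path(tmp), dest)
```

A scheduled or pre-release CI job could call sync with the bundle directory. Validating the source before deleting the old copy means a changed repository layout fails the job and leaves the existing bundle in place.
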
Getting started
The skill is already in Claude Code, CodeRabbit, JetBrains, Junie, Resolve AI, and Warp. To learn more, see the claude-api skill docs.