Claude now creates interactive charts, diagrams and visualizations

  • Product: Claude apps
  • Date: March 12, 2026
  • Reading time: 3 min

Update: Now available in Claude Cowork on all paid plans (April 22, 2026).

Last fall, we previewed Imagine with Claude: a new way for Claude to build visuals in real time, without any code. We’re now bringing a version of this feature, in beta, to Claude’s chat conversations. Claude can create custom charts, diagrams and other visualizations in-line in its responses, then adjust them as the conversation develops.

Claude’s conversations already include artifacts: permanent tools and documents created by Claude, designed to be shared or downloaded as more polished work. These charts, diagrams and visualizations serve a different purpose: Claude builds them to help you understand the topic as you discuss it. They appear in-line rather than in a side panel, and they’re temporary, changing or disappearing as the conversation evolves.

Here are a couple of examples. You can ask Claude how compound interest works, and it’ll give you a curve to play around with. Or you can ask about the periodic table, and it’ll build an interactive visualization that you can click through for more details.

This feature will be on by default. Claude will decide when to build a visual for something, or you can ask it to do so directly (with a query like “draw this as a diagram” or “visualize how this might change over time”). Once Claude has created something, you can ask for adjustments or to dig in deeper.
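
To make "how this might change over time" concrete, here is a minimal sketch of the arithmetic that could sit behind a compound interest curve, using the standard formula A = P(1 + r/n)^(nt). It is an illustration only, not how Claude builds its visuals; the function names, the monthly compounding default and the sample values are all assumptions.

```python
# Hypothetical helpers: names and sample values are illustrative assumptions.


def balance(principal, annual_rate, years, periods_per_year=12):
    """Return the compounded balance A = P * (1 + r/n) ** (n * t)."""
    rate_per_period = annual_rate / periods_per_year
    return principal * (1 + rate_per_period) ** (periods_per_year * years)


def curve(principal, annual_rate, years, periods_per_year=12):
    """Return one (year, balance) point per year, from year 0 to `years`."""
    return [
        (year, balance(principal, annual_rate, year, periods_per_year))
        for year in range(years + 1)
    ]


# Recompute the points with new inputs.
for rate in (0.03, 0.07):
    final_year, final_balance = curve(1000, rate, 30)[-1]
    print(f"{rate:.0%} for {final_year} years: {final_balance:,.2f}")
```

In an interactive chart, inputs such as the rate or the number of years are the values you might change to see the curve redraw.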

These visuals are part of a broader set of recent improvements to Claude’s responses. Earlier this year, Claude began using purpose-designed formats for some topics: recipes, for example, now appear with ingredients and steps, and Claude provides a visual when you ask it for the weather. You can also interact directly with apps like Figma, Canva, and Slack within your conversations.

Try it today. This feature is available on all plan types.
