Claude Code and new admin controls for business plans

Claude brings its conversational AI and powerful coding agent together in one enterprise subscription.

  • Product: Claude Platform
  • Date: August 20, 2025
  • Reading time: 6 min

Enterprise and Team customers can now upgrade to premium seats that include more usage and Claude Code, bringing our app and our coding agent together under one subscription. Users can move between ideation and implementation within the same plan, while admins get the visibility and controls they need to scale Claude across their organization.

We are also introducing a new Compliance API, giving organizations programmatic access to usage data and customer content for better observability, auditing, and governance.

Add Claude Code to your plan

Admins can assign standard or premium seats based on each user's needs and role. Premium seats include both Claude and Claude Code, so users can work with Claude throughout the development lifecycle.

For example, developers can research unfamiliar frameworks through interactive chats with Claude, then implement production-ready code using Claude Code in their terminal. They can explore architectural approaches and evaluate trade-offs in Claude conversations, then switch to Claude Code to build their chosen architecture.

Early customers like Behavox, a compliance and security company, have seen immediate results. “Since bundling Claude for Enterprise with Claude Code, we’ve rolled it out to hundreds of developers, and it has quickly become our go-to pair programmer,” shares Artem Pikulin, Senior Manager of Machine Learning Operations. “Its coding assistance consistently outperforms other agents, delivering superior results and value every day.”

Altana, the AI-powered Product Network connecting the global supply chain, reports similar results. “Claude Code and Claude have accelerated Altana’s development velocity by 2-10x, transforming how we build sophisticated AI/ML systems that facilitate multi-party collaboration on large-scale knowledge graphs of global supply chains,” says Peter Swartz, Co-founder and Chief Science Officer. “We’re taking on significantly more ambitious projects as a result.”

Flexible pricing, predictable costs

Claude seats include enough usage for a typical workday. When your teams need more capacity or additional conversations with Claude, admins can enable extra usage for individual users at standard API rates. Admins also set the maximum amount each user can spend on extra usage, so users get flexibility and billing stays predictable.

This approach gives organizations a simple way to scale with Claude while keeping centralized billing, centralized management, and enterprise-grade administrative controls.
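
To see why a per-user cap makes billing predictable, here is a minimal sketch of the arithmetic. It is an illustration, not Anthropic's billing logic: the names (ExtraUsageAccount, request_cost, try_charge, worst_case_extra_spend), the per-million-token pricing model, and all rates and caps are assumptions with placeholder values.

```python
from dataclasses import dataclass
from decimal import Decimal


@dataclass
class ExtraUsageAccount:
    """Hypothetical record of one user's extra usage for a billing period."""
    enabled: bool                      # admin toggle for extra usage
    cap_usd: Decimal                   # maximum extra spend set by the admin
    spent_usd: Decimal = Decimal("0")  # extra spend accrued so far


def request_cost(input_tokens: int, output_tokens: int,
                 input_rate: Decimal, output_rate: Decimal) -> Decimal:
    """Cost in USD, assuming rates are quoted per million tokens."""
    return (input_tokens * input_rate + output_tokens * output_rate) / 1_000_000


def try_charge(account: ExtraUsageAccount, cost: Decimal) -> bool:
    """Record the charge only if extra usage is on and the cap is respected."""
    if not account.enabled or account.spent_usd + cost > account.cap_usd:
        return False
    account.spent_usd += cost
    return True


def worst_case_extra_spend(accounts: list[ExtraUsageAccount]) -> Decimal:
    """Upper bound on extra spend: the sum of caps for enabled users."""
    return sum((a.cap_usd for a in accounts if a.enabled), Decimal("0"))


# Placeholder rates and caps, not real prices.
cost = request_cost(500_000, 100_000, Decimal("2"), Decimal("10"))
alice = ExtraUsageAccount(enabled=True, cap_usd=Decimal("5"))
bob = ExtraUsageAccount(enabled=False, cap_usd=Decimal("20"))

results = [try_charge(alice, cost) for _ in range(3)]
print(results)                               # [True, True, False]
print(worst_case_extra_spend([alice, bob]))  # 5
```

Under these assumptions, the extra-usage bill can never exceed the sum of the caps for users who have it enabled, and that bound is known before the billing period starts.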

Admin control and management

We've built comprehensive new controls that give organizations the visibility and management capabilities they need to help employees work productively with Claude.

  • Self-serve seat management: Purchase new seats, directly manage seat allocation, and provision users through the admin panel.
  • Granular spend controls: Set spending limits at the organization and individual user level to stay within budget while maintaining flexibility for essential projects.
  • Usage analytics: View Claude Code analytics in Claude, including metrics like lines of code accepted, suggestion accept rate, and usage patterns.
  • Managed policy settings: Deploy and enforce settings across all Claude Code users to match internal policies, including tool permissions, file access restrictions, and MCP server configurations.
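
As a rough sketch of what a managed policy might contain, the snippet below generates a JSON document covering tool permissions, file access restrictions, and MCP servers. The key names (permissions, allow, deny, allowedMcpServers, serverName) and the Bash(...)/Read(...) rule syntax are assumptions to verify against the current Claude Code settings documentation; build_policy and the sample commands, paths, and server name are hypothetical.

```python
import json


def build_policy(allowed_commands: list[str], blocked_paths: list[str],
                 approved_servers: list[str]) -> dict:
    """Hypothetical helper that assembles a managed policy document."""
    # Assumption: key names and rule syntax below match the settings schema.
    return {
        "permissions": {
            # Tool permissions: shell commands that may run without a prompt.
            "allow": [f"Bash({command})" for command in allowed_commands],
            # File access restrictions: paths that must not be read.
            "deny": [f"Read({path})" for path in blocked_paths],
        },
        # MCP configuration: the servers the organization has approved.
        "allowedMcpServers": [{"serverName": name} for name in approved_servers],
    }


# Hypothetical values for illustration.
policy = build_policy(
    allowed_commands=["git status", "npm run lint"],
    blocked_paths=["./.env", "./secrets/**"],
    approved_servers=["internal-docs"],
)
policy_json = json.dumps(policy, indent=2)
print(policy_json)
```

Generating the policy from a script lets a team keep its rules in version control and review changes before rolling them out to every user.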

Compliance API

Enterprise organizations can now better meet regulatory requirements with our new Compliance API. Instead of relying on manual exports and periodic reviews, compliance teams get real-time programmatic access to Claude usage data and customer content, which they can use to build continuous monitoring and automated policy enforcement systems.

Administrators can integrate Claude data into existing compliance dashboards, automatically flag potential issues, and manage data retention by selectively deleting data. These capabilities give organizations the visibility and control they need to scale AI adoption while meeting regulatory obligations.
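
The flagging and retention steps could be sketched as a review pass over records that have already been retrieved. This minimal example does not call the Compliance API or reflect its schema: the Record fields, the review function, the regex rules, and the 90-day retention window are all hypothetical stand-ins for an organization's own policy.

```python
import re
from dataclasses import dataclass
from datetime import datetime, timedelta, timezone


@dataclass(frozen=True)
class Record:
    """Hypothetical shape of a retrieved item; the real schema may differ."""
    record_id: str
    created_at: datetime
    content: str


# Assumed example rules; a real policy would be broader and tuned.
RULES = {
    "possible_ssn": re.compile(r"\b\d{3}-\d{2}-\d{4}\b"),
    "private_key": re.compile(r"-----BEGIN [A-Z ]*PRIVATE KEY-----"),
}


def review(records: list[Record], now: datetime, retention: timedelta):
    """Return (flagged rule hits by record ID, IDs eligible for deletion)."""
    flagged: dict[str, list[str]] = {}
    expired: list[str] = []
    for record in records:
        hits = [name for name, rule in RULES.items() if rule.search(record.content)]
        if hits:
            # Flagged records are held for review regardless of age.
            flagged[record.record_id] = hits
        elif now - record.created_at > retention:
            expired.append(record.record_id)
    return flagged, expired


now = datetime(2025, 8, 20, tzinfo=timezone.utc)
sample = [
    Record("r1", now - timedelta(days=1), "Customer SSN is 000-12-3456"),
    Record("r2", now - timedelta(days=120), "Refactor the billing module"),
    Record("r3", now - timedelta(days=120), "-----BEGIN RSA PRIVATE KEY-----"),
]
flagged, expired = review(sample, now, retention=timedelta(days=90))
print(flagged)  # {'r1': ['possible_ssn'], 'r3': ['private_key']}
print(expired)  # ['r2']
```

Checking the rules before the retention window means that an old record with a potential issue goes to a reviewer instead of being deleted automatically.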

Getting started

Team and Enterprise plan admins can now upgrade to premium seats with Claude Code and take advantage of flexible pricing with extra usage options. Both plans include granular spend caps, self-serve seat management, and Claude Code usage analytics.

To explore how Claude for Enterprise can improve your organization's productivity, or to learn more about the Compliance API, contact our sales team.
