Claude Code and Slack

  • Product: Claude Code
  • Date: December 8, 2025
  • Reading time: 3 min

Today, we're introducing the ability to delegate tasks to Claude Code directly from Slack. Now in beta as a research preview, the integration makes it easy to move context from Slack conversations into coding sessions.

From discussion to implementation

Critical context for engineering work, such as bug reports, feature requests, and engineering discussions, often lives in Slack. When a bug report appears or a teammate needs a code fix, you can now tag Claude in Slack to automatically spin up a Claude Code session that uses the surrounding context. Use it for:

  • Bug investigation and fixes: Ask Claude to investigate and fix bugs as soon as they’re reported.
  • Quick code reviews and modifications: Have Claude implement small features or refactor code based on team feedback.
  • Collaborative debugging: When a team discussion provides crucial context, such as error reproductions or user reports, Claude can use that information to inform its debugging approach.

Route tasks to Claude Code automatically

This functionality expands on our existing Claude app for Slack, allowing Claude to relay tasks to Claude Code on the web. When you mention @Claude in Slack, Claude reviews your message to determine whether it’s a coding task. If it is, Claude automatically creates a new Claude Code session. You can also explicitly tell Claude to handle a request as a coding task.

Claude gathers context from recent channel and thread messages in Slack and feeds it into the Claude Code session. It also uses this context to automatically choose which repository to run the task in, selecting from the repositories you’ve authenticated with Claude Code on the web.

As the Claude Code session progresses, Claude posts status updates back to your Slack thread. Once the session is complete, you'll find a link to the full session, where you can review changes, and a direct link to open a pull request.
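
The shape of that exchange can be sketched as a series of threaded messages. This is a rough illustration, using a payload in the style of Slack's chat.postMessage method, where thread_ts ties a reply to its parent message. The session_updates helper, the message wording, the channel ID, the timestamp, and the URLs are hypothetical, and nothing is sent over the network.

```python
from typing import Dict, Iterable, Iterator


def session_updates(channel: str, thread_ts: str, steps: Iterable[str],
                    session_url: str, pr_url: str) -> Iterator[Dict[str, str]]:
    """Hypothetical helper: yield one payload per step, then a final one."""

    def reply(text: str) -> Dict[str, str]:
        # chat.postMessage-style fields. Reusing thread_ts keeps
        # every update in the thread where Claude was mentioned.
        return {"channel": channel, "thread_ts": thread_ts, "text": text}

    # Progress updates while the session runs (wording is illustrative).
    for step in steps:
        yield reply(f"Status: {step}")

    # Completion message with both links.
    yield reply(f"Done. Review the session: {session_url}\n"
                f"Open a pull request: {pr_url}")


# Hypothetical identifiers and placeholder URLs.
updates = list(session_updates(
    channel="C0000000000",
    thread_ts="1700000000.000100",
    steps=["reproducing the bug", "applying a fix"],
    session_url="https://example.com/session",
    pr_url="https://example.com/pull-request",
))
for update in updates:
    print(update["text"])
```

Keeping every update in the original thread means teammates can follow progress next to the report that started the task.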

Getting started

To get started, make sure the Claude app is installed in your Slack workspace from the Slack App Marketplace. Then authenticate with your Claude account and start mentioning @Claude on coding tasks. You’ll need access to Claude Code on the web for Claude to route those tasks.

Explore the documentation to learn more.
