Redesigning Claude Code on desktop for parallel agents

Today, we're releasing a redesign of the Claude Code desktop app, built to help you run more Claude Code tasks at once.

  • Product: Claude Code
  • Date: April 14, 2026
  • Reading time: 4 min

The redesign includes a new sidebar for managing multiple sessions, a drag-and-drop layout for arranging your workspace, an integrated terminal and file editor, and a set of performance and quality-of-life improvements.

The new desktop experience

For many developers, the shape of agentic work has changed. You're not typing one prompt and waiting. You're kicking off a refactor in one repo, a bug fix in another, and a test-writing pass in a third, checking on each as results come in, steering when something drifts, and reviewing diffs before you ship.

The new app is built for this way of working: many tasks in flight, and you in the orchestrator seat.

Run sessions in parallel

The new sidebar puts every active and recent session in one place. Kick off work across multiple repos and move between them as results arrive.
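
To make the pattern concrete, here is a minimal sketch of starting several tasks at once and handling each one as it finishes rather than in the order it was launched. It is not how the app is built: run_session, the repo names, and the timings are all hypothetical, and a sleep stands in for real agent work.

```python
import asyncio


async def run_session(repo: str, task: str, seconds: float) -> str:
    """Hypothetical stand-in for a session; the sleep simulates work."""
    await asyncio.sleep(seconds)
    return f"{repo}: {task} ready for review"


async def orchestrate() -> list[str]:
    # Hypothetical repos and tasks, listed in launch order.
    sessions = [
        run_session("api", "refactor", 0.3),
        run_session("web", "bug fix", 0.1),
        run_session("cli", "test pass", 0.2),
    ]
    arrived = []
    # as_completed runs all three concurrently and yields them in finish order.
    for finished in asyncio.as_completed(sessions):
        arrived.append(await finished)
    return arrived


results = asyncio.run(orchestrate())
print("\n".join(results))
```

The refactor starts first but takes longest, so the bug fix and the test pass are ready to review before it completes.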

You can filter by status, project, or environment, or group the sidebar by project to find and resume sessions faster. When a session's PR merges or closes, the session archives itself so the sidebar stays focused on what's live.
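
Those rules can be sketched roughly as follows. The Session fields, the status values, and the sidebar function are assumptions made for illustration, not the app's data model; only the status filter is shown.

```python
from collections import defaultdict
from dataclasses import dataclass
from typing import Optional


@dataclass
class Session:
    """Hypothetical session record; all field names are assumptions."""
    name: str
    project: str
    status: str                     # e.g. "running" or "idle" (assumed values)
    pr_state: Optional[str] = None  # None, "open", "merged", or "closed"


def sidebar(sessions: list[Session], status: Optional[str] = None) -> dict[str, list[str]]:
    """Group live sessions by project, optionally filtered by status."""
    groups: dict[str, list[str]] = defaultdict(list)
    for session in sessions:
        if session.pr_state in ("merged", "closed"):
            continue  # treated as archived, so it is hidden
        if status is not None and session.status != status:
            continue  # excluded by the status filter
        groups[session.project].append(session.name)
    return dict(groups)


sessions = [
    Session("refactor", "api", "running"),
    Session("bug fix", "web", "idle", "merged"),
    Session("test pass", "api", "idle", "open"),
]
print(sidebar(sessions))             # {'api': ['refactor', 'test pass']}
print(sidebar(sessions, "running"))  # {'api': ['refactor']}
```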

When you need to ask a question mid-task, open a side chat (⌘ + ; or Ctrl + ;) to branch off the conversation. Side chats pull context from the main thread but add nothing back to it, so a quick question can't misdirect the task in progress.
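
One way to picture that one-way flow is a branch that pulls context from the main thread's messages and keeps its own additions separate. The SideChat class below is hypothetical.

```python
class SideChat:
    """Hypothetical model: reads from the main thread, never writes to it."""

    def __init__(self, main_thread: list[str]) -> None:
        # Pull context from the main thread.
        self._inherited = list(main_thread)
        self._own: list[str] = []

    def ask(self, question: str) -> None:
        # New messages are stored only on the side chat.
        self._own.append(question)

    def context(self) -> list[str]:
        # The side chat sees the inherited messages plus its own.
        return self._inherited + self._own


main_thread = ["Refactor the auth module", "Renamed the token helpers"]
side = SideChat(main_thread)
side.ask("Why was that helper renamed?")

print(len(side.context()))  # 3
print(len(main_thread))     # 2
```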

Review and ship without leaving the app

The redesign brings more commonly used tools into the app, so you can review, tweak, and ship Claude's work without bouncing to your editor:

  • Integrated terminal: Run tests or builds alongside your session.
  • In-app file editor: Open files, make spot edits directly, and save changes.
  • Faster diff viewer: Rebuilt for performance on large changesets.
  • Expanded preview: Open HTML files or PDFs in-app, in addition to running local app servers in the preview pane.

Every pane is drag-and-drop. Arrange the terminal, preview, diff viewer, and chat in whatever grid matches how you work.

Fits your stack

The desktop app now has plugin parity with the CLI. Whether your org manages Claude Code plugins centrally or you've installed your own locally, they work in the desktop app exactly the way they do in your terminal.

You can still run sessions locally or in the cloud. SSH support now extends to Mac alongside Linux, so you can point sessions at remote machines from either platform.
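
Before pointing a session at a remote machine, it can help to confirm that plain SSH reaches it. This is a small sketch using the standard OpenSSH client, assuming key-based login is already set up; the host name and both helper functions are hypothetical, and the app may have its own connection requirements.

```python
import subprocess


def ssh_check_command(host: str) -> list[str]:
    """Hypothetical helper: build a non-interactive SSH connectivity check."""
    return [
        "ssh",
        "-o", "BatchMode=yes",     # fail instead of prompting for a password
        "-o", "ConnectTimeout=5",  # give up connecting after 5 seconds
        host,
        "true",                    # remote command that exits with status 0
    ]


def is_reachable(host: str) -> bool:
    """Hypothetical helper: True if login and the remote command succeed."""
    result = subprocess.run(ssh_check_command(host), capture_output=True)
    return result.returncode == 0


# "dev@build-box" is a placeholder; this line only prints the command.
print(" ".join(ssh_check_command("dev@build-box")))
```

Call is_reachable with your own host to run the check.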

Customize for how you work

Three view modes (Verbose, Normal, and Summary) let you choose how much detail you see, from full transparency into Claude's tool calls to just the results. New keyboard shortcuts cover switching, spawning, and navigating sessions; press ⌘ + / (or Ctrl + /) to see the full list. A new usage button shows both your context window and session usage at a glance.
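
The view modes can be thought of as filters over the same stream of session events. In this sketch the event kinds and the visible function are hypothetical, and only the two ends of the range, Verbose and Summary, are shown.

```python
# Hypothetical event kinds shown in each mode.
VISIBLE_KINDS = {
    "Verbose": {"tool_call", "message", "result"},
    "Summary": {"result"},
}


def visible(events: list[tuple[str, str]], mode: str) -> list[str]:
    """Return the text of each event whose kind the chosen mode displays."""
    return [text for kind, text in events if kind in VISIBLE_KINDS[mode]]


events = [
    ("message", "Looking at the failing test"),
    ("tool_call", "run test suite"),
    ("result", "All tests pass"),
]
print(len(visible(events, "Verbose")))  # 3
print(visible(events, "Summary"))       # ['All tests pass']
```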

Under the hood, the app has been rebuilt for reliability and speed, and now streams responses as Claude generates them.
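
Streaming means each piece of a response is displayed as it arrives instead of after the whole reply is done. A minimal sketch of the idea, where fake_stream and render are hypothetical stand-ins rather than anything from the app or the Claude API:

```python
from collections.abc import Iterable, Iterator


def fake_stream() -> Iterator[str]:
    """Hypothetical source that yields a response in small chunks."""
    yield from ["Running ", "the tests", "... done."]


def render(chunks: Iterable[str]) -> str:
    """Print each chunk immediately, then return the assembled text."""
    parts = []
    for chunk in chunks:
        print(chunk, end="", flush=True)  # flush so the chunk shows right away
        parts.append(chunk)
    print()
    return "".join(parts)


full_text = render(fake_stream())
```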

Getting started

The redesigned desktop app is available now for all Claude Code users on Pro, Max, Team, and Enterprise plans, and via the Claude API.

Download the app, or update and restart if you already have it. Explore the documentation to learn more.

Redesigning Claude Code on desktop for parallel agents | Claude by Anthropic