The Claude Code guide for startups

How fast-growing startups use Claude Code to ship: five operating principles drawn from interviews with more than a dozen companies.

  • Product: Claude Code
  • Author: Michael Segner
  • Date: August 20, 2026
  • Reading time: 16 min

AI natives working at the frontier

If you want to take a peek at the future of work, ask startups how they are operating today. So we did.

We spoke with more than a dozen fast-growing startups about how they use agentic coding tools to build products and scale their companies. These startups are changing the rules of who gets to build, what gets scrapped, and how to create a flywheel between how you build and what you build.

And they are shipping like organizations ten times their size.

  • 30% more features shipped
  • 2–3x engineering productivity
  • 100% of bug triage automated
  • 6,000+ PRs a week

In this guide, we'll dive into the unique deployments of these organizations to learn the rules they follow to ship fast and maintain their competitive advantage.

In doing so, we'll also start to answer a larger question: what would it look like if an organization built its product development lifecycle with Claude Code from the ground up?

01 Everyone ships

Agentic coding lowers the barrier to entry, so the person who understands the problem can ship the first version of the fix.

Agentic coding makes it easier for non-technical employees to build products. With Claude Code, you can create functional features without being fluent in a programming language or knowing how to use an IDE.

"Not only were engineers shipping much more, but non-technical people (like me) were also suddenly shipping UI changes and other product improvements."

Mads Lunau Liechti, co-founder, Parahelp

For startup founders, this has obvious advantages. For one, they don't have the headcount of their larger competitors, so it's "all hands on deck." But founders are after more than raw capacity: these non-technical team members bring domain expertise as well.

"Claude Code changed what it meant to be a lawyer at Crosby. The lawyers have the best product insights, because they are the users. It's been amazing to watch them cook."

Ryan Daniels, co-founder and CEO, Crosby

We heard the same thing from Dr. Thomas Kelly, co-founder and CEO of Heidi.

"For us, Claude Code solved the broken telephone problem. The way a new idea used to move through a team was the person with the idea tells a PM, who tells a designer, who then tells an engineer… and inevitably the essence of the idea gets lost in that chain. By the time something shipped, it often didn't resemble what the person had in mind. And it took weeks. Claude Code collapses that chain. The person who actually understands the problem can ship a PR bringing in designers and engineers for the parts where their expertise matters."

Dr. Thomas Kelly, co-founder and CEO, Heidi

Saying "everyone ships" makes for a great LinkedIn post, but how does that work in reality? Is the marketing team approving pull requests? Is the legal team working through the intricacies of bisecting flaky tests?

The answer we got is that there is still a division of labor. Marketers still focus on marketing and developers still focus on developing. But the all-important first step of getting an idea to a working prototype, of going from 0 to 1, is open to everyone.

We also saw the most effective startups create mechanisms to make these contributions systemic rather than leaving them to chance or individual ambition.

Create connections

It's one thing to expect employees to use AI; it's another to give them access to Claude Code and the tools they need.

"We're actually not running away from [having non-technical employees contribute], we're going towards it. Our take is every role is becoming an engineering role because you can build software for it… so we hire people who are tinkerers, who are interested in building."

Kareem Amin, co-founder and CEO, Clay

At Crosby, the team didn't bring lawyers to Claude Code; they brought Claude Code to the lawyers by connecting it to the tools and operating systems the lawyers already worked in every day.

MCP Connector Directory in Claude Code desktop.

Standup showcases

At some point, ideas need a chance to be prioritized so that the organization can put resources behind bringing them to market. That road is clear for product managers (it's their job, after all) but less clear for non-technical employees.

Clay holds quarterly reviews where prototypes are considered and can enter the formal roadmap. This is how a go-to-market team member at Clay built an autonomous agent that visits your websites, fills out your lead-capture forms, times how long you take to respond, rates the experience, and generates a performance report.

Omni has a dedicated Slack channel for Claude-generated prototypes, with contributions from everyone, including senior technical staff. The company also practices the corollary of "everyone ships," which is "everyone talks with customers."

Even though engineers don't naturally gravitate toward customer calls, Omni deliberately puts them in front of customers because it closes the feedback loop faster.

Chris Merrick, co-founder and CTO, Omni

Share skills

The line between "everyone ships" and "piecemeal" can be a thin one. Feature prototypes, whoever they come from, still need to be integrated into a product that feels like a cohesive whole. This is where skills, reusable instruction files that encode your team's standards and context, can help ensure development stays aligned even as the process becomes increasingly democratized.

"Anyone on the team can draft product components, marketing collateral or deck material from Claude Code using our design system as reference. AI that touches the product must clear a much higher bar, which Claude Code helps us meet with more precision," said Dr. Thomas Kelly, Heidi.

Skills can also get new developers and non-technical employees up and running quickly.

"...we also have a GitHub repo of Claude Code skills which works as a shared knowledge base to quickly bootstrap a Claude Code session with known Emergent details like database [and data warehouse] location, some schema [information], overall company context….instead of trying to be perfect here, it is ok to live with slightly outdated context files as long as the agent can quickly verify and course correct."

Mukund Jha, co-founder and CEO, Emergent
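
Tolerating slightly outdated context files works when staleness is cheap to detect. Here is a minimal sketch of such a check, assuming each skill lives in its own folder with a SKILL.md file and names its tables on lines like "table: orders". That line convention and the function names are hypothetical, not Emergent's actual setup.

```python
import re
from pathlib import Path

# Assumption: skills name database tables on lines such as "table: orders".
TABLE_LINE = re.compile(r"^table:[ \t]*(\S+)[ \t]*$", re.MULTILINE)


def load_skills(root: Path) -> dict[str, str]:
    """Map each skill's folder name to its instruction text."""
    return {
        path.parent.name: path.read_text(encoding="utf-8")
        for path in sorted(root.glob("*/SKILL.md"))
    }


def find_stale_skills(root: Path, live_tables: set[str]) -> dict[str, list[str]]:
    """Report tables that a skill mentions but the live database lacks."""
    stale = {}
    for name, text in load_skills(root).items():
        missing = sorted(set(TABLE_LINE.findall(text)) - live_tables)
        if missing:
            stale[name] = missing
    return stale
```

An agent could run a check like this at the start of a session and correct only the entries that fail.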

"Our engineers use Claude Code to spin up an in-house marketplace of specialized internal agents, organized by role, so engineering, delivery, and sales each get tools built for how they actually work."

Jack O'Hara, founder and CEO, Translucent

02 Automate the tedium

Agents own the mechanical 80% of the lifecycle so engineers spend their time on the cases that actually need judgment.

All companies have sought to gain efficiencies through technology since the dawn of the industrial revolution, but these startups separated themselves by the speed and depth of their adoption.

These founders believe AI is an essential component of their mission. Many are explicit that agents own the mechanical 80% so engineers spend their time on the cases that actually need judgment.

"Everyone's racing to build AI products. Far fewer are rebuilding how their company actually runs. The second one is the bigger unlock. Artemis Security runs as an AI-native company, not a company that happens to use AI. This supercharges our velocity and allows us to help customers stop attacks at machine speed."

Shachar Hirshberg, co-founder and CEO, Artemis Security

Specifically, compared with other companies, we saw AI integrated more tightly across the stages of their software development lifecycle (SDLC), along with more purpose-built agents designed to take recurring tasks end to end. Let's look at a couple of examples of each.

AI-native SDLCs

Many of these startups have found ways to speed up onboarding into their agentic coding processes. For example, at Emergent, Mukund told us, "on day one, a new hire bootstraps their entire dev setup by pointing Claude at the right markdown file. If Claude hits anything broken or out of date during onboarding, it updates that file."

Code Review tags each finding with a severity level.

These engineers need to be onboarded quickly because these teams ship fast.

"Engineers here are orchestrating agent fleets, shipping fixes to production data problems the same day they're found, and running multiple PRs in flight simultaneously. One engineer ran a ~13-ticket initiative with Claude subagents in parallel, each owning a ticket and its PR."

Tanay Tandon, CEO and founder, Commure
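
The one-ticket-per-subagent pattern boils down to a bounded fan-out. The sketch below assumes a hypothetical agent callable that takes a ticket ID and returns a PR reference; it illustrates the shape of the orchestration, not Commure's tooling or how Claude Code schedules subagents.

```python
from concurrent.futures import ThreadPoolExecutor
from typing import Callable


def run_tickets(
    tickets: list[str],
    agent: Callable[[str], str],  # hypothetical: ticket ID in, PR reference out
    max_parallel: int = 4,        # assumed cap on concurrent agents
) -> tuple[dict[str, str], dict[str, str]]:
    """Give each ticket its own agent run; return (PRs, failures)."""
    prs, failures = {}, {}
    with ThreadPoolExecutor(max_workers=max_parallel) as pool:
        futures = {ticket: pool.submit(agent, ticket) for ticket in tickets}
        for ticket, future in futures.items():
            try:
                prs[ticket] = future.result()
            except Exception as exc:  # one failed ticket must not sink the rest
                failures[ticket] = str(exc)
    return prs, failures
```

Keeping failures separate lets the engineer review finished PRs right away and retry only what broke.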

At these organizations, Claude Code not only helps generate code, but reviews it too. "We run automated code reviews against our vetted technical and compliance frameworks, flagging critical issues and routing suggested changes to the right reviewers before anything ships," said Dr. Kelly of Heidi.

Some of these organizations have also built custom agents for code review, testing, and CI. These startups put considerable attention into building loops rather than just deploying code.

"My favorite [agent] is the 'Translucent code reviewer,' which fans out across a change, reviews it from multiple angles, and synthesizes the results the way one of our senior engineers would but faster than any one person could," said Translucent founder Jack O'Hara.

Clay "...built an agent that handles…bug triage, from first pass to suggesting code changes for fixes," said Kareem.
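
A reviewer that fans out across a change and then synthesizes the results can be sketched in a few lines. The Finding type, the numeric severity scale, and the merge rule (group by location, rank by worst severity) are assumptions for illustration, not how Translucent's agent is built.

```python
from concurrent.futures import ThreadPoolExecutor
from dataclasses import dataclass
from typing import Callable


@dataclass(frozen=True)
class Finding:  # hypothetical shape of one review comment
    file: str
    line: int
    severity: int  # assumption: higher means more serious
    note: str


def review(
    diff: str, reviewers: list[Callable[[str], list[Finding]]]
) -> list[tuple[str, int, int, list[str]]]:
    """Run every reviewer on the diff, then merge findings by location."""
    with ThreadPoolExecutor() as pool:
        batches = list(pool.map(lambda reviewer: reviewer(diff), reviewers))

    by_location: dict[tuple[str, int], list[Finding]] = {}
    for batch in batches:
        for finding in batch:
            by_location.setdefault((finding.file, finding.line), []).append(finding)

    merged = [
        (file, line, max(f.severity for f in group), [f.note for f in group])
        for (file, line), group in by_location.items()
    ]
    # Most severe first; ties are ordered by file and line.
    return sorted(merged, key=lambda item: (-item[2], item[0], item[1]))
```

Each reviewer might cover one angle, such as security or performance, while the merge step keeps overlapping comments together.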

Claude Tag picks up an on-call thread in Slack and reports progress in-channel.

This loop-building pattern was most pronounced at ClickHouse, where co-founder and CTO Alexey Milovidov reported that the database company had turned nearly every SDLC stage into an autonomous loop. Two purpose-built agents, designed to fix flaky tests and find missing test coverage, are now the #2 and #3 contributors to the ClickHouse repo. A separate family of agents handles operations, and the team uses Claude Code to build and iterate on those agents themselves.
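
An agent that fixes flaky tests first needs a way to tell flaky from broken. One simple approach, shown here as a sketch rather than ClickHouse's method, is to rerun a test on unchanged code and look for mixed outcomes. The run_test callable and the default of 20 runs are assumptions.

```python
from typing import Callable


def classify(run_test: Callable[[], bool], runs: int = 20) -> str:
    """Rerun one test on unchanged code and label its behavior.

    run_test is hypothetical: it returns True on pass and False on fail.
    """
    outcomes = {run_test() for _ in range(runs)}
    if outcomes == {True}:
        return "stable"
    if outcomes == {False}:
        return "broken"
    return "flaky"  # both passes and failures were observed


def miss_probability(failure_rate: float, runs: int) -> float:
    """Chance that every run passes, assuming independent failures."""
    return (1 - failure_rate) ** runs
```

The run count matters: a test that fails 10% of the time still passes 20 independent runs in a row about 12% of the time.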

Accelerating processes with agents

Another consistent pattern: these startups were not only using agentic loops in Claude Code to accelerate development but also creating agents to speed up recurring and often tedious processes.

Handing off this routine work freed attention for their competitive advantage, customer relationships, and top-line growth. One of the most common processes we saw accelerated by Claude was self-service data analytics.

Nearly every one of these companies had a process for making quick decisions with fresh data, including unstructured data, which fuels the pivots so essential in the life of a startup.

For example, Clay built an internal analytics agent, and Heidi uses Claude Code to categorize customer and clinician feedback alongside usage data to surface the signals that matter for product insights.

Both ClickHouse and Omni ship products with this type of AI data analysis built in, all powered by Claude.

Other examples include summarizing thousands of legal documents with subagents (Crosby), sweeping claims data to flag anomalies across sites (Commure), and continuously mining hospital financial data for warning signs no analyst team could catch in time (Translucent).

03 Trust, but verify

You can't automate a process unless you have a reliable means of monitoring and verifying the outcome.

This rule is the necessary corollary to Rule 2: Automate the tedium. You can't automate a process unless you have a reliable means of monitoring and verifying the outcome.

Artemis Security co-founder Dan Shiebler said their increased deployment speed only works "because we've invested deeply in testing infrastructure, codebase organization, and team knowledge systems that let agents ship end to end. This is the flywheel we've built with Claude: structure your codebase, knowledge base, and team the right way, and every contribution compounds."

Dan Shiebler, co-founder, Artemis Security

"Early on we gave Claude full autonomy and it did what AI does. It shipped plausible code fast. The problem was it drifted from our architecture in ways that looked right but weren't. So we…wrote down every invariant. How we frame problems. What has to be true no matter what. How to prove something works instead of trusting a confident answer. 567 lines of how this team thinks."

Victor Hunt, co-founder and CEO, Zingage
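
Some written invariants can also be enforced mechanically, so architectural drift fails a check instead of slipping through review. As a minimal sketch, assume a hypothetical rule that the domain layer never imports the web or db packages; the layer names are illustrative and do not come from Zingage's document.

```python
import ast

# Hypothetical invariant: layer name -> top-level packages it must not import.
FORBIDDEN = {"domain": {"web", "db"}}


def imported_roots(source: str) -> set[str]:
    """Collect the top-level package of every absolute import."""
    roots = set()
    for node in ast.walk(ast.parse(source)):
        if isinstance(node, ast.Import):
            roots.update(alias.name.split(".")[0] for alias in node.names)
        elif isinstance(node, ast.ImportFrom) and node.level == 0 and node.module:
            roots.add(node.module.split(".")[0])
    return roots


def violations(layer: str, source: str) -> list[str]:
    """List the forbidden packages that a file in this layer imports."""
    return sorted(imported_roots(source) & FORBIDDEN.get(layer, set()))
```

Run in CI, a check like this catches code that looks right but crosses a boundary the team has ruled out.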

To be clear, none of these startups lets agents merge to main and hopes for the best. Many of them operate in highly regulated industries and require strong governance frameworks. Cainex is a particularly illustrative example: it combines agents with deterministic checks to read medical records and generate the codes that direct hospital billing.

"In medical coding, a wrong code isn't a typo. It's a billing and compliance event. That one fact governs how we build."

Uriah Israel, co-founder and CTO, Cainex

"Here's the loop Claude Code runs for us. We process a batch with an agent, and our auditors review the output in an internal app. They don't just see the codes. They see the model's reasoning, and they comment on both….Everything is versioned and auditable," he said.

"Then Claude Code takes over. It reads the original predictions, along with every correction and comment, straight from the database. Each correction is tagged by the kind of code involved, so Claude Code knows whether it's looking at a diagnosis issue, a procedure issue, or another category, and it can go straight to the guidance that governs that specific kind of coding.

From there, it finds the part of the agent's instructions that produced the mistake and revises it, or writes new guidance when the case is genuinely new. Every change is made against a versioned set of instructions and tested against the records that failed. The rule we enforce: fix the principle, not the example," he continued.

"Then the back-test. A record can have more than one acceptable coding, so it's not a string match. The check combines semantic matching against our accepted sets with a judge that asks, 'Is this a real error or just a different valid path,' and Claude Code adds its own comparisons on top.

It runs the candidate change across a golden set plus random samples and surfaces any regressions before anything ships. What comes back is a short list: suggested edits, the records it couldn't resolve, and the questions it wants answered. Engineers spend their time on genuinely hard cases rather than the mechanical 80%," he said.
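
The routing and back-test steps Uriah describes can be sketched as follows. All names are hypothetical, the judge is any callable that decides whether a different coding is still valid, and exact set membership stands in for the semantic matching Cainex uses.

```python
import random
from collections import defaultdict
from dataclasses import dataclass
from typing import Callable

Coder = Callable[[str], frozenset]        # hypothetical: record text -> codes
Judge = Callable[[str, frozenset], bool]  # hypothetical: True if a valid path


@dataclass(frozen=True)
class Record:
    id: str
    text: str
    accepted: tuple  # several code sets can be acceptable for one record


def group_corrections(corrections: list[tuple[str, str]]) -> dict[str, list[str]]:
    """Bucket (category, comment) pairs by the guidance that governs them."""
    grouped = defaultdict(list)
    for category, comment in corrections:
        grouped[category].append(comment)
    return dict(grouped)


def passes(record: Record, coder: Coder, judge: Judge) -> bool:
    """Accept a known-good coding outright; otherwise ask the judge."""
    predicted = coder(record.text)
    return predicted in record.accepted or judge(record.text, predicted)


def regressions(golden: list[Record], pool: list[Record], baseline: Coder,
                candidate: Coder, judge: Judge, sample_size: int,
                seed: int = 0) -> list[str]:
    """IDs that passed with the baseline but fail with the candidate."""
    sample = random.Random(seed).sample(pool, min(sample_size, len(pool)))
    return [
        record.id
        for record in golden + sample
        if passes(record, baseline, judge) and not passes(record, candidate, judge)
    ]
```

The golden set guards known cases, while the random sample helps expose a change that only works on records it was tuned against.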

Although this workflow is specific to healthcare billing, it offers general takeaways for any founder.

For example, Cainex has subject matter experts routinely review and guide Claude's reasoning. Those experts aren't there to fix mistakes example by example; their guidance feeds a self-improvement loop. As Uriah puts it, "fix the principle, not the example."

Loops repeat cycles of work until a stop condition is met.
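
In code, such a loop might look like the sketch below. The work and check callables are hypothetical stand-ins for an agent step and a verifier such as a test suite, and the iteration cap is an assumed safeguard.

```python
from typing import Callable


def run_loop(
    work: Callable[[str], str],                # hypothetical: feedback -> attempt
    check: Callable[[str], tuple[bool, str]],  # hypothetical: (done, feedback)
    max_iterations: int = 5,                   # assumed budget
) -> tuple[str, int]:
    """Repeat work until the check passes; return the result and attempts used."""
    feedback = ""
    for attempt in range(1, max_iterations + 1):
        result = work(feedback)
        done, feedback = check(result)
        if done:
            return result, attempt
    # Budget exhausted: hand the problem to a person instead of looping forever.
    raise RuntimeError(f"no passing result after {max_iterations} attempts: {feedback}")
```

The stop condition comes from the verifier rather than from the agent's own confidence.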

Another takeaway is the diligence Cainex puts into maintaining a strong evaluation "golden set": a group of verified question-answer pairs the team uses to check the agent's accuracy. Every startup should maintain multiple sets of evals for its key use cases, and update them regularly, so it can prevent drift and evaluate future models.
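
A minimal sketch of checking a new model or prompt against several eval sets follows. Exact-match scoring, the stored baseline scores, and the two-point tolerance are simplifying assumptions, and the function names are hypothetical.

```python
from typing import Callable

Pairs = list[tuple[str, str]]  # verified (question, answer) pairs


def accuracy(agent: Callable[[str], str], pairs: Pairs) -> float:
    """Fraction of questions answered correctly (assumes exact match)."""
    return sum(agent(question) == answer for question, answer in pairs) / len(pairs)


def find_drift(
    agent: Callable[[str], str],
    eval_sets: dict[str, Pairs],
    baseline: dict[str, float],  # scores recorded for the current release
    tolerance: float = 0.02,     # assumed acceptable drop
) -> dict[str, float]:
    """Return the new score of each eval set that dropped beyond the tolerance."""
    scores = {name: accuracy(agent, pairs) for name, pairs in eval_sets.items()}
    return {
        name: score
        for name, score in scores.items()
        if baseline[name] - score > tolerance
    }
```

Scoring each use case separately keeps a gain in one area from hiding a loss in another.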

"[Claude Code has] also transformed how we manage model velocity. New video and image models arrive constantly. Each requires new skills, evaluations, routing logic, and production testing before deployment. Claude Code has compressed that cycle from days to hours, allowing us to identify issues in production and deploy fixes in the same session….When you're competing against companies with 10x the headcount, that kind of leverage changes everything."

Alex Mashrabov, co-founder and CEO, Higgsfield

The final point Uriah makes is that this process can take some work. "It didn't start this clean. Our first version overfitted. It would 'fix' things by encoding the specific case, and we were accumulating patches instead of getting smarter. We changed the approach to force general principles and to cap how many specifics can enter a change at all."
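
One crude way to cap specifics is to count case-level references in a proposed instruction change and reject it above a limit. In this sketch, the record ID format, the code pattern, and the limit of two are all hypothetical; Uriah doesn't say how Cainex defines or counts a specific.

```python
import re

# Hypothetical patterns: record IDs like REC-104 and codes like E11.9.
SPECIFIC = re.compile(r"\bREC-\d+\b|\b[A-Z]\d{2}(?:\.\d{1,4})?\b")


def specifics(added_text: str) -> set[str]:
    """Distinct case-level references in the proposed new guidance."""
    return set(SPECIFIC.findall(added_text))


def within_cap(added_text: str, cap: int = 2) -> bool:
    """Accept a change only if it stays general enough (assumed cap)."""
    return len(specifics(added_text)) <= cap
```

A rejected change can go back to the agent with a request to restate it as a principle.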

04 Build for rebuilding

Model capability keeps shifting underneath these teams, so very little is treated as permanent.

Many of these AI-native startups are in a state of constant reinvention.

AI is often at the heart of what they are building as well as how they are building it. Because model capability evolves continuously, they discard once-groundbreaking features and critical scaffolding the minute those become sunk costs. Many of these organizations see this constant rebuilding as part of their competitive advantage.

"What we do at Clay is you build it and then you build it again and then you build it again. And then the fourth time you build it, you know everything that's needed and you get it right. And so we don't necessarily throw away things. We just rebuild it: and this time with more clarity," said Kareem.

"A rebuild isn't done when the new path ships. It's done when the old path is gone. Teardown always lost the prioritization fight before: it's tedious and it ships no features," said Commure co-founder Tanay. "Now one of Commure's engineers just invokes a Claude skill to the tune of 'for every feature flag already released to everyone, open a PR removing it and the associated code,' then the engineer reviews what comes back. Migrations that used to eat a lot of dev cycles are now a plan and a fan out, done in a couple of hours."

One repository, one object store: three checkouts you can work in simultaneously, each on its own branch.

Each linked worktree is an ordinary directory with its own checked-out branch; all three share the single .git object store inside acme-web.
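
Worktrees pair naturally with the "plan and a fan out" approach to flag removal: each fully released flag gets its own branch and checkout. The sketch below assumes rollout percentages are available as a dictionary and that the code is in Python files; the branch and folder naming scheme is hypothetical, and this is not Commure's skill.

```python
import re
import subprocess
from pathlib import Path


def teardown_plan(rollout: dict[str, int], repo: Path) -> dict[str, list[str]]:
    """For each flag at 100% rollout, list the files that mention it."""
    sources = {p: p.read_text(encoding="utf-8") for p in sorted(repo.rglob("*.py"))}
    plan = {}
    for flag, percent in sorted(rollout.items()):
        if percent < 100:
            continue  # still rolling out, so leave it alone
        pattern = re.compile(rf"\b{re.escape(flag)}\b")
        plan[flag] = [
            path.relative_to(repo).as_posix()
            for path, text in sources.items()
            if pattern.search(text)
        ]
    return plan


def worktree_command(repo: Path, flag: str) -> list[str]:
    """Build a git command that adds a sibling worktree on a new branch."""
    repo = repo.resolve()
    target = repo.parent / f"{repo.name}-{flag}"  # hypothetical naming scheme
    return ["git", "-C", str(repo), "worktree", "add",
            "-b", f"remove-flag/{flag}", str(target)]


def fan_out(rollout: dict[str, int], repo: Path) -> None:
    """Create one worktree per removable flag (requires git)."""
    for flag in teardown_plan(rollout, repo):
        subprocess.run(worktree_command(repo, flag), check=True)
```

Each agent can then work in its own directory and open its own PR without touching the other checkouts.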

Kareem also described part of Clay's moat as the ability to constantly rebuild, evolve, and create self-improvement loops.

"I think the moat for any company right now is that it needs to be self-improving. So Clay is a self-learning revenue engine. So the more you use this, the more we know who your best customers are, what should you say, what's worked, what hasn't and that's changing over time," he said. "The race is really, whoever can get to the distribution fastest… so you can help each [customer] so that you can self-improve."

At a May 2026 Code with Claude event, Niko Grupen, Harvey's Head of Applied AI, spoke about how each new wave of model capabilities (emergent reasoning, agentic automation, planning and orchestration) required a full re-architecture of the platform.

"If you asked me six months ago what our architecture looks like, I'd give a fundamentally different answer from what it looks like today. If we hadn't been willing to say 'Hey, we need to scrap this and go agent native' we simply could not have these capabilities in our platform right now."

Niko Grupen, Head of Applied AI, Harvey

05 Prototype, dogfood, productionize

Building with AI helps these startups create disruptive products with AI, the flywheel at the heart of their process.

Many of these startups have a key flywheel at the heart of their development process. Building with AI helps them create disruptive products with AI.

As developers advance their agentic coding practices, they gain a stronger grasp of the model's capabilities and insight into how harness design evolves at the frontier. They can then apply those lessons to their own agents and products.

"We took inspiration from [Anthropic's] file vs embedding approach, which emboldened us to keep things simple in our own product. We avoided a lot of complexity that would have come from a RAG pipeline," said Chris, Omni. "We also saw how Claude Code's harness was enabling users to do things in parallel and adapted some of those concepts into our own UI."

Building this way also helps them stay attuned to their own product's performance.

"Because our app builder also uses Anthropic models behind the scenes, if we ever see a behavior on our product… we can quickly debug locally via Claude Code to tell whether it's model behavior or a harness issue. This has tremendously helped improve our triage cycles," said Mukund, Emergent.

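The triage logic is a controlled comparison: send the same prompt through two harnesses backed by the same model and see where the behavior reproduces. This sketch uses hypothetical callables for the two runs and an assumed threshold; it is not Emergent's procedure.

```python
from typing import Callable

Runner = Callable[[str], str]  # hypothetical: prompt in, model output out


def failure_rate(run: Runner, prompt: str,
                 is_bad: Callable[[str], bool], trials: int) -> float:
    """Repeat the run, since model output can vary between attempts."""
    return sum(is_bad(run(prompt)) for _ in range(trials)) / trials


def triage(product: Runner, local: Runner, prompt: str,
           is_bad: Callable[[str], bool], trials: int = 10) -> str:
    """Guess whether a bad behavior comes from the model or the harness."""
    in_product = failure_rate(product, prompt, is_bad, trials)
    if in_product == 0:
        return "not reproduced"
    in_local = failure_rate(local, prompt, is_bad, trials)
    # Assumption: reproducing at half the product's rate points at the model.
    return "likely model" if in_local >= in_product / 2 else "likely harness"
```

The result is a starting hypothesis for debugging, not proof.
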
We heard the same pattern repeatedly: build an internal agent with Claude Code, use it internally (dogfood), and, depending on the response, promote it to a customer-facing product, often using the Claude API, SDK, or Claude Managed Agents.

"We built our own AI agents [in our product] that teams interact with directly, including an agent in the SQL console and an AI SRE. We use Claude Code to build and iterate on these agents themselves. The tooling that powers our customers' AI experiences is, in part, built with AI," said Alexey, ClickHouse.

The Checklist

This guide covered a lot of ground. Here are the key tips consolidated on one page:

Chapter 1: Everyone ships

Chapter 2: Automate the tedium

Chapter 3: Trust, but verify

Chapter 4: Build for rebuilding

Startups on the frontier build at the frontier

These insights come from your peers building at the frontier, and we hope you found them practical and actionable. The Claude startup community is a constant source of inspiration, best practices, and advice. You can join this community by:
