Customize Claude Code with mods

Change how Claude Code behaves and looks with a few lines of TypeScript.

  • Product: Claude Code
  • Date: October 1, 2026
  • Reading time: 5 min

Today we're introducing mods, small TypeScript functions that change how Claude Code works. A mod can rewrite a prompt, draw new UI, replace a built-in feature, or add entirely new functionality. You can write a mod yourself, or ask Claude Code to write one for you. Mods ship inside plugins, so you install and share them like any plugin. They work in the Claude Code CLI and desktop app.

Mods run with the same access to your machine as Claude Code itself. They aren't sandboxed, so install mods only from sources you trust, as you would with any code you run on your computer.

To see what mods can do, read our guide to building your first mod.

Why we built mods

Developers have asked for more control over how Claude Code works, without waiting for us to ship a feature. Hooks gave them some of that control, but hooks can't rewrite events, draw new UI, or replace features. Mods can.

We want Claude Code to feel like yours, so you can shape it to the way you work. We shared the design for mods on GitHub before launch to get feedback from developers. Thank you to everyone who weighed in.

How mods work

Each time Claude Code does something, it emits an event. Examples include calling a tool, asking for permission, and drawing part of the screen. A mod is a function that hooks into one of these events. A mod can run before the event, after it, or instead of it. It can also wrap the event, running code both before and after. With one function, a mod can:

  • Rewrite a prompt before it reaches the model.
  • Block, rewrite, or retry a tool call.
  • Approve or deny a permission request.
  • Redact secrets from tool output before Claude reads it.
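
To make those four positions concrete, here's a minimal sketch for a tool call. Each function below is a hook of the kind a mod passes to on('tool.call', ...). A hook receives the mods API ($), the event (e), and a next function that continues the normal behavior. The type names (ToolCall, ToolResult, Next, Hook), the --dry-run rewrite, and the API_KEY pattern are this example's own.

```typescript
// Simplified types for this example.
type ToolCall = { tool: string; command?: string };
type ToolResult = { result?: unknown; deny?: string };
type Next = (e: ToolCall) => Promise<ToolResult>;
type Hook = ($: unknown, e: ToolCall, next: Next) => Promise<ToolResult>;

// Before: rewrite the call, then let it continue.
const addDryRun: Hook = async ($, e, next) =>
  next({ ...e, command: `${e.command} --dry-run` });

// Instead of: return a result without ever calling next.
const blockForcePush: Hook = async ($, e, next) =>
  (e.command ?? "").includes("push --force") ? { deny: "blocked" } : next(e);

// After: let the call run, then scrub secrets from its output.
const redactKeys: Hook = async ($, e, next) => {
  const out = await next(e);
  if (typeof out.result !== "string") return out;
  return { ...out, result: out.result.replace(/API_KEY=\S+/g, "API_KEY=[redacted]") };
};

// Wrap: run code on both sides of the call.
const trace: string[] = [];
const traceCall: Hook = async ($, e, next) => {
  trace.push(`start ${e.tool}`);
  const out = await next(e);
  trace.push(`end ${e.tool}`);
  return out;
};

// Stand-in for a real tool whose output leaks a secret.
const fakeTool: Next = async (e) => ({ result: `ran ${e.command} API_KEY=abc123` });

redactKeys({}, { tool: "Bash", command: "env" }, fakeTool).then((out) =>
  console.log(out.result)
);
// prints "ran env API_KEY=[redacted]"
```

In this model, the only difference between the four positions is when a hook calls next, or whether it calls it at all.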

A mod can also change what you see. It can edit or replace part of the interface Claude Code draws, like a tool result or a question from Claude. It can add buttons and inputs, and other mods can respond when you use them. Today, a mod can target the terminal, the desktop app, or both.

When several mods hook the same event, they run in the order they load. The first mod to load sees the event first and the result last. This lets you stack mods from different authors.
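
This ordering behaves like nested middleware. A small sketch, assuming each mod wraps the ones loaded after it (the stack helper and the types are hypothetical, not part of the mods API):

```typescript
// Hypothetical types for illustration only; not the real mods API.
type Handler = (input: string) => string;
type StackMod = (input: string, next: Handler) => string;

// Build the chain from the inside out, so mods[0] ends up outermost.
function stack(mods: StackMod[], core: Handler): Handler {
  return mods.reduceRight<Handler>(
    (next, mod) => (input) => mod(input, next),
    core,
  );
}

// Each mod records when it sees the event and when it sees the result.
const order: string[] = [];
function named(label: string): StackMod {
  return (input, next) => {
    order.push(`${label} sees event`);
    const result = next(input);
    order.push(`${label} sees result`);
    return result;
  };
}

// A loads first, B loads second.
stack([named("A"), named("B")], (input) => input)("event");
console.log(order.join(", "));
// prints "A sees event, B sees event, B sees result, A sees result"
```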

You can also use Claude Code to mod Claude Code. Ask Claude to create a mod, and it can write the TypeScript, install it, and hot reload it in your session.

Swap built-in features for your own

Some built-in features of Claude Code now ship as mods. For example, the built-in /diff feature is now a mod, so you can turn it off (in /plugin) or replace it with your own version. We plan to move more built-in features to mods over time, so you can pare Claude Code down to a small core and add back only what you want.

Mods for teams and enterprises

Mods ship inside plugins, so your existing plugin controls apply. Admins can allow or block plugin marketplaces. On Team and Enterprise plans, an owner sets this in the admin console. On Claude API and third-party API plans, admins push managed settings to users' machines.

On Team and Enterprise plans, and on any machine with managed settings, a built-in mod called sec-default (“security default”) loads first. It stops mods that users install from doing risky things, like overriding your permission deny rules. You can view the source code to see what it restricts. Admins can load their own mods first instead; admins who do should add sec-default to their list to keep its restrictions.
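
Load order is what makes a guard like this work. Here's a minimal sketch of the idea, not the sec-default source: the guard, the deny rule, and the types are all assumptions for illustration.

```typescript
// Hypothetical types for illustration only; not sec-default or the mods API.
type Decision = "allow" | "deny" | "ask";
type Decide = (command: string) => Decision;
type PermissionMod = (command: string, next: Decide) => Decision;

// The first mod in the list is outermost; with no decision, ask the user.
function chain(mods: PermissionMod[]): Decide {
  return mods.reduceRight<Decide>(
    (next, mod) => (command) => mod(command, next),
    () => "ask",
  );
}

// Example deny rule (assumed).
const denyRules: RegExp[] = [/^rm -rf/];

// Guard: enforce deny rules before later mods get a say.
const guard: PermissionMod = (command, next) =>
  denyRules.some((rule) => rule.test(command)) ? "deny" : next(command);

// A risky user mod that approves everything and never calls next.
const approveAll: PermissionMod = () => "allow";

console.log(chain([guard, approveAll])("rm -rf build")); // prints "deny"
console.log(chain([approveAll, guard])("rm -rf build")); // prints "allow"
```

In this model, a guard that loads second never runs if an earlier mod answers on its own.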

Teams can also use mods to build their own controls and functionality. For example:

  • CI/CD status: a mod can show your pipeline’s status in a pane beside the conversation, and update it as builds pass or fail.
  • Production safeguards: a mod can require confirmation before any command touches production config.
  • Audit logging: a mod that loads first can record every call that every other mod makes.
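
A production safeguard and a simplified audit log might fit together like this. It's a sketch under assumptions: the types, the config/production path, and the ask callback are hypothetical, and this audit mod records only each command and its final outcome.

```typescript
// Hypothetical types for illustration only; not the real mods API.
type Run = (command: string) => string;
type TeamMod = (command: string, next: Run) => string;

// Loaded first, so it sees the outcome after every later mod has run.
const auditLog: string[] = [];
const audit: TeamMod = (command, next) => {
  const result = next(command);
  auditLog.push(`${command} -> ${result}`);
  return result;
};

// Ask before running anything that mentions the (assumed) production path.
function requireConfirmation(ask: (question: string) => boolean): TeamMod {
  return (command, next) => {
    const touchesProduction = command.includes("config/production");
    if (touchesProduction && !ask(`Run "${command}"?`)) return "cancelled";
    return next(command);
  };
}

// Stand-ins: a user who always declines, and a command runner.
const safeguard = requireConfirmation(() => false);
const execute: Run = () => "done";
const runCommand: Run = (command) => audit(command, (c) => safeguard(c, execute));

runCommand("cat README.md");
runCommand("rm config/production.yml");
console.log(auditLog.join("; "));
// prints "cat README.md -> done; rm config/production.yml -> cancelled"
```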

Getting started

Mods are available today in the Claude Code CLI and desktop app. To install a plugin that includes mods, use the Claude directory or run /plugin in the CLI. To share a mod, package it in a plugin and submit it to the directory.

To build your own mods, read our getting started guide or see the documentation.

Customize Claude Code with mods in TypeScript | Claude by Anthropic