Claude Code on the web

  • Product: Claude Code
  • Date: October 20, 2025
  • Reading time: 4 min

Update (September 23, 2026): Cloud sessions (previously known as Claude Code on the web) are now generally available for Pro, Max, Ultra, and Team users, and for Enterprise users with premium seats or Chat + Claude Code seats. Read the docs for the latest information, or see our field guide to cloud sessions.

Today, we're introducing Claude Code on the web, a new way to delegate coding tasks directly from your browser.

Now in beta as a research preview, it lets you assign Claude multiple coding tasks that run on Anthropic-managed cloud infrastructure, making it well suited to bug backlogs, routine fixes, and parallel development work.

Run coding tasks in parallel

Claude Code on the web lets you kick off coding sessions without opening your terminal. Connect your GitHub repositories, describe what you need, and Claude handles the implementation.

Each session runs in its own isolated environment with real-time progress tracking, and you can steer Claude to change course while it works.

With Claude Code running in the cloud, you can run multiple tasks in parallel across different repositories from a single interface. Automatic PR creation and clear change summaries help you ship faster.
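
To see why isolation makes parallel work safe, here is a minimal local sketch, not Claude Code's implementation or API. It assumes a temporary directory stands in for each session's environment and a thread stands in for each cloud session. The function names, repository names, and the CHANGES.txt file are all hypothetical.

```python
import tempfile
from concurrent.futures import ThreadPoolExecutor
from pathlib import Path


def run_session(repo, task):
    """Hypothetical session: does its work inside a private workspace."""
    # Assumption: a temporary directory stands in for the isolated environment.
    with tempfile.TemporaryDirectory() as workspace:
        # Every session writes the same filename, but in its own directory.
        notes = Path(workspace) / "CHANGES.txt"
        notes.write_text(f"{repo}: {task}")
        return {"repo": repo, "summary": notes.read_text()}


def run_in_parallel(jobs):
    """Start one session per (repo, task) pair; return results in input order."""
    with ThreadPoolExecutor() as pool:
        futures = [pool.submit(run_session, repo, task) for repo, task in jobs]
        return [future.result() for future in futures]


# Hypothetical repositories and tasks.
jobs = [
    ("acme/api", "fix pagination bug"),
    ("acme/web", "update dependencies"),
]
results = run_in_parallel(jobs)
for result in results:
    print(result["summary"])
```

Because no two sessions share a workspace, neither can overwrite the other's files, and each reports back its own summary.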

Flexible for every workflow

The web interface complements your existing Claude Code workflow. Running tasks in the cloud is especially effective for:

  • Answering questions about how a project works and how its repository is organized
  • Bug fixes and routine, well-defined tasks
  • Backend changes, where Claude Code can use test-driven development to verify its work
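
Backend work suits this approach because a test can confirm a fix without anyone looking at a screen. The sketch below shows the test-driven loop on a hypothetical pagination helper: write the test cases first, watch the existing code fail, then change the code until the cases pass. The functions and cases are invented for illustration.

```python
# Step 1: write the expected behavior first (hypothetical cases).
# Each entry is ((total_items, per_page), expected_page_count).
CASES = [((0, 10), 0), ((10, 10), 1), ((11, 10), 2)]


def failing_cases(page_count):
    """Return the inputs for which page_count gives the wrong answer."""
    return [args for args, expected in CASES if page_count(*args) != expected]


# Step 2: run the cases against the existing code and see the failure.
def page_count_before(total, per_page):
    # Bug: floor division drops the final, partially filled page.
    return total // per_page


# Step 3: fix the code and rerun the same cases.
def page_count_after(total, per_page):
    # Ceiling division counts the partial page.
    return (total + per_page - 1) // per_page


print(failing_cases(page_count_before))  # [(11, 10)]
print(failing_cases(page_count_after))   # []
```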

You can also use Claude Code on mobile. As part of this research preview, we’re making Claude Code available in our iOS app so developers can explore coding with Claude on the go. It’s an early preview, and we hope to refine the mobile experience quickly based on your feedback.

Security-first cloud execution

Every Claude Code task runs in an isolated sandbox with network and filesystem restrictions. Git interactions go through a secure proxy service that limits Claude to authorized repositories, helping protect your code and credentials throughout the workflow.
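
One way such a proxy could work is sketched below. This illustrates the general pattern rather than our service's actual code. It assumes the sandbox holds only a session-scoped token, while the proxy holds the real credential and attaches it after checking the repository. The class, tokens, and repository names are hypothetical.

```python
class GitProxy:
    """Hypothetical proxy that runs outside the sandbox."""

    def __init__(self, upstream_credential, grants):
        # Assumption: the real credential is stored only on the proxy side.
        self._credential = upstream_credential
        # Maps each session token to the set of repositories it may access.
        self._grants = grants

    def build_upstream_request(self, session_token, repo):
        """Check access, then build the request the proxy would send upstream."""
        # Unknown tokens map to an empty set, so access is denied by default.
        if repo not in self._grants.get(session_token, set()):
            raise PermissionError(f"session may not access {repo}")
        return {"repo": repo, "authorization": f"Bearer {self._credential}"}


# Hypothetical values: one session, authorized for one repository.
proxy = GitProxy("real-credential", {"session-123": {"acme/api"}})

allowed = proxy.build_upstream_request("session-123", "acme/api")

try:
    proxy.build_upstream_request("session-123", "acme/secrets")
    denied = False
except PermissionError:
    denied = True

print(allowed["repo"], denied)  # acme/api True
```

Under these assumptions, code inside the sandbox never handles the real credential, and its session token reaches only the repositories granted to it.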

You can also add a custom network configuration to choose which domains Claude Code can connect to from its sandbox. For example, you can allow Claude to download npm packages so that it can run tests and validate changes.
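
Conceptually, this works like a domain allowlist. The sketch below is a generic allowlist check; it does not show the product's configuration format or matching rules, and the function name is hypothetical. It allows registry.npmjs.org, npm's default public registry.

```python
from urllib.parse import urlsplit

# Sample allowlist for this sketch.
ALLOWED_DOMAINS = {"registry.npmjs.org"}


def is_allowed(url, allowed=ALLOWED_DOMAINS):
    """Hypothetical check: permit a request only if its host is listed."""
    # .hostname is lowercased and excludes any port or user info.
    return urlsplit(url).hostname in allowed


print(is_allowed("https://registry.npmjs.org/express"))        # True
print(is_allowed("https://example.com/"))                      # False
print(is_allowed("https://registry.npmjs.org.example.com/"))   # False
```

Comparing the parsed hostname, rather than searching the URL for a substring, rejects lookalike hosts such as the one in the last call.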

Read our engineering blog and documentation for a deep dive into Claude Code’s sandboxing approach.

Getting started

Claude Code on the web is available now in research preview for Pro and Max users. Visit claude.com/code to connect your first repository and start delegating tasks.

Cloud-based sessions share rate limits with all other Claude Code usage. Explore our documentation to learn more.
