Customize Claude Code with plugins

Claude Code now supports plugins: custom collections of slash commands, agents, MCP servers, and hooks that install with a single command.

  • Product: Claude Code
  • Date: October 9, 2025
  • Reading time: 5 min

Share your Claude Code setup with plugins

Slash commands, agents, MCP servers, and hooks are all extension points you can use to customize your experience with Claude Code. As we've rolled them out, we've seen users build increasingly powerful setups that they want to share with teammates and the broader community. We built plugins to make this easier.

Plugins are a lightweight way to package and share any combination of:

  • Slash commands: Create custom shortcuts for frequently used operations
  • Subagents: Install purpose-built agents for specialized development tasks
  • MCP servers: Connect to tools and data sources through the Model Context Protocol
  • Hooks: Customize Claude Code's behavior at key points in its workflow
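
To make the packaging concrete, here is a minimal sketch that scaffolds a plugin with one slash command and one subagent. The directory layout (a .claude-plugin/plugin.json manifest, plus Markdown files under commands/ and agents/) and the field names are assumptions to check against the documentation. The names team-tools, changelog, test-writer, and scaffold_plugin are hypothetical.

```python
import json
import tempfile
from pathlib import Path


def scaffold_plugin(parent: Path) -> Path:
    """Create a hypothetical plugin under parent and return its root directory."""
    root = parent / "team-tools"  # hypothetical plugin name

    # Assumed manifest fields; verify them against the plugin documentation.
    manifest = {
        "name": "team-tools",
        "description": "Shared shortcuts and agents for our team",
        "version": "0.1.0",
    }

    # Assumed layout: only the manifest goes in .claude-plugin/, while each
    # component type gets its own directory at the plugin root.
    files = {
        ".claude-plugin/plugin.json": json.dumps(manifest, indent=2) + "\n",
        "commands/changelog.md": (  # hypothetical slash command
            "---\ndescription: Draft a changelog entry\n---\n\n"
            "Summarize the staged changes as a changelog entry.\n"
        ),
        "agents/test-writer.md": (  # hypothetical subagent
            "---\nname: test-writer\n"
            "description: Writes unit tests for new code\n---\n\n"
            "You write focused unit tests that follow the project's conventions.\n"
        ),
    }

    for relative_path, content in files.items():
        path = root / relative_path
        path.parent.mkdir(parents=True, exist_ok=True)
        path.write_text(content, encoding="utf-8")
    return root


if __name__ == "__main__":
    # Write to a scratch directory so nothing in your project changes.
    print(scaffold_plugin(Path(tempfile.mkdtemp())))
```

Because a plugin can hold any combination of components, this one simply leaves out hooks and MCP servers.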

You can install plugins directly within Claude Code using the /plugin command, now in public beta. Plugins are designed to toggle on and off: enable one when you need its capabilities, and disable it when you don’t to reduce system prompt context and complexity.

[Image: product screenshot showing the Claude Code plugin menu]
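
The /plugin menu is the usual place to toggle a plugin, but it can help to picture the state behind that switch. This sketch assumes the on/off state is stored in a JSON settings file under an enabledPlugins key, with entries named plugin@marketplace. The helper set_plugin_enabled and the ID team-tools@acme-plugins are hypothetical.

```python
import json
import tempfile
from pathlib import Path


def set_plugin_enabled(settings_path: Path, plugin_id: str, enabled: bool) -> dict:
    """Hypothetical helper: flip one plugin's flag and keep all other settings."""
    settings = {}
    if settings_path.exists():
        settings = json.loads(settings_path.read_text(encoding="utf-8"))

    # Assumed schema: {"enabledPlugins": {"plugin@marketplace": true or false}}
    settings.setdefault("enabledPlugins", {})[plugin_id] = enabled

    settings_path.parent.mkdir(parents=True, exist_ok=True)
    settings_path.write_text(json.dumps(settings, indent=2) + "\n", encoding="utf-8")
    return settings


if __name__ == "__main__":
    # Use a scratch file rather than your real settings.
    demo_path = Path(tempfile.mkdtemp()) / "settings.json"
    plugin = "team-tools@acme-plugins"  # hypothetical plugin ID
    print(set_plugin_enabled(demo_path, plugin, True))
    print(set_plugin_enabled(demo_path, plugin, False))
```

In this model, disabling changes a flag instead of deleting the entry, so turning the plugin back on is a one-value change.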

Moving forward, plugins will be our standard way to bundle and share Claude Code customizations, and we’ll continue to evolve the format as we add more extension points.

Use cases

Plugins help you standardize Claude Code environments around a set of shared best practices. Common plugin use cases include:

  • Enforcing standards: Engineering leaders can keep their team consistent by using plugins to ensure specific hooks run during code review or testing workflows
  • Supporting users: Open source maintainers, for example, can provide slash commands that help developers use their packages correctly
  • Sharing workflows: Developers who build productivity-boosting workflows, such as debugging setups, deployment pipelines, or testing harnesses, can easily share them with others
  • Connecting tools: Teams that connect internal tools and data sources through MCP servers can use plugins to speed up setup while keeping the same security and configuration protocols
  • Bundling customizations: Framework authors or technical leads can package multiple customizations that work together for specific use cases
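
As one illustration of enforcing standards, this sketch adds a hook to a plugin so the test suite runs after Claude edits a file. The hooks/hooks.json location, the PostToolUse event, the matcher format, and the convention that exit code 2 passes stderr back to Claude are assumptions to confirm in the documentation. The helper add_test_hook is hypothetical, and pytest stands in for whatever test runner your team uses.

```python
import json
import tempfile
from pathlib import Path


def add_test_hook(plugin_root: Path, test_command: str) -> Path:
    """Hypothetical helper: write a hook config that runs tests after edits."""
    # Redirect test output to stderr and exit with 2 on failure.
    # Assumption: exit code 2 makes Claude Code show stderr to Claude.
    shell_command = f"{test_command} >&2 || exit 2"

    # Assumed schema: event name -> tool matchers -> commands to run.
    config = {
        "hooks": {
            "PostToolUse": [
                {
                    "matcher": "Write|Edit",
                    "hooks": [{"type": "command", "command": shell_command}],
                }
            ]
        }
    }

    path = plugin_root / "hooks" / "hooks.json"  # assumed location
    path.parent.mkdir(parents=True, exist_ok=True)
    path.write_text(json.dumps(config, indent=2) + "\n", encoding="utf-8")
    return path


if __name__ == "__main__":
    # pytest is a placeholder for your own test runner.
    written = add_test_hook(Path(tempfile.mkdtemp()), "pytest -q")
    print(written.read_text(encoding="utf-8"))
```

Running a full suite after every edit can be slow, so a fast subset of tests may be the better command to pass in.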

Plugin marketplaces

To make these customizations easier to share, anyone can build and host plugins or create a plugin marketplace: a curated collection where other developers can discover and install plugins.

You can use plugin marketplaces to share plugins with the community, distribute approved plugins across your organization, and build on existing solutions for common development challenges.

To host a marketplace, all you need is a Git repository, GitHub repository, or URL that contains a properly formatted .claude-plugin/marketplace.json file. See our documentation for details.
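
For a sense of what that file might contain, here is a minimal sketch that writes a marketplace.json listing plugins stored in the same repository. The fields (name, owner, plugins, source, description) are assumptions about the format, and acme-plugins, Acme, team-tools, the plugins/ folder, and write_marketplace are hypothetical.

```python
import json
import tempfile
from pathlib import Path


def write_marketplace(repo_root: Path, plugins: dict) -> Path:
    """Hypothetical helper: list plugins found under plugins/<name> in the repo."""
    entries = []
    for name, description in plugins.items():
        # Fail early if the catalog would point at a missing directory.
        if not (repo_root / "plugins" / name).is_dir():
            raise FileNotFoundError(f"plugins/{name} does not exist")
        # Assumption: source can be a path relative to the repository root.
        entries.append(
            {"name": name, "source": f"./plugins/{name}", "description": description}
        )

    # Assumed top-level fields; the name and owner values are hypothetical.
    catalog = {"name": "acme-plugins", "owner": {"name": "Acme"}, "plugins": entries}

    path = repo_root / ".claude-plugin" / "marketplace.json"
    path.parent.mkdir(parents=True, exist_ok=True)
    path.write_text(json.dumps(catalog, indent=2) + "\n", encoding="utf-8")
    return path


if __name__ == "__main__":
    repo = Path(tempfile.mkdtemp())  # scratch stand-in for your repository
    (repo / "plugins" / "team-tools").mkdir(parents=True)
    result = write_marketplace(repo, {"team-tools": "Shared shortcuts and agents"})
    print(result.read_text(encoding="utf-8"))
```

Keeping the catalog and its plugins in one repository means a single pull request can add a plugin and list it.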

To use plugins from a marketplace, run /plugin marketplace add user-or-org/repo-name, then browse and install plugins using the /plugin menu.
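
Teams distributing approved plugins may prefer to record the marketplace in a shared project file instead of asking everyone to type that command. The sketch below assumes a .claude/settings.json file that accepts extraKnownMarketplaces and enabledPlugins keys in the shape shown. The names acme-plugins, team-tools, and team_settings are hypothetical.

```python
import json


def team_settings(marketplace: str, repo: str, approved: list) -> dict:
    """Hypothetical helper: build settings that point a project at a marketplace."""
    return {
        # Assumed key and shape for registering a GitHub-hosted marketplace.
        "extraKnownMarketplaces": {
            marketplace: {"source": {"source": "github", "repo": repo}}
        },
        # Assumed key, with plugin IDs written as plugin@marketplace.
        "enabledPlugins": {f"{name}@{marketplace}": True for name in approved},
    }


if __name__ == "__main__":
    # Hypothetical names; the output is intended for .claude/settings.json.
    settings = team_settings("acme-plugins", "user-or-org/repo-name", ["team-tools"])
    print(json.dumps(settings, indent=2))
```

Committing a file like this would put changes to the approved list through the same code review as the rest of the project.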

Discover new marketplaces

Plugin marketplaces amplify the best practices our community has already developed, and community members are leading the way. For instance, engineer Dan Ávila's marketplace offers plugins for DevOps automation, documentation generation, project management, and testing suites. Engineer Seth Hobson has curated over 80 specialized subagents in his GitHub repository, which developers can access instantly via plugins.

You can also check out a few example plugins we've developed for PR reviews, security guidance, and Claude Agent SDK development, plus a meta-plugin for creating new plugins.

Getting started

Plugins are now in public beta for all Claude Code users. Install them with the /plugin command, and they'll work in both your terminal and VS Code.

Check out our documentation to get started, build your own plugins, or publish a marketplace. To see plugins in action, try this multi-agent workflow we use to develop Claude Code:

/plugin marketplace add anthropics/claude-code
/plugin install feature-dev
