Remote MCP support in Claude Code

Connect your favorite development tools and data sources securely to Claude Code through remote MCP servers.

  • Product: Claude Platform
  • Date: June 18, 2025
  • Reading time: 3 min

Today, we’re announcing support for remote MCP (Model Context Protocol) servers in Claude Code. Connect your favorite tools and data sources to personalize your coding experience without managing local servers.

Using Claude Code as your primary development interface

Claude Code can access both the tools and the resources exposed by MCP servers. This lets it pull context from your third-party services (such as dev tools, project management systems, and knowledge bases) and take actions within those services.
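
To make the split between resources and tools concrete, here is a minimal sketch of the JSON-RPC 2.0 messages an MCP client can send for each. The method names follow the MCP specification; the request helper, the docs:// URI, and the create_ticket tool are hypothetical. It skips the connection handshake and transport, and it is not Claude Code's own implementation.

```python
import itertools
import json
from typing import Optional

# Each JSON-RPC request needs its own id so responses can be matched to it.
_ids = itertools.count(1)


def request(method: str, params: Optional[dict] = None) -> dict:
    """Hypothetical helper: build one JSON-RPC 2.0 request message."""
    message = {"jsonrpc": "2.0", "id": next(_ids), "method": method}
    if params is not None:
        message["params"] = params
    return message


# Resources supply context: discover them, then read one by URI.
list_resources = request("resources/list")
read_resource = request(
    "resources/read",
    {"uri": "docs://example/onboarding"},  # hypothetical URI
)

# Tools take actions: discover them, then call one with arguments.
list_tools = request("tools/list")
call_tool = request(
    "tools/call",
    # Hypothetical tool name and arguments; real ones come from tools/list.
    {"name": "create_ticket", "arguments": {"title": "Fix login bug"}},
)

for message in (list_resources, read_resource, list_tools, call_tool):
    print(json.dumps(message))
```

Because the client discovers what is available through the list methods, a server can describe its own capabilities instead of having them hard-coded into the client.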

You can integrate Claude Code with any remote MCP server, and as the ecosystem of servers grows, so does the range of capabilities available to you.

For example, integrating Claude Code with the Sentry MCP server gives you access to your Sentry errors and issues, so you can debug with that context without leaving your terminal.
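
As a rough sketch of how issue data could become debugging context, the snippet below extracts the text from an MCP tool-call response. It assumes the result shape from the MCP specification (a content list plus an optional isError flag). The helper name and the sample issue text are made up for illustration and do not reflect Sentry's actual tools or output.

```python
def tool_result_text(response: dict) -> str:
    """Hypothetical helper: return the text of an MCP tools/call response."""
    # Protocol-level failure: JSON-RPC returns "error" instead of "result".
    if "error" in response:
        raise RuntimeError(response["error"]["message"])

    result = response["result"]
    # Keep only text items; a result may also hold images or other content.
    text = "\n".join(
        item["text"] for item in result["content"] if item["type"] == "text"
    )
    # Tool-level failure: the call ran, but the tool reported a problem.
    if result.get("isError"):
        raise RuntimeError(text)
    return text


# Made-up response for illustration; not real Sentry output.
sample_response = {
    "jsonrpc": "2.0",
    "id": 1,
    "result": {
        "content": [
            {"type": "text", "text": "KeyError: 'user_id'"},
            {"type": "text", "text": "at app/session.py, line 42"},
        ],
        "isError": False,
    },
}

context = tool_result_text(sample_response)
print(context)
```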

You can also integrate Claude Code with the Linear MCP server to bring in context from your active projects, such as issue details and project status.

“Linear's MCP integration brings Linear projects and issues directly into Claude Code,” shares Tom Moor, Head of Engineering at Linear. “With structured, real-time context from Linear, Claude Code can pull in issue details and project status—engineers can now stay in flow when moving between planning, writing code, and managing issues. Fewer tabs, less copy-paste. Better software, faster.”

Seamless connections with minimal maintenance

Remote MCP servers offer a lower-maintenance alternative to local servers: just add the vendor’s URL to Claude Code, with no server to set up yourself. Vendors handle updates, scaling, and availability, so you can focus on building instead of managing server infrastructure.
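
To show how little a remote server needs, here is a minimal sketch that builds both a command line and a config entry from just a name and a URL. It assumes the claude mcp add command with its --transport option, the mcpServers layout of a project .mcp.json file, and a server that speaks the HTTP transport; check the documentation for your version. The helper names, server name, and URL are hypothetical placeholders.

```python
import json
import shlex


def add_command(name: str, url: str) -> str:
    """Hypothetical helper: build a shell-safe command string (not executed)."""
    # Assumption: `claude mcp add --transport http <name> <url>` syntax.
    return shlex.join(["claude", "mcp", "add", "--transport", "http", name, url])


def with_remote_server(config: dict, name: str, url: str) -> dict:
    """Hypothetical helper: return a new config that includes the server."""
    # Assumption: .mcp.json keeps servers under "mcpServers", keyed by name.
    servers = {**config.get("mcpServers", {}), name: {"type": "http", "url": url}}
    return {**config, "mcpServers": servers}


# Placeholders: substitute the URL your vendor publishes.
NAME = "example"
URL = "https://mcp.example.com/mcp"

command = add_command(NAME, URL)
config = with_remote_server({}, NAME, URL)

print(command)
print(json.dumps(config, indent=2))
```

The entry holds no local command to launch and no dependencies to install, which is where the maintenance savings come from.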

Claude Code also supports OAuth natively for remote MCP servers, so you can connect securely to your existing accounts. Authenticate to each server once and Claude Code handles the rest, with no API keys to manage or credentials to store.
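
For a sense of what the one-time sign-in can involve, the sketch below builds the first step of a standard OAuth authorization code flow with PKCE (RFC 7636), a common choice for command-line clients that cannot keep a client secret. Using PKCE here is an assumption for illustration, not a description of Claude Code's internals, and the helper names, endpoint, client ID, and redirect URI are hypothetical.

```python
import base64
import hashlib
import secrets
from urllib.parse import urlencode


def s256_challenge(verifier: str) -> str:
    """PKCE S256: base64url(SHA-256(verifier)) with padding removed."""
    digest = hashlib.sha256(verifier.encode("ascii")).digest()
    return base64.urlsafe_b64encode(digest).rstrip(b"=").decode("ascii")


def authorization_url(endpoint: str, client_id: str, redirect_uri: str,
                      verifier: str, state: str) -> str:
    """Hypothetical helper: build the URL the user opens in a browser."""
    query = urlencode({
        "response_type": "code",
        "client_id": client_id,
        "redirect_uri": redirect_uri,
        "code_challenge": s256_challenge(verifier),
        "code_challenge_method": "S256",
        "state": state,  # echoed back so the client can reject forged redirects
    })
    return f"{endpoint}?{query}"


# 32 random bytes encode to 43 URL-safe characters, the minimum verifier length.
verifier = secrets.token_urlsafe(32)
state = secrets.token_urlsafe(16)

url = authorization_url(
    "https://auth.example.com/authorize",  # hypothetical endpoint
    "example-client",                      # hypothetical client ID
    "http://localhost:8080/callback",      # hypothetical redirect URI
    verifier,
    state,
)
print(url)
```

Only the hashed challenge appears in the browser URL. The client reveals the verifier later, when it exchanges the returned code for an access token, so an intercepted code is not enough on its own.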

Getting started

Remote MCP server support is available now in Claude Code. View the documentation to get started, or explore our MCP directory of recommended servers.
