Claude Design now stays on brand for daily work
Update, September 2026: Claude Design now works inside any conversation with Claude, including Claude Code and the Artifacts tab, in beta on paid plans. Slide decks have their own starting point in Claude Slides. Details in the launch post.

Claude Design now sticks to your design system across projects, works fluidly with Claude Code, lets you edit directly on the canvas, and connects to more of the tools you already use. It also has a new home in the sidebar of the Claude desktop app. Learn more at https://claude.com/product/design
Our goal hasn't changed: to let you explore more directions than a deadline usually allows, and to make the handoff to polishing or building as easy as possible. That goal now serves a lot more people. Over one million people used Claude Design in its first week, and your feedback is shaping what we build next.
Build with your design system components
We rebuilt the design system import to give you more flexibility and precision. Bring in one or several design systems from a GitHub repo, design files, or raw uploads. Claude builds with your components, checks its output against your design system, and makes corrections before you see the result. For larger teams, a new admin role can approve one standard system and lock down edits, so the work always matches your company guidelines.
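To give a feel for what "check, then correct" can mean, here is a minimal sketch that assumes a design system reduced to a few named colors. It flags any color in a draft that isn't in the palette and swaps in the closest approved one. This is only an illustration, not how Claude Design works internally: the palette, the element names, the function names, and the choice of nearest match by RGB distance are all hypothetical.

```python
# Hypothetical illustration only; not Claude Design's actual logic.
# Assumption: the design system is a map of token names to 6-digit hex colors.
PALETTE = {"ink": "#1a1a1a", "accent": "#0055ff", "paper": "#ffffff"}


def rgb(hex_color):
    """Convert '#rrggbb' to an (r, g, b) tuple of integers."""
    digits = hex_color.lstrip("#")
    return tuple(int(digits[i:i + 2], 16) for i in (0, 2, 4))


def nearest_token(color, palette):
    """Return the token whose color has the smallest squared RGB distance."""
    target = rgb(color)
    return min(
        palette,
        key=lambda name: sum((a - b) ** 2 for a, b in zip(rgb(palette[name]), target)),
    )


def check_and_correct(elements, palette):
    """Keep on-palette colors; replace the rest and record each fix."""
    allowed = {value.lower() for value in palette.values()}
    corrected, fixes = {}, []
    for name, color in elements.items():
        if color.lower() in allowed:
            corrected[name] = color.lower()
        else:
            token = nearest_token(color, palette)
            corrected[name] = palette[token]
            fixes.append((name, color, token))
    return corrected, fixes


# Hypothetical draft: the headline is on brand, the button is slightly off.
draft = {"headline": "#1A1A1A", "button": "#0a5cf5"}
corrected, fixes = check_and_correct(draft, PALETTE)
print(fixes)  # [('button', '#0a5cf5', 'accent')]
```

A real design system covers much more than color, such as components, type, and spacing, but the loop has a similar shape: compare the draft to the approved set, fix what drifts, and only then show the result.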
Move between design and code
It's now easier to move between Claude Design and Claude Code while keeping your work in sync. Use /design-sync to pull in your design system, so everything you build in Claude Design starts from your existing components. When a design is ready to become software, you can hand it off to Claude Code, which picks up where you left off instead of starting over from a screenshot.
Prefer to begin in Claude Code? Ask for a design from your session on desktop or in the terminal, or use /design to create, edit, and sync design projects. Import a design into your codebase, turn your code into a live prototype, or let Claude carry a project all the way through.
“Claude Design gives me the intelligence of frontier models with the functionality & capabilities of tried & true design tools. Anytime I'm working on design directions for Tenex's site, new brand assets, or presentations, Claude Design is the first place I go. The combination of approachable UX with strong taste & design instinct is why it's become a core part of my tech stack. And then the hand-off between Claude Design and Claude Code makes the process of prototype to production seamless.” - Alex Lieberman, Cofounder, Morning Brew & Tenex
Steadier for daily work
Our new editor gives you direct, fine-grained control over every element of your designs. Rich layout controls let you drag, resize, and align elements, and hundreds of stability fixes help the editor hold up under real use.
Claude Design also now shares usage limits with the rest of your work with Claude, including Claude Code. Most people will get much more headroom to create, and those who do hit limits will hit them less often.
From the canvas to the tools you use
Export reliably to PDF, PowerPoint, or HTML, or send your work to the apps you already use. Connectors include Adobe, Base44, Canva, Gamma, Lovable, Miro, Replit, Vercel, and Wix.
“Replit and Anthropic share a belief that anyone, anywhere should be able to bring their ideas to life with AI. Our mutual goal is to meet builders wherever ideas begin. The Claude Design MCP integration is a natural next step: builders can now design on-brand apps in Claude Design and build, refine, and ship them in Replit, all in one seamless experience.”
“At Lovable, we believe the people closest to a problem should have the power to solve it themselves. Through our partnership with Claude Design, we're excited to see even more people sketching out solutions for the world around them. Now they can seamlessly bring those ideas to life inside Lovable as production-ready applications.”
“Generating a deck is the easy part now; making it yours has always been the hard part. Connecting Claude Design to Gamma closes that gap. We built this with Anthropic so anything you design in Claude can move straight into Gamma, fully editable, the moment you want to take it further.”
“Wix has always been a home for designers - we're now excited to be taking that one step further with Anthropic. Claude Design connects seamlessly to Wix Headless, giving designers a straight path to Wix's backend infrastructure without leaving their creative process. The design community can now take their UX vision from first sketch to a fully functional, scalable product - exactly the way they imagined it.”
“Adobe’s mission is to empower everyone to create — wherever they choose to work. We're excited to build on our Anthropic collaboration, making it possible for anyone to start their concepts in Claude and use the Adobe for creativity connector to take social posts, presentations, flyers and more from draft to done in Adobe Express. Marketers can also turn an idea from Claude Design into a personalized, on-brand website or email campaign ready to deliver to customers in just a few clicks with Adobe Experience Manager and Adobe Journey Optimizer.”
“Miro is where teams come together to turn ideas into impactful decisions, on a shared canvas built for collaboration. Connecting with Claude Design means a concept can land on that canvas early, ready for the whole team to refine and build on together. It's been great working with Anthropic to make that first step from idea to alignment feel effortless.”
“At Vercel, we're focused on shortening the path from idea to production. That's why we like Claude Design. Designers and developers can take a first concept all the way to a polished, on-brand interface, then push it straight to Vercel to ship.”
“We've loved partnering with Anthropic and seeing how users turn an initial prompt in Claude Design into real, usable work inside Canva's AI and design platform. Design is deeply human. People don't just want faster ways to create; they want their work to feel personalized and full of intent. Canva brings that layer to the process, helping people move from idea to outcome while staying in control of the design. We're excited to keep building on this.”
Getting started
Claude Design is in beta on paid plans. It's on by default on Pro, Max, and Team plans and off by default on Enterprise, where an admin can turn it on in Organization settings > Artifacts for the whole organization or for specific groups. On Team and Enterprise plans, links are shared inside your organization by default.
Ask for a design in any conversation with Claude, including Claude Code, start one from the Artifacts tab, or keep using claude.ai/design. Bring in your design system and create. No ideas? Ask for three directions for your next landing page, and pick the one worth refining.