Work has a new rhythm with Claude Duet

Claude Duet is now out of research preview and available in more than 150 countries for Pro, Max, Ultra, and Team plans, with no waitlist. We're working to bring it to the EEA, the UK, and Switzerland next.

  • Product: Claude Duet
  • Date: December 10, 2026
  • Reading time: 8 min

Claude Duet is a proactive agent for work, available as a standalone app. Throughout the day, it checks connected tools like your email and calendar and picks up tasks without waiting to be asked. It might propose a time for your next client call, build a slide deck you've been putting off, or prototype a website update from a meeting transcript. It can tee up drafts in the apps you use while you stay in control of what gets sent.

Much of the workday goes into keeping track of what's happening, updating documents, and communicating across different apps. Senior executives often have staff to help with this, but most people handle it themselves.

We built Claude Duet to be a partner in that work, so more people can make room for the decisions and projects that matter most. It runs on Claude Opus 5.5 by default, which holds context well over long, complex projects and is our strongest daily driver for knowledge work and computer use.

Claude Duet has its own computer and browser in the cloud, so it can keep working while you're away. Every morning, it sends you a short brief, which may include your priorities, overnight updates, and prep for the day's meetings. As your day goes on, it tells you what's urgent and what can wait, so you stay on top of what needs your attention. You can message it in one ongoing conversation, as you would a teammate, and hand it whole objectives rather than just simple tasks.

“Claude Duet is the closest thing I've had to a chief of staff who never clocks out. It reads everything, flags what needs me, and does the prep before I ask. The time savings are nice, but the real change is coverage. I can follow far more of the business than one person could and still know what's moving.”

Curtis Salinas, Head of Business Technology, Harvey

Claude Duet is now available on iOS, Android, Mac, and the web to all Pro, Max, Ultra, and Team subscribers, except in the EEA, the UK, and Switzerland, where we are working to add support.

Get started with Claude Duet by downloading the app. Customers on Enterprise plans can request private beta access by reaching out to their account team or filling out our contact sales form.

What we learned and improved from the research preview

An agent that comes to you and works on its own has to decide when to check in, when to ask for permission, and when a task is done. We opened the research preview first to startups, founders, and small businesses, who helped us hone its judgment and make interactions more delightful before we expanded to more users and countries.

What we learned shaped the version of Claude Duet rolling out today in four ways: it finishes more of the work, interrupts you less often, integrates more deeply with other Claude products, and shows you more of what it's doing.

Finishing more of the work

Identifying where and when work needs to be done is only half the job. We made Claude Duet more proactive and thorough, so instead of sending you a list of steps, it completes more of them itself and hands the work back to you for review.

To take work further, Claude Duet connects with the tools your business runs on through more than 15,000 connectors and plugins in the Claude Marketplace. For sites without a connector, it can use its own remote browser. You can also opt into computer use on the Mac or give it read-only access to files you pick.

Finding the right balance with check-ins and approvals

Too many messages or requests add to the noise of a workday, but too few risk missing something important. In the research preview, Claude Duet occasionally raised things that didn't need your attention or asked you to approve routine tasks too often. It now asks about a third less often before starting email, calendar, and document work, and when it does need a decision, it includes a recommendation so you can decide quickly.

You can also give it a standing rule, like letting it post updates in a particular Slack channel without asking first, and you can keep leaving feedback in the chat to help it improve. It's still designed to ask for your approval before higher-risk actions like payments and deletions.
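
To show how standing rules and higher-risk actions can fit together, here is a minimal sketch of such an approval check for Slack posts, payments, and deletions. It isn't Claude Duet's actual logic: the names `Action`, `HIGH_RISK`, and `needs_approval`, and the `#updates` and `#general` channels are made up for illustration.

```python
from dataclasses import dataclass

# Hypothetical categories, based on the examples of payments and deletions.
HIGH_RISK = {"payment", "deletion"}


@dataclass(frozen=True)
class Action:
    """Hypothetical description of something the agent wants to do."""
    kind: str    # "slack_post", "payment", or "deletion"
    target: str  # e.g. a channel name or a vendor


def needs_approval(action: Action, standing_rules: set[Action]) -> bool:
    """Return True if the user should be asked before the action runs."""
    # Higher-risk actions ask, even if a standing rule matches.
    if action.kind in HIGH_RISK:
        return True
    # Sending a message asks unless a standing rule covers it.
    return action not in standing_rules


rules = {Action("slack_post", "#updates")}
print(needs_approval(Action("slack_post", "#updates"), rules))  # False
print(needs_approval(Action("slack_post", "#general"), rules))  # True
print(needs_approval(Action("payment", "vendor"), rules))       # True
```

In this sketch the risk check comes first, so a standing rule can cut down on routine prompts but can't waive approval for a payment or deletion.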

Claude Duet also spends more time reasoning before it sends a morning brief or a check-in, so its summaries are more accurate and its messages are clearer and shorter. It times notifications better, too, waiting for a pause in the conversation before sending.

One place to coordinate across other Claude products

Many early users enjoy having a separate app built for coordinating their work across Claude. You can now start a project or Claude Code session from the app and choose what it can read and act on. Claude Duet can message your Claude Code sessions and projects without showing a permission card each time, and Auto mode checks each message. Claude is still designed to ask you about significant requests.

More visibility into what Claude Duet is doing

When we first opened the research preview, users couldn't yet see Claude Duet navigating a website, so a task like signing in may have stalled out. Now you can watch its browser, take over at any time, and hand it back to Claude after a step like signing or paying for something. In eligible countries, it can sign in to sites with logins you've saved in 1Password, and we plan to add a built-in password manager soon.

Claude Duet's browser and secure form are also designed not to see your credentials. When you're done filling out the form, submit or clear it and Claude will pick it up from there using any account you've signed in to.
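
One way to picture this handoff is as a session with a single controller at a time, where form values stay out of what the agent can read. The sketch below is a simplified model, not how the product is built: `BrowserSession`, its methods, and the assumption that submitting a filled form always signs you in are hypothetical.

```python
from enum import Enum, auto


class Controller(Enum):
    AGENT = auto()
    USER = auto()


class BrowserSession:
    """Hypothetical model of a browser shared by an agent and a user."""

    def __init__(self) -> None:
        self.controller = Controller.AGENT
        self.signed_in = False
        self._form: dict[str, str] = {}  # values never included in agent_view

    def take_over(self) -> None:
        """The user can take control at any time."""
        self.controller = Controller.USER

    def fill(self, field: str, value: str) -> None:
        """Only the user may type into the secure form."""
        if self.controller is not Controller.USER:
            raise PermissionError("take over the browser before filling the form")
        self._form[field] = value

    def hand_back(self, submit: bool) -> None:
        """Submit or clear the form, then return control to the agent."""
        if submit and self._form:
            self.signed_in = True  # assumption: the sign-in succeeds
        self._form.clear()  # the form is emptied either way
        self.controller = Controller.AGENT

    def agent_view(self) -> dict[str, object]:
        """The state the agent sees: status only, no credentials."""
        return {"controller": self.controller.name, "signed_in": self.signed_in}


session = BrowserSession()
session.take_over()
session.fill("password", "example-secret")
session.hand_back(submit=True)
print(session.agent_view())  # {'controller': 'AGENT', 'signed_in': True}
```

In this model the agent resumes with a signed-in session but never receives the password itself.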

All of Claude Duet's active, saved, and past tasks now live in one place: the Tasks tab. Channels are where you talk with Claude about the work, while the Tasks tab is a to-do list you share with Claude, where you can see what's in progress and steer what it's doing.

Stronger safeguards and controls

Claude Duet draws on our years of security, safety, and privacy work on agents, both our own and the infrastructure businesses use to run theirs. It's designed to handle your information securely and with discretion. Before important actions, a separate safety system called a classifier checks that what Claude Duet is about to do is in line with what you asked for. This is the same safeguard that protects Claude and Claude Code.
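
The general pattern of a separate check between a request and an important action can be sketched in a few lines. This is an illustration, not the real safeguard: `guarded_run`, `same_recipients`, and the email addresses are hypothetical, and a simple recipient-matching rule stands in for the classifier.

```python
import re
from typing import Callable

# A check receives the user's request and the proposed action.
Check = Callable[[str, str], bool]

EMAIL = re.compile(r"[\w.]+@\w+(?:\.\w+)+")


def same_recipients(request: str, action: str) -> bool:
    """Toy stand-in for a classifier (assumption): every address in the
    proposed action must also appear in the user's request."""
    return set(EMAIL.findall(action)) <= set(EMAIL.findall(request))


def guarded_run(request: str, action: str, run: Callable[[], str],
                check: Check, important: bool) -> str:
    """Hypothetical gate: important actions run only if the check passes."""
    if important and not check(request, action):
        return "blocked"
    return run()


request = "Send the proposal to ana@example.com"
print(guarded_run(request, "email ana@example.com", lambda: "sent",
                  same_recipients, important=True))  # sent
print(guarded_run(request, "email eve@example.org", lambda: "sent",
                  same_recipients, important=True))  # blocked
```

Passing the check in as its own function mirrors the idea that it is separate from the agent that proposes the action.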

You can delete your history or reset what it remembers, and it asks before it learns your writing style. We've also strengthened the safeguards that keep sensitive information where it belongs.

We're continuing to build on these protections and will share more in the coming days about how we designed them.

How people use Claude Duet

We're hearing that customers now run core parts of their work through Claude Duet, such as prioritizing contract negotiations, working through invoices from several locations, or finding gaps in their company's systems. With help carrying that load, they can do their best work.

Start each day a step ahead

When your calendar is full, preparation is the first thing to slip. Claude Duet's morning brief pulls together what you need for the day: for example, the proposal you're meant to read, who will be on your calls, and a recap of the latest discussions. It flags calendar conflicts ahead of time, like a meeting scheduled over a trip to the airport, and offers to make adjustments.
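
At its simplest, spotting a conflict like that comes down to checking whether two time ranges overlap. Here is a minimal sketch using a plain interval-overlap test. The `Event` type, `find_conflicts`, and the sample schedule are hypothetical and don't describe how the brief is actually produced.

```python
from dataclasses import dataclass
from datetime import datetime
from itertools import combinations


@dataclass(frozen=True)
class Event:
    """Hypothetical calendar entry."""
    title: str
    start: datetime
    end: datetime


def find_conflicts(events: list[Event]) -> list[tuple[str, str]]:
    """Return the titles of every pair of events whose times overlap."""
    return [
        (a.title, b.title)
        for a, b in combinations(events, 2)
        # Each event must start before the other ends.
        if a.start < b.end and b.start < a.end
    ]


# Made-up schedule for illustration.
day = [
    Event("Standup", datetime(2026, 12, 10, 9, 0), datetime(2026, 12, 10, 9, 30)),
    Event("Trip to airport", datetime(2026, 12, 10, 14, 0), datetime(2026, 12, 10, 15, 30)),
    Event("Client call", datetime(2026, 12, 10, 15, 0), datetime(2026, 12, 10, 16, 0)),
]
print(find_conflicts(day))  # [('Trip to airport', 'Client call')]
```

The strict comparisons mean back-to-back events, where one ends exactly as the next begins, don't count as a conflict.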

Stay on top of what needs you

Claude Duet follows the connected chats and channels you're in and flags what's time-sensitive, even when you weren't tagged. It also keeps track of what you've committed to, like an update you promised your manager, and proactively drafts it for you to review.

Talk through goals big and small

Claude Duet can help with many kinds of work, from simple administrative tasks like managing your calendar to more complex ones like building dashboards, creating financial or sales forecasts, and prototyping web apps.

Getting started

You can download the app for iOS, Android, or Mac, or go to claude.ai/duet on the web, then connect the tools you use for work. We're also working to add the ability to email and message Claude Duet on more of the platforms you use.

Claude Duet uses the memory, skills, plugins, and connected apps already in your Claude account, so it has context on your work from your first message. Pick one thing on your plate today and ask Claude to take it on.

The work you do with Claude Duet counts toward the same plan limits as Claude and Claude Code. More complex tasks, like building a financial model, can use more of those limits than a typical conversation.

Learn more about how to get started in our help center. To see Claude Duet in action, register for our live webinar with the team that built it on Thursday, December 17 at 11 AM PT.

Connect the tools you use for work, then hand Claude Duet one thing on your plate today.
