Inference hooks: inline data loss prevention for Claude Enterprise

  • Product: Claude Enterprise, Claude apps, Claude Cowork, Claude Code
  • Date: August 5, 2026
  • Reading time: 4 min

Inference hooks lets your compliance team inspect and enforce policy on every prompt and tool call response across Claude Enterprise surfaces, including chat, Claude Code, Claude Cowork, and more. Your data loss prevention (DLP) server decides whether to block or allow, and Claude enforces that decision in real time, stopping unapproved content before it reaches the model.

Security teams require every channel where employees can move sensitive data to pass through an inspection point they control. Until today, native inline enforcement was limited to Claude Code's client-side hooks. Inference hooks closes that gap with a single enforcement layer that covers every Claude Enterprise surface, with no separate integration or agent needed for each product.

How inference hooks works

When your organization turns on inference hooks, every inference request routes through a signed WebSocket connection to your security server. Before the model starts generating, Claude sends the prompt and its surrounding context to that server. Your server returns a verdict of allow or deny, and Claude proceeds only once it has one. The same check runs on tool calls: when Claude calls a tool (including tools connected through MCP, skills, and plugins), the tool's response is checked before it's sent back to the model.

Teams are already putting that real-time check to work. "Inference hooks add a checkpoint to inspect what's flowing to Claude in real time, before the model ever sees it," said Andrew Grimmett, Vice President of Information Security at Bandwidth. "This lets us safely move faster on AI without giving up control."

Ways to use inference hooks

Extend your existing DLP program to Claude. Inference hooks uses an open, webhook-based protocol with a published schema. To deploy it, point it at the same server your other tools already report to, whether that's Netskope, Palo Alto Networks, Proofpoint, Zscaler, or an AI security server you built in-house.
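
For an in-house server, the work might amount to a thin adapter around a scanner you already run. This is a minimal sketch that verifies the HMAC-SHA256 signature from the `webhook-id`, `webhook-timestamp`, and `webhook-signature` headers; the function names are the example's own. It leaves out the transport, the timestamp tolerance check, and the request and response formats, which come from the published schema, and handles a single message.

```python
import base64
import hashlib
import hmac
import re

# Hypothetical stand-in for an existing DLP engine: one pattern for SSN-shaped text.
SSN_PATTERN = re.compile(r"\b\d{3}-\d{2}-\d{4}\b")


def existing_dlp_scan(text: str) -> bool:
    """Return True if the text violates policy."""
    return SSN_PATTERN.search(text) is not None


def sign(secret: str, message_id: str, timestamp: str, body: bytes) -> bytes:
    # "v1," plus the base64 HMAC-SHA256 of "{message_id}.{timestamp}." and the raw body.
    key = base64.b64decode(secret.removeprefix("whsec_"))
    payload = f"{message_id}.{timestamp}.".encode() + body
    return b"v1," + base64.b64encode(hmac.new(key, payload, hashlib.sha256).digest())


def handle_message(secret: str, headers: dict, body: bytes) -> str:
    # Verify the signature with a constant-time comparison before scanning.
    expected = sign(secret, headers["webhook-id"], headers["webhook-timestamp"], body)
    candidates = headers["webhook-signature"].split()
    if not any(hmac.compare_digest(expected, c.encode()) for c in candidates):
        raise PermissionError("invalid signature")

    # Scan the raw body as text.
    return "deny" if existing_dlp_scan(body.decode()) else "allow"


secret = "whsec_" + base64.b64encode(b"example-shared-secret").decode()  # placeholder value, for illustration only
body = b"Look up 123-45-6789"
headers = {
    "webhook-id": "example-id",
    "webhook-timestamp": "1700000000",
    "webhook-signature": sign(secret, "example-id", "1700000000", body).decode(),
}
print(handle_message(secret, headers, body))
# prints deny
```

Keeping the scanner behind its own function means the same rules can serve Claude and your other channels.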

Cover chat, Claude Code, Cowork, and additional Claude Enterprise products with one configuration. Turn on inference hooks once at the organization level and it applies across Claude Enterprise surfaces, including tool calls made through MCP connectors, skills, and plugins.

Simplify rollout with shadow mode (always allow), role-based exclusions, and percentage-based rollouts. Tune failure-policy tolerance, timeouts, and other settings to match your organization's appetite for risk.
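
One way to picture how these controls could combine is the sketch below. It uses the setting names that the Compliance API reports for the inference hooks configuration: `shadow_mode`, `rollout_percentage`, `prompt_verdict_timeout_ms`, and `fail_mode`. The `excluded_roles` set, the sampling helper, and the values are the sketch's own.

```python
import logging
import random
from dataclasses import dataclass, replace
from typing import Callable

log = logging.getLogger("hooks")


@dataclass(frozen=True)
class Policy:
    shadow_mode: bool
    excluded_roles: frozenset
    rollout_percentage: int
    prompt_verdict_timeout_ms: int
    fail_mode: str  # "fail_open" or "fail_closed"


def in_rollout(percent: int) -> bool:
    # percent is the percentage of requests that are inspected, from 0 to 100.
    return random.randrange(100) < percent


def decide(policy: Policy, user_id: str, role: str,
           ask_server: Callable[[int], str]) -> str:
    # Excluded roles and requests outside the rollout skip the check.
    if role in policy.excluded_roles or not in_rollout(policy.rollout_percentage):
        return "allow"
    try:
        verdict = ask_server(policy.prompt_verdict_timeout_ms)
    except (TimeoutError, ConnectionError):
        # The failure policy decides what happens when no verdict arrives.
        verdict = "allow" if policy.fail_mode == "fail_open" else "deny"
    if policy.shadow_mode:
        # Record what would have happened, but always allow.
        log.info("shadow verdict for %s: %s", user_id, verdict)
        return "allow"
    return verdict


policy = Policy(shadow_mode=True, excluded_roles=frozenset(), rollout_percentage=100,
                prompt_verdict_timeout_ms=2000, fail_mode="fail_closed")

print(decide(policy, "user-1", "engineer", lambda timeout: "deny"))  # prints "allow"
print(decide(replace(policy, shadow_mode=False), "user-1", "engineer",
             lambda timeout: "deny"))  # prints "deny"
```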

Getting started

Inference hooks is available today in beta for Claude Enterprise customers. Read the documentation to configure your organization's DLP server and start enforcing policy across Claude Enterprise surfaces.

If you're a security vendor, you can build an integration against the webhook-based protocol and its documented schema, and Claude Enterprise customers can then point their organizations at your platform.
