More visibility and control over Claude Enterprise for security teams

  • Product: Claude Enterprise, Claude apps
  • Date: November 5, 2026
  • Reading time: 9 min

Claude Enterprise has new security and admin features, including a security center, generally available inference hooks, centralized management, and additional access controls.

Each feature addresses a different need:

  • See how Claude is set up. The security center shows how your organization's Claude settings compare with Anthropic's recommended configuration.
  • Apply your policies. Inference hooks send prompts and tool calls to your data security tools for a check.
  • Manage access. Centralized management gives your company one admin console for company-wide settings. New access controls let you sign members out through the Admin API, manage your IP allowlist yourself, and help prevent shadow IT by blocking personal and other outside Claude accounts in Claude Desktop on managed computers.

We also recently announced an Endpoint Detection and Response (EDR) integration, which runs your organization's sensor inside the unified Claude and Cowork virtual machine on the user's computer.

Security teams need to see how Claude is configured, what it does on company devices, and how data is handled as people work. These features give them that visibility and control.

Security center: review your Claude security settings in one place

[Image: Security posture dashboard in Claude Organization settings, with 13 of 16 controls passed.]

Security teams can review Claude's security settings for chat, Cowork, and Claude Code on one page instead of setting by setting. The security center, a new page in Organization settings, compares your settings with Anthropic's recommended configuration so your team can see what to change and where to change it.

For each control, the security center shows the current value, the recommended value where there is one, and a link to the setting where you can change it. It also shows which settings are new or recently changed. Your configuration is checked each time the page loads, so automatically checked controls reflect your current settings. Organizations with access to the Compliance API can read the same results through that API.
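
The comparison itself is easy to picture in code. This is a minimal sketch of matching current values against recommended ones; the Control type, the control names, and the values are hypothetical and are not the Compliance API's format or Anthropic's actual recommendations.

```python
from dataclasses import dataclass
from typing import Any, List, Optional


@dataclass(frozen=True)
class Control:
    """Hypothetical record for one security control."""
    name: str
    current: Any
    recommended: Optional[Any] = None  # None means no recommendation exists


def needs_review(controls: List[Control]) -> List[str]:
    """Return names of controls whose value differs from the recommendation."""
    return [
        c.name
        for c in controls
        if c.recommended is not None and c.current != c.recommended
    ]


# Illustrative names and values only.
controls = [
    Control("example_control_a", current=True, recommended=True),
    Control("example_control_b", current=False, recommended=True),
    Control("example_control_c", current="custom"),  # nothing to compare against
]
to_review = needs_review(controls)
print(to_review)  # ['example_control_b']
```

Controls with no recommended value are skipped rather than counted as mismatches, since there is nothing to compare them with.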

Attestations give your admins a shared workspace for security reviews. Admins can work through a review together once, recording the current state of each control, accepting risks, and flagging issues in one place.

You can download the security center page as a report to share with auditors and other stakeholders. The report marks which controls the page checked automatically and which an Owner confirmed. The security center is guidance based on Anthropic's recommendations, not a certification or a guarantee of compliance with any law or standard.
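
An auditor may want to treat those two kinds of evidence differently. As a small sketch, assuming you have transcribed the report into rows with hypothetical "control" and "checked_by" fields (not the report's actual layout), you could separate them like this:

```python
from collections import defaultdict
from typing import Dict, List


def group_by_evidence(rows: List[Dict[str, str]]) -> Dict[str, List[str]]:
    """Group control names by how each was checked."""
    groups = defaultdict(list)
    for row in rows:
        groups[row["checked_by"]].append(row["control"])
    return dict(groups)


# Hypothetical rows; the field names and values are assumptions.
report_rows = [
    {"control": "example_control_a", "checked_by": "automatic"},
    {"control": "example_control_b", "checked_by": "owner"},
    {"control": "example_control_c", "checked_by": "automatic"},
]
evidence = group_by_evidence(report_rows)
print(evidence["owner"])  # ['example_control_b']
```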

Inference hooks

Inference hooks connect Claude to the data security tools your organization already uses, so your data loss prevention (DLP) and security policies can apply to prompts and tool calls as people work.

There are two kinds of hooks, both now generally available:

  • Prompt hooks send prompts from supported Claude products to your security tool for a check.
  • Pre-tool-call hooks check tool calls in supported Claude products before they run.

Hooks work with tools from security vendors, so your team keeps the policies it has already written and applies them to Claude.
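
To illustrate the two kinds of checks, here is a minimal sketch of the policy logic a security tool might run. The function names, the "allow" and "deny" verdicts, the tool name, and the pattern are all assumptions for illustration, not the inference hook request or response format.

```python
import re
from typing import Any, Dict, Iterator

# Toy DLP rule: text shaped like 123-45-6789. Real policies are far richer.
SENSITIVE = re.compile(r"\b\d{3}-\d{2}-\d{4}\b")
DENIED_TOOLS = {"example_external_upload"}  # hypothetical tool name


def iter_strings(value: Any) -> Iterator[str]:
    """Yield every string value nested inside dicts and lists."""
    if isinstance(value, str):
        yield value
    elif isinstance(value, dict):
        for item in value.values():
            yield from iter_strings(item)
    elif isinstance(value, list):
        for item in value:
            yield from iter_strings(item)


def check_prompt(prompt: str) -> str:
    """Prompt check: deny text that matches the sensitive pattern."""
    return "deny" if SENSITIVE.search(prompt) else "allow"


def check_tool_call(tool: str, arguments: Dict[str, Any]) -> str:
    """Pre-tool-call check: look at the tool name and its arguments."""
    if tool in DENIED_TOOLS:
        return "deny"
    if any(SENSITIVE.search(text) for text in iter_strings(arguments)):
        return "deny"
    return "allow"


print(check_prompt("Summarize this memo"))  # allow
print(check_tool_call("example_send", {"lines": ["ID 123-45-6789"]}))  # deny
```

Both checks share one rule here, which mirrors the idea of writing a policy once and applying it to prompts and tool calls alike.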

Centralized management: one console for identity and access across your organization

Centralized management gives your parent organization, which represents your company across its Claude Enterprise and Claude Platform organizations, its own admin console at admin.claude.com. Admins manage company-wide settings there once for the organizations under your parent, instead of from individual organization settings. These settings include single sign-on, directory sync (SCIM), domain verification, groups, and Compliance API keys.

The console shows every organization under the parent in one place and adds two roles. Parent organization owners can manage everything at the parent level, including who holds the owner and admin roles. Parent organization admins can manage everything except those role assignments.

Companies can also connect more than one identity provider, each with its own single sign-on and SCIM configuration. An acquired company can keep its existing provider, or your team can move to a new provider one domain at a time.
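
One way to think about a domain-by-domain move is as a map from email domain to identity provider. This sketch assumes that model; the domains, provider names, and function are hypothetical and do not describe how Claude routes sign-ins internally.

```python
from typing import Dict


def provider_for(email: str, routes: Dict[str, str]) -> str:
    """Return the identity provider mapped to the email's domain."""
    local, at, domain = email.rpartition("@")
    if not (local and at and domain):
        raise ValueError(f"not an email address: {email!r}")
    return routes[domain.lower()]  # KeyError if the domain has no provider


# Hypothetical starting point: an acquired company keeps its own provider.
before = {
    "example.com": "old-idp",
    "eu.example.com": "old-idp",
    "acquired.example": "acquired-idp",
}
# Move one domain to the new provider and leave the others unchanged.
after = {**before, "eu.example.com": "new-idp"}

print(provider_for("ana@eu.example.com", after))  # new-idp
print(provider_for("sam@example.com", after))  # old-idp
```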

Each organization keeps its own members, roles, settings, and organization-level security controls, such as IP allowlisting, tenant restrictions, and session duration. A parent role doesn't grant access inside an organization by default, but Compliance API keys created at the parent can read data across organizations.
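
The split between parent roles and organization-level controls can be sketched as a small permission check. The identifiers are hypothetical labels for the settings named in this section, the set is not exhaustive, and the logic is a simplified model of the default behavior rather than the product's authorization code.

```python
from enum import Enum


class ParentRole(Enum):
    OWNER = "owner"
    ADMIN = "admin"


# Hypothetical labels for company-wide settings managed at the parent.
PARENT_SETTINGS = {
    "single_sign_on",
    "directory_sync",
    "domain_verification",
    "groups",
    "compliance_api_keys",
}
ROLE_ASSIGNMENTS = "parent_role_assignments"  # hypothetical label


def can_manage(role: ParentRole, item: str) -> bool:
    """Return whether a parent role alone lets someone manage an item."""
    if item == ROLE_ASSIGNMENTS:
        return role is ParentRole.OWNER  # only owners assign parent roles
    # Anything else outside the set, such as an organization's IP allowlist
    # or session duration, is not granted by a parent role by default.
    return item in PARENT_SETTINGS


print(can_manage(ParentRole.ADMIN, "groups"))  # True
print(can_manage(ParentRole.ADMIN, ROLE_ASSIGNMENTS))  # False
print(can_manage(ParentRole.OWNER, "ip_allowlist"))  # False
```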

Access controls: member sign-out and shadow IT prevention

Security teams can now sign a member out of Claude with a single Admin API call, without removing them from the organization. The call ends that member's sign-in sessions on every browser and device, and apps like Claude Code have to sign in again. It doesn't revoke API keys or stop cloud sessions already running or scheduled routines, and the member can sign in again afterwards.
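
Because some access survives a sign-out, it can help to list what still needs follow-up. This sketch models only the effect described above and makes no Admin API call; the inventory format and the kind labels are hypothetical.

```python
from typing import List, Tuple

# Hypothetical labels for access that a sign-out ends.
ENDED_BY_SIGN_OUT = {"browser_session", "device_session", "app_sign_in"}


def follow_up_items(inventory: List[Tuple[str, str]]) -> List[str]:
    """Return IDs of access that remains after the member is signed out."""
    return [item_id for kind, item_id in inventory if kind not in ENDED_BY_SIGN_OUT]


# Illustrative inventory for one member, as (kind, id) pairs.
member_access = [
    ("browser_session", "s1"),
    ("app_sign_in", "a1"),
    ("api_key", "k1"),
    ("running_cloud_session", "c1"),
    ("scheduled_routine", "r1"),
]
remaining = follow_up_items(member_access)
print(remaining)  # ['k1', 'c1', 'r1']
```

Listing what is ended, rather than what survives, means any unrecognized kind of access is flagged for review.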

Enterprise admins can now set up and manage their IP allowlist themselves, without going through Anthropic. An IP allowlist limits access to most Claude products to the IP addresses your organization approves.
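
Before changing an allowlist, you may want to confirm that your office and VPN addresses are covered. A minimal sketch using Python's standard ipaddress module, with entries written as CIDR ranges (an entry can also be a single address); the addresses come from ranges reserved for documentation.

```python
import ipaddress
from typing import List


def is_allowed(address: str, allowlist: List[str]) -> bool:
    """Return True if the address falls inside any allowlisted range."""
    ip = ipaddress.ip_address(address)
    # An IPv4 address is never "in" an IPv6 network, so mixed lists are safe.
    return any(ip in ipaddress.ip_network(entry) for entry in allowlist)


# Placeholder ranges in CIDR notation.
allowlist = ["203.0.113.0/24", "2001:db8::/32"]

print(is_allowed("203.0.113.42", allowlist))  # True
print(is_allowed("198.51.100.7", allowlist))  # False
```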

Admins can now configure the most-used Claude Desktop settings without pushing them through device management. To help prevent shadow IT, they can block personal and other outside Claude accounts in Claude Desktop on managed computers. Owners can also limit which workspace folders people can use with Claude.
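
A folder limit generally comes down to asking whether a path sits inside an approved folder. This is a sketch of that general check, not Claude Desktop's implementation; the function name and the paths are hypothetical.

```python
from pathlib import Path
from typing import List


def is_within_allowed(folder: str, allowed_roots: List[str]) -> bool:
    """Return True if folder is an allowed root or is nested inside one."""
    # resolve() follows symlinks and collapses "..", so neither escapes a root.
    target = Path(folder).resolve()
    for root in allowed_roots:
        resolved_root = Path(root).resolve()
        if target == resolved_root or resolved_root in target.parents:
            return True
    return False


allowed = ["/example/projects"]  # hypothetical approved folder

print(is_within_allowed("/example/projects/app", allowed))  # True
print(is_within_allowed("/example/projects/../private", allowed))  # False
```

Comparing path components instead of string prefixes keeps a sibling such as /example/projects-old from matching by accident.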

Endpoint Detection and Response (EDR) in Cowork and unified Claude

When Cowork and unified Claude work locally, they run shell commands and code in an isolated virtual machine on the user's computer. That isolation helps protect the device, but security teams have asked for the same visibility into the virtual machine that they have everywhere else on the endpoint.

Admins can now run their organization's EDR sensor inside the Cowork virtual machine. The sensor reports activity there to the same console your security team already monitors. This covers the virtual machine on the user's computer, not Cowork sessions in the cloud.

Admins set up the integration through device management on macOS and Windows. Each time the virtual machine starts, Claude verifies the sensor package's signature from your EDR vendor before installing it. Sensors run in detection mode: they report activity to your security team and don't block it. The integration works with supported EDR vendors, which are listed in the Help Center.
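
The two behaviors above, verify before installing and report without blocking, can be sketched as control flow. All names here are hypothetical, and an HMAC stands in for the vendor's signature only to keep the example self-contained (vendor package signing normally uses public-key signatures).

```python
import hashlib
import hmac
from typing import Any, Callable, List

DEMO_KEY = b"demo-key"  # stand-in secret; not how vendors sign packages


def sign(package: bytes) -> bytes:
    """HMAC stand-in for a vendor signature."""
    return hmac.new(DEMO_KEY, package, hashlib.sha256).digest()


def install_on_start(package: bytes, signature: bytes, installed: List[bytes]) -> bool:
    """Run at each VM start: install the sensor only if the signature verifies."""
    if not hmac.compare_digest(sign(package), signature):
        return False  # an unverified package is not installed
    installed.append(package)
    return True


def run_observed(name: str, action: Callable[[], Any], console: List[str]) -> Any:
    """Detection mode: report the activity, then let it run unblocked."""
    console.append(name)
    return action()


installed: List[bytes] = []
console: List[str] = []
package = b"example-sensor"
accepted = install_on_start(package, sign(package), installed)
tampered = install_on_start(package + b"!", sign(package), installed)
result = run_observed("example command", lambda: "ran", console)
print(accepted, tampered, result)  # True False ran
```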

Getting started

These features are available for Claude Enterprise. Some exceptions apply during beta and are listed in the Help Center.

The security center is in beta. Inference hooks, including prompt hooks and pre-tool-call hooks, are generally available. Admins can manage both inference hooks and the security center in Organization settings.

Centralized management is generally available. To start setup, an admin of any organization under your parent goes to admin.claude.com and proposes the parent organization admins. Admins of the other organizations review and approve, and the last approval completes setup. Setup can't be undone, so identify your parent organization admins before you start.
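
The setup flow can be sketched as a small state machine: one organization proposes, the others approve, and the last approval completes setup for good. The class and names are hypothetical, and this simplified model leaves out anything not described above, such as a rejected proposal.

```python
from typing import Iterable


class ParentSetup:
    """Hypothetical model of the propose-and-approve setup flow."""

    def __init__(self, orgs: Iterable[str], proposer: str, admins: Iterable[str]):
        self.admins = frozenset(admins)  # proposed parent organization admins
        self.pending = set(orgs) - {proposer}  # orgs that still must approve

    @property
    def complete(self) -> bool:
        return not self.pending

    def approve(self, org: str) -> bool:
        """Record one approval and return whether setup is now complete."""
        if org not in self.pending:
            raise ValueError(f"{org} has no pending approval")
        self.pending.remove(org)
        return self.complete  # there is deliberately no method to undo this


setup = ParentSetup(["org-a", "org-b", "org-c"], "org-a", ["admin@example.com"])
first = setup.approve("org-b")
last = setup.approve("org-c")
print(first, last)  # False True
```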

Signing members out through the Admin API and the self-serve IP allowlist are in beta. Owners can manage Claude Desktop settings in Organization settings, also in beta.

EDR in Cowork is in beta on macOS and Windows for Claude Team and Enterprise, and for the Claude desktop app on Amazon Bedrock, Google Cloud Vertex AI, and Microsoft Foundry. It is deployed through mobile device management (MDM) for supported vendors.
