Advancing Claude for Excel and PowerPoint

Claude for Excel and PowerPoint now share full context across open files, and skills make any workflow instantly repeatable.

Update: Claude for Word beta now available on Team and Enterprise plans. (April 10, 2026)

Starting today, Claude for Excel and Claude for PowerPoint share the full context of your conversation across all open files, so every action Claude takes in one application is informed by everything that’s happening in the other.

Skills are now available inside the Excel and PowerPoint add-ins, and both add-ins are available through the three leading cloud platforms: Amazon Bedrock, Google Cloud’s Vertex AI, and Microsoft Foundry.

These updates let Claude move between tasks, spreadsheets, and slides, so you can produce better work faster without re-explaining the context at every step.

One conversation across Excel and PowerPoint

Claude can pass context across multiple open Excel and PowerPoint files in one continuous conversation as it reads cell values, writes formulas, merges datasets, and edits slides.

For example, a financial analyst can pull comparable company financials from an open workbook and other data sources. From there, they can build a trading comps table in Excel, drop the valuation summary into the pitch deck, and draft the email to the managing director (MD), all without switching tabs or re-explaining the dataset at each step. Cutting the back-and-forth across tools is what gets you to a finished deliverable faster.
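
To make that handoff concrete, here is a minimal sketch of the arithmetic a comps table might carry from the workbook to the slide. It is an illustration, not how Claude works internally: the peer names, figures, and function names are hypothetical, and it assumes a single EV/EBITDA multiple with enterprise value simplified to market cap plus net debt.

```python
from statistics import median

# Hypothetical figures in $ millions; these are not real companies.
peers = [
    {"name": "PeerA", "market_cap": 900.0, "net_debt": 100.0, "ebitda": 100.0},
    {"name": "PeerB", "market_cap": 1000.0, "net_debt": 200.0, "ebitda": 100.0},
    {"name": "PeerC", "market_cap": 650.0, "net_debt": 50.0, "ebitda": 50.0},
]


def ev_to_ebitda(peer):
    # Assumption: EV = market cap + net debt (ignores preferred and minority interest).
    return (peer["market_cap"] + peer["net_debt"]) / peer["ebitda"]


def valuation_summary(peers, target_ebitda, target_net_debt):
    """Apply the peer median multiple to the target and format a slide line."""
    multiple = median(ev_to_ebitda(p) for p in peers)
    ev = multiple * target_ebitda
    equity = ev - target_net_debt
    return (f"Median EV/EBITDA of {multiple:.1f}x implies EV of ${ev:,.0f}M "
            f"and equity value of ${equity:,.0f}M")


summary = valuation_summary(peers, target_ebitda=80.0, target_net_debt=60.0)
print(summary)
# Median EV/EBITDA of 12.0x implies EV of $960M and equity value of $900M
```

The slide line and the email both depend on the same peer set, which is why carrying that context across files saves a round of re-explaining.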

Turn best practices into one-click actions with skills

Skills turn complete workflows into one-click actions. When someone on the team figures out the right way to run a variance analysis or build a client deck on the firm's template, saving the process as a skill makes it instantly repeatable.
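
As a rough sketch of the kind of decisions a variance-analysis skill could pin down, consider the logic below. It shows the procedure itself rather than the skill format, and the 5% threshold, line items, figures, and function name are all hypothetical.

```python
def variance_report(budget, actual, threshold=0.05):
    """Return (item, variance, pct, flagged) for each budget line.

    Assumption: a 5% threshold stands in for the team's own rule.
    """
    rows = []
    for item, plan in budget.items():
        diff = actual[item] - plan
        # A zero budget has no meaningful percentage variance.
        pct = diff / abs(plan) if plan else None
        # Flag any spend against a zero budget, or a swing above the threshold.
        flagged = (diff != 0) if pct is None else (abs(pct) > threshold)
        rows.append((item, diff, pct, flagged))
    return rows


# Hypothetical figures.
budget = {"Revenue": 1000, "COGS": 400, "Opex": 200}
actual = {"Revenue": 1080, "COGS": 410, "Opex": 180}

report = variance_report(budget, actual)
print([item for item, _, _, flagged in report if flagged])
# ['Revenue', 'Opex']
```

The threshold, the sign convention, and the handling of zero budgets are the sort of choices that drift from analyst to analyst until someone writes them down once.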

We've shipped a preloaded set of starter skills for the most common Excel and PowerPoint use cases. For Excel, they cover the workflows that come up most often in financial analysis:

  • Auditing a model for formula errors and balance-sheet integrity
  • Building and populating LBO, DCF, and 3-statement model templates
  • Running comparable company analyses
  • Cleaning messy spreadsheet data in a range, the active sheet, or the whole file
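
For a sense of what balance-sheet integrity means in practice, here is a minimal sketch of its most basic test: assets must equal liabilities plus equity in every period. The starter skill's actual checks may differ; the periods, figures, tolerance, and function name here are hypothetical.

```python
def balance_breaks(periods, tolerance=0.5):
    """Return (period, gap) wherever assets != liabilities + equity.

    Assumption: a tolerance of 0.5 absorbs rounding in displayed figures.
    """
    breaks = []
    for name, p in periods.items():
        gap = p["assets"] - (p["liabilities"] + p["equity"])
        if abs(gap) > tolerance:
            breaks.append((name, gap))
    return breaks


# Hypothetical figures in $ millions.
periods = {
    "FY1": {"assets": 500.0, "liabilities": 300.0, "equity": 200.0},
    "FY2": {"assets": 560.0, "liabilities": 320.0, "equity": 230.0},
}

print(balance_breaks(periods))
# [('FY2', 10.0)]
```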

For PowerPoint, the starter skills cover the presentation-layer work that follows an analysis:

  • Building competitive landscape decks, including market positioning and peer deep-dives
  • Updating an existing deck with new information or additional data
  • Reviewing an investment banking deck for number consistency, data-narrative alignment, and language polish
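
The number-consistency part of a deck review can be sketched as comparing each figure quoted on a slide against the model. This is a simple pattern-matching stand-in, not the starter skill's method; the slide text, the "$…M" number format, and the function name are assumptions.

```python
import re


def find_mismatches(slides, model):
    """Return (slide, label, quoted, expected) where a slide disagrees with the model."""
    mismatches = []
    for label, expected in model.items():
        # Assumption: each figure follows its label and is written like $960M.
        pattern = re.escape(label) + r"[^$]*\$(\d[\d,]*(?:\.\d+)?)M"
        for number, text in slides.items():
            for match in re.finditer(pattern, text):
                quoted = float(match.group(1).replace(",", ""))
                if quoted != expected:
                    mismatches.append((number, label, quoted, expected))
    return mismatches


# Hypothetical model output and slide text, keyed by slide number.
model = {"Implied EV": 960.0}
slides = {
    3: "Implied EV of $960M at the peer median",
    7: "Summary: Implied EV of $950M",
}

print(find_mismatches(slides, model))
# [(7, 'Implied EV', 950.0, 960.0)]
```

A pattern like this only catches figures written in the expected format; checking that the narrative agrees with the data takes reading the slide, not just matching it.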

Every skill already set up in the Claude desktop or web app, whether personal or organization-wide, works inside the add-ins out of the box, the same way MCP connectors do. The starter skills for Excel and PowerPoint are also available through the Financial Analysis plugin, which installs automatically on both add-ins. New skills added to the plugin are available without any additional setup.

Finally, instructions handle persistent, app-level preferences that should always apply, such as using the firm’s number formatting in Excel, keeping PowerPoint bullets to one line, or flagging cells that reference hardcoded assumptions. Set an instruction once and it applies automatically, without additional prompting. Claude can also help you write and edit instructions.
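
One possible reading of the hardcoded-assumptions rule is sketched below: flag any formula that points at a cell holding a typed-in number. It illustrates the rule rather than how Claude applies it. The dictionary standing in for a sheet, its contents, and the function name are hypothetical, and ranges and cross-sheet references are not resolved.

```python
import re

# Matches A1-style references (with optional $) but not function names like LOG10(.
CELL_REF = re.compile(r"(?<![A-Z])\$?([A-Z]{1,3})\$?(\d+)(?![\d(])")


def flag_hardcoded_refs(sheet):
    """Map each formula cell to the typed-in numeric cells it references."""
    flagged = {}
    for address, value in sheet.items():
        if not (isinstance(value, str) and value.startswith("=")):
            continue  # Only formulas can reference other cells.
        refs = {col + row for col, row in CELL_REF.findall(value)}
        # Assumption: any cell holding a plain number counts as hardcoded.
        hardcoded = sorted(r for r in refs if isinstance(sheet.get(r), (int, float)))
        if hardcoded:
            flagged[address] = hardcoded
    return flagged


# Hypothetical sheet: B1 is a growth rate, B2 is base revenue.
sheet = {
    "B1": 0.08,
    "B2": 1000,
    "C2": "=B2*(1+$B$1)",
    "D2": "=C2*(1+$B$1)",
    "E2": "=C2+D2",
}

print(flag_hardcoded_refs(sheet))
# {'C2': ['B1', 'B2'], 'D2': ['B1']}
```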

Deployment flexibility

Claude for Excel and PowerPoint can now fit into the compliance setup an organization already has. Organizations can access both add-ins with a Claude account or route traffic through an existing LLM gateway to Claude models running on Amazon Bedrock, Google Cloud’s Vertex AI, or Microsoft Foundry. See the guide on using Claude for Excel and PowerPoint with an LLM gateway.

Claude also powers Agent Mode natively inside Excel, so Microsoft 365 Copilot customers can build, edit, and analyze workbooks side by side with Copilot.

Getting started

Shared context between Claude for Excel (see guide) and Claude for PowerPoint (see guide) is available in beta to all Mac and Windows users on paid plans. Skills in Excel and PowerPoint are also available on all paid plans. For tips on getting the most out of these tools, register for our webinar.

We're proud of our partnership with Microsoft and aspire to help more people experience the power of Microsoft 365 and Claude together.
