Building commerce agents with Claude
Retailers running shopping agents on Claude have seen carts up to 35% larger and shoppers 60% more likely to complete a purchase.
Many of the world’s largest retailers, marketplaces, e-commerce platforms, and travel companies use Claude to build agents that make shopping easier. Enterprise customers like Shopify and Priceline have agents that let consumers describe what they want in plain language, then find it, compare it, and buy it.
Today, we're launching a blueprint for building commerce agents on Claude. It contains the harnesses, patterns, and guardrails an engineering team needs to get a commerce agent running in days, with reference implementations of a shopping agent and a merchant agent for retail, travel, telecom, and ticketing platforms. It also includes a Claude Code plugin to get you started.
The code deploys wherever you already build with Claude, including the Claude API, Amazon Bedrock, Microsoft Foundry, and Google Cloud Vertex AI. You can also work with our solutions and ecosystem partners, such as Accenture, Mastercard, and Visa, who are helping their clients and merchant communities put the blueprint to use.
It’s available today, with live demos for each vertical and an engineering deep-dive on how it was built, just in time for holiday season planning.

What's in the blueprint
The repository contains complete, working implementations of a shopping agent and a merchant agent that can be built using the Messages API, the Agent SDK, or Claude Managed Agents (beta). You can see them running in a self-guided demo before writing any code, then work with Claude Code to customize them to your catalogs, policies, brand, and more.
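To give a feel for the Messages API route, here is a minimal sketch of a tool-use loop: the model asks for a tool, your code runs it, and the result goes back to the model. The tool definition and the `tool_use` / `tool_result` blocks follow the Messages API's shape, but the `search_catalog` tool, the catalog data, the turn limit, and the `fake_model` stand-in are all hypothetical and not taken from the repository.

```python
import json

# Hypothetical catalog data, for illustration only.
CATALOG = [{"sku": "T-4", "name": "4-person tent", "price_cents": 19900}]

# Hypothetical tool, declared with a name, description, and JSON Schema input.
TOOLS = [{
    "name": "search_catalog",
    "description": "Search the store catalog by keyword.",
    "input_schema": {
        "type": "object",
        "properties": {"query": {"type": "string"}},
        "required": ["query"],
    },
}]


def search_catalog(query):
    """Return products whose name contains the query, ignoring case."""
    return [p for p in CATALOG if query.lower() in p["name"].lower()]


HANDLERS = {"search_catalog": search_catalog}


def run_agent(call_model, user_text, max_turns=5):
    """Alternate model calls and tool calls, up to an assumed turn limit."""
    messages = [{"role": "user", "content": user_text}]
    for _ in range(max_turns):
        reply = call_model(messages, TOOLS)
        messages.append({"role": "assistant", "content": reply["content"]})
        if reply["stop_reason"] != "tool_use":
            return "".join(b["text"] for b in reply["content"] if b["type"] == "text")
        # Run every requested tool and return the results in one user message.
        results = [
            {
                "type": "tool_result",
                "tool_use_id": b["id"],
                "content": json.dumps(HANDLERS[b["name"]](**b["input"])),
            }
            for b in reply["content"]
            if b["type"] == "tool_use"
        ]
        messages.append({"role": "user", "content": results})
    raise RuntimeError("tool iteration limit reached")


def fake_model(messages, tools):
    """Hypothetical stand-in for a real model call, so the sketch runs offline."""
    if len(messages) == 1:
        call = {"type": "tool_use", "id": "call_1",
                "name": "search_catalog", "input": {"query": "tent"}}
        return {"stop_reason": "tool_use", "content": [call]}
    hits = json.loads(messages[-1]["content"][0]["content"])
    text = {"type": "text", "text": "Found: " + hits[0]["name"]}
    return {"stop_reason": "end_turn", "content": [text]}


print(run_agent(fake_model, "I need a tent"))  # Found: 4-person tent
```

The turn limit keeps a model that repeatedly requests tools from looping forever.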
The shopping agent
The shopping agent lives inside your app or website. The blueprint includes the integration points for catalog, cart, checkout, customer preferences, and order history. It leaves payment to you, whether through your existing checkout or an agentic payments provider.
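One way to picture those five integration points is as a small interface that your store implements. The sketch below is illustrative: every class name, method name, and data value is a hypothetical choice, not the blueprint's actual interface. It has no method for charging a customer, because payment stays on your side.

```python
from dataclasses import dataclass, field
from typing import Protocol, runtime_checkable


@runtime_checkable
class StoreBackend(Protocol):
    """Hypothetical interface: one method per integration point."""

    def search(self, query: str) -> list: ...                       # catalog
    def add_to_cart(self, customer: str, sku: str, qty: int): ...   # cart
    def begin_checkout(self, customer: str) -> dict: ...            # checkout
    def preferences(self, customer: str) -> dict: ...               # preferences
    def orders(self, customer: str) -> list: ...                    # order history


@dataclass
class InMemoryStore:
    """Hypothetical in-memory implementation, for illustration only."""

    products: dict                                # sku -> {"name", "price_cents"}
    carts: dict = field(default_factory=dict)     # customer -> {sku: qty}
    prefs: dict = field(default_factory=dict)     # customer -> preferences
    history: dict = field(default_factory=dict)   # customer -> past orders

    def search(self, query):
        return [sku for sku, p in self.products.items()
                if query.lower() in p["name"].lower()]

    def add_to_cart(self, customer, sku, qty):
        if sku not in self.products:
            raise KeyError(sku)
        cart = self.carts.setdefault(customer, {})
        cart[sku] = cart.get(sku, 0) + qty

    def begin_checkout(self, customer):
        # Returns a cart summary to hand off; no payment is taken here.
        cart = self.carts.get(customer, {})
        total = sum(self.products[s]["price_cents"] * q for s, q in cart.items())
        return {"lines": dict(cart), "total_cents": total}

    def preferences(self, customer):
        return self.prefs.get(customer, {})

    def orders(self, customer):
        return self.history.get(customer, [])


store = InMemoryStore({"B-1": {"name": "Sleeping bag", "price_cents": 5900}})
store.add_to_cart("c1", "B-1", 2)
print(store.begin_checkout("c1"))  # {'lines': {'B-1': 2}, 'total_cents': 11800}
```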
A customer can say “I need a tent, sleeping bag, and stove for a weekend trip with two kids,” and the agent can take it from there. Here’s what it can do:
- Search the catalog and assemble the right set of items, including multi-item requests.
- Remember the customer's preferences and tailor what it suggests.
- Show products, comparisons, and the cart right in the conversation, not just as text.
- Build the cart and hand it to checkout.
- Answer customer service questions in the same conversation, like where an order is, how to return or exchange an item, and what the refund policy says, instead of sending the customer to a support page.
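The first two capabilities, multi-item assembly and preference-aware suggestions, can be sketched for the camping request. This assumes the model has already turned the sentence into structured needs for a party of three (one adult and two kids, which is a guess). The catalog, brand names, and ranking rule (preferred brand first, then lowest price) are hypothetical, not the blueprint's planning skill.

```python
from dataclasses import dataclass


@dataclass(frozen=True)
class Product:
    sku: str
    category: str
    brand: str
    capacity: int      # number of people the item serves
    price_cents: int
    stock: int


@dataclass(frozen=True)
class Need:
    category: str
    qty: int
    min_capacity: int = 1


# Hypothetical catalog data.
CATALOG = [
    Product("T-2", "tent", "BrandA", 2, 12900, 5),
    Product("T-4", "tent", "BrandA", 4, 19900, 3),
    Product("B-1", "sleeping bag", "BrandA", 1, 5900, 10),
    Product("B-2", "sleeping bag", "BrandB", 1, 7900, 10),
    Product("S-1", "stove", "BrandA", 1, 4500, 0),
    Product("S-2", "stove", "BrandB", 1, 6500, 2),
]


def plan(needs, catalog, preferred_brands=()):
    """Pick one product per need and report the needs that cannot be met."""
    picks, missing = [], []
    for need in needs:
        options = [p for p in catalog
                   if p.category == need.category
                   and p.capacity >= need.min_capacity
                   and p.stock >= need.qty]
        if not options:
            missing.append(need.category)
            continue
        # Assumed ranking: preferred brands sort first (False < True), then price.
        best = min(options,
                   key=lambda p: (p.brand not in preferred_brands, p.price_cents))
        picks.append((best.sku, need.qty))
    return picks, missing


# Assumed reading of the request: one adult plus two kids.
needs = [Need("tent", 1, min_capacity=3), Need("sleeping bag", 3), Need("stove", 1)]
print(plan(needs, CATALOG))  # ([('T-4', 1), ('B-1', 3), ('S-2', 1)], [])
```

Returning unmet needs separately lets the agent tell the customer what is unavailable instead of silently dropping an item.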
The agent has guardrails designed to constrain prices and products to actual catalog data, and it avoids manipulative upsell patterns. In the repository, these capabilities ship as skills and tools for catalog search, multi-item planning, deep research, personalization, customer care, and in-conversation UI.
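One simple way to constrain prices and products to catalog data is to check the agent's output in code before it is shown. This is a minimal sketch of that idea under assumed names and data; the blueprint's own guardrails may work differently.

```python
# Hypothetical source of truth: sku -> catalog record.
CATALOG = {
    "T-4": {"name": "4-person tent", "price_cents": 19900},
    "S-2": {"name": "Camp stove", "price_cents": 6500},
}


def ground_in_catalog(proposed, catalog):
    """Keep only known SKUs and rebuild each product card from the catalog."""
    cards, rejected = [], []
    for item in proposed:
        record = catalog.get(item["sku"])
        if record is None:
            rejected.append(item["sku"])  # not a product this store sells
            continue
        # Name and price come from the catalog; the proposed values are ignored.
        cards.append({"sku": item["sku"], **record})
    return cards, rejected


# Hypothetical agent output with one wrong price and one unknown product.
proposed = [{"sku": "T-4", "price_cents": 14900}, {"sku": "X-9", "price_cents": 999}]
cards, rejected = ground_in_catalog(proposed, CATALOG)
print(cards[0]["price_cents"], rejected)  # 19900 ['X-9']
```

Treating the SKU as the only field taken from the model means a misquoted price never reaches a product card.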
The merchant agent
The merchant agent supports the people running the store. A user can ask “what should we discount to clear last season’s inventory?” and get an answer based on their own data. Here’s what it can do:
- Answer questions about sales performance, like what's selling and what isn't.
- Track inventory and proactively flag problems, like an item about to sell out before a promotion starts.
- Recommend pricing and promotions based on the store's own sales history.
- Draft marketing campaigns to move the products that need moving.
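The inventory and discount questions above can be approximated with a days-of-cover calculation: units on hand divided by average daily sales. This is a swapped-in heuristic for illustration, not the blueprint's method, and the data, function names, and 90-day threshold are all assumptions.

```python
import math
from statistics import mean


def days_of_cover(on_hand, daily_sales):
    """Days until stock runs out at the recent average sales rate."""
    rate = mean(daily_sales)
    return math.inf if rate == 0 else on_hand / rate


def review_inventory(items, days_until_promo, slow_after_days=90):
    """List SKUs at risk of selling out, and slow movers (assumed threshold)."""
    stockout_risks, discount_candidates = [], []
    for sku, item in items.items():
        cover = days_of_cover(item["on_hand"], item["daily_sales"])
        if cover < days_until_promo:
            stockout_risks.append(sku)        # likely gone before the promotion
        elif cover > slow_after_days:
            discount_candidates.append(sku)   # stock is moving slowly
    return stockout_risks, discount_candidates


# Hypothetical store data.
items = {
    "T-4": {"on_hand": 40, "daily_sales": [8, 10, 12]},   # 4 days of cover
    "B-1": {"on_hand": 150, "daily_sales": [5, 5, 5]},    # 30 days of cover
    "J-7": {"on_hand": 200, "daily_sales": [1, 2, 3]},    # 100 days of cover
}
print(review_inventory(items, days_until_promo=10))  # (['T-4'], ['J-7'])
```

A flat average ignores seasonality, so a real store would likely want a better forecast behind the same check.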
When the agent proactively suggests a change, a person approves it before anything goes live, so users keep the final say while the agent watches the store. In the repository, these capabilities ship as skills for sales analytics, catalog and inventory management, marketing and promotions, and in-portal UI such as charts and dashboards.
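The approval step can be modeled as a queue: the agent may only add proposals, and live data changes only when a person approves one. This is a minimal sketch for price changes, with hypothetical class and method names that do not come from the repository.

```python
from dataclasses import dataclass


@dataclass
class PriceProposal:
    sku: str
    new_price_cents: int
    reason: str
    status: str = "pending"   # pending, approved, or rejected
    reviewer: str = ""


class ApprovalQueue:
    """Hypothetical gate between agent suggestions and live prices."""

    def __init__(self, live_prices):
        self.live_prices = live_prices
        self.proposals = []

    def propose(self, sku, new_price_cents, reason):
        """The only method exposed to the agent; live prices are untouched."""
        self.proposals.append(PriceProposal(sku, new_price_cents, reason))
        return len(self.proposals) - 1  # index used as the proposal id

    def review(self, proposal_id, reviewer, approve):
        """Called from the merchant's portal by a person."""
        proposal = self.proposals[proposal_id]
        if proposal.status != "pending":
            raise ValueError("proposal already reviewed")
        proposal.reviewer = reviewer
        proposal.status = "approved" if approve else "rejected"
        if approve:
            self.live_prices[proposal.sku] = proposal.new_price_cents


# Hypothetical data.
queue = ApprovalQueue({"J-7": 8900})
pid = queue.propose("J-7", 6900, "clear last season's inventory")
price_before_review = queue.live_prices["J-7"]
queue.review(pid, reviewer="store manager", approve=True)
print(price_before_review, queue.live_prices["J-7"])  # 8900 6900
```

Giving the agent `propose` but not `review` enforces the approval rule in code rather than relying on the prompt alone.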

Trusted across the industry
Companies that serve shoppers, travelers, subscribers, and merchants build and run agents on Claude. Here's what they have to say about building commerce agents with Claude:
“AI will fundamentally reshape commerce, but trust must remain at the center of every transaction. Merchants are telling us they want more control over how AI engages their customers. Our collaboration with Anthropic on their commerce blueprint helps bring together the intelligence of Claude with the trust, security, and global reach of the Visa network, empowering merchants to deliver better customer experiences while maintaining the relationships that drive their businesses forward.”
“Trust is the currency of commerce, and it is even more critical in the agentic era. With Anthropic's commerce blueprint, we're helping merchants build their own agents with Claude to drive their growth. By combining AI innovation with trusted payments and commerce infrastructure, we're helping connect consumers, merchants and AI agents securely, seamlessly and at scale.”
“Commerce agents are quickly becoming a critical capability for organizations seeking to deliver the personalized, intelligent customer experiences that today’s consumers expect. Our latest research revealed that 85% are now open to collaboration with an AI agent and nearly three in four would trust a personal AI agent more than their best friend to make a purchase on their behalf. This is more than a shift in how people shop. Agentic commerce is rewriting the rules of brand value – fundamentally shaping what gets purchased, when, where and by whom. Anthropic’s commerce agent blueprint provides a proven starting point that can help organizations accelerate deployment and build differentiated experiences that increase customer satisfaction, loyalty, and growth. Combined with Accenture's deep retail and consumer goods expertise, we can help clients move from concept to production and realize value from agentic AI faster.”
“A trip is one of the most complex things a person buys: flights, hotels, cars, and dozens of options to weigh against each other. Penny, our AI assistant, navigates all of that in one conversation and surfaces the best options and best value. We built the latest generation of Penny on Claude because that kind of reasoning is exactly what Claude models are good at.”
“Millions of consumers, businesses and accountants run their finances on Intuit. Working with partners like Anthropic, we're building highly personalized experiences that provide customers with a clear understanding of what's shifting in their business and why, so they can take action with complete confidence. We are creating a financial system of intelligence by combining frontier AI reasoning, including Claude, with our proprietary data, capabilities, intelligence, and human expertise that powers the next level of prosperity for our customers.”
“We want our merchants to be everywhere customers are shopping, and increasingly that means a conversation with an agent. We're building on Anthropic's blueprints with a reference storefront implementation that connects them to a merchant's store through Catalog, UCP and Shop Sign-in. Merchants can use Claude to build agents that help customers find products, check out, and answer questions about their orders.”
“Commerce and stunning customer experiences require personalization, and every brand on Klaviyo sits on more customer data and decisions than any team could act on by hand. Claude closes that gap, turning consumer preferences and performance data into the insights, campaigns and personalization that drive revenue. That's why we keep building with Anthropic: agents do complex analysis, design and decision making, and businesses can focus on delighting customers.”
“Wix’s mission has always been to make complex technology simple and accessible for our users. For merchants, that means providing powerful commerce capabilities without adding operational complexity, and agents are a natural next step. Our engineers had a working commerce agent taking prompts within fifteen minutes, and the pilot showed the potential of combining Anthropic’s AI capabilities with Wix’s commerce platform and deep expertise in commerce for SMB.”
“Our engineers had the blueprint running with no blockers; the setup worked exactly as documented. The practices it bakes in, from tool iteration limits to prompt caching, are the ones we recognized from building Zomato's own agent. Teams standing up their first agent on Claude will skip weeks of trial and error.”
“Our engineers had both commerce agents from Anthropic's blueprint running locally in well under an hour, with live conversations working on the first attempt. We ran the Claude Code workflow twice and got two different architectures back, each designed to what we'd asked for. For a team starting from scratch, that turns days of agent scaffolding into hours.”
“Much of what we build at Square is about giving sellers time back, and agents are a big leap in our ability to do that. We're building agentic tools that watch sales, labor, and inventory and come back with real next steps, not just an answer, while keeping sellers in control. Trust is the hardest part of that work, and Claude helps us meet a high standard.”
Getting started
The blueprint is available today. Contact our sales team to learn more, schedule a demonstration, or discuss how to implement it for your organization.
- Fork the repository at github.com/anthropics/commerce-agents.
- Read the engineering deep-dive at claude.com/blog/the-anatomy-of-effective-commerce-agents.
- See the vertical demos and request a working session at claude.com/solutions/commerce.
Register for our webinar for a deep dive, where we'll share live walkthroughs and demos and cover how commerce builders can get the most out of Claude.