Claude for Enterprise

The Claude for Enterprise plan helps organizations drive cross-functional collaboration with AI at scale.

  • Product: Claude Enterprise
  • Date: September 10, 2024
  • Reading time: 5 min

Today, we’re announcing the Claude Enterprise plan to help organizations securely collaborate with Claude using internal knowledge.

Teams with more context do better work. The Claude Enterprise plan offers an expanded 500K-token context window, more usage capacity, and a native GitHub integration so you can work on entire codebases with Claude. It also includes enterprise-grade security features, such as SSO, role-based permissions, and admin tooling, that help protect your data and team.

With Claude, your organization’s knowledge is easier to share and reuse, enabling every individual on the team to quickly and consistently produce their best work. At the same time, your data is protected. We do not train Claude on your conversations and content. To get started with the Enterprise plan, contact our sales team.

Enterprise-grade control

The Enterprise plan introduces critical security and administrative controls for managing and protecting your company’s sensitive data, including:

  • Single sign-on (SSO) and domain capture: Securely manage user access and centralize provisioning control.
  • Role-based access with fine-grained permissioning: Designate a primary owner for your workspace to enhance security and information management.
  • Audit logs: Trace system activities for security and compliance monitoring. Audit logs will be available in the coming weeks.
  • System for Cross-domain Identity Management (SCIM): Automate user provisioning and access controls. SCIM will also be available in the coming weeks.
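
For a sense of what SCIM automates, here is a minimal sketch of two request bodies from the SCIM 2.0 standard (RFC 7643 and RFC 7644): one an identity provider sends to create a user, and one it sends to deactivate a user. It assumes SCIM 2.0 and shows the generic standard only, not which attributes or endpoints the Enterprise plan supports. The helper names and the example user are hypothetical.

```python
import json

# Schema URNs defined by the SCIM 2.0 standard (assumed version).
USER_SCHEMA = "urn:ietf:params:scim:schemas:core:2.0:User"
PATCH_SCHEMA = "urn:ietf:params:scim:api:messages:2.0:PatchOp"


def create_user_body(email: str, given: str, family: str) -> dict:
    """Hypothetical helper: body for a SCIM POST to /Users."""
    return {
        "schemas": [USER_SCHEMA],
        "userName": email,
        "name": {"givenName": given, "familyName": family},
        "emails": [{"value": email, "primary": True}],
        "active": True,
    }


def deactivate_user_body() -> dict:
    """Hypothetical helper: body for a SCIM PATCH to /Users/{id}."""
    return {
        "schemas": [PATCH_SCHEMA],
        # Setting "active" to false marks the user inactive without deleting it.
        "Operations": [{"op": "replace", "path": "active", "value": False}],
    }


# Hypothetical user, for illustration only.
new_hire = create_user_body("jane@example.com", "Jane", "Doe")
print(json.dumps(new_hire, indent=2))
print(json.dumps(deactivate_user_body(), indent=2))
```

In a typical setup, the identity provider sends messages like these when someone joins or leaves, so admins do not have to add or remove accounts by hand.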

Enterprise features

By integrating Claude with your organization’s knowledge, you can scale expertise across more projects, decisions, and teams than ever before.

With the Enterprise plan, you can collaborate with Claude using an expanded 500K-token context window, equivalent to hundreds of sales transcripts, dozens of 100+ page documents, or a medium-sized codebase. With that knowledge in context, Claude can provide deep guidance specific to each team’s function.
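
How much fits in that window comes down to simple division. Here is a rough sketch in which only the 500K figure comes from this announcement. The reserve for prompts and replies, the per-item token sizes, and the helper name are all illustrative assumptions, not measurements.

```python
CONTEXT_WINDOW = 500_000  # tokens, per the announcement
RESERVE = 20_000          # assumption: room left for prompts and replies


def items_that_fit(tokens_per_item: int) -> int:
    """Hypothetical helper: whole items that fit in the remaining budget."""
    return (CONTEXT_WINDOW - RESERVE) // tokens_per_item


# Every size below is an assumption for illustration.
transcripts = items_that_fit(2_000)       # short sales transcript
sparse_docs = items_that_fit(100 * 200)   # 100 pages at 200 tokens per page
dense_docs = items_that_fit(100 * 600)    # 100 pages at 600 tokens per page

print(transcripts, sparse_docs, dense_docs)  # 240 24 8
```

Under these assumptions the count shifts a lot with page density, so it is worth sizing your own material rather than relying on page counts alone.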

Image: Claude UI showing a user uploading several documents, CSVs, and PDFs

We’re also introducing a native GitHub integration that lets engineering teams sync GitHub repositories with Claude. Now you can work with your codebase in Claude to iterate on new features, debug issues, or onboard new engineers. GitHub is the first of the native integrations we’re building to connect Claude to your most important data sources so it can provide more relevant and insightful assistance. This feature is available today in beta for early Enterprise plan users, and we plan to make it more broadly available later this year.
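
Before syncing a repository, you may want a rough idea of how it compares to the 500K window. Here is a minimal local sketch, assuming about four characters per token (a common rule of thumb, not Claude’s tokenizer). The file extensions, helper name, and sample files are hypothetical, and this does not reflect how the integration itself selects or counts files.

```python
import tempfile
from pathlib import Path

CONTEXT_WINDOW = 500_000                 # tokens, per the announcement
CHARS_PER_TOKEN = 4                      # assumption: rough heuristic
SOURCE_SUFFIXES = {".py", ".ts", ".md"}  # assumption: files worth counting


def estimate_repo_tokens(root: Path) -> int:
    """Hypothetical helper: approximate token count of a local checkout."""
    chars = 0
    for path in root.rglob("*"):
        # Skip Git's internal metadata directory.
        if ".git" in path.relative_to(root).parts:
            continue
        if path.is_file() and path.suffix in SOURCE_SUFFIXES:
            chars += len(path.read_text(encoding="utf-8", errors="ignore"))
    return chars // CHARS_PER_TOKEN


# Hypothetical throwaway repository: one source file and one binary asset.
with tempfile.TemporaryDirectory() as tmp:
    repo = Path(tmp)
    (repo / "app.py").write_text("x = 1\n" * 1000, encoding="utf-8")
    (repo / "logo.png").write_bytes(b"\x00" * 5000)  # not counted
    tokens = estimate_repo_tokens(repo)

print(tokens, tokens <= CONTEXT_WINDOW)  # 1500 True
```

Filtering by extension keeps binary assets such as images from inflating the estimate.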

Image: Claude UI showing a user selecting the GitHub connector to add knowledge to a project

When you combine the expanded context window with Projects and Artifacts, Claude becomes an end-to-end solution that helps your team take any initiative from idea to high-quality output. For example, marketers can turn market trends into a compelling campaign. Product managers can upload product specifications for Claude to build an interactive prototype. Engineers can connect codebases for help with troubleshooting errors and identifying optimizations.

Image: Claude UI featuring a scatter plot artifact

Customer spotlights

Early customers like GitLab and Midjourney have used Claude for Work across a variety of tasks and stages of work, including brainstorming, streamlining internal processes, creating and translating content, and writing code. Claude collaborates with team members to create purposeful outputs that unlock creativity, boost productivity, and expand what’s possible.

“Claude offers our team members a tool that feels like an extension of their work and expertise, allowing us to take on more complex tasks and deliver greater impact while ensuring GitLab’s IP remains private and protected.”

— Taylor McCaslin, Product Lead for AI and ML Tech, GitLab

“Claude has been an incredible virtual collaborator for Midjourney. We use Claude for everything from summarizing research papers, to doing Q&A with user feedback notes, to iterating on our moderation policies. We're excited to keep working alongside Claude as we grow and explore new domains.”

— Caleb Kruse, Chief of Staff, Midjourney

Getting started

To get started with the Claude Enterprise plan and unlock the full potential of AI for your organization, contact our sales team today.

Claude for Enterprise | Claude by Anthropic