Claude for Financial Advisors
Financial advisors can now connect Claude to the custodians, portfolio platforms, CRMs, and planning tools they depend on, along with new skills tailored to the daily work of a financial advisor.
Today we're releasing Claude for Financial Advisors, a suite of connectors and workflow skills designed to help with the research, prep, and documentation tasks that occupy advisors’ time and keep them from client-facing work.
Time is scarce for financial advisors. A typical advisory practice spends only a sixth of its time in client meetings, according to Kitces research. The rest goes to the work around those meetings: piecing together information across systems to prepare, plan, and document what was discussed. Meanwhile, more than four in 10 American workers say they don't know who to go to for good financial or retirement planning advice, according to EBRI's 2026 Retirement Confidence Survey. Time an advisor saves on prep and paperwork can go to a current client or to a new household they don’t yet have capacity to serve.
Claude for Financial Advisors includes:
- Connectors, which let Claude access the custodians, asset managers, and wealth technology providers advisors rely on most, so an advisor can work with a client’s information in one place.
- Skills, which use that information to help with specific tasks, like meeting prep, portfolio analysis, and compliance checks, always in service of the advisor's own judgment and style.
Connectors to the tools advisors already use
New connectors bring in the CRM, custodian, portfolio reporting, financial planning software, estate tools, and meeting capture that advisors rely on.
- Addepar brings investment intelligence into Claude, giving advisors governed access to portfolio data, analytics, and workflows across public and private markets.
- BlackRock brings its portfolio construction expertise, model portfolios, and institutional analytics into Claude through Advisor Center, so advisors can deliver holistic advice across public and private markets.
- CAIS opens its alternative investment platform to advisors in Claude, so they can query fund data, review manager and fund performance, and see a client's public and private holdings together.
- Charles Schwab connects Claude to Schwab Advisor Services custodial data, including balances, positions, transactions, cost basis, alerts, and money-movement status, so advisors can review client information, see which clients need attention, and prepare for reviews.
- Conquest Planning brings its Strategic Advice Manager planning engine into Claude, so advisors can create new client plans, review and apply strategies, update existing plans, and prepare for client meetings, all in one place.
- Envestnet lets advisors summarize Tamarac accounts and households in natural language, with a financial plan snapshot from MoneyGuide.
- FactSet brings multi-asset class content including funds and ETFs, news, company fundamentals, analyst estimates, and market data to Claude, so advisors can research the companies and securities in a client's portfolio.
- FINNY, the growth and prospecting platform, connects Claude to an advisor's campaign results by channel and sequence step, and lets advisors enrich prospect lists from their CRM or upload new lists directly in Claude.
- Flourish connects Claude to financial advisors’ books of business, enabling them to work with client information, check rates, manage invitations, and prepare for client meetings, all within Claude.
- Franklin Templeton provides publicly approved fund and share-class information in Claude, including performance, fees, NAV, holdings, distributions, and fund documents, along with its published market and investment insights.
- iCapital brings a client's alternative investment holdings into Claude, so advisors can view NAV, commitments, unfunded capital, recent capital activity, and performance, and more easily connect those insights to the client's broader portfolio.
- Invesco brings portfolio intelligence and practice management insights into Claude through its Invesco for Advisors connector.
- J.P. Morgan Asset Management (55ip) extends tax transition technology to Claude, so advisors can evaluate the tax impact of moving a client's holdings into a new portfolio.
- Jump, an AI platform for financial professionals, gives Claude client context (meetings, documents, tasks) and Jump-built skills that prepare next steps for the advisor’s review.
- MSCI brings its proprietary data and analytics into Claude, so wealth firms can assess investment options across public and private markets, monitor performance, and evaluate rebalancing opportunities.
- Nevis, the AI platform for wealth management, draws on client information from meetings, documents, and communications to support meeting prep and follow-up in Claude.
- Orion brings portfolio reporting and Redtail CRM insights into Claude for household reviews, opportunity analysis, meeting prep, and follow-up.
- SS&C Black Diamond brings portfolio, performance, holdings, and rebalancing data into Claude, so advisors can review their book, spot clients out of tolerance, surface tax-loss harvesting opportunities, and generate client reports, tasks, and rebalance sessions, subject to their approval.
- Wealthbox connects Claude to client records and meeting history to power onboarding, meeting prep, and follow-up.
- Wealth.com gives Claude a structured view of each client's estate and tax picture, including trust and will summaries, tax return insights, and the full balance sheet, so advisors can begin planning with an organized summary of available information instead of documents spread across multiple systems.
- Vanguard brings information on its model portfolios and advisor investment solutions into Claude, so advisors can draw on Vanguard's trusted research, portfolio construction, and asset allocation expertise when making decisions for clients.
- Zocks, the AI meeting assistant for financial advisors, brings Claude the client intelligence it captures from every conversation, including profiles, goals, life events, and commitments.
These join other connectors already available in Claude, including Microsoft 365, Salesforce, DocuSign, Box, S&P Global, Morningstar, and more.
The Claude for Financial Advisors plugin, which bundles advisor skills and connectors into a single install, works with BlackRock, Charles Schwab, Addepar, Envestnet, iCapital, Orion, Wealthbox, Wealth.com, and Zocks. Advisors choose which of these to connect during guided setup. Some partners also offer their own plugins: BlackRock is launching one for Advisor Center, joining existing plugins from S&P Global and LSEG.
Skills built around an advisor’s day
Each skill in the Claude for Financial Advisors plugin supports a specific moment in an advisor's day, from prepping for a client meeting to explaining a drifted portfolio, and routes to the tools the firm already uses to run its business. Firms can adopt these skills as is from our Claude for Financial Advisors skill repository, or adapt them to their own workflows, service model, and house style.
- Advisor onboarding connects a firm's tools and runs the first meeting prep automatically, helping a new advisor be productive on day one instead of week three.
- Alternative investments brief pulls a household's alternative investments from iCapital or Addepar into a meeting-ready summary, shown alongside the rest of the portfolio, so the advisor doesn't have to reconcile separate statements by hand.
- Compliance and AI policy highlights content that may warrant additional compliance review based on user-configured criteria, assists firms in documenting review workflows, and supports AI-governance documentation processes.
- Estate and tax brief checks a client's estate plan against actual account titling and beneficiaries, looks back at the prior year's taxes, and can create CRM follow-up tasks, so mismatches surface for the advisor to review.
- Portfolio rebalance review flags drift and concentrated positions against a client's target allocation, and creates a first-draft explanation that an advisor would otherwise write from scratch.
- Post-meeting notes and follow-up turns a transcript into a client summary, a recap email, and CRM tasks in one pass, so the advisor doesn't have to do each by hand after the call.
- Pre-meeting prep consolidates information from connected systems (including a client's holdings, recent account activity, and open items from prior meetings) into a single brief for the advisor to review, so they can walk in ready to discuss that client's specific situation instead of reconstructing context from three systems.
- Prospect intake organizes what a prospect shares into a summary, an analyst handoff, and a what-to-expect memo, so the first meeting starts with the basics already in place.
Together, the skills gather information, summarize it, and draft client communications across the advisor’s day. Investment recommendations, client communications, compliance determinations, and other regulated activities remain subject to human review and approval.
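To make the portfolio rebalance review concrete, here is a minimal sketch of the kind of check it describes: compare each asset class's weight to the target allocation, and flag large single-security positions. This is an illustration, not the skill's actual logic. The `Position` type, the `review_portfolio` function, the 5-point drift limit, the 20% concentration limit, the exemption for funds, and the sample holdings are all assumptions.

```python
from dataclasses import dataclass


# Hypothetical holding record; real connector data will look different.
@dataclass(frozen=True)
class Position:
    symbol: str
    asset_class: str
    value: float
    is_fund: bool = False


def review_portfolio(positions, targets, drift_limit=0.05, concentration_limit=0.20):
    """Return (drift, concentrated) flags. Both limits are assumed values."""
    total = sum(p.value for p in positions)
    if total <= 0:
        raise ValueError("portfolio value must be positive")

    by_class, by_security = {}, {}
    for p in positions:
        by_class[p.asset_class] = by_class.get(p.asset_class, 0.0) + p.value
        # Assumption: funds are diversified, so only single securities count
        # toward concentration.
        if not p.is_fund:
            by_security[p.symbol] = by_security.get(p.symbol, 0.0) + p.value

    # Drift = actual weight minus target weight. The union of keys also covers
    # classes held without a target and targets with no holdings.
    drift = {}
    for asset_class in sorted(set(targets) | set(by_class)):
        gap = by_class.get(asset_class, 0.0) / total - targets.get(asset_class, 0.0)
        if abs(gap) > drift_limit:
            drift[asset_class] = round(gap, 4)

    concentrated = {
        symbol: round(value / total, 4)
        for symbol, value in by_security.items()
        if value / total > concentration_limit
    }
    return drift, concentrated


# Made-up household with a 60/40 target.
holdings = [
    Position("STOCK_A", "equity", 30_000),
    Position("EQUITY_FUND", "equity", 40_000, is_fund=True),
    Position("BOND_FUND", "bonds", 30_000, is_fund=True),
]
drift, concentrated = review_portfolio(holdings, {"equity": 0.60, "bonds": 0.40})
print(drift)         # {'bonds': -0.1, 'equity': 0.1}
print(concentrated)  # {'STOCK_A': 0.3}
```

The sketch returns only flags, not trades: whether and how to rebalance stays with the advisor.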
Built for regulated professionals
Claude for Financial Advisors is designed so that the advisor stays in control, with approval required on critical tasks. Claude prepares briefs, summaries, and draft analyses for advisor review, and stages administrative actions like CRM updates and draft client communications for the advisor's approval. The compliance skill screens client-facing language against the SEC Marketing Rule to flag potential issues, helps firms document review activities within their existing governance and recordkeeping processes, and includes a self-guided AI-policy workflow that helps firms document their use of AI under SEC rules. Workflow activities can also be documented to help firms maintain appropriate records and oversight processes.
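The stage-then-approve pattern can be sketched in a few lines: an action is queued, nothing runs until a named reviewer approves it, and each step is recorded. This is a generic illustration under assumed names, not the product's implementation; `StagedAction`, `ReviewQueue`, their methods, the status values, and the log format are all hypothetical.

```python
from dataclasses import dataclass, field
from datetime import datetime, timezone


# Hypothetical types for illustration only.
@dataclass
class StagedAction:
    kind: str     # e.g. "crm_update" or "client_email"
    payload: str
    status: str = "pending"


@dataclass
class ReviewQueue:
    log: list = field(default_factory=list)

    def _record(self, event, action, actor):
        # Append one timestamped entry per step for later oversight.
        timestamp = datetime.now(timezone.utc).isoformat()
        self.log.append((timestamp, event, action.kind, actor))

    def stage(self, kind, payload):
        action = StagedAction(kind, payload)
        self._record("staged", action, "assistant")
        return action

    def decide(self, action, reviewer, approved):
        if action.status != "pending":
            raise ValueError("action was already reviewed")
        action.status = "approved" if approved else "rejected"
        self._record(action.status, action, reviewer)

    def execute(self, action, handler):
        # The gate: pending, rejected, and already executed actions never run.
        if action.status != "approved":
            raise PermissionError("advisor approval required")
        handler(action.payload)
        action.status = "executed"
        self._record("executed", action, "system")


crm_tasks = []  # stand-in for a real CRM
queue = ReviewQueue()
task = queue.stage("crm_update", "Schedule beneficiary review")
queue.decide(task, reviewer="advisor", approved=True)
queue.execute(task, crm_tasks.append)
print([entry[1] for entry in queue.log])  # ['staged', 'approved', 'executed']
```

Putting the approval check inside `execute` means no action that goes through the queue can skip review, and the log records who made each decision.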
More households served well
When Claude handles administrative tasks like meeting prep, follow-up drafts, and pipeline review, advisors can spend more of their time serving clients. Practices can expand their client base and offer more of the services those clients need, like tax, estate, insurance, and retirement planning.
Here’s what customers and ecosystem partners have told us about working with Claude:
“Advisors are navigating increasingly complex client needs while facing an accelerating pace of change across markets and technology. Our work with Anthropic is an important step in our broader effort to bring BlackRock’s portfolio intelligence and asset allocation expertise to more advisors to help them scale their business and build better portfolios. By making our institutional-quality portfolio analytics more accessible, we are helping more advisors leverage our portfolio intelligence so they can spend more time focused on client relationships.”
“Anthropic builds AI aligned with human values. Mercer Advisors builds family offices aligned with client interests. That shared obsession is core to both firms and anchors our partnership. Claude helps our teams to work seamlessly across clients’ financial lives, while judgment and accountability stay with the advisor. That is how AI should work in any profession built on trust.”
“We are pleased to see Anthropic’s continued investment in capabilities tailored to the unique needs of financial advisors. Our collaboration is rooted in a shared belief that technology should support advisors, not replace them, helping them navigate complexity and more efficiently serve clients while keeping human judgment and discretion at the forefront.”
“Vanguard is committed to helping advisors spend more time with clients and less time navigating complexity. Our integration with Claude expands access to Vanguard investment solutions, freeing up advisors’ time to deliver more personalized service.”
“The future of advisor technology will be defined by how well firms can connect trusted data, powerful intelligence, and everyday workflows. Our collaboration with Anthropic reflects Schwab’s commitment to helping registered investment advisors (RIAs) leverage innovation within the tools they already use, making it easier to serve clients, scale their practices, and grow with confidence.”

“AI is already part of the everyday workflow in the advice business. I don’t want my CFPs spending hours every week laboring over CRM updates and task assignments. I want them talking to clients and engaged in the planning itself, because that's the part clients truly value. Claude for Financial Advisors is the first thing I’ve seen that sits on top of the whole stack and does that work across it, with the compliance controls we need built in.”

“Nobody at Ritholtz is going to be replaced by a chatbot. The math on this business is hours, not headcount: an advisor has a finite number of them, and most were going to prep and paperwork instead of the people who actually pay us. Claude for Financial Advisors can move that busy work forward across the systems we already use, with the advisor staying in the loop on anything that reaches the client. That gives us meaningful time back across the firm, so clients get faster responses and more focused attention.”

“This is the moment the industry stops adapting to AI and starts running on it. The way we see it, Anthropic is the engine, Dynasty is the plane, and the advisor is always the pilot. We build the plane so advisors can fly it, at scale, safely, without ever touching the machinery underneath. The result is, we are not giving advisors another dashboard, we are giving them their time back!”
“Every hour an advisor spends assembling information is an hour not spent with a client. Bringing Claude together with Tamarac and MoneyGuide means an advisor can understand certain elements of a household or a financial plan in the time it takes to ask.”
“As private markets become a larger part of client portfolios, advisors need easier ways to navigate complexity. iCapital combines a comprehensive marketplace with the data and infrastructure to manage specialized investments, and connecting that data through Claude helps turn investment intelligence into actionable insights.”
“AI is most effective for advisors when it works with the data and systems they already use. Connecting Claude with SS&C Black Diamond Wealth Solutions allows advisors to bring client and portfolio information into their workflows, reducing preparation time and ensuring they remain in control.”
“Addepar has built the data and intelligence foundation that the world’s leading investment professionals rely on to manage nearly $10 trillion in assets, with the governance, rigor and controls built natively into our platform. Addepar’s collaboration with Anthropic brings our uniquely deep understanding of sophisticated investment portfolios into Claude, giving clients access to Addepar’s industry-leading portfolio intelligence wherever they work.”
“Estate and tax are the layers of a client’s plan that have to be exact. Advisors already trust Wealth.com as the system of record for the estate and tax positions their clients actually have. Inside Claude, that record can answer questions directly, with every figure tracing back to the source document that produced it.”
“Advisors do their best work with the full picture of a client in front of them. Connecting Salesforce to Claude lets the relationships firms have built on our platform travel with the advisor, within the permissions and controls they already have in place. Together with Anthropic we're giving firms more ways to put that trusted client data to work for the people they serve.”
“Clients never see the work behind a good meeting, but they feel it when it’s missing. Through our collaboration with Anthropic, Orion’s plugin for Claude for Financial Advisors brings a firm’s portfolio and CRM data into meeting prep, follow-up drafts and pipeline review, all within the firm’s existing permissions and controls. The technology handles more of the preparation in the background so the advisor can stay focused on the client and the conversation. Advisors walk in prepared, without spending hours pulling everything together.”

“Good financial advice depends on knowing what’s going on in a client’s life, not just what’s in their accounts,” said Mark Gilbert, CEO and Co-founder of Zocks. “The expanded collaboration between Claude and Zocks brings together data and personal client context that used to be fragmented across sources and systems. Now, every task and analysis through Claude is grounded in a more complete understanding of the client. It also gives enterprise firms greater flexibility to build AI workflows around how their advisors actually work.”

“MCPs are fundamentally changing how we build technology for advisors. With Claude and Zocks integrated directly into our stack, problems that once required months of configuration and dependence on outside partners can increasingly be solved by our own development team. That gives us the freedom to move faster, work with best-in-class partners, and build around the way advisors actually operate. Instead of asking advisors to adapt to technology, we can make the technology adapt to them.”
“Advisors have spent years building deep client context in Wealthbox. This lets them bring that context straight into Claude and put a frontier model to work on it, such as preparing for meetings, handling follow-up, drafting communications, while everything stays connected to the CRM their practice runs on.”
Getting started
The advisor plugin is available today. We recommend Enterprise plans for registered investment advisers because they include the audit logs that support recordkeeping. If you already have an Enterprise license, open Cowork, find "Claude for Financial Advisors" in the plugin browser, install it, and follow the guided setup to connect your tools (or install from the marketplace here).
If you don't have an Enterprise license, request one using this form, and an Anthropic team member will reach out with next steps. Firms that request a new license before the end of September 2026 will also receive a one-time usage credit to help them get started with the plugin.
Learn more at our solutions page, and join our webinar this Friday, 9/18, at 11 AM ET.
This article was originally published on September 14, 2026. It has been updated to include additional connectors from Anthropic partners.