Building intelligent apps for Apple platforms with Claude in the Foundation Models framework

  • Product: Claude Platform, Claude apps
  • Date: June 8, 2026
  • Reading time: 3 min

Today we're releasing a new Swift package that lets Apple developers call Claude through Apple's Foundation Models framework for more complex workflows.

Apple’s Foundation Models framework gives developers native access to models from Swift. It is easy to use and, through guided generation, can return typed Swift values in as few as three lines of code. Developers can use it to run fast, local tasks like summarization or extraction on Apple’s on-device models.
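
As a minimal sketch of guided generation, the example below asks the on-device model for a typed summary of a journal entry. @Generable, @Guide, LanguageModelSession, and respond(to:generating:) come from Apple's framework; EntrySummary, summaryPrompt, summarize, and the prompt wording are hypothetical names chosen for illustration.

```swift
/// Hypothetical helper: builds the instruction sent to the on-device model.
func summaryPrompt(for entry: String) -> String {
    "Summarize this journal entry:\n\(entry)"
}

// The framework only exists on Apple platforms, so this part is compiled conditionally.
#if canImport(FoundationModels)
import FoundationModels

/// Hypothetical output type: @Generable lets the model produce it directly.
@available(iOS 26.0, macOS 26.0, visionOS 26.0, *)
@Generable
struct EntrySummary {
    @Guide(description: "A one-sentence summary of the entry")
    var summary: String

    @Guide(description: "Short themes mentioned in the entry")
    var themes: [String]
}

/// Hypothetical wrapper: runs the on-device model and returns a typed value.
@available(iOS 26.0, macOS 26.0, visionOS 26.0, *)
func summarize(_ entry: String) async throws -> EntrySummary {
    let session = LanguageModelSession()
    let response = try await session.respond(to: summaryPrompt(for: entry), generating: EntrySummary.self)
    return response.content
}
#endif
```

The body of summarize is three lines, and the caller reads summary and themes as ordinary properties with no string parsing.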

Developers can now use the same framework to hand off to Claude when a request calls for multi-step reasoning, code generation, and more. Claude can also search the web for current information and execute code for data analysis, and its response can stream back into the same view.
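
One way to picture streaming into the same view is a single piece of UI state fed by whichever model is answering. This is a rough sketch, not the package's API: StreamingResponder, CannedResponder, and AnswerModel are hypothetical. As in the package, each streamed chunk is a cumulative snapshot of the response so far, not a delta.

```swift
/// Hypothetical interface that an on-device model or Claude could sit behind.
protocol StreamingResponder: Sendable {
    func stream(_ prompt: String) -> AsyncThrowingStream<String, Error>
}

/// Hypothetical stand-in that replays fixed chunks instead of calling a model.
struct CannedResponder: StreamingResponder {
    let chunks: [String]

    func stream(_ prompt: String) -> AsyncThrowingStream<String, Error> {
        AsyncThrowingStream { continuation in
            for chunk in chunks {
                continuation.yield(chunk)
            }
            continuation.finish()
        }
    }
}

/// Hypothetical view state: the view shows `text` regardless of which model produced it.
@MainActor
final class AnswerModel {
    private(set) var text = ""

    func show(_ prompt: String, from responder: some StreamingResponder) async throws {
        text = ""  // Clear the previous answer.
        // Chunks are cumulative snapshots, so each one replaces the text.
        for try await chunk in responder.stream(prompt) {
            text = chunk
        }
    }
}
```

Keeping AnswerModel on the main actor means UI state is only mutated there. In a SwiftUI app it would also need to be observable so the view refreshes as chunks arrive.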

Because Apple's framework returns typed Swift values for types annotated with @Generable, developers arrive at the Claude API call with clean, structured inputs instead of raw user text.
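
To make "clean inputs" concrete, here is a small sketch that turns an already-extracted value into prompt text for Claude. ContractFacts, claudePrompt, and the JSON-inside-tags layout are assumptions for illustration; the package may pass typed values differently.

```swift
import Foundation

/// Hypothetical typed result of an on-device extraction pass.
struct ContractFacts: Codable {
    let parties: [String]
    let termMonths: Int
}

/// Hypothetical helper: serializes the typed value and attaches it to a task.
func claudePrompt(task: String, facts: ContractFacts) throws -> String {
    let encoder = JSONEncoder()
    encoder.outputFormatting = [.sortedKeys]  // Stable key order across runs.
    let data = try encoder.encode(facts)
    let json = String(decoding: data, as: UTF8.self)
    // Assumption: tags separate the task from the data it applies to.
    return "\(task)\n<facts>\(json)</facts>"
}
```

In this sketch only the fields the type declares end up in the prompt, so the request has a predictable shape.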

What this unlocks

The Foundation Models framework already powers a range of intelligent on-device features: journaling apps that surface personalized prompts, document apps that summarize contracts, and learning apps that explain a concept at a student's level. Adding Claude extends each of those patterns.

A journaling app can generate daily prompts on-device, then ask Claude to find threads across months of entries. A study app can define a term on-device, then hand off to Claude when the student follows up with "why does this matter for everything else we've covered?"
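
The study app's handoff can be sketched as a simple routing rule, assuming the request has already been classified. StudyRequest, Route, StudySession, and the prompt wording are hypothetical; the point is that definitions stay on-device while follow-ups go to Claude along with the terms covered so far.

```swift
/// Hypothetical classified request from the student.
enum StudyRequest {
    case define(term: String)
    case followUp(question: String)
}

/// Hypothetical destination, paired with the prompt to send there.
enum Route: Equatable {
    case onDevice(prompt: String)
    case claude(prompt: String)
}

/// Hypothetical session that remembers which terms were defined.
struct StudySession {
    private(set) var coveredTerms: [String] = []

    mutating func route(_ request: StudyRequest) -> Route {
        switch request {
        case .define(let term):
            // Short lookup: record the term and keep the work local.
            coveredTerms.append(term)
            return .onDevice(prompt: "Define: \(term)")
        case .followUp(let question):
            // Cross-topic reasoning: hand off with the accumulated context.
            let context = coveredTerms.joined(separator: ", ")
            return .claude(prompt: "Covered so far: \(context)\nQuestion: \(question)")
        }
    }
}
```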

It's one experience for the user, backed by the right model for each step.

Getting started

Claude support will be available tomorrow and works through Apple's Foundation Models framework on iOS 27, iPadOS 27, macOS 27, visionOS 27, and watchOS 27. Add the Swift package to your project, sign in with an Anthropic API key, and feed the typed outputs of Apple's on-device pass into a Claude request. The package handles streaming, tool calls, and returning structured responses to your SwiftUI view.
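
The overall shape of that flow, typed value in and structured response out, might look like the sketch below. It does not use the package's API: HandoffPipeline and its two closures are hypothetical placeholders, and it leaves out streaming, tool calls, and authentication.

```swift
/// Hypothetical two-step flow: an on-device pass, then a Claude request.
struct HandoffPipeline<Input: Sendable, Output: Sendable>: Sendable {
    /// Placeholder for guided generation on the device.
    let onDevice: @Sendable (String) async throws -> Input
    /// Placeholder for the Claude call; takes the typed value and returns a typed result.
    let claude: @Sendable (Input) async throws -> Output

    func run(_ userText: String) async throws -> Output {
        let typedInput = try await onDevice(userText)        // Raw text to typed value.
        return try await claude(typedInput)                  // Hand off to Claude.
    }
}
```

Injecting both steps as closures makes it easy to swap in fixed responses for previews and tests.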

Claude support for Apple's Foundation Models framework | Claude by Anthropic