Claude for Government is now generally available

Claude Code CLI and Claude for Microsoft 365 are also now available in early access.

  • Date: September 30, 2026
  • Reading time: 4 min

Today, Claude for Government is generally available for federal and state agencies. The platform, which delivers Claude's coding and agentic work capabilities through a FedRAMP High authorized environment, has been in public beta since July.

Agencies get capabilities comparable to those available to Anthropic’s commercial customers while still meeting their compliance requirements. New capabilities generally arrive on the commercial release cadence.

Claude works directly with files on the desktop, so agency staff can use skills, plugins, and projects for drafting memos, reviewing requests for proposals (RFPs), casework, and other tasks. With Claude Code, public sector teams can build and modernize the software systems that underpin public services.

The governance controls in Claude for Government are purpose-built for public sector agencies. Administrators can set configuration defaults and can allocate and control spending across departments. Security teams and authorizing officials get audit logs and documentation to support the agency's authorization to operate (ATO) process. Procurement officers can contract with Anthropic directly and award on general-availability terms.

The Claude Code command-line interface and Claude for Microsoft 365 are also rolling out in early access through the same environment and with the same administrative controls.

[Figure: Configuration view in the admin console]

Billing, administration, and oversight

No seat fees. Agencies pay for usage in fixed increments with a hard not-to-exceed cap, so spend does not exceed what an agency has obligated. Administrators define user tiers with spend and model limits per group, track usage by user and by model, and get burndown alerts before a balance runs low.

[Figure: Spend analytics view in the admin console]
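The billing model described above can be illustrated with a minimal sketch. It shows how fixed increments, a hard not-to-exceed cap, per-user and per-model tracking, and a burndown alert could fit together. Every name and dollar figure here (PrepaidAccount, LimitExceeded, the alert threshold, the model labels) is a hypothetical assumption for illustration, not Anthropic's billing system or API.

```python
from dataclasses import dataclass, field
from decimal import Decimal


class LimitExceeded(Exception):
    """Hypothetical error raised when a purchase or charge would break a limit."""


@dataclass
class PrepaidAccount:
    # Hypothetical model: field names and rules are assumptions.
    increment: Decimal      # usage is bought only in multiples of this amount
    not_to_exceed: Decimal  # hard cap, e.g. the amount the agency obligated
    alert_below: Decimal    # assumed burndown alert threshold
    purchased: Decimal = Decimal("0")
    usage: dict = field(default_factory=dict)  # (user, model) -> amount spent

    @property
    def balance(self) -> Decimal:
        return self.purchased - sum(self.usage.values(), Decimal("0"))

    def buy(self, count: int) -> None:
        """Buy whole increments, refusing any purchase that passes the cap."""
        cost = self.increment * count
        if self.purchased + cost > self.not_to_exceed:
            raise LimitExceeded("purchase would exceed the not-to-exceed cap")
        self.purchased += cost

    def charge(self, user: str, model: str, amount: Decimal) -> bool:
        """Record usage; return True when the balance is below the threshold."""
        if amount > self.balance:
            raise LimitExceeded("charge would exceed the prepaid balance")
        key = (user, model)
        self.usage[key] = self.usage.get(key, Decimal("0")) + amount
        return self.balance < self.alert_below


# Illustrative figures only.
account = PrepaidAccount(Decimal("1000"), Decimal("3000"), Decimal("500"))
account.buy(2)
first_alert = account.charge("user-1", "model-a", Decimal("1200"))
second_alert = account.charge("user-2", "model-b", Decimal("400"))
print(first_alert, second_alert, account.balance)  # False True 400
```

In this sketch, spend never exceeds purchases and purchases never exceed the cap, so total spend stays within the obligated amount.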

Administration that matches how departments are organized. Department-level administrators allocate prepaid usage to sub-agencies, and each sub-agency manages its own users. Agencies connect their own identity provider for single sign-on, with self-serve setup in the admin portal. System for Cross-domain Identity Management (SCIM) group mappings set rate limits, dollar caps, and allowed models for each seat tier. Layered configuration sets defaults for sub-agencies, including what Claude can connect to and which features are available.
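As a rough illustration of group mappings, the sketch below resolves a seat tier from a SCIM user's groups. The userName and groups attributes follow the SCIM core schema (RFC 7643). The group names and tier values are placeholders, not the admin portal's actual configuration format.

```python
from dataclasses import dataclass
from typing import Optional


@dataclass(frozen=True)
class SeatTier:
    # Hypothetical fields mirroring the three limits named in the text.
    requests_per_minute: int
    dollar_cap: int
    allowed_models: frozenset


# Listed in directory group order, highest group first.
GROUP_MAPPINGS = [
    ("developers", SeatTier(60, 500, frozenset({"model-a", "model-b"}))),
    ("caseworkers", SeatTier(20, 100, frozenset({"model-a"}))),
]


def resolve_tier(scim_user: dict) -> Optional[SeatTier]:
    """Return the tier of the highest mapped group among the user's SCIM groups."""
    names = {group.get("display") for group in scim_user.get("groups", [])}
    for group_name, tier in GROUP_MAPPINGS:
        if group_name in names:
            return tier
    return None


user = {
    "userName": "user-1",
    "groups": [{"display": "caseworkers"}, {"display": "developers"}],
}

tier = resolve_tier(user)
print(tier.dollar_cap)  # 500
```

Directory sync (SCIM) uses the directory group order when choosing a seat tier, so a member in several mapped groups gets the tier of the highest group.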

Oversight by design. Administrative actions are recorded in an audit log that organization administrators can review. Sensitive operations on Anthropic's side require two-person approval. Usage exports contain only metering data, so agencies can answer ATO and inspector general (IG) requests without moving sensitive material. Conversation history stays local on the agency-managed device.
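The general patterns behind these controls can be sketched in a few lines: a logged two-person check and an export restricted to an allowlist of metering columns. The function names, column names, log format, and the reading of two-person approval as "a requester plus one different approver" are all hypothetical assumptions, not a description of Anthropic's internal systems or export schema.

```python
import csv
import io

# Hypothetical allowlist of metering columns.
METERING_FIELDS = ["user_id", "model", "cost_usd"]
audit_log = []  # hypothetical in-memory stand-in for an audit log


def authorize(action: str, requester: str, approvers: set) -> bool:
    """Allow an action only if someone other than the requester approved it."""
    # Assumption: self-approval does not count toward the second person.
    allowed = bool(approvers - {requester})
    audit_log.append(
        {"action": action, "requester": requester, "allowed": allowed}
    )
    return allowed


def export_metering(records: list) -> str:
    """Write CSV containing only allowlisted columns; other keys are dropped."""
    buffer = io.StringIO()
    writer = csv.DictWriter(
        buffer,
        fieldnames=METERING_FIELDS,
        extrasaction="ignore",
        lineterminator="\n",
    )
    writer.writeheader()
    writer.writerows(records)
    return buffer.getvalue()


self_approved = authorize("example-operation", "admin-1", {"admin-1"})
peer_approved = authorize("example-operation", "admin-1", {"admin-2"})
report = export_metering([
    {"user_id": "u-1", "model": "model-a", "cost_usd": "1.25",
     "project_name": "not for export"},
])
print(self_approved, peer_approved)  # False True
print(report, end="")
```

An allowlist is the safer choice for an export like this: a field added to the records later stays out of the report until someone deliberately lists it.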

Getting started

Claude for Government is generally available to federal and state agencies today. Agencies do not need a separate cloud-provider relationship to get started. Existing customers can move to the desktop application and bring their conversation history with them through an in-app import.

Our FedRAMP Secure Configuration Guide is available through Anthropic's trust center. The application deploys through standard agency mobile device management (MDM) platforms.

New agencies can request access at claude.com/solutions/government. To join early access for Claude Code CLI or Claude for Microsoft 365, contact our public sector team.
