Introducing Claude for Manufacturing

A new plugin with 17 skills and four connectors helps manufacturers draft quotes, quality reports, and supplier requests from the systems they already run.

  • Date: November 12, 2026
  • Reading time: 6 min

Today we’re launching Claude for Manufacturing, a plugin that includes skills for work from pricing a new job to diagnosing a stopped machine. An estimator can now have Claude read a customer’s request, compare costs on similar jobs, and draft the quote. The plugin works from a manufacturer’s own records through connectors to Autodesk Fusion, Infor, Microsoft 365, and Oracle NetSuite. Claude for Manufacturing is built so the person responsible can review and approve the work before it reaches a customer or supplier.

Manufacturing teams can spend much of the day gathering information. In a 2025 Manufacturing Leadership Council survey, 79% of manufacturers said they enter data manually. With Claude carrying each process to the point of review, an estimator can focus on the price, a quality engineer on the fix, and a technician on what to check first.

Skills built for manufacturers

The plugin’s 17 skills cover sales, quality, operations, supply chain, design, and setup. Some handle a single task, while others run several tasks in order, so Claude can carry a job forward until a person needs to review it. The processes the skills can run include:

  • Quoting a new job: An estimator can ask Claude to read a customer’s request, list what’s missing, compare costs on similar jobs, and draft the quote for release.
  • Investigating a failed inspection: A quality engineer can have Claude document the failure, check past reports for the same problem, rank the likely causes, and draft the corrective action report.
  • Diagnosing a breakdown: A technician can have Claude read the sensor exports, repair notes, photos, and manual, then rank the likely causes so the technician can check them and decide on next steps.
  • Sourcing from another supplier: A buyer can have Claude prepare the request for quotes, then compare the bids that come back.
  • Comparing designs with Autodesk Fusion: An engineer can have Claude generate variations from an existing model, score them against the engineer’s targets, and draft a decision memo.
  • Reporting on production: A plant manager can have Claude compile production data into one report showing output against target, equipment downtime, and what the downtime and missed output cost.
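
The arithmetic behind a production report like the one in the last item can be shown in a minimal sketch. It is an illustration, not the plugin’s code: the field names, the function, the flat cost rates, and the sample numbers are all assumptions.

```python
from dataclasses import dataclass


@dataclass
class LineDay:
    """One production line's totals for one day (hypothetical fields)."""
    line: str
    target_units: int
    actual_units: int
    downtime_hours: float


def production_report(rows, downtime_cost_per_hour, margin_per_unit):
    """Summarize output against target, downtime, and what each cost."""
    target = sum(r.target_units for r in rows)
    actual = sum(r.actual_units for r in rows)
    downtime = sum(r.downtime_hours for r in rows)
    # Count shortfalls per row so one line's surplus can't hide another's miss.
    missed = sum(max(r.target_units - r.actual_units, 0) for r in rows)
    return {
        "percent_of_target": round(100 * actual / target, 1),
        "downtime_hours": downtime,
        # Assumption: one flat hourly rate and one flat margin per unit.
        "downtime_cost": downtime * downtime_cost_per_hour,
        "missed_units": missed,
        "missed_output_cost": missed * margin_per_unit,
    }


# Illustrative numbers only.
rows = [LineDay("A", 500, 450, 2.0), LineDay("B", 300, 310, 0.5)]
report = production_report(rows, downtime_cost_per_hour=400, margin_per_unit=12)
print(report)
```

The sketch keeps the two costs separate rather than adding them, since downtime often causes the missed output and a single total could count the same loss twice.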

The plugin’s skills are a starting point. Organizations can build on them to fit their own operations, and we plan to add new manufacturing skills over time.

Connectors to manufacturing systems

Claude for Manufacturing works with the software at the core of manufacturing operations, and that software stays central to how teams run the business:

  • Autodesk Fusion: Engineers can compare more design options before choosing one, because Claude generates variations from their existing model.
  • Infor: Buyers and planners can check purchase orders and stock before they act, because Claude looks them up in Infor.
  • Microsoft 365: Quality engineers can bring procedures, supplier emails, and exported reports into one job, because Claude finds them in shared folders and inboxes.
  • Oracle NetSuite: Estimators can price new work against actual orders, inventory, production steps, and job costs, because Claude pulls those records when it drafts a quote.
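
One way to picture the design comparison in the Autodesk Fusion item is a weighted score against the engineer’s targets. This is a sketch under assumptions: the metrics, weights, variant names, and scoring rule are hypothetical, and it doesn’t call Fusion or reproduce the plugin’s method.

```python
def rank_variants(variants, targets, weights):
    """Drop variants that exceed a target, then rank the rest.

    Assumption: every target is an upper limit, so lower values are better.
    """
    passing, rejected = [], []
    for name, metrics in variants.items():
        if any(metrics[key] > limit for key, limit in targets.items()):
            rejected.append(name)
            continue
        # Dividing by the target puts different units on one scale.
        score = sum(weights[k] * metrics[k] / targets[k] for k in targets)
        passing.append((name, round(score, 3)))
    passing.sort(key=lambda pair: pair[1])  # lowest score first
    return passing, rejected


# Hypothetical targets, weights, and variants.
targets = {"mass_kg": 2.0, "unit_cost": 40.0, "deflection_mm": 0.5}
weights = {"mass_kg": 0.5, "unit_cost": 0.3, "deflection_mm": 0.2}
variants = {
    "baseline": {"mass_kg": 2.0, "unit_cost": 36.0, "deflection_mm": 0.40},
    "thin_wall": {"mass_kg": 1.6, "unit_cost": 34.0, "deflection_mm": 0.55},
    "ribbed": {"mass_kg": 1.8, "unit_cost": 38.0, "deflection_mm": 0.35},
}
ranked, rejected = rank_variants(variants, targets, weights)
print(ranked, rejected)
```

Filtering before scoring keeps a light, cheap variant from winning when it misses a hard limit.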

Manufacturers can also use the plugin with systems that have no connector. They save regular exports from those systems to Microsoft 365, and Claude works from the files to draft a quote or compile a production report.
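
As a rough illustration of working from an exported file, the sketch below prices a job from similar past jobs in a CSV. The column names, the rule for what counts as similar, the use of a median, and the data are assumptions, not the plugin’s logic.

```python
import csv
import io
from statistics import median

# Stand-in for a saved export; columns and values are hypothetical.
EXPORT = """job_id,material,process,quantity,total_cost
J-101,steel,cnc,100,2500
J-102,steel,cnc,200,4600
J-103,aluminum,cnc,150,2700
J-104,steel,cnc,50,1500
"""


def draft_quote(export_text, material, process, quantity, margin):
    """Draft a price from past jobs with the same material and process."""
    similar = [
        row for row in csv.DictReader(io.StringIO(export_text))
        if row["material"] == material and row["process"] == process
    ]
    if not similar:
        return {"status": "missing_history", "sources": []}
    # The median limits the pull of one unusually cheap or costly job.
    unit_cost = median(
        float(r["total_cost"]) / int(r["quantity"]) for r in similar
    )
    return {
        "status": "needs_review",  # the estimator releases the quote
        "unit_cost": unit_cost,
        # Margin is a share of price, so divide rather than mark up.
        "price": round(unit_cost * quantity / (1 - margin), 2),
        "sources": [r["job_id"] for r in similar],
    }


quote = draft_quote(EXPORT, "steel", "cnc", quantity=120, margin=0.2)
print(quote)
```

Returning the job IDs alongside the price gives the estimator something concrete to check.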

Making changes in Infor with Claude

Infor, which makes core software for manufacturers, is also releasing its own plugin. With the Infor connector in Claude for Manufacturing, teams can look up records. With Infor’s plugin, they can also make changes in Infor from Claude.

For example, if a steel shipment slips by two weeks, a buyer can ask Claude which customer orders are affected and how much steel other sites have. Once the buyer approves, Claude can release a purchase order to another supplier and reschedule the affected production in Infor. Claude’s access follows the buyer’s Infor permissions.
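
The steel example can be sketched as a read step followed by a gated write step. Everything here is hypothetical, including the records, function names, and permission string; none of it is Infor’s API.

```python
from datetime import date, timedelta


def assess_delay(arrival, delay_days, orders, other_site_stock):
    """Read step: find affected orders and the steel still uncovered."""
    new_arrival = arrival + timedelta(days=delay_days)
    # Assumption: every listed order depends on this shipment, so it is
    # affected if production starts before the steel now arrives.
    affected = [o for o in orders if o["start"] < new_arrival]
    needed = sum(o["tons"] for o in affected)
    available = sum(other_site_stock.values())
    return {
        "affected": [o["id"] for o in affected],
        "shortfall_tons": max(needed - available, 0),
    }


def release_purchase_order(tons, approved, permissions):
    """Write step: requires the buyer's approval and the buyer's access."""
    if not approved:
        raise PermissionError("buyer approval required")
    if "release_po" not in permissions:  # hypothetical permission name
        raise PermissionError("buyer lacks permission")
    return {"tons": tons, "status": "released"}


# Illustrative data only.
orders = [
    {"id": "SO-1", "start": date(2026, 12, 3), "tons": 4},
    {"id": "SO-2", "start": date(2026, 12, 10), "tons": 6},
    {"id": "SO-3", "start": date(2026, 12, 20), "tons": 5},
]
impact = assess_delay(date(2026, 12, 1), 14, orders, {"east": 3, "west": 2})
po = release_purchase_order(impact["shortfall_tons"], True, {"release_po"})
print(impact, po)
```

Splitting the two steps means the lookup can run freely, while nothing changes until both checks pass.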

Manufacturing teams stay in control

Skills are built to end with a user’s review, so an estimator checks and releases a quote, and a quality engineer verifies a fix for the corrective action report. To support that review, Claude can link figures and claims back to the underlying data and documents.
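
A minimal sketch of that review pattern, assuming each claim in a draft carries a pointer to its source, might look like this. The classes, the rule that blocks unsourced claims, and the record names are hypothetical rather than the plugin’s design.

```python
from dataclasses import dataclass, field
from typing import List, Optional


@dataclass
class Claim:
    text: str
    source: Optional[str] = None  # e.g. a record ID or file name


@dataclass
class Draft:
    claims: List[Claim] = field(default_factory=list)
    released_by: Optional[str] = None

    def unsourced(self):
        """Return the claims a reviewer can't trace to data or documents."""
        return [c.text for c in self.claims if not c.source]

    def release(self, reviewer):
        """Record the reviewer; assumption: unsourced claims block release."""
        if self.unsourced():
            raise ValueError(f"missing sources: {self.unsourced()}")
        self.released_by = reviewer


# Hypothetical draft with one claim that still needs a source.
draft = Draft([Claim("Unit cost is $25", "J-101"), Claim("Lead time is 3 weeks")])
gaps = draft.unsourced()
draft.claims[1].source = "supplier_email.pdf"
draft.release("estimator")
print(gaps, draft.released_by)
```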

Claude for Manufacturing doesn’t operate equipment. For that, Anthropic is developing the Model Hardware Standard, a research preview that gives programmable equipment a standard way to describe its measurements, settings, and safety limits.

How to get started

On Team or Enterprise plans, install the plugin and tell Claude, “Set us up.” Claude asks which systems the team uses, tests the connectors, and reports which skills can’t fully run yet.

To see the plugin at work, register for our technical webinar on November 17 at 11:00 a.m. ET. To talk through your company’s manufacturing systems, contact our sales team.
