Advancing Claude for Microsoft 365

  • Product: Claude Enterprise
  • Date: December 16, 2026
  • Reading time: 3 min

Claude for Outlook is now generally available on all paid plans, joining Claude for Excel, PowerPoint, and Word.

We've also redesigned redlining in Word and improved how Claude builds decks in PowerPoint.

New in Outlook, Word, and PowerPoint

Email and meetings in Outlook. Claude helps you catch up on unread email and draft replies. With this update, you can tell it when a draft doesn't match your writing style (for example, when it's too formal or too long) and save that feedback for future drafts. We've also added support for recurring meetings.

Redlining in Word. We wanted to make Claude's edits easier to follow, especially for legal teams working on contracts. Its tracked changes are now listed in one place for you to accept or reject. There's also an expanded sidebar that shows the edits next to your chat, in case you have questions about any of them.

Screenshot: Claude now lists all tracked changes in one place and shows edits in an expanded sidebar next to your chat. This screenshot was generated with demo information, for illustrative purposes only.
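
For a sense of what listing tracked changes in one place involves, here is a minimal sketch that collects insertions and deletions from the XML inside a .docx file, where Word stores them as `w:ins` and `w:del` elements. It illustrates the file format only and is not how the add-in is built. The `Change` type, the `list_changes` helper, and the sample clause are hypothetical.

```python
import xml.etree.ElementTree as ET
from dataclasses import dataclass

# WordprocessingML namespace, in ElementTree's {uri}tag form.
W = "{http://schemas.openxmlformats.org/wordprocessingml/2006/main}"


@dataclass(frozen=True)
class Change:
    """Hypothetical record for one row of a review list."""
    change_id: str
    kind: str
    author: str
    text: str


def list_changes(document_xml: str) -> list[Change]:
    """Hypothetical helper: return text insertions and deletions in document order."""
    changes = []
    for el in ET.fromstring(document_xml).iter():
        # Inserted text lives in w:t; deleted text lives in w:delText.
        if el.tag == W + "ins":
            kind, text_tag = "insert", W + "t"
        elif el.tag == W + "del":
            kind, text_tag = "delete", W + "delText"
        else:
            continue
        text = "".join(node.text or "" for node in el.iter(text_tag))
        # Skip revisions that carry no text, such as tracked paragraph marks.
        if text:
            changes.append(
                Change(el.get(W + "id", ""), kind, el.get(W + "author", ""), text)
            )
    return changes


# Made-up contract clause with one tracked replacement (30 becomes 45).
SAMPLE = """<w:document xmlns:w="http://schemas.openxmlformats.org/wordprocessingml/2006/main">
<w:body><w:p>
<w:r><w:t xml:space="preserve">Payment is due within </w:t></w:r>
<w:del w:id="1" w:author="Reviewer"><w:r><w:delText>30</w:delText></w:r></w:del>
<w:ins w:id="2" w:author="Reviewer"><w:r><w:t>45</w:t></w:r></w:ins>
<w:r><w:t xml:space="preserve"> days.</w:t></w:r>
</w:p></w:body></w:document>"""

for change in list_changes(SAMPLE):
    print(change.change_id, change.kind, change.author, change.text)
# 1 delete Reviewer 30
# 2 insert Reviewer 45
```

In this sample, one replacement is stored as two revisions, a deletion and an insertion, which is part of why a consolidated list is easier to review than marks scattered through a long contract.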

Deck building in PowerPoint. Claude is now better at following your company's templates and choosing charts that make sense for your data. It can also work on several slides at the same time, using the first one it builds as a style guide for the rest of the deck.
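
The ordering matters: if every slide were built independently, each could settle the choices a template leaves open in a different way. The sketch below shows the general pattern of building one slide first and then building the rest concurrently from its style. It is a toy model rather than Claude's implementation, and every name in it (`Style`, `Slide`, `build_slide`, `build_deck`, the palette, and the rule for picking an accent color) is hypothetical.

```python
from concurrent.futures import ThreadPoolExecutor
from dataclasses import dataclass, replace
from typing import Optional

# Hypothetical colors a slide builder may choose from.
PALETTE = ("navy", "teal", "amber")


@dataclass(frozen=True)
class Style:
    """Hypothetical style: the template fixes the font but may leave the accent open."""
    font: str
    accent: Optional[str] = None


@dataclass(frozen=True)
class Slide:
    """Hypothetical finished slide."""
    title: str
    style: Style


def build_slide(title: str, style: Style) -> Slide:
    # Stand-in for a per-slide judgment call, made only when the accent is still open.
    accent = style.accent or PALETTE[len(title) % len(PALETTE)]
    return Slide(title, replace(style, accent=accent))


def build_deck(titles: list[str], template: Style) -> list[Slide]:
    if not titles:
        return []
    # Step 1: build the first slide alone so it settles the open choices.
    first = build_slide(titles[0], template)
    # Step 2: build the rest concurrently from that style; map keeps input order.
    with ThreadPoolExecutor(max_workers=4) as pool:
        rest = list(pool.map(lambda title: build_slide(title, first.style), titles[1:]))
    return [first, *rest]


deck = build_deck(["Summary", "Revenue by region", "Risks"], Style(font="Arial"))
print([slide.style.accent for slide in deck])  # ['teal', 'teal', 'teal']
```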

Screenshot: Claude working on a PowerPoint deck (illustrative).

“In internal evals, the improvement of Claude for PowerPoint has been clear, with gains in visual craft as well as basic formatting. Our consultants see it too, reporting a notable improvement in understanding layout and slides that are closer to production-ready.”
Abhirath Sharma, Manager, TSG Product Management, Bain & Company

“At PwC, our teams are using Claude for PowerPoint within the Microsoft 365 tools they already rely on every day, raising the bar on how we turn complex analysis into clear, compelling stories for clients. Our people focus their effort where clients see significant value: testing the thinking, sharpening the insight and shaping the recommendation. Every deliverable still gets human review before it reaches a client. That’s how we scale AI with trust.”
Sanjay Subramanian, Anthropic Alliance Leader and Principal, PwC US

Controls for your security team

On Enterprise plans, your security team can review add-in sessions through the Compliance API or stream activity to your own OpenTelemetry collector. They can also encrypt add-in data with customer-managed keys. If you use Microsoft Purview, you can choose which sensitivity labels are off limits to Claude.
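
As a rough illustration of what a security team might do with streamed activity, the sketch below tallies spans that a collector has written out as OTLP JSON, one payload per line. The activity arrives as trace data, with each user turn producing a tree of spans. The `resourceSpans`, `scopeSpans`, and `spans` nesting comes from the OTLP format; the `your.attribute.key` placeholder, the helper functions, and the sample spans are the example's own, so use the actual attribute names in your own stream.

```python
import json
from collections import Counter
from typing import Iterable, Iterator


def span_attributes(line: str) -> Iterator[dict]:
    """Hypothetical helper: yield each span's string attributes as a flat dict."""
    payload = json.loads(line)
    # Activity is exported as OTLP trace data (spans).
    for resource in payload.get("resourceSpans", []):
        for scope in resource.get("scopeSpans", []):
            for span in scope.get("spans", []):
                yield {
                    attr["key"]: attr["value"]["stringValue"]
                    for attr in span.get("attributes", [])
                    if "stringValue" in attr.get("value", {})
                }


def count_by(lines: Iterable[str], key: str) -> Counter:
    """Hypothetical helper: count spans per attribute value, or as 'unknown' if absent."""
    return Counter(
        attrs.get(key, "unknown") for line in lines for attrs in span_attributes(line)
    )


def sample_line(*values: str) -> str:
    # Builds made-up spans; "your.attribute.key" is a placeholder.
    spans = [
        {"attributes": [{"key": "your.attribute.key", "value": {"stringValue": value}}]}
        for value in values
    ]
    return json.dumps({"resourceSpans": [{"scopeSpans": [{"spans": spans}]}]})


lines = [sample_line("value-a", "value-b"), sample_line("value-a")]
print(dict(count_by(lines, "your.attribute.key")))  # {'value-a': 2, 'value-b': 1}
```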

Getting started

Admins can install the add-ins from the Microsoft 365 admin center. There's one listing for Excel, PowerPoint, and Word, and another for Outlook. For help planning a rollout, talk to sales.

Customers who run Claude through Amazon Bedrock, Google Cloud Vertex AI, Microsoft Foundry, or their own gateway can now manage the add-ins from the Enterprise Admin Console (beta).
