Claude for Small Business launches new workflows, integrations, and training programs
We’re releasing new Claude for Small Business workflows and integrations to help owners run and grow their business. We're also kicking off the next leg of our Claude SMB tour, with free partner webinars and community-run workshops.
Claude for Small Business now includes 43 workflows and 27 new integrations with tools small businesses already use, including Shopify, Salesforce, TikTok, Atlassian, Zoom, Xero, Gusto, Square, Stripe, and Zapier. The new workflows extend Claude from running the back office to growing the business, and they arrive with a fall schedule of free in-person workshops and partner webinars for owners who want help getting started.
We launched Claude for Small Business in May as a set of connectors and ready-to-run workflows that put Claude inside the tools owners depend on. It has since been installed more than 900,000 times. Thank you to our original and continuing partners: Intuit QuickBooks, PayPal, HubSpot, Canva, Docusign, Google Workspace, and Microsoft 365.
On our spring Claude SMB Tour, more than 1,000 owners in 10 cities told us what they wanted Claude to take on next. About a third asked for help growing the business: generating leads, answering inbound inquiries, and writing proposals. Many also wanted day-to-day reporting handled for them. We built this new release around those requests.
The tour returns this fall with free workshops in 10 US cities. More than 150 organizations we've trained as Approved Claude SMB Trainers will run over 750 workshops in their own communities, and 14 integration partners are hosting free webinars about their connectors.
Here's what small business leaders shared with us during the first leg of our Claude SMB tour:
“What used to take me 120 hours now takes me five minutes. I have so much time on my hands that I can now spend more time with my family, do things I like, and pursue parts of my business that I’ve always neglected.” — Pedro Rubio, Founder and CEO, Blackfyre GovCon, Washington, D.C.
"I really see Claude as an equalizer for small businesses, where we can do stuff as big as a 100 person, 200 person firm now. At 40 people and scaling, that's how we get time back for our clients and culture." — Cara Roellgen, Director of Strategy and Innovation, KBSO Consulting, Carmel, Indiana
"At 6:00 am every morning, it goes and looks through our CRM, gets all of the to-do list items, prioritizes them, and sends out an email saying, here's what needs to be done today, here's the biggest priorities. We call it the daily briefing." — Garrett French, Owner, Driller Design Co., Tulsa, Oklahoma
"I made $20,000 in the last month and a half using Claude to do these professional proposals. I know that's getting the business, and it put money in my bank account. How about that?" — Dan Ninerell, Founder, Modern Classical Chefs, South Jersey, New Jersey
"We tell it [Claude] what the end goal is. It goes and tests, and 90% of the time it gets it right. We're a five-person company. I think we've done quite a bit with it." — Bill Hood, Co-Founder, TruckingMBA, Chattanooga, Tennessee
"The thing that makes it most beneficial to us are the integrations. We use Slack, and that's how we talk to it. It integrates with Intuit QuickBooks. It's pulling everything from everywhere instead of us having to find different pieces of information all over. It's all in one place." — Kati Jo Hodges, Director of Operations, Premier Geotech and Testing, Baton Rouge, Louisiana
A week with Claude for Small Business
Here’s a week in the life of a small business owner using Claude to run and grow their business, inspired by how owners use Claude today.
01 Install and onboard
Sunday, 8:00pm. Connect the tools you already use and pick your first task.
Ask “help me get set up” or type /smb-onboard
Claude for Small Business runs in Claude Cowork, the desktop app where Claude works directly with your files and connected tools. You install the plugin, ask Claude to “help me get set up” or run /smb-onboard, connect the tools you already use, and pick a task. The plugin can also set each workflow to run on a schedule you choose.
02 The weekly brief
Monday, 7:00am. Cash, sales, pipeline, and overdue invoices on one page.
Ask “give me my Monday brief” or type /monday-brief
Set it to “weekly” during setup and it runs at the same time every Monday, with the option to push to a standing dashboard via an artifact or website.
All 37 partner connectors are eligible: Airwallex, Apollo, Atlassian, Canva, Clay, Docusign, Emergent, Expensify, Gmail, Google Calendar, Google Drive, Gusto, HubSpot, Intuit Mailchimp, Intuit QuickBooks, Microsoft 365, monday.com, MYOB, NetSuite, Notion, PayPal, Ramp, RingCentral, Salesforce, Shopify, Slack, Square, Stripe, TikTok Ads, Trello, Wix, Xero, Zapier, Zoho Books, Zoho CRM, Zoho Desk, Zoom.
Upload a spreadsheet and Claude builds the brief and your reports from whatever you share.
Before you've opened a spreadsheet, it's all on one page: cash position, last week's sales against the week before, what moved in the pipeline, which invoices are overdue, and the three things that need you this week.
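To make the arithmetic behind a brief like this concrete, here's a minimal sketch of three of its parts: cash, week-over-week sales, and overdue invoices. It is an illustration, not how /monday-brief is built. The `Invoice` record, the `build_brief` function, the Monday-to-Sunday week, and all figures are hypothetical.

```python
from dataclasses import dataclass
from datetime import date, timedelta
from decimal import Decimal


@dataclass(frozen=True)
class Invoice:  # hypothetical record shape
    customer: str
    amount: Decimal
    due: date
    paid: bool


def build_brief(today, cash, sales, invoices):
    """Hypothetical helper. `sales` is a list of (date, amount) pairs."""
    # Assumption: weeks run Monday through Sunday.
    this_monday = today - timedelta(days=today.weekday())

    def week_total(start):
        end = start + timedelta(days=7)
        return sum((amt for day, amt in sales if start <= day < end), Decimal("0"))

    last = week_total(this_monday - timedelta(days=7))
    prior = week_total(this_monday - timedelta(days=14))
    # No percentage change when the earlier week had no sales.
    change = None if prior == 0 else (last - prior) / prior * 100
    # Unpaid and past due, largest first.
    overdue = sorted(
        (inv for inv in invoices if not inv.paid and inv.due < today),
        key=lambda inv: inv.amount,
        reverse=True,
    )
    return {"cash": cash, "last_week": last, "change_pct": change, "overdue": overdue}


# Made-up sample data.
brief = build_brief(
    today=date(2025, 9, 15),
    cash=Decimal("18250"),
    sales=[
        (date(2025, 9, 2), Decimal("4000")),
        (date(2025, 9, 9), Decimal("3000")),
        (date(2025, 9, 12), Decimal("1600")),
    ],
    invoices=[
        Invoice("Customer A", Decimal("750"), date(2025, 9, 1), paid=False),
        Invoice("Customer B", Decimal("1200"), date(2025, 9, 10), paid=False),
        Invoice("Customer C", Decimal("300"), date(2025, 9, 5), paid=True),
    ],
)
print(f"Sales {brief['last_week']} ({brief['change_pct']:+.1f}%)")  # Sales 4600 (+15.0%)
print([inv.customer for inv in brief["overdue"]])  # ['Customer B', 'Customer A']
```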
22% in-store margins, credited in part to tighter scheduling, ordering, and inventory reporting
6 cafés run from one consolidated view
03 Responding to inbound leads
Monday, 9:40pm. After-hours inquiries qualified, answered, and logged.
Ask “answer new leads as they come in” or type /speed-to-lead
A standing workflow, on the schedule you set.
15 connectors: Apollo, Clay, Emergent, Gmail, Google Calendar, HubSpot, Intuit Mailchimp, Microsoft 365, monday.com, Notion, RingCentral, Salesforce, Trello, Zoho CRM, Zoom.
Forward the inquiry to Claude, and it drafts a reply for you to send yourself and keeps your leads in a spreadsheet CRM.
A catering inquiry arrives after close through your website, email, or chat. Claude qualifies it, drafts a reply with two real openings from your calendar, and logs it to your CRM. If you've let this workflow run on its own, you see it Tuesday morning already booked; otherwise the reply is waiting for your OK.
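One step in that flow, picking two real openings from a calendar, can be sketched as a simple scan for free slots. This is an illustration rather than how /speed-to-lead works. The `next_openings` function, the 30-minute slots, the weekday 9:00 to 17:00 hours, and the sample calendar are all hypothetical.

```python
from datetime import datetime, time, timedelta


def next_openings(after, busy, count=2, length=timedelta(minutes=30),
                  opens=time(9), closes=time(17)):
    """Hypothetical helper. `busy` is a list of (start, end) datetimes."""
    found = []
    day = after.date()
    while len(found) < count:
        if day.weekday() < 5:  # assumption: Monday to Friday only
            start = datetime.combine(day, opens)
            end_of_day = datetime.combine(day, closes)
            while start + length <= end_of_day and len(found) < count:
                # Two intervals overlap when each starts before the other ends.
                clash = any(start < b_end and b_start < start + length
                            for b_start, b_end in busy)
                if start >= after and not clash:
                    found.append(start)
                start += length
        day += timedelta(days=1)
    return found


# Made-up example: an inquiry lands Monday at 9:40pm; Tuesday has two meetings.
inquiry = datetime(2025, 9, 15, 21, 40)
busy = [
    (datetime(2025, 9, 16, 9, 0), datetime(2025, 9, 16, 10, 30)),
    (datetime(2025, 9, 16, 11, 0), datetime(2025, 9, 16, 12, 0)),
]
slots = next_openings(inquiry, busy)
print([s.strftime("%m-%d %H:%M") for s in slots])  # ['09-16 10:30', '09-16 12:00']
```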
$60,000 in sales tied to the tool in its first four days
18% of online revenue newly attributed to in-person visits, two weeks into the pilot
04 Writing proposals
Wednesday. A voice memo becomes a priced, branded proposal.
Ask “turn this into a proposal” or type /proposal-builder
First: attach the memo, photos, or RFP, or pull a call transcript.
17 connectors: Apollo, Atlassian Confluence, Canva, Docusign, Google Drive, Microsoft 365, MYOB, NetSuite, Notion, PayPal, Intuit QuickBooks, Square, Stripe, Trello, Xero, Zoho Books, Zoom.
Upload the memo, photos, and a past proposal as your template, and Claude builds and prices from those. You send it for signature yourself.
You walk a job site and record a two-minute voice memo on the way back to your office. By the time you sit down, a branded proposal priced from your past jobs is waiting for your edits. Once you approve, it goes out for signature.
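One plausible way to price from past jobs is to take the median unit rate for each line item. The sketch below assumes that method; it is not necessarily what /proposal-builder does. The `price_scope` function, the item names, and the figures are hypothetical.

```python
from collections import defaultdict
from decimal import ROUND_HALF_UP, Decimal
from statistics import median


def price_scope(scope, past_jobs):
    """Hypothetical helper.

    scope: {item: quantity}; past_jobs: list of (item, quantity, price charged).
    """
    rates = defaultdict(list)
    for item, quantity, price in past_jobs:
        rates[item].append(price / quantity)  # unit rate on that job

    lines, needs_price = {}, []
    for item, quantity in scope.items():
        if item in rates:
            # Assumption: the median past rate is a fair starting price.
            amount = median(rates[item]) * quantity
            lines[item] = amount.quantize(Decimal("0.01"), rounding=ROUND_HALF_UP)
        else:
            needs_price.append(item)  # no history, so leave it for the owner
    return lines, needs_price


# Made-up job history and scope.
past_jobs = [
    ("painting_sqft", 800, Decimal("2400")),
    ("painting_sqft", 1000, Decimal("3500")),
    ("painting_sqft", 600, Decimal("2400")),
    ("trim_ft", 100, Decimal("500")),
    ("trim_ft", 200, Decimal("1200")),
]
lines, needs_price = price_scope(
    {"painting_sqft": 900, "trim_ft": 120, "cabinets": 1}, past_jobs
)
print(sum(lines.values()), needs_price)  # 3810.00 ['cabinets']
```

A median keeps one unusually cheap or expensive job from skewing the quote, and items with no history are surfaced instead of guessed.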
Weeks → minutes from scoping a deal to a statement of work out for signature
05 Unblocking marketing campaigns
Thursday. Next week's posts and review replies, ready for your OK.
Ask “plan next week's content” or type one of these commands:
/social-content-engine keeps the posting calendar full.
/marketing-monday runs on a weekly schedule for the numbers and reviews.
16 connectors: Apollo, Canva, Clay, Gmail, HubSpot, Intuit Mailchimp, monday.com, Notion, PayPal, Shopify, Square, Stripe, TikTok, Trello, Zoho CRM, Zoho Desk.
Claude drafts the calendar, captions, and design briefs, and builds your weekly page from exported sales and pasted reviews.
Next week's posts are drafted in your voice with on-brand graphics, cut into every format your channels need, and staged for your approval. Last week's sales by channel are on one page with your marketing results, and this week's new reviews have replies drafted and waiting for your OK.
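As a rough picture of putting sales by channel next to marketing results, here's a minimal sketch that totals an exported sales file and compares it with spend. It is not how /marketing-monday is built. The column names, the `by_channel` function, the assumption that each sale is already tagged with a channel, and the figures are hypothetical.

```python
import csv
import io
from collections import defaultdict
from decimal import Decimal


def by_channel(sales_csv, spend):
    """Hypothetical helper. Returns (channel, sales, sales per $1 spent) rows."""
    totals = defaultdict(Decimal)
    # Assumption: the export has "channel" and "amount" columns.
    for row in csv.DictReader(io.StringIO(sales_csv)):
        totals[row["channel"]] += Decimal(row["amount"])

    report = []
    for channel, sales in totals.items():
        cost = spend.get(channel)
        report.append((channel, sales, sales / cost if cost else None))
    return sorted(report, key=lambda r: r[1], reverse=True)  # biggest first


# Made-up export and marketing spend.
export = """channel,amount
social,420.00
email,300.00
social,180.00
in_store,950.00
"""
report = by_channel(export, {"social": Decimal("200"), "email": Decimal("50")})
for channel, sales, per_dollar in report:
    print(channel, sales, per_dollar)
```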
06 Closing the books
Month end. Reconciled accounts and a close packet for your accountant.
Ask “close September” or type /close-month
Ask “connect my POS” or type /build-connector
Ask “make this part of the close” or type /build-agent
14 connectors: Expensify, Google Drive, Gusto, MYOB, NetSuite, PayPal, Intuit QuickBooks, Ramp, Shopify, Square, Stripe, Xero, Zapier, Zoho Books.
Upload your bank and processor statements and Claude closes from those.
Claude reconciles your books against every place money moves: sales settlements, card spend, and payroll. It flags mismatches down to the transaction, writes a plain-English P&L, and creates a close packet for your accountant. If one account never reconciles cleanly because your POS has no connector, Claude reaches it through Zapier or builds a connector, and the adjustment your bookkeeper makes by hand becomes a saved step in next month's close.
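To show what flagging mismatches down to the transaction can look like, here's a minimal sketch that matches book entries to statement lines by a shared reference. It is an illustration, not how /close-month reconciles. The `reconcile` function, the assumption that both sides share a unique reference, and the figures are hypothetical.

```python
from decimal import Decimal


def reconcile(books, statement):
    """Hypothetical helper. Both inputs map reference -> signed amount."""
    flags = []
    # Assumption: each transaction has one unique reference on both sides.
    for ref in sorted(books.keys() | statement.keys()):
        in_books, on_statement = books.get(ref), statement.get(ref)
        if in_books == on_statement:
            continue  # matched, nothing to review
        if in_books is None:
            reason = "not in books"
        elif on_statement is None:
            reason = "not on statement"
        else:
            reason = "amount differs"
        # Difference is statement minus books; a missing side counts as zero.
        diff = (on_statement or Decimal("0")) - (in_books or Decimal("0"))
        flags.append((ref, reason, diff))
    return flags


# Made-up settlements (S), payroll (P), and card spend (C).
books = {"S-101": Decimal("1200.00"), "S-102": Decimal("845.50"),
         "P-900": Decimal("-5000.00")}
statement = {"S-101": Decimal("1200.00"), "S-102": Decimal("820.98"),
             "P-900": Decimal("-5000.00"), "C-310": Decimal("-64.20")}

flags = reconcile(books, statement)
for ref, reason, diff in flags:
    print(ref, reason, diff)
# C-310 not in books -64.20
# S-102 amount differs -24.52
```

The flagged differences add up to the gap between the two totals, so every dollar of the discrepancy traces back to a specific transaction.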
16 transactions isolated behind a $13,000 discrepancy
10 seconds for a monthly reporting task that used to take two hours
See the full list of workflows and integrations.
“With Shopify in Claude for Small Business, merchants run their store where they already plan the week—see live sales and inventory, get a reorder drafted before a bestseller sells out, and turn the product catalog into next week’s campaign. The repetitive work comes off their plate so they can focus on growing.”
“With Stripe in Claude for Small Business, we’re helping small business owners delegate more of the day-to-day financial work, from monitoring cash flow and following up on invoices to spotting new opportunities for growth, while staying in control of every decision.”
“Running a small business means constantly translating conversations into work: updating a CRM, starting a project, getting an invoice out the door. With Zoom and Bonsai in Claude for Small Business, Zoom captures what was said and Bonsai turns it into the work, ready for the owner's OK. Owners get the follow-through, not just a summary of the call.”
“If you're a small business owner, you know payroll and compliance have to be right every time, and getting there eats hours you'd rather spend on the business. Claude for Small Business now handles the prep with Gusto: confirms there's cash to cover the run, pulls the hours, flags anything off, and stages it. You still review and approve before any action is taken.”
“Small business owners wear every hat, and organizing the work is often the heaviest one. With Jira, Confluence, Loom, and Trello in Claude for Small Business, that weight lifts: Claude and the Atlassian connector plan the week, track the campaign, and turn the tasks owners repeat into workflows they don't have to rebuild. Those are hours they'd rather spend with their customers.”

“TikTok has always been a place where businesses of any size can turn creativity and discovery into real growth. With TikTok business tools integrated into Claude for Small Business, an owner can go from an idea to a live TikTok campaign in one conversation, understand what their campaign returned, and know where and how to lean in next.”
“Xero is focused on bringing trusted financial data to small businesses and their accountants wherever they work. With Xero in Claude for Small Business, owners have a real-time source of truth on their numbers right in the conversation, so they can make better-informed decisions and have deeper conversations with their advisors.”
“Small businesses don't need more tools, they need more time, more leads, and more confidence that the work is moving the needle. With HubSpot in Claude for Small Business, every new lead gets answered, followed up, and logged to the CRM, so owners can focus on their customers instead of their operations.”
“The hard part of outbound for a small business is knowing who to contact and why they'd care. Clay does that homework inside Claude for Small Business: finds the prospects, scores them against your best customers, and tells you what to lead with. The owner decides who hears from them.”
“Small businesses often struggle to compete with larger enterprises that have massive technical teams. With Zapier in Claude for Small Business, we’re helping them even the odds: owners can connect the apps they already use, including ones without a native connector, and put those workflows to work.”
“Receipts, reimbursements, and the card statement are where a small business's books fall apart. Expensify in Claude for Small Business codes and matches transactions the moment they hit, catches anything outside policy before it becomes a problem, and hands you books that are ready to close at month-end. Business finance is becoming a conversation, not a spreadsheet. This is what that looks like.”

“Many small businesses already run sales, finance, and support on Zoho. With Zoho CRM, Zoho Books, and Zoho Desk in Claude for Small Business, an owner can ask one question and get an answer that draws on all three: which deals are stalling, which invoices are overdue, which tickets need a reply today. That means more time for serving customers and building the business they envision.”
“Post-meeting action items, identifying leads to call, what the month-end close turned up: Claude helps teams set their tasks and priorities, but then someone actually needs to go ahead and make them happen. The monday.com connector in Claude for Small Business places each of these items on your board with all the context, assigns the right owner, and keeps track of progress so the entire team can ensure its goals are being met.”
“Small businesses run on conversations, and every call, text and chat carries context an owner doesn't have time to go back and find. RingCentral with Claude for Small Business changes that. We're making your conversation data accessible and actionable where you already work, turning interaction context into next steps: the after-hours voicemail or chat message becomes a qualified lead with a reply drafted by morning, and the customer's full history is on screen before the renewal call. Every RingCentral customer gets that.”
“Lead generation, outreach, and pipeline used to take an entire go-to-market team. Now, business owners can describe who they sell to once, and Apollo's GTM engine inside Claude for Small Business builds the ranked prospect list, drafts outreach for their approval, and keeps the pipeline full, all in one conversation.”
“Small businesses need AI that turns intent into action. That's why we're bringing Wix's website builder and business platform into Claude for Small Business, so users can build their website and manage their business, all directly where they're already working.”
“With Airwallex now integrated in Claude for Small Business, simple prompts are all it takes for an owner to accept payments, convert currencies to pay global suppliers, manage their cash flow, and a lot more.”

“Every business owner needs confidence in the numbers they're working from, whether they're checking cash flow, preparing for tax time or planning for growth. MYOB in Claude for Small Business helps ensure the insights and actions businesses receive are grounded in the financial and operational records they already rely on every day. The result is AI that can provide more relevant guidance and practical support for Australian and New Zealand businesses.”
Built for trust
Half the owners we surveyed on the spring tour named data security as their biggest hesitation about using AI. Here's how the controls work:
- By default, you decide what runs, and when. Every workflow starts in approval mode. Claude drafts the work and stages it, then waits for your OK. Once you’re comfortable with a workflow, you can let it run on its own. You make that choice one workflow at a time and can switch it back whenever you want.
- Some workflows stop short of the last step. For instance, Claude stages payroll in Gusto for you to submit.
- Your existing software permissions hold. If an employee can’t see something in Intuit QuickBooks or Google Drive today, they can’t see it through Claude.
- By default, we don’t train on your business data on Team and Enterprise plans.
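The approval, staging, and permission rules above can be pictured as a short decision order. This is a minimal sketch of the logic as described, not the product's implementation. The `Workflow` and `Mode` types, the `decide` function, the permission names, and the order of checks are hypothetical.

```python
from dataclasses import dataclass
from enum import Enum


class Mode(Enum):  # hypothetical names for the two settings
    APPROVAL = "approval"
    AUTO = "auto"


@dataclass
class Workflow:  # hypothetical record shape
    name: str
    needs: frozenset            # permissions required in the connected tools
    mode: Mode = Mode.APPROVAL  # every workflow starts in approval mode
    stage_only: bool = False    # stops short of the last step


def decide(workflow, user_permissions):
    # Existing permissions hold: no access in the tool, no access via Claude.
    if not workflow.needs <= user_permissions:
        return "blocked"
    # Assumption: stage-only workflows stay staged regardless of mode.
    if workflow.stage_only:
        return "staged for you to submit"
    if workflow.mode is Mode.APPROVAL:
        return "waiting for your OK"
    return "runs on its own"


owner = {"crm:write", "payroll:write"}
leads = Workflow("leads", frozenset({"crm:write"}))
payroll = Workflow("payroll", frozenset({"payroll:write"}), stage_only=True)

print(decide(leads, owner))            # waiting for your OK
leads.mode = Mode.AUTO                 # changed for this workflow only
print(decide(leads, owner))            # runs on its own
print(decide(payroll, owner))          # staged for you to submit
print(decide(payroll, {"crm:write"}))  # blocked
```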
Full details are in our Trust Center.
New opportunities for training and enablement
Starting this week, the Claude SMB Tour is back with our partner Tenex, running free half-day workshops in Boston, Pittsburgh, Detroit, Minneapolis, Phoenix, Memphis, Savannah, Bentonville, Tampa, and Raleigh. Learn more and register for a workshop here.
"Lucky to be able to be sitting in that room. The most invested hours of my time that I have had in the last couple of years." — Paola Alvarado, President, CORE Boiler & Mechanical Services, Prairieville, Louisiana
We have also begun identifying SMB-focused consulting partners and system integrators in our Claude Partner Network, starting with A.team, AnswerRocket, Bold Tech, Caylent, First Line Software, Grid Dynamics, LightCI, Loka, Praecipio, Rosetree Solutions, and The Agile Monkeys. We plan to add more.
In the coming weeks, we’ll announce community-run Claude workshops hosted by Approved Claude SMB Trainers, who were trained at dedicated “Train the Trainer” events hosted by Tenex and Anthropic in San Francisco and New York City this summer.
This fall, the companies behind our integrations will also teach small business owners how to use Claude with the tools they already run on. In the Claude for Small Business partner webinar series, 14 technology partners will each host a free, live webinar on their connector from late September through November. Each session covers what the connector can do inside Claude, how your data moves between the tool and Claude, and a workflow you'll run live before the session ends.
Register here: Notion (Sept. 25), RingCentral (Oct. 1), Zoom (Oct. 8), monday.com (Oct. 12), Expensify (Oct. 13), Apollo (Oct. 15), HubSpot (Oct. 20), Gusto (Oct. 21), Zapier (Oct. 22), Xero (Oct. 27), Clay (Oct. 28), TikTok (Oct. 29), Alignable (Nov. 5), and Atlassian (Nov. 17). We'll add more here in the coming weeks.
Partnering with the community
We believe AI adoption among small businesses could have significant public benefit through economic growth and employment. That’s why our Beneficial Deployments team works with organizations that support small business owners and entrepreneurs.
We're partnering with Goldman Sachs 10,000 Small Businesses, the widely recognized leader in practical education for small business owners, which has helped more than 19,000 entrepreneurs across the United States grow their businesses and create jobs. Together, we're creating a new learning series on applied AI for small businesses. Globally, we're a founding partner of IncuVersity, a new program from The DO that aims to help 20,000 early-career entrepreneurs build businesses with Claude over the coming years. And we are partnering with Echoing Green, which backs early-stage social entrepreneurs around the world, as it incorporates Claude into its new AI-focused programming.
Getting started
Install Claude for Small Business, say “set me up,” and connect a tool or two. It’s available on every paid Claude plan, and we recommend the Team plan for businesses with more than one person. A step-by-step install guide and a list of workflows are on Claude Academy.