Claude for Teachers, now available for U.S. K-12 schools and districts

Starting today, Claude for Teachers is available for U.S. K-12 schools and districts as a free Enterprise offering. This includes premium Claude capabilities like teaching skills grounded in learning science and a direct connection to academic standards in all 50 states. Claude for Teachers is free for qualifying organizations through July 30, 2028.

  • Product: Claude apps
  • Date: August 28, 2026
  • Reading time: 5 min

In July, we introduced Claude for Teachers, which gave verified U.S. K-12 educators free access to premium Claude capabilities. These include teaching skills grounded in learning science and a direct connection to academic standards in all 50 states, with high-quality curricula mapped to them.

Starting today, Claude for Teachers is available to schools and districts as a free Enterprise offering. School and district leaders can now bring educators and staff into one centrally managed organization under a single set of K-12 Terms, with enterprise features like single sign-on, role-based access controls, and domain claiming.

How it works

A school or district administrator gets verified, accepts the K-12 Terms and student data privacy agreement, and connects the organization's email domain and single sign-on. From there:

  • Educators and school staff get free access to Claude for Teachers. This includes Claude capabilities for K-12 educators like teaching skills, state standards and the high-quality curricula mapped to them, and connections to the K-12 tools teachers already use.
  • Usage limits match those of individual Claude for Teachers accounts, at no cost. Overage billing is off unless administrators opt in.
  • School or district administrators manage the accounts. Qualified schools and districts receive our suite of Enterprise features, like role-based access control and single sign-on. Admins add and remove staff, set policies, and see adoption across schools.
  • Through domain capture, teachers who already verified on the school or district's domain move into the centrally managed account. ‍
  • The school or district holds the terms and privacy agreement. Anthropic provides school- and district-level K-12 Terms and a Data Processing Agreement, so one set of FERPA-aligned commitments applies across your entire organization. Claude for Teachers data is not used for model training, and student information is protected by our K-12 Data Processing Agreement. You can read more about K-12 privacy in Claude for Teachers here.
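
For district IT teams, the setup steps, the overage billing default, and domain capture can be pictured as a small model. This is a rough sketch, not Claude's API or its actual provisioning logic: every class, field, method, and email domain in it is hypothetical.

```python
from dataclasses import dataclass, field
from typing import List, Optional


@dataclass
class TeacherAccount:
    """Hypothetical individual educator account."""
    email: str
    verified: bool
    managed_by: Optional[str] = None  # None means individually managed


@dataclass
class District:
    """Hypothetical centrally managed organization."""
    name: str
    admin_verified: bool = False
    terms_accepted: bool = False   # K-12 Terms and privacy agreement
    domain: Optional[str] = None   # connected email domain
    sso_connected: bool = False
    overage_billing: bool = False  # off unless an administrator opts in
    members: List[TeacherAccount] = field(default_factory=list)

    def setup_complete(self) -> bool:
        """True once every administrator setup step is done."""
        return (self.admin_verified and self.terms_accepted
                and self.domain is not None and self.sso_connected)

    def capture_domain(self, accounts: List[TeacherAccount]) -> List[str]:
        """Move verified accounts on this domain into the district."""
        if not self.setup_complete():
            raise RuntimeError("administrator setup is incomplete")
        moved = []
        for account in accounts:
            email_domain = account.email.rsplit("@", 1)[-1]
            if (account.verified and account.managed_by is None
                    and email_domain == self.domain):
                account.managed_by = self.name
                self.members.append(account)
                moved.append(account.email)
        return moved


# Hypothetical district and accounts, for illustration only.
district = District("Example District", admin_verified=True,
                    terms_accepted=True, domain="example.org",
                    sso_connected=True)
accounts = [
    TeacherAccount("ana@example.org", verified=True),
    TeacherAccount("ben@example.org", verified=False),
    TeacherAccount("cam@example.com", verified=True),
]
print(district.capture_domain(accounts))  # ['ana@example.org']
```

In this sketch, only the teacher who is both verified and on the district's domain moves into the centrally managed account; the other two accounts are left as they were.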

New for back-to-school

We’re also adding new and improved resources for educators heading back to school, including:

  • Two new teaching skills, co-developed with Learning Commons.
    • Lesson preparation: Claude helps you plan for the key moments of an upcoming lesson, so you're prepared and confident.
    • Check for understanding: Claude helps you build short, standards-aligned checks that surface what students are thinking, so you know what to teach next. Available for math at launch.
  • Improvements across existing skills. We’ve made accessibility upgrades to student-facing materials and incorporated a lesson preparation step into our lesson planning skill.
  • Updated Claude for K-12 Academy. Free AI fluency content, including courses, guides, and classroom workflows, for K-12 teachers, coaches, and district teams.

This launch is part of Anthropic's broader efforts in education, which focus on supporting teachers and improving learning outcomes for students. Through our Beneficial Deployments mission, we continue to publish teaching skills as public goods for the community of developers building for teachers. This fall, we are also piloting an evaluation of Claude for Teachers in the Detroit Public Schools Community District, working closely with teachers to study its impact on educator wellbeing and practice.

Getting started

U.S. K-12 school and district leaders can verify their school or district and get started today. Claude for Teachers is free for qualifying organizations through July 30, 2028.
