Claude for the legal industry

Update: Claude for Legal now includes ready-to-use artifacts for legal work.

Earlier this year we released our first legal plugin, and in the months since, legal professionals have become the most engaged Claude Cowork users of any knowledge-work function. We’re now building on that with a much larger set of tools.

Legal work runs on a specific technology stack: contract lifecycle systems, research platforms, document management, e-discovery, data rooms, firm-specific precedents, and much more. Claude now connects to that stack through a few key building blocks. First, MCP connectors bring your legal work (the documents, communications, and records tied to specific matters) into Claude. Second, practice-area plugins package the tasks that lawyers run most often. Finally, because both are built on open protocols, firms and in-house teams can customize Claude to match the way they actually practice.
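
For builders curious about what a connector does under the hood, here is a minimal sketch. MCP exchanges JSON-RPC 2.0 messages, and a client invokes a tool with a tools/call request. The tool name list_matter_documents, the matter IDs, and the records are all hypothetical, and a real server would typically use an MCP SDK and also handle initialization, tool discovery, and authentication.

```python
import json

# Assumption: hypothetical in-memory records standing in for a document system.
DOCUMENTS = [
    {"matter": "M-001", "title": "Mutual NDA"},
    {"matter": "M-001", "title": "Master Services Agreement"},
    {"matter": "M-002", "title": "Office Lease"},
]


def handle(raw: str) -> str:
    """Answer one JSON-RPC request and return the serialized response."""
    request = json.loads(raw)
    if request["method"] != "tools/call":
        body = {"error": {"code": -32601, "message": "Method not found"}}
    elif request["params"]["name"] != "list_matter_documents":  # hypothetical tool
        body = {"error": {"code": -32602, "message": "Unknown tool"}}
    else:
        matter = request["params"]["arguments"]["matter"]
        titles = [d["title"] for d in DOCUMENTS if d["matter"] == matter]
        # Tool results come back as a list of content items; here, one text item.
        body = {"result": {"content": [{"type": "text", "text": "\n".join(titles)}]}}
    return json.dumps({"jsonrpc": "2.0", "id": request["id"], **body})


call = json.dumps({
    "jsonrpc": "2.0",
    "id": 1,
    "method": "tools/call",
    "params": {"name": "list_matter_documents", "arguments": {"matter": "M-001"}},
})
print(handle(call))
```

In this shape the records stay in the source system, and only the result of each call is sent back.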

Today we’re introducing 20+ new MCP connectors that link Claude to the software the legal industry already relies on, and 12 new plugins tailored to specific legal work and practice areas. We're also partnering with the Free Law Project, the Justice Technology Association, and others working to put legal help within reach of people who can’t currently access it.

Claude meets legal teams where they are, working directly inside Microsoft Word, Outlook, Excel, and PowerPoint while carrying context across all four apps. A redline finished in Word doesn’t need to be re-explained when it becomes a cover note in Outlook, a closing checklist in Excel, or a board summary in PowerPoint.

In Word, Claude skills (reusable instructions that encode a team's playbooks and standards) handle drafting, redlining, and clause-by-clause comparisons against those playbooks, tracking every change and explaining the reasoning behind it. They also take on the rote work between turns of a draft: scrubbing internal comments before it goes to the counterparty, running a final formatting check on an execution copy, and pulling fallback language from approved playbooks.
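
To make the clause-by-clause idea concrete, here is a rough sketch that accepts preferred or fallback wording and otherwise proposes a word-level redline. The playbook layout, the clause text, and the redline markers are hypothetical, and exact string matching is a simple stand-in for the language understanding Claude brings to the real task.

```python
import difflib

# Assumption: a hypothetical playbook with one preferred and one fallback wording.
PLAYBOOK = {
    "payment": {
        "preferred": "Payment is due within 30 days.",
        "fallback": "Payment is due within 45 days.",
    },
}


def redline(draft: str, standard: str) -> str:
    """Mark deletions as [-...-] and insertions as {+...+}, word by word."""
    old, new = draft.split(), standard.split()
    out = []
    for op, i1, i2, j1, j2 in difflib.SequenceMatcher(None, old, new).get_opcodes():
        if op == "equal":
            out.extend(old[i1:i2])
            continue
        if i1 < i2:
            out.append("[-" + " ".join(old[i1:i2]) + "-]")
        if j1 < j2:
            out.append("{+" + " ".join(new[j1:j2]) + "+}")
    return " ".join(out)


def review(clause: str, draft: str) -> str:
    """Accept approved wording; otherwise redline toward the preferred text."""
    position = PLAYBOOK[clause]
    if draft == position["preferred"]:
        return "accept"
    if draft == position["fallback"]:
        return "accept fallback"
    return redline(draft, position["preferred"])


print(review("payment", "Payment is due within 90 days."))
# Payment is due within [-90-] {+30+} days.
```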

In Outlook, Claude triages incoming matter work: flagging contract requests, drafting responses and cover notes, and scheduling follow-ups so nothing piles up.

In Claude Cowork, the same connectors and plugins are available for work that spans many documents: triaging a batch of contracts, clearing a product feature for launch, and drafting a note on regulatory developments for the board. Scheduled tasks can automate recurring work such as weekly regulatory update sweeps or intake triage.

And with Projects, matter teams get a persistent workspace where precedents and prior drafts are retained across every conversation.

New MCP connectors let Claude interact with the systems that legal teams already rely on.

Contract lifecycle and drafting:

  • Definely, which gives live, deterministic access to contract structure for review: resolve definitions, validate cross-references, map dependencies, and run structural diffs to see how edits propagate across an agreement;‍
  • Docusign, which connects Claude to your agreement data so you can quickly surface key terms like renewal dates and obligations, and orchestrate agreement workflows across the contract lifecycle, from drafting through signature and post signature management;
  • Ironclad, which lets Claude access your contract repository and workflows and ask questions about contracts in plain language, with results automatically scoped to each user's permissions.
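
Validating cross-references and tracing how an edit propagates can both be framed as questions about a graph of section references. The sketch below illustrates that idea and is not Definely's implementation. It assumes one numbered section per line and references written as "Section N.N"; the sample contract and function names are hypothetical.

```python
import re

# Assumption: each line starts with a section number, and references read "Section N.N".
HEADING = re.compile(r"(\d+(?:\.\d+)*)\.?\s+(.*)")
REFERENCE = re.compile(r"Section (\d+(?:\.\d+)*)")


def reference_map(text: str) -> dict:
    """Map each section number to the set of sections it cites."""
    refs = {}
    for line in text.splitlines():
        match = HEADING.match(line)
        if match:
            refs[match.group(1)] = set(REFERENCE.findall(match.group(2)))
    return refs


def broken_references(refs: dict) -> list:
    """Return (source, target) pairs whose target section does not exist."""
    return sorted(
        (src, dst) for src, targets in refs.items() for dst in targets if dst not in refs
    )


def affected_by(refs: dict, edited: str) -> set:
    """Find every section that cites the edited one, directly or indirectly."""
    affected, stack = set(), [edited]
    while stack:
        current = stack.pop()
        for src, targets in refs.items():
            if current in targets and src not in affected:
                affected.add(src)
                stack.append(src)
    affected.discard(edited)  # a circular reference should not report the edit itself
    return affected


# Hypothetical contract text.
CONTRACT = """1.1 Fees are the amounts described in Section 2.1.
2.1 The customer pays the amounts in the order form.
3.1 Unpaid amounts under Section 1.1 accrue interest as set out in Section 4.2."""

refs = reference_map(CONTRACT)
print(broken_references(refs))           # [('3.1', '4.2')]
print(sorted(affected_by(refs, "2.1")))  # ['1.1', '3.1']
```

Section 3.1 never cites 2.1 directly, but it is flagged because it depends on 1.1, which does.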

Deal rooms and transaction documents:

  • Box, which connects Claude to content stored in Box to search and access files, query documents, create or update content, and extract metadata fields, while enforcing existing Box security and access policies;
  • Datasite, which connects Claude to your Datasite virtual data room (the secure workspace where thousands of M&A deals are facilitated annually) to set up folder structures, invite users, search documents, track buyer Q&A, and audit data room readiness.

Document management:

  • iManage, a knowledge work platform that gives Claude permission-bound, auditable access to governed iManage content, including matter history, documents, and institutional knowledge, eliminating the need for bulk exports or custom integrations;
  • NetDocuments, which lets Claude search and retrieve documents from your NetDocuments repository and draft new documents based on your precedents, with full respect for your organization's permissions and governance policies.
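
Several of these connectors describe access as permission-bound, and iManage also describes it as auditable. One common way to get both properties, shown here as a minimal sketch and not as any vendor's design, is to filter by the user's entitlements before searching and to log every request. The users, matters, documents, and log format are hypothetical.

```python
# Assumption: hypothetical entitlements mapping each user to the matters they may see.
ENTITLEMENTS = {"alice": {"M-001"}, "bob": {"M-001", "M-002"}}

# Hypothetical repository contents.
REPOSITORY = [
    {"id": "D1", "matter": "M-001", "text": "Indemnity cap equals fees paid."},
    {"id": "D2", "matter": "M-002", "text": "Indemnity is uncapped."},
]

AUDIT_LOG = []


def search(user: str, query: str) -> list:
    """Return IDs of matching documents in matters the user is entitled to see."""
    allowed = ENTITLEMENTS.get(user, set())  # unknown users see nothing
    visible = [doc for doc in REPOSITORY if doc["matter"] in allowed]
    hits = [doc["id"] for doc in visible if query.lower() in doc["text"].lower()]
    AUDIT_LOG.append({"user": user, "query": query, "returned": hits})
    return hits


print(search("alice", "indemnity"))  # ['D1']
print(search("bob", "indemnity"))    # ['D1', 'D2']
```

Filtering first means restricted text never enters the result set, so it cannot surface in an answer built from those results.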

Expert networks and skills:

  • Lawve AI, which offers a curated library of legal AI skills written by practicing lawyers, in-house counsel, and legal technologists, searchable from inside Claude;
  • The L Suite, which offers two MCP connectors from its leading in-house counsel community: (1) Lloyd, which lets members of The L Suite connect Claude with the Braintrust member platform; and (2) TopCounsel, which helps any in-house counsel find the right outside counsel for a specific matter based on The L Suite's proprietary dataset and ranking algorithm.

E-discovery and review:

  • Consilio, which puts a client’s own live matters and Consilio’s Aurora Legal AI at Claude's fingertips, with every response scoped to what the user is already entitled to see;
  • Everlaw, a litigation platform that lets Claude search, organize, and retrieve documents from Everlaw projects using metadata, keywords, and document types, with direct review links;
  • Relativity, which lets Claude stand up matters, shape workspace schema, govern access, and analyze usage in its AI platform for legal data intelligence, RelativityOne.

Fiduciary-grade workflows:

  • Thomson Reuters, which connects Claude to CoCounsel Legal, a fiduciary-grade system for end-to-end drafting, research, review, and validation across all major practice areas. CoCounsel Legal serves as an AI assistant for high-stakes legal work, with transparent and verifiable outputs grounded in Westlaw primary law, Practical Law guidance, KeyCite, and your own documents.

Legal research and case law:

  • Legal Data Hunter, which gives Claude access to the world's fastest-growing legal corpus: 31M+ documents from 160+ jurisdictions, including EU consolidated law, case law from supreme and constitutional courts, and official doctrine;
  • Midpage, which connects Claude to a database of case law for complex legal research, opinion review, and work product, with everything hyperlinked to real sources for easy verification;
  • Trellis, which gives Claude direct access to the largest state trial-court dataset in the US, including dockets, rulings, verdicts, and filings, for judge and opposing-counsel analytics and motion drafting.

Legal AI assistants:

  • Harvey, which brings Harvey's legal intelligence into Claude, supporting general legal inquiries, analysis over Vault projects, and research questions for select knowledge sources;
  • Solve Intelligence, which connects Claude to patent and non-patent literature, legal texts, SEP technical standards, and the open web for prior-art search, claim mapping, and patent drafting.

Public service:

  • BoardWise, which guides licensed professionals facing state board matters, helping them understand deadlines, navigate their situation, and draft structured response letters tailored to their jurisdiction;
  • Courtroom5, which provides legal guidance to the roughly 80% of civil litigants who appear in court without an attorney, with jurisdiction-aware case intake, deadline calculation, and next-step guidance across all 50 states;
  • Descrybe, which gives Claude legal-research tools for working with primary law: search cases by concept or citation, check treatment status, find citing authorities, and verify quoted language;
  • Free Law Project, which connects Claude to CourtListener's millions of US court opinions, PACER dockets, judge profiles, oral arguments, and citation data.
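
Verifying quoted language is one of the more mechanical checks in this list. Here is a small sketch of one way to do it, not Descrybe's method: normalize quote marks and whitespace, split the quotation at ellipses, and require each fragment to appear in the source in order. The opinion text is invented for illustration, and bracketed alterations such as "[t]he" are not handled.

```python
import re

# Map curly quote marks to their straight equivalents.
QUOTES = str.maketrans({"\u2018": "'", "\u2019": "'", "\u201c": '"', "\u201d": '"'})
# Assumption: omissions are marked as ". . .", "...", or the single ellipsis character.
ELLIPSIS = re.compile(r"\s*(?:\. \. \.|\.\.\.|\u2026)\s*")


def normalize(text: str) -> str:
    """Straighten quote marks and collapse runs of whitespace."""
    return " ".join(text.translate(QUOTES).split())


def quote_appears(quote: str, source: str) -> bool:
    """Check that every fragment of the quote occurs in the source, in order."""
    haystack, position = normalize(source), 0
    for fragment in ELLIPSIS.split(normalize(quote)):
        if not fragment:
            continue
        found = haystack.find(fragment, position)
        if found < 0:
            return False
        position = found + len(fragment)  # the next fragment must come later
    return True


# Hypothetical opinion text, not a real case.
OPINION = "The agreement\u2019s terms, read as a whole,\nare not ambiguous."

print(quote_appears("The agreement's terms . . . are not ambiguous.", OPINION))  # True
print(quote_appears("The agreement's terms . . . are ambiguous.", OPINION))      # False
```

A match confirms only that the words are there; whether an ellipsis changes their meaning still needs a reader's judgment.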

Practice-area plugins

Legal work looks different depending on the seat you're in. We're releasing 12 practice-area plugins (download them from the Legal Marketplace), each built around a specific legal role. Every plugin starts with a short setup interview that learns your practice (your playbook, escalation chain, risk calibration, and house style) so that Claude’s answers are tailored to your team rather than generic. The plugins are:

  • Commercial Legal reviews vendor agreements and NDAs against your playbooks and routes escalations with a plain-language summary for business stakeholders.
  • Corporate Legal handles M&A: diligence across the data room, disclosure schedules, board consents, and the closing checklist. It can be configured for board work, public-company governance, or entity compliance.
  • Employment Legal covers hires, terminations, worker classification, leave deadlines, and investigations, and drafts policies with state-specific rules built in.
  • Privacy Legal reviews DPAs against your playbook, triages PIAs and DPIAs, prepares DSAR responses within statutory timelines, and flags gaps between written policy and actual practice.
  • Product Legal runs launch reviews against your internal framework, checks marketing claims for substantiation, and answers risk questions from teams across the business.
  • Regulatory Legal monitors regulatory developments, filters them to your materiality threshold, compares new rules against your policy library, and tracks gaps and comment deadlines.
  • AI Governance Legal triages AI use cases against your governance tiers, runs impact assessments, reviews vendor AI terms, and can draft a starting AI policy.
  • IP Legal conducts trademark clearance and freedom-to-operate triage, drafts and responds to cease-and-desist letters, handles DMCA takedowns and open-source compliance, and screens invention disclosures.
  • Litigation Legal manages matter intake and portfolio tracking, legal holds, demand letters, subpoena triage, chronologies, deposition preparation, privilege logs, and brief drafting.
  • Law Student provides Socratic drilling, case briefs, IRAC grading, and bar preparation with jurisdiction-specific distinctions.
  • Legal Clinic manages client intake, deadline tracking, case memos, and the supervisor review queue.
  • Legal Builder Hub finds and installs community-built legal skills from public registries, running a security review, license check, and freshness check on every install and update.
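
As one example of how a plugin's steps fit together, the Regulatory Legal flow (filter by materiality, compare against the policy library, track gaps and comment deadlines) might look roughly like this. It is a sketch under simple assumptions, not the plugin's actual logic: the 1 to 5 materiality score, the topic labels, and the sample items are hypothetical, and matching on topic stands in for reading the rules themselves.

```python
from dataclasses import dataclass
from datetime import date
from typing import Optional


@dataclass(frozen=True)
class Development:
    title: str
    topic: str
    materiality: int  # assumption: hypothetical score from 1 (low) to 5 (high)
    comment_deadline: Optional[date] = None


def sweep(developments, policy_topics, threshold, today):
    """Keep material items, flag policy gaps, and sort by comment deadline."""
    material = [d for d in developments if d.materiality >= threshold]
    # Items without a deadline sort last.
    material.sort(key=lambda d: d.comment_deadline or date.max)
    return [
        {
            "title": d.title,
            "gap": d.topic not in policy_topics,
            "days_left": (d.comment_deadline - today).days if d.comment_deadline else None,
        }
        for d in material
    ]


# Hypothetical inputs.
ITEMS = [
    Development("Retention guidance", "retention", 4),
    Development("Biometrics proposal", "biometrics", 5, date(2026, 6, 15)),
    Development("Form update", "filings", 1, date(2026, 6, 5)),
]

for row in sweep(ITEMS, {"retention"}, threshold=3, today=date(2026, 6, 1)):
    print(row)
```

The threshold and the policy library are inputs, so the same flow can produce different reports for different teams.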

Each plugin can be installed in Cowork or Claude Code with a click and produces outputs that match institutional drafting standards. A subset of them (Commercial Legal, Corporate Legal, Litigation Legal, and Product Legal) is also available as cookbooks that can be deployed as Managed Agents on the Claude Platform for programmatic use. Teams can layer on their own precedents and playbooks to customize the skills.

Every legal organization works differently, and no single set of plugins can cover every practice. The plugin and skill ecosystem is built on open protocols, and early contributors including Box, Legal Quants, Lawve AI, and Thomson Reuters have already shipped skills, plugins, and style conventions of their own. Any partner can submit connectors and skills through the Directory.

Legal services are out of reach for many people and small businesses, and the gap is widening. We’re working with the Free Law Project, the Justice Technology Association, and other legal aid and public service organizations to help make legal services more affordable and available.

Qualifying legal aid clinics, public defenders, and nonprofit legal services organizations can get significantly discounted pricing through the Claude for Nonprofits program. Free and low-cost tools from BoardWise, Courtroom5, Descrybe, and the Free Law Project are also available to Claude users via MCP connectors.

“Most people don't know they have legal rights until it's too late to use them. Claude can now meet them where they are, in the moment they're scared and searching for answers.” - Sonja Ebron, CEO & Co-Founder, Courtroom5

Firms and in-house teams have moved from testing Claude to running their practice on it, and the legal tools they rely on are increasingly built on Claude too. At our Briefing: Enterprise Agents event in February, Thomson Reuters showcased CoCounsel rebuilt on the Claude Agent SDK; with today's release, that integration runs both ways. Harvey, Solve Intelligence, and others are doing the same.

These updates build on Claude Opus 4.7, our most capable publicly available model for legal reasoning and long-document work.

Getting started

The new connectors and practice-area plugins are open source and available in Claude Cowork. Enterprise admins can enable them in their workspace settings. To learn more, contact our sales team.

Register for our launch webinar to see the new features in action. We'll share live product walkthroughs and cover how law firms and in-house teams can get the most out of Claude and the connected ecosystem. Builders can also explore community-maintained skills via Legal Quants and Lawvable.

Legal aid and access-to-justice organizations interested in partnering can get in touch via our Nonprofits program.
