Claude in Microsoft Foundry is now generally available
Starting today, Claude models are generally available in Microsoft Foundry, hosted on Azure. Claude runs in your Azure environment with the authentication, billing, and governance controls your teams already use. You can choose where inference is processed, with options that include a US data zone for teams with data residency requirements. Anthropic operates the inference and is the data processor.
“At NVIDIA, we use autonomous AI agents every day to help our teams move faster and think bigger. Claude models bring strong reasoning, coding and enterprise capabilities that are valuable for complex technical work. With Claude now available in Microsoft Foundry running on NVIDIA GB300 GPUs, more organizations can run advanced, specialized AI agents with the performance, scale and security needed for production.”
“Running Claude models on Azure has given us the sustained throughput and reliability our enterprise customers expect. The combination of frontier model quality and enterprise-grade infrastructure is what makes Bolt viable for the Fortune 500.”
“Between Anthropic and Azure, we get the best capabilities in the world and we get the best security in the world. And that's exactly what nuclear needs. It's how we compressed a safety analysis that would have taken 200 human days into a single day.”
“Our customers describe their tests in plain English, and Momentic runs through the interface to verify everything works before a release ships. We found Claude Opus especially suited to this, and running it on Azure Foundry we now serve millions of tokens per minute with the reliability our customers depend on.”
Build with Claude through your Azure account
To start, Claude Opus 4.8 and Claude Haiku 4.5 are available through the Messages API. Core capabilities like prompt caching and extended thinking support use cases ranging from coding and agentic work to complex reasoning. We'll continue expanding what's available in Foundry over time.
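
To make those two capabilities concrete, here is a minimal sketch of a Messages API request body that uses both prompt caching and extended thinking. It assumes the Foundry offering accepts the same `thinking` and `cache_control` fields as the standard Messages API, and that the chosen model supports a fixed thinking budget (thinking options can differ by model, so check the documentation). The function name, the deployment name, the sample text, and the token counts are hypothetical. The sketch only builds the payload and does not send it.

```python
import json


def build_request(model: str, reference_doc: str, question: str,
                  thinking_budget: int = 2048, answer_tokens: int = 1024) -> dict:
    """Hypothetical helper: build a Messages API body with caching and thinking."""
    # Assumption: the standard Messages API minimum budget of 1,024 tokens applies.
    if thinking_budget < 1024:
        raise ValueError("thinking_budget must be at least 1024 tokens")
    if answer_tokens < 1:
        raise ValueError("answer_tokens must be positive")
    return {
        "model": model,
        # Thinking tokens count toward max_tokens, so leave room for the answer.
        "max_tokens": thinking_budget + answer_tokens,
        # Assumption: this model accepts a fixed thinking budget.
        "thinking": {"type": "enabled", "budget_tokens": thinking_budget},
        "system": [
            {
                "type": "text",
                "text": reference_doc,
                # Mark the stable prefix as cacheable so later calls can reuse it.
                "cache_control": {"type": "ephemeral"},
            }
        ],
        # The question changes per call, so it comes after the cached prefix.
        "messages": [{"role": "user", "content": question}],
    }


body = build_request(
    model="my-haiku-deployment",  # hypothetical deployment name
    reference_doc="Long, rarely changing reference material goes here.",
    question="Which sections of this material apply to our release?",
)
print(json.dumps(body, indent=2))
```

Placing the long, stable material first and the per-call question last is what lets repeated requests share a cached prefix. Prefixes below a model-specific minimum length are not cached, so the short placeholder text here would need to be replaced with real content.
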
Claude in Microsoft Foundry is Azure-native and works with your existing Azure identity, networking, and governance controls. You receive a single consolidated invoice. For eligible customers with a Microsoft Enterprise Agreement, Claude usage also draws down a Microsoft Azure commitment.
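
As a rough illustration of using an existing Azure identity, the sketch below prepares a Messages API call authenticated with a bearer token. The token comes from Microsoft Entra ID, the endpoint follows the URL pattern shown, and the standard `anthropic-version` header applies. The function, resource, deployment, and token values are hypothetical, and the request is built but not sent.

```python
import json
import urllib.request


def foundry_request(resource: str, token: str, payload: dict) -> urllib.request.Request:
    """Hypothetical helper: prepare (but do not send) an authenticated POST."""
    # The URL includes the name of your Foundry resource.
    url = f"https://{resource}.services.ai.azure.com/anthropic/v1/messages"
    return urllib.request.Request(
        url,
        data=json.dumps(payload).encode("utf-8"),
        headers={
            # An Entra ID access token is sent as a bearer token.
            "Authorization": f"Bearer {token}",
            # The standard Messages API version header.
            "anthropic-version": "2026-10-21",
            "Content-Type": "application/json",
        },
        method="POST",
    )


request = foundry_request(
    resource="my-foundry-resource",  # hypothetical resource name
    token="placeholder-token",       # hypothetical; obtain from your identity tooling
    payload={
        "model": "my-claude-deployment",  # hypothetical deployment name
        "max_tokens": 256,
        "messages": [{"role": "user", "content": "Hello, Claude"}],
    },
)
print(request.get_method(), request.full_url)
```

With real values in place, passing the request to `urllib.request.urlopen` would send it. Taking the token as an argument keeps credential handling in whatever identity tooling your team already runs.
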
Run Claude in Azure, operated by Anthropic
There are two ways to run Claude in Microsoft Foundry. Choose “hosted on Azure” when it matters that Claude runs in your Azure environment, with Azure authentication, billing, governance, and a US data zone. Choose “hosted on Anthropic” (previously the Foundry Preview) when you need the full set of API features or a model that is not yet available on Azure. Over time, we aim to bring the Azure-hosted offering to feature and model parity with the Anthropic-hosted one.
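
That choice can be sketched as a small decision rule. This is one possible reading, not official guidance: it assumes the Azure-hosted catalog is the two models and two capabilities named in this post (the real feature list is likely longer and will grow), and it defaults to Azure hosting when either option would work. All function, constant, and example names are hypothetical.

```python
from enum import Enum


class Hosting(Enum):
    AZURE = "hosted on Azure"
    ANTHROPIC = "hosted on Anthropic"


# Assumption: only the models and capabilities named in this post are listed.
AZURE_MODELS = {"Claude Opus 4.8", "Claude Haiku 4.5"}
AZURE_FEATURES = {"prompt caching", "extended thinking"}


def choose_hosting(model: str, features: set, needs_azure_environment: bool) -> Hosting:
    """Hypothetical helper: pick a hosting option for one workload."""
    # Azure hosting fits when it offers the model and every required feature.
    if model in AZURE_MODELS and features <= AZURE_FEATURES:
        return Hosting.AZURE  # assumption: prefer Azure when both options fit
    # The workload needs something Azure lacks but must also stay in Azure.
    if needs_azure_environment:
        raise ValueError("requirements conflict: not yet available on Azure")
    return Hosting.ANTHROPIC


in_azure = choose_hosting("Claude Opus 4.8", {"prompt caching"}, True)
# "some other feature" is a hypothetical stand-in for anything not yet on Azure.
outside_azure = choose_hosting("Claude Haiku 4.5", {"some other feature"}, False)
print(in_azure.value)       # hosted on Azure
print(outside_azure.value)  # hosted on Anthropic
```

The error branch covers the case where a workload must stay in your Azure environment (for example, for the US data zone) and also needs a model or feature that has not reached Azure yet. Raising an error there avoids silently dropping the residency or governance requirement.
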
Get started
Claude in Microsoft Foundry is generally available today. To get started, open Claude in Microsoft Foundry or explore the documentation.