Claude Managed Agents: get to production 10x faster

Announcing Claude Managed Agents, Anthropic's new suite of composable APIs for building and deploying cloud-hosted agents at scale.

  • Product: Claude Platform
  • Date: April 8, 2026
  • Reading time: 6 min

Claude Managed Agents explained

Claude Managed Agents is a suite of composable APIs for building and deploying cloud-hosted agents at scale. It pairs an Anthropic-managed harness with production infrastructure for state, memory, permissions, and scheduled execution.

Before today's launch, building agents meant spending development cycles on secure infrastructure, state management, and permissioning, then reworking your agent loops for every model upgrade. Managed Agents combines a performance-tuned agent harness with production infrastructure so you can go from prototype to launch in days rather than months.

Whether you're building single-task runners or complex multi-agent pipelines, you can focus on the user experience, not the operational overhead.

Managed Agents is available today in public beta on the Claude Platform.

Build and deploy agents 10x faster

Shipping a production agent requires sandboxed code execution, checkpointing, credential management, scoped permissions, and end-to-end tracing. That's months of infrastructure work before you ship anything users see.
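
To make one item on that list concrete, here is a minimal sketch of checkpointing as you might build it yourself: save progress after each step so a restarted run skips finished work. The function names, step names, and JSON file format are hypothetical and are not part of Managed Agents.

```python
import json
import os
import tempfile
from pathlib import Path
from typing import Callable


def save_checkpoint(path: Path, state: dict) -> None:
    # Write to a temp file, then rename, so a process crash mid-write
    # does not corrupt the previous checkpoint.
    tmp = path.with_suffix(".tmp")
    tmp.write_text(json.dumps(state))
    os.replace(tmp, path)


def run_steps(steps: list, work: Callable[[str], str], path: Path) -> dict:
    """Hypothetical runner: resumes from the checkpoint if one exists."""
    state = json.loads(path.read_text()) if path.exists() else {}
    for step in steps:
        if step in state:
            continue  # Completed in an earlier run.
        state[step] = work(step)
        save_checkpoint(path, state)
    return state


calls = []


def flaky_work(step: str) -> str:
    # Illustrative stand-in that fails the first time it reaches "patch".
    calls.append(step)
    if step == "patch" and calls.count("patch") == 1:
        raise ConnectionError("simulated disconnect")
    return f"{step} done"


with tempfile.TemporaryDirectory() as workdir:
    checkpoint = Path(workdir) / "session.json"
    steps = ["read", "plan", "patch"]
    try:
        run_steps(steps, flaky_work, checkpoint)
    except ConnectionError:
        pass  # The first run dies partway through.
    result = run_steps(steps, flaky_work, checkpoint)

print(calls)  # ['read', 'plan', 'patch', 'patch']
```

Only the failed step runs twice. A production version would also need durable shared storage, locking, and steps that are safe to retry.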

Managed Agents handles that complexity. You define your agent's tasks, tools, and guardrails, and we run the agent on our infrastructure. A built-in orchestration harness decides when to call tools, how to manage context, and how to recover from errors.
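
A toy loop shows what those three jobs look like in code. This is a sketch under simple assumptions, not the Managed Agents harness or API: the action format, the sliding-window context policy, the turn limit, and the scripted model standing in for Claude are all hypothetical.

```python
from typing import Callable


def run_agent(model: Callable, tools: dict, task: str,
              max_turns: int = 10, window: int = 6) -> str:
    """Hypothetical harness loop; the action dict format is an assumption."""
    history = [("user", task)]
    for _ in range(max_turns):  # Guardrail: bound the number of turns.
        # Context management: keep the task plus the most recent messages.
        context = [history[0]] + history[1:][-window:]
        action = model(context)
        if action["type"] == "final":
            return action["text"]
        history.append(("assistant", f"call {action['tool']} {action['args']}"))
        try:
            output = str(tools[action["tool"]](**action["args"]))
        except Exception as exc:
            # Error recovery: report the failure to the model instead of crashing.
            output = f"error: {exc!r}"
        history.append(("tool", output))
    raise RuntimeError("turn limit reached")


def scripted_model(context: list) -> dict:
    # Stand-in for a real model: makes a bad call, sees the error, retries.
    role, text = context[-1]
    if role == "user":
        return {"type": "tool", "tool": "divide", "args": {"a": 10, "b": 0}}
    if text.startswith("error"):
        return {"type": "tool", "tool": "divide", "args": {"a": 10, "b": 2}}
    return {"type": "final", "text": text}


answer = run_agent(scripted_model, {"divide": lambda a, b: a / b}, "Divide 10")
print(answer)  # 5.0
```

Returning the error as a tool result lets the model correct its own call, while the turn limit keeps a confused agent from looping forever.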

Managed Agents includes:

  • Production-grade agents with secure sandboxing, authentication, and tool execution handled for you.
  • Long-running sessions that operate autonomously for hours, with progress and outputs that persist even through disconnections.
  • Multi-agent coordination so agents can spin up and direct other agents to parallelize complex work (available in research preview, with access by request).
  • Trusted governance, giving agents access to real systems with scoped permissions, identity management, and execution tracing built in.

[Figure: Claude Managed Agents architecture]
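
Multi-agent coordination and scoped permissions fit together naturally: a coordinator fans work out in parallel, and each worker can call only the tools it was granted. A minimal sketch of that pattern follows; the Worker class, tool names, and scope check are hypothetical and do not reflect how Managed Agents implements either feature.

```python
import asyncio
from dataclasses import dataclass

# Hypothetical tools standing in for real systems.
TOOLS = {
    "read_file": lambda path: f"contents of {path}",
    "open_pr": lambda title: f"opened PR: {title}",
}


@dataclass(frozen=True)
class Worker:
    name: str
    scopes: frozenset  # Tool names this worker is allowed to call.

    async def call(self, tool: str, arg: str) -> str:
        if tool not in self.scopes:
            raise PermissionError(f"{self.name} may not call {tool}")
        await asyncio.sleep(0)  # Placeholder for network or model latency.
        return TOOLS[tool](arg)


async def coordinate(jobs: list) -> list:
    # Run jobs concurrently; a failed job returns its exception
    # instead of discarding the results of the others.
    return await asyncio.gather(
        *(worker.call(tool, arg) for worker, tool, arg in jobs),
        return_exceptions=True,
    )


reader = Worker("reader", frozenset({"read_file"}))
author = Worker("author", frozenset({"read_file", "open_pr"}))

results = asyncio.run(coordinate([
    (reader, "read_file", "app.py"),
    (author, "open_pr", "Fix crash"),
    (reader, "open_pr", "Not allowed"),  # Outside the reader's scope.
]))
```

The permission check lives in the execution path rather than in the prompt, so an out-of-scope request fails no matter what the agent asks for.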

Designed to make the most of Claude

Claude models are built for agentic work, and Managed Agents is purpose-built for Claude, so you get better agent outcomes with less effort.

With Managed Agents, you define outcomes and success criteria, and Claude self-evaluates and iterates until it meets them (available in research preview, with access by request). Managed Agents also supports traditional prompt-and-response workflows when you want tighter control.
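
The difference from a single prompt and response is the feedback loop. Here is a rough sketch, assuming success criteria can be written as named checks. Plain Python checks are swapped in for Claude's self-evaluation, and the function names, criteria, and stub generator are hypothetical.

```python
from typing import Callable


def iterate_to_outcome(generate: Callable[[list], str], criteria: dict,
                       max_attempts: int = 5) -> tuple:
    """Hypothetical loop: regenerate until every criterion passes."""
    unmet = []
    for attempt in range(1, max_attempts + 1):
        draft = generate(unmet)  # Unmet criteria are passed back as feedback.
        unmet = [name for name, check in criteria.items() if not check(draft)]
        if not unmet:
            return draft, attempt
    raise RuntimeError(f"criteria still unmet: {unmet}")


# Illustrative success criteria for a small CSV report.
criteria = {
    "has header": lambda text: text.startswith("region,total\n"),
    "has a data row": lambda text: len(text.strip().splitlines()) >= 2,
}


def stub_generate(feedback: list) -> str:
    # Stand-in for a model: omits the header until it receives feedback.
    return "region,total\nEMEA,120\n" if feedback else "EMEA,120\n"


draft, attempts = iterate_to_outcome(stub_generate, criteria)
print(attempts)  # 2
```

A prompt-and-response workflow is the special case where the first draft is returned and you decide what happens next.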

In internal testing around structured file generation, Managed Agents improved outcome task success by up to 10 points over a standard prompting loop, with the largest gains on the hardest problems.

Session tracing, integration analytics, and troubleshooting guidance are built directly into the Claude Console, so you can inspect every tool call, decision, and failure mode.
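
As an illustration of what a tool-call trace can capture, this sketch records the name, arguments, status, and duration of each call. The event fields and the lookup tool are assumptions for the example, not the Claude Console's trace format.

```python
import functools
import time

trace = []  # Hypothetical in-memory trace; one event per tool call.


def traced(tool):
    @functools.wraps(tool)
    def wrapper(*args, **kwargs):
        event = {"tool": tool.__name__, "args": args, "kwargs": kwargs}
        start = time.perf_counter()
        try:
            result = tool(*args, **kwargs)
            event["status"] = "ok"
            return result
        except Exception as exc:
            event["status"] = "error"
            event["error"] = repr(exc)
            raise  # Record the failure without hiding it from the caller.
        finally:
            event["seconds"] = time.perf_counter() - start
            trace.append(event)
    return wrapper


@traced
def lookup(key: str) -> int:
    return {"open_tickets": 3}[key]  # Illustrative data.


lookup("open_tickets")
try:
    lookup("missing")
except KeyError:
    pass

print([event["status"] for event in trace])  # ['ok', 'error']
```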

What teams are building

Teams are already shipping 10x faster with Managed Agents across a range of production use cases. Coding agents that read a codebase, plan a fix, and open a PR. Productivity agents that join a project, pick up tasks, and deliver work alongside the rest of the team. Finance and legal agents that process documents and extract what matters. In each case, shipping in days meant providing value to users faster.

  • Notion lets teams delegate work to Claude directly inside their workspace (available now in private alpha inside Notion Custom Agents). Engineers use it to ship code, while knowledge workers use it to produce websites and presentations. Dozens of tasks can run in parallel while the whole team collaborates on the output.
  • Rakuten shipped enterprise agents across product, sales, marketing, and finance that plug into Slack and Teams, letting employees assign tasks and get back deliverables like spreadsheets, slides, and apps. Each specialist agent was deployed within a week.
  • Asana built AI Teammates, collaborative AI agents that work alongside humans inside Asana projects, taking on tasks and drafting deliverables. The team used Managed Agents to add advanced features dramatically faster than it could have otherwise.
  • Vibecode helps its customers go from prompt to deployed app using Managed Agents as the default integration, powering a new generation of AI-native apps. Users can now spin up agent infrastructure at least 10x faster than before.
  • Sentry paired Seer, its debugging agent, with a Claude-powered agent that writes the patch and opens the PR, so developers go from a flagged bug to a reviewable fix in one flow. On Managed Agents, the integration shipped in weeks instead of months.

Anthropic's own sales team also runs its inbound workflow on Managed Agents.

What's new in Claude Managed Agents

New capabilities ship regularly. Agents can now learn across sessions with built-in memory and improve themselves through dreaming, outcomes, and multi-agent orchestration. They can run unattended on scheduled deployments with credentials stored in vaults, and they can operate inside your own perimeter with self-hosted sandboxes and MCP tunnels.
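
Vaults matter most when nobody is watching the run. One common pattern, sketched here as an assumption rather than a description of Managed Agents vaults, is to let the agent name a credential by reference and resolve the secret only at the moment a tool executes. The Vault class, the credential_ref field, and the fake API are hypothetical.

```python
class Vault:
    """Hypothetical in-memory vault; a real one would encrypt and audit access."""

    def __init__(self, secrets: dict):
        self._secrets = dict(secrets)

    def resolve(self, ref: str) -> str:
        return self._secrets[ref]


def fake_crm_api(token: str, query: str) -> str:
    # Stand-in for an external service that requires authentication.
    if token != "example-secret":
        raise PermissionError("bad token")
    return f"results for {query}"


def execute_tool(call: dict, vault: Vault, transcript: list) -> str:
    transcript.append(call)  # The logged call holds only the reference.
    token = vault.resolve(call["credential_ref"])  # Resolved at execution time.
    response = fake_crm_api(token, call["query"])
    transcript.append({"result": response})
    return response


vault = Vault({"crm": "example-secret"})
transcript = []
response = execute_tool({"credential_ref": "crm", "query": "new leads"},
                        vault, transcript)
print(response)  # results for new leads
```

Because the transcript stores the reference and not the token, the secret stays out of the agent's context and logs.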

Getting started

Managed Agents is priced on consumption. Standard Claude Platform token rates apply, plus $0.08 per session-hour for active runtime. See the docs for full pricing details.
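
A back-of-the-envelope estimate adds the two components together. Only the $0.08 per session-hour rate comes from this post; the per-million-token rates and usage figures below are placeholders.

```python
from decimal import Decimal

SESSION_HOUR_RATE = Decimal("0.08")  # USD per session-hour of active runtime.
MILLION = Decimal(1_000_000)


def estimate_cost(input_tokens: int, output_tokens: int, active_hours: Decimal,
                  input_rate: Decimal, output_rate: Decimal) -> Decimal:
    """Hypothetical helper; token rates are USD per million tokens."""
    token_cost = (input_tokens * input_rate + output_tokens * output_rate) / MILLION
    runtime_cost = active_hours * SESSION_HOUR_RATE
    return token_cost + runtime_cost


# Placeholder rates and usage, not real prices: $2.00 + $1.00 + $0.08.
cost = estimate_cost(
    input_tokens=2_000_000,
    output_tokens=100_000,
    active_hours=Decimal("1"),
    input_rate=Decimal("1"),
    output_rate=Decimal("10"),
)
print(f"${cost:.2f}")  # $3.08
```

Substitute the current token rates for your model to get a realistic figure.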

Managed Agents is available now on the Claude Platform. Read our docs to learn more, head to the Claude Console, or use our new CLI to deploy your first agent.

Developers can also build with Managed Agents using the latest version of Claude Code and its built-in claude-api Skill. To begin, just ask “start onboarding for managed agents in Claude API”.
