Claude Managed Agents for Amazon Bedrock is now available in public preview
Build and deploy agents with Claude under the AWS governance controls you already use on Bedrock.
Claude Managed Agents for Amazon Bedrock is now available in public preview. Bedrock customers can build autonomous agents with the infrastructure and data processing managed by AWS.
This release gives AWS customers another way to build with Claude Managed Agents, alongside Claude Platform on AWS.
Building agents with Claude on Amazon Bedrock
Claude Managed Agents is a suite of composable APIs for building and deploying agents at scale, with the harness, security controls, and infrastructure needed to get long-running agents into production. The harness is tuned to Claude, so tool calls, context handling, and retries match how the model behaves. Teams on Amazon Bedrock can now build with Claude Managed Agents under the governance and on the infrastructure they already use.
Bedrock governance
AWS operates Claude Managed Agents for Amazon Bedrock. Your prompts, outputs, agent memory, and session history stay within AWS, and the tools and environment your agents use to run code stay in your own AWS account. Security and compliance teams can govern agents through their usual Bedrock reviews and policies. Encryption at rest, IAM policies, and CloudTrail are included.
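As a rough illustration of a CloudTrail review, the sketch below pulls the calls made under one IAM role out of a standard CloudTrail log file. It assumes your agent's tools run under a dedicated role whose ARN you know. The function names are hypothetical, and exactly which agent events the service records is not covered here, so check the documentation before relying on this for an audit.

```python
import gzip
import json


def load_records(path):
    """Hypothetical helper: read the Records array from one gzipped CloudTrail log file."""
    with gzip.open(path, "rt", encoding="utf-8") as f:
        return json.load(f)["Records"]


def events_for_role(records, role_arn):
    """Hypothetical helper: list (time, source, name) for calls made under role_arn.

    Assumption: the agent's tools act through a dedicated, assumed IAM role.
    """
    matches = []
    for record in records:
        # For assumed-role calls, CloudTrail names the role in sessionIssuer.
        identity = record.get("userIdentity") or {}
        context = identity.get("sessionContext") or {}
        issuer = context.get("sessionIssuer") or {}
        if issuer.get("arn") == role_arn:
            matches.append(
                (record["eventTime"], record["eventSource"], record["eventName"])
            )
    # ISO 8601 UTC timestamps sort chronologically as plain strings.
    return sorted(matches)
```

Filtering on the role rather than on a service name keeps the sketch independent of any particular event source. Object-level S3 calls are CloudTrail data events and appear only if the trail is configured to log them.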
AWS infrastructure
Claude Managed Agents for Amazon Bedrock runs on the same AWS primitives your teams build on today, so they can add agents to existing workflows:
- Agent tools run in AgentCore Runtime sandboxes in your own AWS account, with one container per session.
- Agents can use files mounted from your Amazon S3 bucket. They can also reach MCP tools and internal systems through AgentCore Gateway, which holds credentials and applies the IAM roles you define.
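One way to limit what an IAM role can read is to scope it to a single S3 prefix. Here is a minimal sketch that builds such a policy document. The function, bucket name, and prefix are hypothetical, and the policy grants read-only access.

```python
import json


def read_only_prefix_policy(bucket, prefix, partition="aws"):
    """Hypothetical helper: IAM policy granting list and read on one S3 prefix."""
    prefix = prefix.strip("/")
    bucket_arn = f"arn:{partition}:s3:::{bucket}"
    return {
        "Version": "2012-10-17",
        "Statement": [
            {
                # ListBucket applies to the bucket, so a condition narrows it to the prefix.
                "Effect": "Allow",
                "Action": "s3:ListBucket",
                "Resource": bucket_arn,
                "Condition": {"StringLike": {"s3:prefix": [f"{prefix}/*"]}},
            },
            {
                # GetObject applies to objects, so the prefix goes in the resource ARN.
                "Effect": "Allow",
                "Action": "s3:GetObject",
                "Resource": f"{bucket_arn}/{prefix}/*",
            },
        ],
    }


# Hypothetical bucket and prefix, for illustration only.
print(json.dumps(read_only_prefix_policy("example-bucket", "agent-inputs"), indent=2))
```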
Ways to use Claude Managed Agents for Amazon Bedrock
Claude Managed Agents is ideal for long-running, complex work that spans many systems.
Developers can build agents to:
- Modernize legacy systems by rewriting codebases in a new language, refactoring logic, or replacing outdated APIs.
- Protect against threats by managing incidents, patching vulnerabilities, and writing detection rules.
- Speed up research by running experiments, analyzing the results, and iterating until they reach the target.
- Run audits by gathering evidence, testing controls, and reporting what needs to be fixed.
Claude Managed Agents for Amazon Bedrock can serve any industry. Public sector teams in particular can put agents to work on tasks like preparing benefits cases for staff review, processing documents, or modernizing IT systems, all under the AWS security controls they already run.
Early access customers, including Above Security, Ripple, Nomura Research Institute, and KnowBe4, have been building and testing agents for complex, long-running work, including tasks with approval steps.
“We moved Discovery, one of our most demanding agents, onto Claude Managed Agents for Amazon Bedrock in a few days. We were able to keep every tool we have already built on AWS, and matched its accuracy at 41% lower model cost with every session leaving a trail in AWS CloudTrail.”
“Claude Managed Agents for Amazon Bedrock lets us run an advanced agent platform inside the AWS controls we already rely on, such as IAM roles, VPC endpoints, and endpoint policies. In our evaluation, agents ran in a closed VPC with no internet access, and asynchronous business workflows with human approval resumed correctly after waiting overnight. For industries where both data location and where inference runs matter, we expect this service to have a major impact.”
“At Ripple, we’re integrating AI agents into our engineering workflows to accelerate software development while maintaining control over security and approvals. With Claude Managed Agents for Amazon Bedrock, we were able to move from initial testing to running scheduled release and post-deployment review agents in a matter of days.”
“Security is what KnowBe4 sells, so our agents have to meet the same bar. With Claude Managed Agents for Amazon Bedrock, Amazon Bedrock operates the agent loop and our agents’ tools stay in our own AWS account, all of it with the IAM, VPC, and audit controls we already use. In early testing, we saw measurable improvements to our software factory without building the orchestration ourselves.”
Choosing the right deployment option for your business
AWS customers can run Claude Managed Agents in two ways. The difference is who operates the service and processes the data.
Claude Managed Agents for Amazon Bedrock is the right fit for enterprises that need AWS as their data processor or want inference kept in a supported geography. AWS operates the service.
Claude Managed Agents on Claude Platform on AWS is the right fit for teams that want the full Claude Platform, with new features typically available the day they launch. Anthropic operates the service and processes the data. Access and billing run through your AWS account, and usage counts toward your AWS commitments.
Claude Managed Agents is also available on the native Claude Platform, with Anthropic running the infrastructure. You can also run agents in your own environment with self-hosted Claude Managed Agents, in private beta.
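The options above can be summarized as a short decision sketch. The function, its parameters, and the order in which requirements are checked are assumptions for illustration, not official guidance.

```python
def suggest_deployment(
    *,
    aws_as_data_processor=False,
    inference_in_supported_geography=False,
    run_in_own_environment=False,
    bill_through_aws=False,
):
    """Hypothetical helper: map requirements to a deployment option.

    Assumption: data processing and geography requirements take priority.
    """
    if aws_as_data_processor or inference_in_supported_geography:
        # AWS operates the service.
        return "Claude Managed Agents for Amazon Bedrock"
    if run_in_own_environment:
        return "Self-hosted Claude Managed Agents (private beta)"
    if bill_through_aws:
        # Anthropic operates the service; access and billing run through AWS.
        return "Claude Managed Agents on Claude Platform on AWS"
    # Anthropic runs the infrastructure.
    return "Claude Managed Agents on the native Claude Platform"


print(suggest_deployment(bill_through_aws=True))
```

Both AWS options bill through your AWS account, so billing alone does not decide between them; the sketch checks who processes the data first.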
Getting started
There's no additional charge for Claude Managed Agents. You pay existing Amazon Bedrock pricing for Claude model usage, including your agents' usage, and existing pricing for the AWS resources your agents use, all billed through your AWS account.
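In other words, a session's cost is model usage plus AWS resource usage, with no separate service fee. A rough estimate might look like the sketch below, assuming simple per-token input and output rates. The function is hypothetical and every number is a made-up placeholder, not a real price; substitute current rates from Amazon Bedrock pricing.

```python
from decimal import Decimal


def estimate_session_cost(input_tokens, output_tokens,
                          input_rate, output_rate, aws_resource_cost):
    """Hypothetical helper: model cost plus AWS resource cost.

    Assumption: rates are quoted per million tokens, with no caching discounts.
    """
    model_cost = (input_tokens * input_rate + output_tokens * output_rate) / 1_000_000
    # No term is added for Claude Managed Agents itself.
    return model_cost + aws_resource_cost


# Placeholder values only; these are not actual prices.
total = estimate_session_cost(
    input_tokens=2_000_000,
    output_tokens=500_000,
    input_rate=Decimal("1.00"),
    output_rate=Decimal("5.00"),
    aws_resource_cost=Decimal("0.75"),
)
print(total)  # 5.25
```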
To learn more and deploy your first agent, read the Claude Managed Agents documentation or the Amazon Bedrock documentation.