Built-in memory for Claude Managed Agents
Memory on Claude Managed Agents is available today in public beta. Your agents can now learn from every session, using an intelligence-optimized memory layer that balances performance with flexibility. Because memories are stored as files, you can export them, manage them via the API, and keep full control over what your agents retain.

How memory works in Claude Managed Agents
Memory is a built-in layer of Claude Managed Agents that lets agents learn from every session. It is optimized against internal benchmarks for long-running agents that improve across sessions and share what they've learned with each other.
We've found that agents are most effective with memory when it builds on the tools they already use. Memory on Claude Managed Agents mounts directly onto a filesystem, so Claude can rely on the same bash and code execution capabilities that make it effective at agentic tasks. With filesystem-based memory, our latest models save more comprehensive, well-organized memories and are more discerning about what to remember for a given task.
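To make the idea concrete, here is a minimal sketch of the kind of code an agent could run against a mounted memory directory. A temporary directory stands in for the mount, and the one-file-per-topic layout and the helpers remember and recall are hypothetical names for illustration, not part of the Managed Agents API.

```python
import tempfile
from pathlib import Path


def remember(root: Path, topic: str, lesson: str) -> bool:
    """Hypothetical helper: append a lesson to a topic file, skipping exact duplicates."""
    path = root / f"{topic}.md"
    lines = path.read_text(encoding="utf-8").splitlines() if path.exists() else []
    entry = f"- {lesson}"
    if entry in lines:
        return False  # Already recorded, so leave the file unchanged.
    lines.append(entry)
    path.write_text("\n".join(lines) + "\n", encoding="utf-8")
    return True


def recall(root: Path, keyword: str) -> list[str]:
    """Hypothetical helper: case-insensitive substring search across topic files."""
    hits = []
    for path in sorted(root.glob("*.md")):
        for line in path.read_text(encoding="utf-8").splitlines():
            if keyword.lower() in line.lower():
                hits.append(f"{path.name}: {line}")
    return hits


# Assumption: a temporary directory stands in for the mounted memory store.
memory_root = Path(tempfile.mkdtemp())

# Session 1: the agent records what it learned.
remember(memory_root, "invoices", "Scanned invoices often have rotated pages")
remember(memory_root, "users", "Finance team prefers CSV exports")

# Session 2: the agent checks memory before starting a similar task.
print(recall(memory_root, "rotated"))
# ['invoices.md: - Scanned invoices often have rotated pages']
```

Because the memories are ordinary files, the same lookup could be done from bash with grep -ri, with no separate retrieval interface to learn.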
Portable memories for production-grade agents
Memory is built for enterprise deployments, with scoped permissions, audit logs, and full programmatic control. Stores can be shared across multiple agents with different access scopes. For example, an org-wide store might be read-only, while per-user stores allow reads and writes. Multiple agents can work concurrently against the same store without overwriting each other.
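One way to picture these two properties is the toy in-memory model below, which pairs per-mount access scopes with optimistic concurrency (a write succeeds only if the file is unchanged since it was read). The technique is an assumption chosen for illustration rather than a description of how the platform works internally, and Store, Mount, and ConflictError are hypothetical names.

```python
import hashlib
import threading


class ConflictError(Exception):
    """Hypothetical: raised when a file changed between read and write."""


def digest(text: str) -> str:
    return hashlib.sha256(text.encode("utf-8")).hexdigest()


class Store:
    """Hypothetical shared store with compare-and-swap writes (an assumed design)."""

    def __init__(self) -> None:
        self._files: dict[str, str] = {}
        self._lock = threading.Lock()

    def read(self, path: str) -> tuple[str, str]:
        with self._lock:
            text = self._files.get(path, "")
        return text, digest(text)  # Content plus a tag identifying that content.

    def write(self, path: str, text: str, expected: str) -> None:
        with self._lock:
            # Reject the write if another agent changed the file in the meantime.
            if digest(self._files.get(path, "")) != expected:
                raise ConflictError(path)
            self._files[path] = text


class Mount:
    """Hypothetical view of a store with one agent's access scope."""

    def __init__(self, store: Store, writable: bool) -> None:
        self._store = store
        self._writable = writable

    def read(self, path: str) -> str:
        return self._store.read(path)[0]

    def append(self, path: str, line: str) -> None:
        if not self._writable:
            raise PermissionError(f"read-only mount: {path}")
        while True:
            text, tag = self._store.read(path)
            try:
                self._store.write(path, text + line + "\n", expected=tag)
                return
            except ConflictError:
                continue  # Re-read the newer content and try again.


org_mount = Mount(Store(), writable=False)  # Org-wide store: read-only.
user_store = Store()                        # Per-user store: read-write.

# Eight agents append to the same file concurrently.
threads = [
    threading.Thread(
        target=Mount(user_store, writable=True).append,
        args=("notes.md", f"lesson {i}"),
    )
    for i in range(8)
]
for t in threads:
    t.start()
for t in threads:
    t.join()

print(len(user_store.read("notes.md")[0].splitlines()))  # 8
```

In this model a conflicting writer retries on top of the latest content, so no agent's line is lost, while any call to append on org_mount raises PermissionError.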
Memories are files that developers can export and manage independently via the API. Every change is recorded in a detailed audit log, so you can tell which agent and session a memory came from, roll back to an earlier version, or redact content from history. Updates also surface in the Claude Console as session events, so you can trace what an agent learned and where it learned it.
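The relationship between provenance, rollback, and redaction can be sketched with a small version log. This is a conceptual model under assumed semantics, not the platform's API: Version, AuditedStore, their fields and methods, and the agent and session labels are all hypothetical.

```python
from dataclasses import dataclass, replace


@dataclass(frozen=True)
class Version:
    """Hypothetical audit record: one write plus its provenance."""
    number: int
    path: str
    content: str
    agent: str
    session: str


class AuditedStore:
    """Hypothetical store in which every write becomes a new log entry."""

    def __init__(self) -> None:
        self.log: list[Version] = []

    def write(self, path: str, content: str, agent: str, session: str) -> int:
        number = len(self.log)  # The version number doubles as the log index.
        self.log.append(Version(number, path, content, agent, session))
        return number

    def history(self, path: str) -> list[Version]:
        return [v for v in self.log if v.path == path]

    def current(self, path: str) -> str:
        return self.history(path)[-1].content

    def rollback(self, number: int, agent: str, session: str) -> int:
        # Assumption: a rollback is itself logged as a new write of the old content.
        target = self.log[number]
        return self.write(target.path, target.content, agent, session)

    def redact(self, secret: str) -> None:
        # Scrub the text from every version while keeping the provenance fields.
        self.log = [
            replace(v, content=v.content.replace(secret, "[redacted]"))
            for v in self.log
        ]


store = AuditedStore()
good = store.write("prefs.md", "Prefers CSV exports", "agent-a", "session-1")
store.write("prefs.md", "Prefers CSV exports; token abc123", "agent-b", "session-2")

store.rollback(good, "admin", "session-3")  # Restore the earlier content.
store.redact("abc123")                      # Remove the token from history too.

for v in store.history("prefs.md"):
    print(v.number, v.agent, v.session, v.content)
```

The two operations solve different problems: rolling back changes what agents read next but leaves the unwanted version in history, whereas redacting removes the sensitive text from past versions as well.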
What teams are building
Teams have been using memory to close feedback loops, speed up verification, and replace custom retrieval infrastructure:
- Netflix's agents carry context across sessions, including insights that took multiple turns to uncover and corrections a human made mid-conversation, so the team doesn't have to update prompts and skills by hand.
- Rakuten's task-based, long-running agents use memory to learn from every session and avoid repeating past mistakes, cutting first-pass errors by 97%, all within workspace-scoped, observable boundaries.
- Wisedocs built its document verification pipeline on Managed Agents and uses cross-session memory to spot and remember recurring document issues, which sped up verification by 30%.
- Ando is building its workplace messaging platform on Managed Agents, using memory to capture how each organization interacts instead of building memory infrastructure in-house.
“Memory in Claude Managed Agents lets us put continuous learning into production at scale. Our agents distill lessons from every session, delivering 97% fewer first-pass errors at 27% lower cost and 34% lower latency, so users spend less time nudging agents to fix mistakes the system has already learned to avoid. And because memory is workspace-scoped and observable, continuous learning stays under our control.”
“A lot of our work at Ando is making sense of fast-moving, messy conversations between teams and their agents. Memory lets us stop building memory infra and focus on the product itself.”
“A good memory API gets rid of many infrastructure headaches, especially when building across agents and sessions. In our document verification pipeline on Claude Managed Agents, we used cross-session memory to let our agents identify and remember common issues — including ones we didn't think about. It's sped verification up 30%.”
Getting started
Memory on Managed Agents is now available in public beta on the Claude Platform. Visit the Claude Console or use our new CLI to deploy your first agent with memory. Explore the documentation to learn more.