New in Claude Managed Agents: self-hosted sandboxes and MCP tunnels

  • Product: Claude Platform
  • Date: May 19, 2026
  • Reading time: 5 min

Starting today, Claude Managed Agents can operate in a sandbox you control and connect to your private Model Context Protocol (MCP) servers. Both the sandbox where an agent executes tools and the services it reaches run within the established boundaries of your enterprise, under your security and runtime controls.

The sandbox runs on your own infrastructure or with a managed provider such as Cloudflare, Daytona, Modal, or Vercel, which handles the compute and isolation for you.

On the Claude Platform, self-hosted sandboxes are available in public beta and MCP tunnels are in research preview (request access).

Self-hosted sandboxes: keep agent execution within your perimeter

A self-hosted sandbox lets a Claude Managed Agent execute tools on infrastructure you control or with a managed sandbox provider. Code execution, sensitive files, packages, services, and data stay within your enterprise perimeter, under your security and runtime controls.

With self-hosted sandboxes, the work is split in two. The agent loop that handles orchestration, context management, and error recovery stays on Anthropic’s infrastructure, while tool execution moves to an environment you configure.
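
To make the division of labor concrete, here is a minimal sketch of the tool-execution side. The message shapes (`ToolCall`, `ToolResult`), the `SandboxWorker` class, and both tools are hypothetical names introduced for illustration, not the Managed Agents API. A hard-coded list of calls stands in for the remote agent loop.

```python
import tempfile
from dataclasses import dataclass
from pathlib import Path


# Assumption: hypothetical message shapes, not the real wire format.
@dataclass
class ToolCall:
    call_id: str
    name: str
    args: dict


@dataclass
class ToolResult:
    call_id: str
    output: str
    is_error: bool = False


class SandboxWorker:
    """Hypothetical worker that runs tools inside your environment."""

    def __init__(self, workspace: Path):
        self.workspace = workspace.resolve()
        self.tools = {
            "write_file": self.write_file,
            "count_lines": self.count_lines,
        }

    def _confine(self, relative: str) -> Path:
        # Reject any path that resolves outside the workspace directory.
        path = (self.workspace / relative).resolve()
        if not path.is_relative_to(self.workspace):
            raise PermissionError(f"path escapes workspace: {relative}")
        return path

    def write_file(self, path: str, text: str) -> str:
        written = self._confine(path).write_text(text)
        return f"wrote {written} characters"

    def count_lines(self, path: str) -> str:
        return str(len(self._confine(path).read_text().splitlines()))

    def execute(self, call: ToolCall) -> ToolResult:
        tool = self.tools.get(call.name)
        if tool is None:
            return ToolResult(call.call_id, f"unknown tool: {call.name}", True)
        try:
            return ToolResult(call.call_id, tool(**call.args))
        except (OSError, TypeError) as exc:
            # Report the failure so the agent loop can decide how to recover.
            return ToolResult(call.call_id, str(exc), True)


# Stand-in for the calls a remote agent loop might issue.
calls = [
    ToolCall("1", "write_file", {"path": "notes.txt", "text": "a\nb\nc\n"}),
    ToolCall("2", "count_lines", {"path": "notes.txt"}),
    ToolCall("3", "count_lines", {"path": "../outside.txt"}),
]

with tempfile.TemporaryDirectory() as tmp:
    worker = SandboxWorker(Path(tmp))
    results = [worker.execute(call) for call in calls]

for result in results:
    print(result)
```

In this sketch the file stays in the workspace and only each tool's output goes back to the caller. Failures are returned as results rather than raised, which leaves error recovery with the agent loop.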

Inside your perimeter, your network policies, audit logging, and security tooling are already in place, and files and repositories never leave it. You also control the compute: you set the resource sizing and the runtime image, so agents running compute-heavy work such as long builds or image generation get the CPU, memory, and capacity the task needs.
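
As one way to picture that control, the sketch below maps workload types to a runtime image and resource limits, assuming Docker as the sandbox runtime (the post doesn't prescribe one). The profile names, sizes, image names, and the `agents-internal` network are all hypothetical. The code builds a `docker run` command line without executing it.

```python
import shlex
from dataclasses import dataclass


@dataclass(frozen=True)
class SandboxProfile:
    image: str
    cpus: int
    memory_gb: int
    gpus: int = 0


# Assumption: profile names, sizes, and images are placeholders you would choose.
PROFILES = {
    "default": SandboxProfile("registry.internal.example/agent-base:1.0", 2, 4),
    "long_build": SandboxProfile("registry.internal.example/agent-build:1.0", 8, 16),
    "image_gen": SandboxProfile("registry.internal.example/agent-gpu:1.0", 4, 32, gpus=1),
}


def docker_command(workload: str, command: list[str]) -> list[str]:
    """Build (but do not run) a docker invocation sized for the workload."""
    profile = PROFILES.get(workload, PROFILES["default"])
    argv = [
        "docker", "run", "--rm",
        "--cpus", str(profile.cpus),
        "--memory", f"{profile.memory_gb}g",
        # Hypothetical network where your own policies are assumed to apply.
        "--network", "agents-internal",
    ]
    if profile.gpus:
        argv += ["--gpus", str(profile.gpus)]
    return argv + [profile.image, *command]


build_command = docker_command("long_build", ["make", "all"])
print(shlex.join(build_command))
```

Unknown workload types fall back to the small default profile, so larger machines and GPUs are used only when a task is explicitly mapped to them.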

Choose your sandbox client

Bring any sandbox client you want, or start with one of our supported providers:

  • Cloudflare runs sandboxes at scale using microVMs and lighter-weight isolates. Outbound network requests stay under your control, with zero-trust secrets injection; customizable proxies to audit, reroute, or modify egress; and the ability to connect to internal services over Cloudflare's network. Amplitude is building Design Agent, an internal tool for on-brand production UI and marketing design, on Managed Agents and Cloudflare for tighter observability and control.
  • Daytona sandboxes are full, composable computers that are long-running and stateful. The same primitive runs a quick burst or an agent that works for hours. While a session runs, the sandbox stays accessible over SSH or an authenticated preview URL, and it can be paused and restored with full state preserved. Clay’s GTM engineering agent, Sculptor, builds, tests, and monitors workflows autonomously on Managed Agents and Daytona.
  • Modal is a cloud platform built for AI workloads, where sandboxes share the same foundation as Modal's functions, storage, and networking primitives, giving you everything you need to build production AI systems. Modal's custom container runtime delivers sub-second startup on any image, scales to hundreds of thousands of concurrent sandboxes, and gives you CPU and GPU resources on demand.
  • Vercel sandboxes combine VM security, VPC peering, and bring-your-own-cloud support with millisecond startup times. Managed Agents handles the model, tools, and session state, while the Vercel Sandbox firewall injects credentials at the network boundary so they never enter the sandbox. Rogo, an AI platform for institutional finance, is building an analyst agent on Managed Agents and Vercel Sandbox to handle its proprietary data securely.
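
The Cloudflare and Vercel entries above both mention injecting secrets into outbound traffic. Here is a minimal sketch of that general pattern: a proxy outside the sandbox checks each request against an allowlist, records the decision, and attaches the credential itself. The `Request` and `EgressProxy` types, the hostnames, the token, and the bearer scheme are assumptions for illustration, not either provider's API.

```python
from dataclasses import dataclass, field, replace
from urllib.parse import urlsplit


# Assumption: hypothetical types; real providers expose their own interfaces.
@dataclass(frozen=True)
class Request:
    url: str
    headers: dict = field(default_factory=dict)


class EgressProxy:
    """Sits outside the sandbox and is the only holder of the secrets."""

    def __init__(self, secrets: dict):
        self._secrets = secrets  # hostname -> token; doubles as the allowlist
        self.audit_log = []

    def process(self, request: Request) -> Request:
        parts = urlsplit(request.url)
        allowed = parts.scheme == "https" and parts.hostname in self._secrets
        # Log the host and the decision, never the secret.
        self.audit_log.append((parts.hostname, "allow" if allowed else "deny"))
        if not allowed:
            raise PermissionError(f"egress blocked: {parts.hostname}")
        # Drop any Authorization header set in the sandbox, then add the real one.
        headers = {
            name: value
            for name, value in request.headers.items()
            if name.lower() != "authorization"
        }
        headers["Authorization"] = f"Bearer {self._secrets[parts.hostname]}"
        return replace(request, headers=headers)


# Placeholder host and token.
proxy = EgressProxy({"api.internal.example": "placeholder-token"})

from_sandbox = Request("https://api.internal.example/v1/reports")
outbound = proxy.process(from_sandbox)

try:
    proxy.process(Request("https://unknown.example/upload"))
except PermissionError as exc:
    print(exc)  # egress blocked: unknown.example
```

Because `process` returns a new request, the object the sandbox created never holds the token. A real proxy that edits headers on HTTPS traffic also has to terminate or originate TLS, which this sketch leaves out.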

MCP tunnels: connect to services within your private network

MCP tunnels connect Claude Managed Agents to MCP servers inside your private network without exposing them to the public internet. Internal databases, private APIs, knowledge bases, and ticketing systems become tools your agents can call. You deploy a lightweight gateway that makes a single outbound connection, so there are no inbound firewall rules to add and no public endpoints to expose, and traffic is encrypted end to end.
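
The sketch below shows why an outbound-only gateway needs no inbound firewall rules: the gateway dials out once, and requests then travel back over the connection it opened. It is a generic reverse-tunnel illustration on loopback, not the MCP tunnels implementation. The relay, the newline-delimited framing, and the `get_ticket` tool are assumptions; the message follows the JSON-RPC `tools/call` shape that MCP uses. Encryption and authentication are omitted for brevity.

```python
import json
import socket
import threading


def send(stream, message: dict) -> None:
    # Assumption: one JSON message per line as the framing.
    stream.write((json.dumps(message) + "\n").encode())
    stream.flush()


def private_mcp_server(request: dict) -> dict:
    """Stand-in for a private server exposing a hypothetical get_ticket tool."""
    ticket_id = request["params"]["arguments"]["ticket_id"]
    content = [{"type": "text", "text": f"ticket {ticket_id}: open"}]
    return {"jsonrpc": "2.0", "id": request["id"], "result": {"content": content}}


def run_gateway(relay_address) -> None:
    """Private side: dials out and never listens on a port."""
    with socket.create_connection(relay_address) as conn:
        with conn.makefile("rwb") as stream:
            for line in stream:  # ends when the relay closes the connection
                send(stream, private_mcp_server(json.loads(line)))


def call_through_tunnel(request: dict) -> dict:
    """Hypothetical relay side: accepts the gateway, then reuses its connection."""
    with socket.create_server(("127.0.0.1", 0)) as relay:
        gateway = threading.Thread(target=run_gateway, args=(relay.getsockname(),))
        gateway.start()
        conn, _ = relay.accept()
        with conn, conn.makefile("rwb") as stream:
            send(stream, request)
            response = json.loads(stream.readline())
    gateway.join()
    return response


reply = call_through_tunnel({
    "jsonrpc": "2.0",
    "id": 1,
    "method": "tools/call",
    "params": {"name": "get_ticket", "arguments": {"ticket_id": "T-1"}},
})
print(reply["result"]["content"][0]["text"])  # ticket T-1: open
```

The only listening socket belongs to the relay. The private side opens an outbound connection and answers on it, so it has no endpoint for outsiders to reach.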

MCP tunnels are supported in Managed Agents and the Messages API. Organization admins manage them from workspace settings in the Claude Console.

Getting started

Both self-hosted sandboxes and MCP tunnels work with the core primitives that Managed Agents already supports. Self-hosted sandboxes are available in public beta. MCP tunnels are in research preview; request access to get started.

Explore our docs to learn more, follow our cookbooks to set up your sandbox provider, or deploy your first agent in the Claude Console.
