Claude Marketplace: one place to discover plugins, agents, and services from our partners

Find the tools and services to do more with Claude, or list what you've built to grow alongside Claude customers.

  • Product: Claude Platform
  • Date: September 23, 2026
  • Reading time: 3 min

Starting today, the Claude Marketplace brings plugins and connectors, agents and products, and service partners into one place. For customers, it provides a single destination to find the right tools and services. For builders and partners, it offers an easier way to reach teams using Claude.

For customers: discover tools and services to help you do more with Claude

The Claude Marketplace is where teams find what they need to expand how they use Claude. You can:

  • Add connectors and plugins. Choose from more than 2,000 available today, including integrations for Atlassian, Google, Microsoft, Notion, and Salesforce.
  • Buy agents and products. Use a portion of your committed Anthropic spend on Claude-powered software from companies like CrowdStrike, Cursor, Harvey, Legora, Lovable, and Snowflake.
  • Scale with service partners. Connect with a consulting partner or systems integrator from the Claude Partner Network, such as Accenture, Boston Consulting Group, or Deloitte, to build your AI strategy and roll out Claude across your organization.

For builders and partners: get discovered by teams using Claude

Companies that build tools, products, or services for Claude customers can be listed in the Claude Marketplace. Pick the path that fits what you offer:

  • Building for teams that use Claude? Create a connector or plugin using the Model Context Protocol (MCP) and Agent Skills, the open standards pioneered by Anthropic.
  • Selling a Claude-powered agent or product? Apply to list it on the marketplace. Teams can then use a portion of their committed Anthropic spend to buy it.
  • Offering consulting or systems integration? Join the Claude Partner Network to appear in the marketplace, where Claude customers can find and connect with you.
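
For builders weighing the connector path, here is a minimal sketch of what an MCP server does at the protocol level: it answers JSON-RPC 2.0 requests to initialize a session, list its tools, and call one of them. The server name, the get_order_status tool, its order data, the --serve flag, and the pinned protocol version are all assumptions made for illustration. It uses only the Python standard library rather than an MCP SDK, and it does not cover marketplace listing requirements.

```python
import json
import sys

PROTOCOL_VERSION = "2025-06-18"  # Assumption: one published MCP spec revision.
ORDERS = {"A-100": "shipped"}  # Hypothetical data standing in for your product.

# Hypothetical tool, described with a JSON Schema for its arguments.
TOOLS = [{
    "name": "get_order_status",
    "description": "Look up the status of an order by its ID.",
    "inputSchema": {
        "type": "object",
        "properties": {"order_id": {"type": "string"}},
        "required": ["order_id"],
    },
}]


def error(msg_id, code, text):
    """Build a JSON-RPC error response."""
    return {"jsonrpc": "2.0", "id": msg_id,
            "error": {"code": code, "message": text}}


def handle(msg):
    """Return the response to one message, or None for a notification."""
    if "id" not in msg:
        return None  # Notifications carry no id and get no reply.
    method, params = msg.get("method"), msg.get("params", {})
    if method == "initialize":
        result = {
            "protocolVersion": PROTOCOL_VERSION,
            "capabilities": {"tools": {}},
            "serverInfo": {"name": "example-orders", "version": "0.1.0"},
        }
    elif method == "ping":
        result = {}
    elif method == "tools/list":
        result = {"tools": TOOLS}
    elif method == "tools/call":
        if params.get("name") != "get_order_status":
            return error(msg["id"], -32602, "Unknown tool")
        order_id = params.get("arguments", {}).get("order_id")
        status = ORDERS.get(order_id)
        # A failed lookup is a tool result flagged with isError, so the
        # model can read the message and decide what to do next.
        result = {
            "content": [{"type": "text", "text": status or "Order not found"}],
            "isError": status is None,
        }
    else:
        return error(msg["id"], -32601, "Method not found")
    return {"jsonrpc": "2.0", "id": msg["id"], "result": result}


def serve():
    """Read newline-delimited JSON from stdin and reply on stdout."""
    for line in sys.stdin:
        if line.strip():
            reply = handle(json.loads(line))
            if reply is not None:
                print(json.dumps(reply), flush=True)


if __name__ == "__main__":
    if "--serve" in sys.argv:  # Hypothetical flag for this sketch.
        serve()
    else:
        # Without the flag, print the tool list as a quick local check.
        demo = {"jsonrpc": "2.0", "id": 1, "method": "tools/list"}
        print(json.dumps(handle(demo), indent=2))
```

Keeping handle separate from serve lets you test the protocol logic without any transport. A production connector would likely be built on an MCP SDK and add input validation, authentication, and a network transport.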

Customer spotlight

Through the Claude Marketplace, CodeRabbit put part of its Anthropic commitment toward Vercel, where its coding agents run. Power Digital and ThoughtSpot put part of theirs toward Snowflake, where their data lives.

Getting started

The Claude Marketplace is live today. Explore the tools, agents, and services that can help your teams do more with Claude. If you're a builder or partner, see the ways to join the marketplace and grow alongside Claude customers.
