Introducing Claude Meetings

Add Claude to your video call and get the work started while you talk

  • Date: November 12, 2026
  • Reading time: 5 min

Claude can now join your video calls as a visible participant, follow the conversation and start on work during the meeting. Claude Meetings is now in beta.

Your team can ask Claude questions during the meeting, out loud or in chat. By default, Claude answers in writing, and it can use your connected tools with your permission.

Screenshot of a meeting with Claude as a participant

Claude also works with you live to build docs, whiteboards, or other artifacts while teammates on the invite refine them. Claude writes the notes and action items, so no one on the call has to.

Claude Meetings is starting to roll out in beta on Team and Enterprise plans, with support for Google Meet. Support for other video conferencing platforms is coming soon.

What it looks like

Say your team is planning a customer event, and Claude is on the call. You say, “Claude, start a doc for this plan.” Claude writes up what the team has said so far, and teammates on the invite can edit the plan while you keep talking.

When you start discussing the budget, someone asks Claude what last year’s event cost. Claude asks for their approval to look it up, posts the figure in the meeting chat, and compares it to the current plan. When the conversation turns to timelines, someone asks Claude to put the schedule on a whiteboard, and the team works on it alongside the doc.

Screenshot showing a meeting with the customer event plan

Before the meeting ends, someone asks Claude to share a recap with the team. After the call, the notes, action items, plan, and whiteboard are on the meeting’s page in claude.ai.

Screenshot showing a meeting document in progress

Later, you can go back to meetings you were part of and ask Claude about them, or add Claude to the next one from your calendar in claude.ai.

We’re working with partners like Gong, Attention, Granola, Fireflies.ai, Otter, and Plaud, so you’ll soon be able to send a meeting’s transcript to the tools your team already uses.

Security and privacy

Claude adds a separate page for each meeting in claude.ai with the notes, transcript, and anything it built. People from your organization who are on the invite can see the page and edit what Claude made. The meeting can also be shared from that page with others in your organization.

On Team plans, Claude can join calls with outside guests by default, and an admin can turn this off. On Enterprise plans, until an admin allows it, Claude stays out of those calls and leaves if someone from outside joins partway through. When Claude is on a call with outside guests, it posts its notice in the call’s chat but doesn’t reply there, and what guests say is included in the notes and transcript.
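
If it helps to see the guest rules side by side, here is a minimal sketch of them as a decision function. It isn’t a product API: GuestPolicy, can_be_on_call, and replies_in_chat are hypothetical names, and modeling the admin setting as a single on/off/unset value is an assumption.

```python
from dataclasses import dataclass
from typing import Optional


@dataclass(frozen=True)
class GuestPolicy:
    """Hypothetical model of an organization's outside-guest setting."""
    plan: str  # assumed values: "team" or "enterprise"
    # Assumption: None means no admin has changed the plan's default.
    admin_allows_guests: Optional[bool] = None


def can_be_on_call(policy: GuestPolicy, has_outside_guest: bool) -> bool:
    """Hypothetical check; covers only the outside-guest rule."""
    if not has_outside_guest:
        return True
    if policy.admin_allows_guests is not None:
        return policy.admin_allows_guests  # an admin's choice overrides the default
    return policy.plan == "team"  # default: on for Team, off for Enterprise


def replies_in_chat(has_outside_guest: bool) -> bool:
    """Hypothetical check: no chat replies while an outside guest is present."""
    return not has_outside_guest
```

Running can_be_on_call again each time someone joins would capture the Enterprise case where Claude leaves partway through: the result flips to False once an outside guest appears and no admin has allowed it.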

Claude uses each person’s connected tools with that person’s permission. It asks the first time, and a yes applies going forward. For now, when someone makes the request out loud, Claude asks every time so it can confirm who’s speaking. An answer posted in the call’s chat is visible to everyone on the call.
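
The permission flow can be sketched roughly as follows. ToolPermissions and its methods are hypothetical names for illustration only.

```python
class ToolPermissions:
    """Hypothetical record of who has approved use of their connected tools."""

    def __init__(self) -> None:
        self._approved: set[str] = set()

    def needs_prompt(self, person: str, spoken: bool) -> bool:
        # Spoken requests always prompt, to confirm who is speaking.
        # Other requests prompt the first time, and a yes applies going forward.
        return spoken or person not in self._approved

    def record_yes(self, person: str) -> None:
        # A yes carries forward.
        self._approved.add(person)
```

In this sketch, someone who approves once isn’t asked again for requests typed in chat, but is still asked whenever they make a request out loud.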

When Claude joins, it appears as a participant and posts a notice in the call’s chat. It saves a transcript, a summary, and screen descriptions, but not audio.

Before you add Claude or turn on auto-join, make sure everyone on your calls is OK with being transcribed.

Getting started

Claude joins when someone adds it or has auto-join on. Google Meet is supported today, with other platforms coming soon. On Team plans, inviting Claude to your meetings is available by default, and an admin can turn it off. On Enterprise plans, an admin turns it on for all or part of the organization. While in beta, Claude Meetings isn’t available to some organizations, including those with zero data retention (ZDR), HIPAA-ready configuration, or customer-managed encryption keys (CMEK).
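
As a rough way to check where you stand, the availability rules might be written like this. The function can_invite_claude, its parameters, and the short labels for plans and configurations are hypothetical, not real settings or API names.

```python
# Hypothetical labels. Only the three named exclusions are listed;
# other organizations may also be excluded during the beta.
BETA_EXCLUDED = frozenset({"zdr", "hipaa_ready", "cmek"})


def can_invite_claude(
    plan: str,
    org_configs: set[str],
    team_admin_turned_off: bool = False,
    enterprise_enabled_for_user: bool = False,
) -> bool:
    """Hypothetical availability check for one person during the beta."""
    if org_configs & BETA_EXCLUDED:
        return False  # excluded regardless of plan or admin settings
    if plan == "team":
        return not team_admin_turned_off  # on unless an admin turned it off
    if plan == "enterprise":
        # Off unless an admin turned it on for this part of the organization.
        return enterprise_enabled_for_user
    return False  # the beta covers only Team and Enterprise plans
```

Because the exclusion list may be incomplete, treat a True result as “not ruled out” rather than a guarantee of access.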

During the beta, Claude’s notes and transcripts are free on Team and Enterprise plans. So are its answers in your calls, unless an answer uses one of your connected tools, in which case it counts toward your plan’s usage. The docs, whiteboards, and other artifacts Claude makes in a call are free through February 10, 2027.
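
Since two different time windows apply, a small sketch may make the pricing easier to follow. The function usage_status, its parameters, and the kind labels are hypothetical. It assumes “through February 10, 2027” includes that day, and it returns "not stated" wherever this post doesn’t give a price.

```python
from datetime import date

# Assumption: the cutoff date itself is included in the free period.
ARTIFACTS_FREE_THROUGH = date(2027, 2, 10)


def usage_status(
    kind: str,
    on: date,
    in_beta: bool,
    uses_connected_tool: bool = False,
) -> str:
    """Hypothetical lookup for Team and Enterprise plans."""
    if kind == "artifact":  # docs, whiteboards, and other artifacts
        return "free" if on <= ARTIFACTS_FREE_THROUGH else "not stated"
    if not in_beta:
        return "not stated"  # the remaining rules cover only the beta
    if kind in ("notes", "transcript"):
        return "free"
    if kind == "answer":
        return "counts toward usage" if uses_connected_tool else "free"
    raise ValueError(f"unknown kind: {kind}")
```

Artifacts are checked first because their free period is tied to a calendar date, while notes, transcripts, and answers are tied to the beta itself.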

Setup steps are in the Help Center.
