Choosing a Claude model and effort level in Claude Code

  • Product: Claude Code
  • Author: Lydia Hallie
  • Date: July 7, 2026
  • Reading time: 3 min

Key takeaways:

  • Model selection picks the set of fixed weights that handles your request, and with it the overall capability range. You can give a model context and steer it, but its underlying knowledge and capabilities are set.
  • Effort means more than "thinking time." It controls how much work Claude does on your request overall, including how many files it reads, which tools it uses, and how many steps it takes before it checks back in with you.
  • Choose smaller models for routine tasks and larger models for complex or ambiguous ones. Start with each model's default effort level, and tune it as a general preference based on the type of work you do rather than task by task.
  • If Claude had all the pertinent context, clearly tried, and still got it wrong, that's a signal to pick a more capable model. If Claude got it wrong by skipping a file, not running the tests, or bailing on a refactor partway through, pick a higher effort level.

Claude Code effort level and model selection

Claude Code gives you two settings that appear to "make the answer better": the model and the effort level. You may expect that larger models like Claude Fable 5 produce smarter output than Claude Sonnet, and that a higher effort level means Claude thinks longer before it answers.

The first assumption is accurate. Our largest models are more capable, according to industry-standard benchmarks.

But effort means more than just "thinking time." Effort level controls how much work Claude does on your request overall. This does include how long the model thinks, but also:

  • How many files it reads;
  • How much it verifies; and
  • How far it pushes through a multi-step task before checking in with you.

At higher effort, Claude takes more of those actions (reading files, running tests, double-checking) before it comes back to you. At lower effort, it would rather ask you for more context than spend tokens figuring something out on its own.

How model selection works

When you press enter, Claude Code assembles your message together with the system prompt, tool definitions, your CLAUDE.md, the conversation history, and any files in context. All of this is sent as one request to the API.

[Figure: Everything Claude Code has gets packed into one API request. On the server, the text is tokenized before it ever reaches the model.]

The model never sees that request as plain text, though. The first thing that happens on the server is tokenization: the text is split into pieces, and each piece is mapped to an integer from a fixed vocabulary the model was trained with. For example, const might map to 1978 and await might map to 4293. From here on, your prompt is an array of integers.

[Figure: The tokenizer splits your text into pieces and maps each piece to an integer in a fixed vocabulary. Each chunk in the top row becomes its token ID (bottom row); IDs shown are illustrative.]
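
A toy tokenizer shows the text-to-integers step. This sketch uses greedy longest-match over a five-entry vocabulary as a stand-in; it is not Claude's tokenizer. The IDs for const and await are the illustrative ones from above, and the rest are made up.

```python
# Hypothetical vocabulary: every ID here is illustrative.
VOCAB = {"const": 1978, "await": 4293, " ": 11, "x": 87, "=": 28}


def tokenize(text, vocab):
    """Map text to token IDs by greedy longest-match (a simplified stand-in)."""
    ids = []
    pos = 0
    while pos < len(text):
        # Find every vocabulary piece that starts at the current position.
        matches = [piece for piece in vocab if text.startswith(piece, pos)]
        if not matches:
            raise ValueError(f"no token for text at position {pos}")
        # Take the longest piece and move past it.
        piece = max(matches, key=len)
        ids.append(vocab[piece])
        pos += len(piece)
    return ids


print(tokenize("const x = await", VOCAB))
# [1978, 11, 87, 11, 28, 11, 4293]
```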

The model's job is to take that array and predict which token comes next. It does this by computing a probability for every token in its vocabulary and picking from the most likely candidates. After const x = await, a well-trained model puts high probability on fetch and near-zero probability on banana.

[Figure: The model’s prediction is a probability for every token in its vocabulary. The gap between the top guess and an unrelated one is enormous.]
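
To see why that gap gets so large, here is a sketch using softmax, the standard way language models turn raw scores into probabilities. The four candidate tokens and their scores are made-up values, not real model output.

```python
import math

# Hypothetical raw scores for the token after "const x = await".
scores = {"fetch": 9.0, "Promise": 7.0, "db": 6.0, "banana": -4.0}


def softmax(raw):
    """Convert raw scores into probabilities that sum to 1."""
    # Subtracting the max avoids overflow and leaves the result unchanged.
    top = max(raw.values())
    exps = {token: math.exp(score - top) for token, score in raw.items()}
    total = sum(exps.values())
    return {token: value / total for token, value in exps.items()}


probs = softmax(scores)
best = max(probs, key=probs.get)
print(best)
# fetch
```

Because softmax exponentiates, a modest difference in scores becomes a huge ratio in probabilities: the 13-point gap between fetch and banana here works out to a factor of e^13, over 400,000.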

The weights (also called parameters) are what turn your input tokens into those probabilities. They are billions of numbers organized into large matrices. To predict one token, the model runs your input through those matrices in a long chain of matrix multiplications and reads the probabilities at the end. The weights are where everything the model "knows" lives.

The weights of each model are set during training, and by the time you're sending requests they're read-only. Nothing in your prompt, your CLAUDE.md, or your context changes them. (If you've run into the word inference, that's all it means: using the model after training is done, with the weights fixed.)

[Figure: Your prompt goes in, probabilities come out. The weights in the middle don’t change.]
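
A tiny network makes the read-only idea concrete. This is a sketch, not Claude's architecture: the vocabulary and matrix values are invented, and averaging the embeddings stands in for the much richer way real models combine tokens.

```python
import math

# Hypothetical "weights". Tuples are immutable, so inference can only read them.
VOCAB = ("const", "await", "fetch", "banana")
EMBED = ((1.0, 0.0), (0.0, 1.0), (0.5, 0.5), (0.0, 0.0))  # one row per token
HIDDEN = ((1.0, 0.0), (0.0, 2.0))
OUTPUT = ((0.0, 1.0, 1.0, -2.0), (0.0, 0.0, 2.0, -2.0))  # one column per token


def vec_mat(vec, mat):
    """Multiply a row vector by a matrix."""
    return [sum(a * b for a, b in zip(vec, col)) for col in zip(*mat)]


def predict(token_ids):
    """Run token IDs through the fixed matrices and return probabilities."""
    rows = [EMBED[i] for i in token_ids]
    # Simplification: average the embeddings into a single vector.
    x = [sum(col) / len(rows) for col in zip(*rows)]
    hidden = [max(0.0, v) for v in vec_mat(x, HIDDEN)]  # ReLU nonlinearity
    scores = vec_mat(hidden, OUTPUT)
    # Softmax turns the final scores into probabilities.
    exps = [math.exp(s - max(scores)) for s in scores]
    return {token: e / sum(exps) for token, e in zip(VOCAB, exps)}


probs = predict([0, 1])  # IDs for "const" and "await" in this toy vocabulary
print(max(probs, key=probs.get))
# fetch
```

Call predict as many times as you like, with any input: the probabilities change with the prompt, but nothing ever writes to the matrices.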

Everything Claude knows about TypeScript, popular frameworks, idiomatic Go, or programming in general was encoded into those weights at training time.

Your prompt and context can still steer the prediction (putting your real code in front of Claude is steering, and it works really well), but they don't add anything to the weights themselves.

If a library didn't exist when the model was trained, it isn't in the weights. You can put the docs in context and Claude will use them, but that's steering, not teaching. The docs influence Claude’s response only for requests that include them; the underlying model doesn’t retain the information.

So when Claude confidently calls an API that doesn't exist (a hallucination), that's the weights producing a token sequence that looks plausible from training patterns, not a failed lookup.
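
Here is a toy version of steering versus teaching. The method names, the scores, and the flat boost for names mentioned in context are all hypothetical, and real models don't steer through a lookup like this. Assume the new library only offers client.iter_rows.

```python
from types import MappingProxyType

# Hypothetical frozen preferences; MappingProxyType is a read-only view.
WEIGHTS = MappingProxyType({
    "client.fetch_all": 2.0,  # looks like training patterns, but doesn't exist here
    "client.iter_rows": 0.5,  # the real call, with no learned reason to prefer it
})
CONTEXT_BOOST = 3.0  # assumption: names seen in context get a temporary lift


def predict_call(context):
    """Pick the highest-scoring call for this request only."""
    scores = {
        name: score + (CONTEXT_BOOST if name in context else 0.0)
        for name, score in WEIGHTS.items()
    }
    return max(scores, key=scores.get)


prompt = "List the rows."
docs = "Docs: call client.iter_rows() to list rows."

print(predict_call(prompt))         # client.fetch_all (plausible, but wrong)
print(predict_call(docs + prompt))  # client.iter_rows (steered by the docs)
print(predict_call(prompt))         # client.fetch_all (nothing was learned)
```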

So what does changing the model actually do? It swaps which set of frozen weights handles your request.

The model doesn't generate a whole answer at once. It predicts one token, appends it to the sequence, and runs the whole computation again to get the next one. A 200-token response is 200 separate passes through the weights. This loop is where most of your wait time and your output cost come from.

[Figure: The sequence grows by exactly one token per step. The model re-reads the whole array each time to predict what comes next.]
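
The loop itself is short. In this sketch, a hypothetical lookup table stands in for the pass through the weights, and the <end> marker is an assumed stop token.

```python
END = "<end>"  # assumed stop token

# Hypothetical stand-in for the model: maps the last token to the next one.
NEXT = {"await": "fetch", "fetch": "(", "(": "url", "url": ")", ")": END}


def predict_next(tokens):
    """Receive the whole sequence; this toy only looks at the last token."""
    return NEXT[tokens[-1]]


def generate(prompt):
    """Append one token per pass until the stop token appears."""
    tokens = list(prompt)
    passes = 0
    while tokens[-1] != END:
        tokens.append(predict_next(tokens))
        passes += 1
    return tokens, passes


tokens, passes = generate(["const", "x", "=", "await"])
print(passes)
# 5
```

Five new tokens take five passes. Serving systems commonly cache intermediate results for earlier tokens so that work isn't redone from scratch, but each new token still depends on everything before it.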

So the model setting decides which weights handle your request, and it also decides what each output token costs.

What it doesn't fix is how many tokens get generated. That number can vary a lot for the same prompt, depending on how much work Claude decides to do.

This is what effort level controls: how much work Claude decides to do for each turn.
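
Roughly, the two settings act on different factors of your output cost. The symbols below are my own shorthand, and the price and token counts are hypothetical numbers chosen for easy arithmetic.

```latex
% C_out: output cost, p_model: price per output token, N_out: tokens generated
C_{\text{out}} = p_{\text{model}} \times N_{\text{out}}(\text{task}, \text{effort})

% Hypothetical price of $10 per million output tokens, same prompt, two token counts
\frac{\$10}{10^{6}} \times 1{,}000 = \$0.01
\qquad
\frac{\$10}{10^{6}} \times 7{,}000 = \$0.07
```

Switching models sets the first factor directly; changing effort mainly moves the second.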

How Claude Code effort level works

When Claude Code is working on a task, the tokens it generates fall into a few categories:

  • Thinking: the reasoning you see streaming before and between actions.
  • Tool calls: structured blocks naming a tool like Read or Edit and its arguments, which Claude Code then parses and executes.
  • Text to you: the plan, progress updates, the summary at the end.

These are all ordinary output tokens from the same loop, billed at the same rate. Thinking tokens, for example, are generated exactly like any other output token and stay in context for the rest of that turn.

When Claude moves on to writing code, its earlier reasoning is part of the input, just like a file it has read.

[Figure: All of Claude’s output is tokens. Thinking, tool calls, and text to you are all generated from the same loop.]
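
A quick sketch of that accounting for a single turn. The Block type, token counts, starting context size, and price are all hypothetical, and tool results are left out to keep the focus on what Claude generates.

```python
from dataclasses import dataclass


@dataclass(frozen=True)
class Block:
    """A hypothetical chunk of model output."""
    kind: str  # "thinking", "tool_call", or "text"
    tokens: int


PRICE_PER_TOKEN = 10  # made-up cost units; one rate for every kind of block

turn = [
    Block("thinking", 600),
    Block("tool_call", 120),
    Block("thinking", 300),
    Block("tool_call", 180),
    Block("text", 200),
]

# Billing ignores the kind of block.
cost = sum(block.tokens for block in turn) * PRICE_PER_TOKEN

# Each block becomes input for the blocks that follow it.
context = 5000  # assumed size of the initial request
seen_by_block = []
for block in turn:
    seen_by_block.append(context)
    context += block.tokens

print(cost)           # 14000
print(seen_by_block)  # [5000, 5600, 5720, 6020, 6200]
```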

How does effort change any of this? The effort level is sent to the model as part of the request, right alongside your prompt. The model was trained on how to behave at each effort level, and that learned behavior is baked into the frozen weights.

When your request arrives, the effort level is one more input the model responds to, the same way it responds to your prompt text. It sets how thorough and how certain Claude needs to be before it considers the task done.

Claude weighs this on every turn, so a higher effort level means more tokens spent to reach a higher-confidence answer.

[Figure: Same prompt, two effort levels. The high-effort path generates roughly 7x more tokens to reach a higher-confidence answer.]
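
One way to picture this is as a confidence bar Claude has to clear before it stops. This is only an analogy, since the real behavior is learned rather than coded as a threshold. The level names, thresholds, and token counts are assumptions, picked so the low-to-high ratio lands on 7x.

```python
# Hypothetical confidence each effort level requires before calling the task done.
CONFIDENCE_BAR = {"low": 0.5, "medium": 0.9, "high": 0.99}
TOKENS_PER_ACTION = 500  # assumed cost of one read, test run, or check


def tokens_spent(effort):
    """Keep acting until confidence reaches the bar for this effort level."""
    uncertainty = 1.0
    tokens = 0
    while 1.0 - uncertainty < CONFIDENCE_BAR[effort]:
        uncertainty /= 2  # assumption: each action halves the remaining doubt
        tokens += TOKENS_PER_ACTION
    return tokens


for level in CONFIDENCE_BAR:
    print(level, tokens_spent(level))
# low 500
# medium 2000
# high 3500
```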

At higher effort levels, Claude often starts by creating a plan, and the effort level influences that plan's depth and breadth. The plan is not frozen in place, though. As results come back from its actions, Claude updates its view of how much progress it has made and how certain it is of the result so far.

So when step 1 of a three-hypothesis debugging plan finds the bug, "investigate hypotheses 2 and 3" may no longer be necessary. Claude will typically say so explicitly ("the first check found it, so the remaining checks aren't needed") and skip ahead. You see this happen in Claude Code when task lists get revised mid-run.

At higher effort levels, Claude is more inclined to check additional hypotheses or verify correctness, but it generally won’t inflate usage on simple tasks. In fact, our team pays close attention to “overthinking” during model training because it degrades effectiveness.
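
The three-hypothesis example can be sketched as a plan that shrinks as results arrive. The debug helper, the hypothesis names, and the rule that only high effort adds a verification step are simplifying assumptions.

```python
def debug(hypotheses, check, effort):
    """Work through a plan, dropping steps that are no longer needed (toy model)."""
    log = []
    plan = list(hypotheses)
    while plan:
        hypothesis = plan.pop(0)
        log.append(f"checked {hypothesis}")
        if check(hypothesis):
            # The bug is found, so the rest of the plan is obsolete.
            if plan:
                log.append(f"skipped {len(plan)} remaining checks")
            # Assumption: high effort spends extra work confirming the fix.
            if effort == "high":
                log.append("verified fix with tests")
            break
    return log


hypotheses = ["stale cache", "off-by-one", "race condition"]  # hypothetical
print(debug(hypotheses, lambda h: h == "stale cache", "high"))
# ['checked stale cache', 'skipped 2 remaining checks', 'verified fix with tests']
```

Even at high effort, the toy skips the two dead hypotheses; the extra work goes into confirming the answer.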

Picking an effort level

Our guidance is to use the model’s default effort level for most tasks. At the default, Claude scales its token usage to what most people would want to spend on a task.

Think of effort as a manual override for how hard and how long Claude works. Change it deliberately when your domain or type of work gives you a strong preference for thoroughness or speed. Treat it as a general preference rather than a task-by-task decision.

One practical data point following the launch of Claude Opus 4.8: in our testing, Opus 4.8 at its default effort setting produced better results than Opus 4.7 at its default on the same task, for about the same number of tokens.

What to change when Claude gets it wrong

When Claude gets something wrong, your first instinct shouldn’t be to adjust a knob, but to examine the context you have provided. Is your prompt too vague? Is Claude connected to the right tools? Equipped with the right skills?

If you're increasing effort on a task that shouldn't need it, the fix is often upstream, in your context, your CLAUDE.md, or how the task is scoped.

But assuming you have provided clear context and Claude still gets something wrong, the question to ask yourself is: did it not try hard enough, or did it not know enough?

[Figure: Two questions, one fallback. Use the heuristic as a starting point, not a hard rule.]

Model: The problem was too hard

Pick a larger model when the problem is genuinely hard: subtle bugs, unfamiliar domains, or architecture decisions. A larger model helps when the smaller one is confidently wrong no matter how much context you give it.

Larger models are also better at handling ambiguity, whereas smaller models do best with specific instructions that direct execution.

Pick a smaller model when the work is routine: edits you can describe precisely, mechanical changes, or questions about code that's already in context. There's no reason to pay for capability the task doesn't need.

If Claude had all the pertinent context, clearly tried, and still got it wrong, that's a signal to pick a larger model. If you're on the larger model and the work has been routine for a while, dropping down will increase speed and typically reduce cost without hurting output quality.

Effort: Claude didn’t try hard enough

Pick a higher effort level if Claude got it wrong by skipping a file, not running the tests, or not double-checking its work. This is most relevant if you selected an effort level below the model’s default.
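
Put together, the triage order (context first, then effort or model) can be sketched as a small function. The function and its flags are hypothetical names for judgments you make yourself, so treat it as a starting point rather than a rule.

```python
def next_adjustment(context_is_clear, skipped_work):
    """Suggest what to change after Claude gets something wrong (heuristic only).

    context_is_clear: prompt, tools, skills, and CLAUDE.md cover the task.
    skipped_work: Claude skipped a file, the tests, or a double-check.
    """
    if not context_is_clear:
        # Look upstream before touching either setting.
        return "fix the context"
    if skipped_work:
        # It didn't try hard enough.
        return "raise effort"
    # It had the context and clearly tried, so it didn't know enough.
    return "use a larger model"


print(next_adjustment(context_is_clear=True, skipped_work=True))
# raise effort
```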

Fable vs. Opus vs. Sonnet: The specialist, the expert, and the generalist

One way I like to think about how the two settings relate: Fable is a specialist who's seen problems almost no one else has, Opus is the expert, and Sonnet is a really good generalist. The effort level decides how much time any of them spends on your task.

Opus at low effort is like getting five minutes with an expert who has deep experience with problems like yours. They bring knowledge that isn't anywhere in your codebase: patterns they've seen before, gotchas they know to check for, the kind of thing you only get from having solved a lot of similar problems. But five minutes buys only a quick read of your code, not a careful one.

Sonnet at high effort is like giving a really good generalist the whole afternoon. They'll read everything, run things, double-check their work, and end up understanding your specific code thoroughly. What they bring less of is that "I've seen exactly this before" recognition.

Fable, even at low effort, is that specialist glancing at the problem everyone else is stuck on and still spotting the thing no one else would. That recognition is what you're paying the most for, so it's worth saving for the tasks that genuinely need it.

None of these is universally better. The model setting is roughly how capable; the effort setting is roughly how thorough. Most real tasks need some of both.

Effort, model, and token consumption

So how do model selection, effort, and token consumption all interact? It depends on the task.

On routine work at the same effort level, a smaller and a larger model will generally both get it right. The larger model spends more tokens on extra verification steps, at a higher per-token price. That's why dropping to the smaller model for routine stretches saves real money at no quality cost.

[Figure: Curves are for illustration purposes only, shown for a single task simple enough to be accomplished quickly by both models. They do not represent real benchmark data.]

On harder, multi-step work, the equation is different. The smaller model has to grind toward the limit of its ability, burning iterations, while the larger model reaches the same quality bar in fewer steps.

You're paying more per token for the larger model, but on tasks that genuinely stretch the smaller one, the total cost per task can come out lower. More importantly, the larger model can accomplish tasks the smaller one cannot, even at the highest effort settings.

This is most pronounced with Fable, which pulls furthest ahead on long, multi-step work. In our testing, it finished jobs Opus and Sonnet couldn't complete at any effort level. It also costs the most per token, which is the other reason to save it for the work that needs it.

[Figure: Curves are for illustration purposes only, shown for a single task hard enough to stretch both models. They do not represent real benchmark data.]

The key point in the graphs above is that the effort level sets how far Claude is willing to travel along the curve, not how far it will need to travel to complete the task.
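
The flip between routine and hard work comes down to simple arithmetic. All prices and token counts in this sketch are made up; they are not real pricing or benchmark data.

```python
# Hypothetical price per 1,000 output tokens, in arbitrary units.
PRICE = {"small": 3, "large": 5}

# Hypothetical thousands of tokens each model needs to finish the task.
TOKENS = {
    "routine": {"small": 10, "large": 12},  # large adds extra verification
    "hard": {"small": 200, "large": 80},    # small burns iterations
}


def task_cost(task, model):
    """Total cost is per-token price times tokens used."""
    return PRICE[model] * TOKENS[task][model]


for task in TOKENS:
    print(task, task_cost(task, "small"), task_cost(task, "large"))
# routine 30 60
# hard 600 400
```

The larger model comes out cheaper once its token count, relative to the smaller model's, drops below the price ratio (3/5 with these numbers).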

One more nuance: effort shapes token consumption but doesn't limit it. The only hard cap in the system is max_tokens, which truncates a response mid-stream when hit. It’s a blunt instrument, mostly relevant to API developers. Softer controls, like task budgets or asking Claude in your prompt to keep it brief, are more helpful. They act as guidance the model is trained to follow (it will look to wrap up its tasks as it nears the limit) rather than a wall it runs into.
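
Here is a toy comparison of the two behaviors. The step names, token costs, and both helpers are hypothetical, and the soft version models with an explicit check what the real model does through training.

```python
# Hypothetical steps and their token costs.
STEPS = [("read files", 400), ("edit code", 500), ("run tests", 300), ("extra checks", 600)]
SUMMARY = ("summary", 100)


def hard_cap(steps, max_tokens):
    """Run everything in order and get cut off mid-step at the limit."""
    done, used = [], 0
    for name, cost in [*steps, SUMMARY]:
        if used + cost > max_tokens:
            done.append(f"{name} (truncated)")
            break
        done.append(name)
        used += cost
    return done


def soft_budget(steps, budget):
    """Stop starting new steps when the budget gets tight, then wrap up."""
    done, used = [], 0
    for name, cost in steps:
        # Leave room for the closing summary.
        if used + cost + SUMMARY[1] > budget:
            break
        done.append(name)
        used += cost
    done.append(SUMMARY[0])  # always concludes, even if that overshoots
    return done


print(hard_cap(STEPS, 1500))
# ['read files', 'edit code', 'run tests', 'extra checks (truncated)']
print(soft_budget(STEPS, 1500))
# ['read files', 'edit code', 'run tests', 'summary']
```

With the same limit, the hard cap leaves a half-finished step and no summary, while the soft budget drops the optional work and finishes cleanly.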

Start with the defaults, then reach for the dials

Most of the time, you shouldn't be thinking about either setting. When a result misses the mark, ask, “Did Claude not know enough, or did it not try hard enough?” and adjust as needed.

For the full set of efficiency techniques, see “Maximizing the value of your Claude Code sessions.”

This article was written by Lydia Hallie, member of technical staff on the Claude Code team.
