The full Claude Platform, available on Google Cloud

Use Claude Models on Google Cloud (Anthropic managed) to access Claude Platform features with Google Cloud authentication, billing, and commitment retirement.

  • Product: Claude Platform
  • Date: October 22, 2026
  • Reading time: 2 min

Claude Models on Google Cloud (Anthropic managed) is now generally available. It gives Google Cloud customers the full set of Claude Platform features with Google Cloud IAM credentials, billing, and commitment retirement. Claude also remains available via the Google managed offering, where Google is the data processor.

Access the complete Claude Platform on Google Cloud

With the Anthropic managed offering, Google Cloud customers now receive the full set of Claude API features, with new features and betas shipping the same day they go live on the native Claude Platform.

The Anthropic managed offering works with existing Google Cloud IAM credentials, so teams can stay within the tools and permissions they already manage. Billing comes through a single Google Cloud invoice, and Claude usage draws down your existing Google Cloud commitment.

Claude Models on Google Cloud (Anthropic managed) is currently available with US and Global endpoints.

What’s included

Google Cloud customers using the Anthropic managed offering get the full set of Claude Platform features, so they can:

  • Build and deploy agents
  • Connect to systems and knowledge
  • Manage cost and performance

Fast Mode on Claude Opus 5.5 is also generally available for customers using Claude Models on Google Cloud (Anthropic managed). Fast Mode prioritizes speed, generating output tokens up to 2.5x faster. It suits rapid iteration, live debugging, and interactive agents, where faster output means a better user experience. Input and output tokens cost $8 and $40 per million, respectively.
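
For a rough sense of what those numbers mean per request, here is a back-of-the-envelope sketch. It assumes the listed prices apply with no discounts or other adjustments, and it treats 2.5x as the best case. The token counts, the 50 tokens-per-second baseline, and both function names are hypothetical placeholders, not measured figures.

```python
from decimal import Decimal

INPUT_USD_PER_MILLION = Decimal("8")    # listed input price
OUTPUT_USD_PER_MILLION = Decimal("40")  # listed output price
MAX_SPEEDUP = 2.5                       # "up to" 2.5x, so an upper bound


def request_cost(input_tokens: int, output_tokens: int) -> Decimal:
    """Hypothetical helper: list-price cost in USD (assumes no discounts)."""
    total = (input_tokens * INPUT_USD_PER_MILLION
             + output_tokens * OUTPUT_USD_PER_MILLION)
    return total / 1_000_000


def generation_seconds(output_tokens: int, baseline_tps: float,
                       speedup: float = 1.0) -> float:
    """Hypothetical helper: output generation time only, ignoring other latency."""
    return output_tokens / (baseline_tps * speedup)


# Hypothetical request: 20,000 input tokens, 5,000 output tokens.
print(f"${request_cost(20_000, 5_000):.2f}")       # $0.36
# Hypothetical baseline of 50 output tokens per second.
print(generation_seconds(5_000, 50))               # 100.0
print(generation_seconds(5_000, 50, MAX_SPEEDUP))  # 40.0
```

Because the speedup is stated for output token generation, requests with long responses stand to save the most time.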

See the full list of features available on Claude Models on Google Cloud in our documentation.

Customers using the Anthropic managed offering also get access to the Claude Console, Anthropic’s development environment for observing and managing agents built with Claude. The Console includes tools to write prompts, configure agents and run them in hosted environments, monitor usage and costs, and manage access and security per workspace.

Claude Fable 5.1, Opus 5.5, Sonnet 5.5, and Haiku 5.5 are available, with new models shipping on the Anthropic managed offering as they launch.

Two paths to build with Claude

There are two ways to build with Claude on Google Cloud.

Claude Models on Google Cloud (Anthropic managed) is best for customers who want full Claude Platform feature parity through Google Cloud, including day-zero access to all beta and generally available features. Anthropic operates the service and acts as the data processor.

Claude Models on Google Cloud (Google managed) remains the best choice for customers who need Google Cloud as the data processor, have strict regional data residency requirements, or want native Google Cloud integrations like Model Armor or Agent Engine.
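
One way to read the two paths is as a simple decision rule. This sketch assumes that any of the three Google managed criteria is a hard requirement and therefore outranks feature parity; that ordering is an assumption, and the Requirements class and suggest_offering function are hypothetical names for illustration.

```python
from dataclasses import dataclass


@dataclass(frozen=True)
class Requirements:
    """Hypothetical checklist of the Google managed criteria."""
    google_as_data_processor: bool = False
    strict_regional_residency: bool = False
    native_integrations: bool = False  # e.g. Model Armor or Agent Engine


def suggest_offering(req: Requirements) -> str:
    """Hypothetical helper: suggest which offering to evaluate first."""
    # Assumption: any one of these needs outranks day-zero feature access.
    if (req.google_as_data_processor
            or req.strict_regional_residency
            or req.native_integrations):
        return "Google managed"
    # Otherwise, prefer full Claude Platform feature parity.
    return "Anthropic managed"


print(suggest_offering(Requirements()))                          # Anthropic managed
print(suggest_offering(Requirements(native_integrations=True)))  # Google managed
```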

Get started

The Anthropic managed offering is generally available today. To get started, open Claude Models on Google Cloud (Anthropic managed) or explore the documentation.

If you have an existing discount, please contact your Anthropic or Google Cloud account executive before you start using the Anthropic managed offering so that your discount is applied correctly. Discounts cannot be applied retroactively to past usage.
