Claude is now available in Microsoft 365 Copilot

  • Product: Claude apps
  • Date: September 24, 2025
  • Reading time: 4 min

Today, Microsoft announced that Claude models are now available in Microsoft 365 Copilot, bringing Claude to millions of enterprise users through Microsoft's productivity platform.

Starting with Microsoft's Researcher agent and Copilot Studio, enterprise customers can now choose Claude Sonnet 4 and Opus 4.1 alongside existing model options, giving organizations greater flexibility to select the right AI for their specific business needs.

The addition of Claude Sonnet 4 and Claude Opus 4.1 helps Microsoft bring the best AI innovation from across the industry to Microsoft 365 Copilot, tuned for work and tailored to your business needs.

Here is where Anthropic models now appear in Microsoft 365 Copilot:

  • Researcher agent: Microsoft’s reasoning agent can now be powered by Claude Opus 4.1. Whether you’re building a detailed go-to-market strategy, analyzing emerging product trends, or creating a comprehensive quarterly report, you can now select your preferred model to power in-depth work. Researcher helps you tackle complex, multistep research by reasoning over not only the web and trusted third-party data but also your work content across emails, chats, meetings, files, and more, delivering highly skilled expertise on demand.
  • Copilot Studio: Claude Sonnet 4 and Claude Opus 4.1 are now available as model options in Copilot Studio, where you can create and customize enterprise-grade agents. With this launch, you can build, orchestrate, and manage agents powered by Anthropic models for deep reasoning, workflow automation, and flexible agentic tasks. With the multiagent systems and prompt tools in Copilot Studio, you can choose Claude for the specialized tasks where it fits best.

Once you opt in, you can select Claude directly in Researcher.

With Claude Opus 4.1 now available in Microsoft's Researcher agent, organizations can select the right AI for their specific business needs, and teams can tackle complex, multistep research powered by Anthropic's industry-leading AI.

Getting started

Claude in Researcher is rolling out today via Microsoft’s Frontier Program to licensed Microsoft 365 Copilot customers who opt in. Users who want to build agents can also opt in to try Claude in Copilot Studio through the Frontier Program. Anthropic models are hosted outside Microsoft-managed environments and are subject to Anthropic’s Terms and Conditions. To get started, an organization’s admin can enable access to Anthropic models in the Microsoft 365 admin center.

Stay tuned for additional Claude experiences within the Microsoft 365 ecosystem, and learn more about Claude's enterprise capabilities and our commitment to safe, trusted AI at anthropic.com/enterprise. Additional details are available in Microsoft’s launch blog.
