Claude now works with Google Docs, Sheets, and Slides

Teams that run on Google Workspace can now bring Claude into their files with our new add-on, or work on those files directly from Claude with our Google Docs, Sheets, and Slides connectors (in beta).

  • Product: Claude Enterprise
  • Date: October 6, 2026
  • Reading time: 5 min

Claude for Google Workspace™ is now in public beta on all paid Claude plans. It adds Claude to Google Docs, Sheets, and Slides so that you can work with Claude directly in your open files. We are also releasing new Google Docs, Sheets, and Slides connectors (beta) that let you create and edit Google files from a conversation in Claude.

Claude works where you work

With the add-on, Claude opens in a sidebar next to your file, so you don’t need to switch between apps or browser tabs when you work. Claude can read the doc, sheet, or deck you have open, see which text, cells, or slides you’ve selected, and make changes directly in the file.

In Docs, for example, Claude can fix a sentence or restyle a heading in place without touching the surrounding formatting. For bigger rewrites, it can propose edits as suggestion cards in the sidebar. Each card highlights the passage it would change, and you can apply or dismiss it. You can ask Claude to tighten the executive summary of a product requirements document and turn the next steps into a table, and Claude will do both directly in the doc.
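
A minimal sketch of the apply-or-dismiss idea, treating the document as a plain string. The Suggestion class and resolve function are hypothetical names for illustration, not part of the add-on, and a real doc also carries formatting that this toy model ignores.

```python
from dataclasses import dataclass


@dataclass
class Suggestion:
    """Hypothetical stand-in for a suggestion card."""
    original: str  # the passage the card highlights
    proposed: str  # the text that would replace it


def resolve(text: str, card: Suggestion, apply: bool) -> str:
    """Hypothetical helper: return the text after applying or dismissing a card."""
    if not apply:
        return text  # dismissed: the document is unchanged
    # Assumption: only edit when the passage matches exactly one place.
    if text.count(card.original) != 1:
        raise ValueError("passage is missing or ambiguous")
    return text.replace(card.original, card.proposed)


doc = "We plan to launch in order to grow revenue."
card = Suggestion(original="in order to", proposed="to")
print(resolve(doc, card, apply=True))  # We plan to launch to grow revenue.
```

In this sketch, tying each card to a single passage keeps an applied edit from changing text elsewhere in the document.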

In Sheets, Claude can write formulas, build pivot tables and native Sheets charts, and add new tabs. For joins or data cleaning, it can pull a range into Python and write the results back into the sheet. You can start from an empty sheet, attach your source files, and ask for a Q3 budget vs. actuals report with a tab for each team and a summary chart. Claude can also flag anything that’s over budget.
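
A rough sketch of the kind of clean-and-join step this describes. The sample ranges, column names, team names, figures, and the budget_vs_actuals function are made up for illustration and may differ from the code Claude would write for your sheet.

```python
from collections import defaultdict

# Hypothetical ranges with made-up numbers; the first row is the header.
budget = [["Team", "Budget"], ["Design", 50000], ["Sales", 120000]]
actuals = [
    ["Team", "Amount"],
    ["design ", 30000],  # inconsistent case and spacing to clean up
    ["Design", 25000],
    ["Sales", 110000],
]


def budget_vs_actuals(budget, actuals):
    """Hypothetical helper: left-join summed actuals onto the budget rows."""
    spent = defaultdict(int)
    for team, amount in actuals[1:]:
        spent[team.strip().lower()] += amount  # normalize the join key

    rows = [["Team", "Budget", "Actual", "Variance", "Status"]]
    for team, planned in budget[1:]:
        actual = spent[team.strip().lower()]  # 0 if the team has no actuals
        variance = actual - planned
        status = "Over budget" if variance > 0 else "OK"
        rows.append([team, planned, actual, variance, status])
    return rows


for row in budget_vs_actuals(budget, actuals):
    print(row)
# ['Team', 'Budget', 'Actual', 'Variance', 'Status']
# ['Design', 50000, 55000, 5000, 'Over budget']
# ['Sales', 120000, 110000, -10000, 'OK']
```

Because this is a left join on the budget, spending by a team with no budget row is left out. Once the rows are back in a sheet, a formula such as =IF(C2>B2, "Over budget", "OK") could keep the status column current as the numbers change.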

In Slides, Claude can build new slides from your deck’s layouts and themes so they match the rest of the deck. It can then check its work and flag elements that overlap or run off the slide, as well as text that’s hard to read.
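
To make the layout check concrete, here is one simple way such a test could work, using axis-aligned bounding boxes. This is an illustrative technique, not a description of how Claude checks slides. The Box class, check_layout function, element positions, and the 720 by 405 point slide size are assumptions.

```python
from dataclasses import dataclass
from itertools import combinations


@dataclass
class Box:
    """Hypothetical unrotated slide element, measured from the top-left corner."""
    name: str
    x: float
    y: float
    w: float
    h: float


def check_layout(boxes, slide_w=720, slide_h=405):  # assumed slide size in points
    """Hypothetical helper: list off-slide and overlapping elements."""
    issues = []
    for b in boxes:
        if b.x < 0 or b.y < 0 or b.x + b.w > slide_w or b.y + b.h > slide_h:
            issues.append(f"{b.name} runs off the slide")
    for a, b in combinations(boxes, 2):
        # Boxes overlap only if their ranges intersect on both axes;
        # boxes that merely touch at an edge are not flagged.
        overlap_x = a.x < b.x + b.w and b.x < a.x + a.w
        overlap_y = a.y < b.y + b.h and b.y < a.y + a.h
        if overlap_x and overlap_y:
            issues.append(f"{a.name} overlaps {b.name}")
    return issues


slide = [
    Box("title", 40, 20, 640, 60),
    Box("chart", 40, 70, 400, 300),
    Box("logo", 680, 350, 60, 40),
]
print(check_layout(slide))  # ['logo runs off the slide', 'title overlaps chart']
```

A geometric check like this cannot tell a deliberate overlap, such as a caption placed on an image, from a mistake, so its results are best treated as flags to review.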

You decide how much Claude does on its own. In the default “Ask before edits” mode, each change appears as an approval card with a summary, and Claude waits for your approval before making the edit. In “Accept all edits” mode, Claude works through the task and applies changes without stopping.
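
The difference between the two modes can be sketched as a gate in front of each edit. The Mode enum, edit_is_applied function, and approve callback are hypothetical.

```python
from enum import Enum
from typing import Callable


class Mode(Enum):
    """Hypothetical enum; the values are the mode names shown to users."""
    ASK = "Ask before edits"
    ACCEPT_ALL = "Accept all edits"


def edit_is_applied(
    summary: str,
    approve: Callable[[str], bool],
    mode: Mode = Mode.ASK,  # asking first is the default
) -> bool:
    """Hypothetical helper: return whether this edit gets applied."""
    # ACCEPT_ALL short-circuits, so approve() is never called in that mode.
    return mode is Mode.ACCEPT_ALL or approve(summary)


def approve(summary: str) -> bool:
    """Stand-in for a person declining any deletion."""
    return not summary.startswith("Delete")


print(edit_is_applied("Restyle heading", approve))  # True
print(edit_is_applied("Delete appendix", approve))  # False
print(edit_is_applied("Delete appendix", approve, Mode.ACCEPT_ALL))  # True
```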

Your connectors, skills, and enterprise controls come with you

When you are signed in with your Claude account, the sidebar has the same models, connectors, and skills you use in Claude. For example, if you ask for a quarterly business review (QBR) deck for your customer, Claude can pull the account history from Salesforce and recent call notes through your Google Drive connector. If you save the QBR format as a skill, your team can build the next deck following the same format and steps.

On Enterprise plans, controls such as the Compliance API, customer-managed encryption keys (CMEK), and OpenTelemetry audit export apply to the add-on too.

Edit Google files from Claude

With the Google Docs, Sheets, and Slides connectors, also in beta, you can start in Claude and have it create and edit your Google files from the chat. Paste a Google file link or ask for a Google doc, sheet, or deck, and on supported setups the file will open in a pane beside your conversation. Starting from Claude makes the most sense when you need a new file or your work spans several files. Claude’s access matches your existing Google sharing permissions.

Getting started

Claude for Google Workspace is in beta on all paid plans.

Install it from the Google Workspace Marketplace, then open a file and go to Extensions > Claude > Open Claude. Admins can deploy it to their domain or selected groups from the Google Admin console. The Help Center guide covers setup.

To edit Google files from Claude, turn on the Google Docs, Sheets, and Slides connectors. On Team and Enterprise plans, an owner or primary owner needs to enable the connectors first.
