Claude on Google Cloud’s Vertex AI: FedRAMP High and IL2 Authorized

Claude is now authorized for FedRAMP High and IL2 workloads on Google Cloud's Vertex AI, enabling federal agencies and defense organizations to use our models while meeting strict compliance requirements.

  • Product: Claude Platform
  • Date: April 2, 2025
  • Reading time: 3 min

Today, we're announcing that Claude models are now authorized for FedRAMP High and IL2 workloads through Google Cloud's Vertex AI platform.

With these authorizations, federal civilian agencies and defense organizations can use Claude while meeting strict regulatory compliance requirements, which helps them balance innovation with security.

Expanding government access to Claude

The Federal Risk and Authorization Management Program (FedRAMP) provides a standardized approach to security assessment for federal cloud services. With Vertex AI, federal agencies working in healthcare, law enforcement, finance, and emergency services can use Claude in environments authorized up to FedRAMP High while meeting compliance requirements for sensitive unclassified data.

Similarly, defense contractors and agencies can use Claude in environments authorized up to Department of Defense (DoD) Impact Level 2 (IL2) when working with non-controlled unclassified information, which opens up a broader range of defense use cases.

With Claude, federal agencies can now:

  • Build AI applications and workflows while maintaining compliance with stringent security standards
  • Access the complete Claude model family, including Claude 3.7 Sonnet, our most intelligent model to date
  • Support digital transformation initiatives with frontier AI capabilities

Clearing the way for government AI innovation

Vertex AI offers Claude models as fully managed, serverless APIs, so agencies can build AI solutions that meet their technical and security needs without provisioning or managing infrastructure.

Claude's FedRAMP High and IL2 availability marks significant progress for government customers and lays the groundwork for future IL5 compatibility, which will enable use with more sensitive Department of Defense workloads.

Getting started

Federal agency employees and contractors can access Claude models on Vertex AI through Google Cloud's Assured Workloads, which provides enhanced security and compliance controls designed for government workloads.

To get started with Claude in a FedRAMP High or IL2 environment:

  1. Set up a Google Cloud environment with Assured Workloads configured for FedRAMP High or IL2
  2. Access Claude models through the Vertex AI Model Garden
  3. Begin building with Claude using the Vertex AI API endpoints
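
To illustrate step 3, here is a minimal sketch of calling Claude through a Vertex AI endpoint using only the Python standard library. It assumes steps 1 and 2 are complete and that the gcloud CLI is installed and signed in. The project ID and the helper functions `build_request` and `ask_claude` are hypothetical. The region, model ID, URL pattern, and response shape are assumptions to check against the current Vertex AI documentation and the regions your Assured Workloads configuration permits.

```python
import json
import subprocess
import urllib.request

PROJECT_ID = "my-assured-project"      # hypothetical project ID
REGION = "us-east5"                    # assumption: a region your setup permits
MODEL = "claude-3-7-sonnet@20250219"   # assumption: confirm in Model Garden


def build_request(project, region, model, prompt, token):
    """Hypothetical helper: build (but do not send) a request to Claude."""
    # Assumption: regional rawPredict URL pattern for Anthropic models.
    url = (
        f"https://{region}-aiplatform.googleapis.com/v1/projects/{project}"
        f"/locations/{region}/publishers/anthropic/models/{model}:rawPredict"
    )
    # The model is named in the URL, so it is not repeated in the body.
    body = {
        "anthropic_version": "2026-10-21",  # API version string
        "max_tokens": 256,
        "messages": [{"role": "user", "content": prompt}],
    }
    return urllib.request.Request(
        url,
        data=json.dumps(body).encode("utf-8"),
        headers={
            "Authorization": f"Bearer {token}",
            "Content-Type": "application/json",
        },
        method="POST",
    )


def ask_claude(prompt):
    """Hypothetical helper: send a prompt and return the text of the reply."""
    # Fetch a short-lived access token for the signed-in gcloud account.
    token = subprocess.run(
        ["gcloud", "auth", "print-access-token"],
        capture_output=True, text=True, check=True,
    ).stdout.strip()
    request = build_request(PROJECT_ID, REGION, MODEL, prompt, token)
    with urllib.request.urlopen(request, timeout=60) as response:
        reply = json.load(response)
    # Assumption: the reply holds a "content" list of typed blocks.
    return "".join(
        block["text"] for block in reply["content"] if block["type"] == "text"
    )
```

With real values filled in, a call such as `ask_claude("Summarize this public notice in two sentences: ...")` would return the model's reply as a string. The project and region appear directly in the URL, which makes it easy to review where each request is sent. The compliance controls come from the Assured Workloads environment set up in step 1, not from this client code.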

Contact our team for expert guidance on integrating Claude into federal client applications in full compliance with FedRAMP and DoD security requirements.
