Coding sessions are longer and use more context. Claude Opus 5.5 is built with that in mind.

Our latest Opus model is priced and trained to optimize costs for how developers code now.

We estimate Claude Opus 5.5 costs about 40% less to run than Opus 5 for typical workloads billed by token. For developers, exactly how those savings stack up matters.

If you pay by the token, you will see the greatest cost difference on longer-running, higher-context sessions, exactly the type of Claude Code session that has become more prevalent in the last six months.

This post covers the mechanics that make Opus 5.5 cost-effective for how developers are coding today (and likely tomorrow).

We've pulled aggregate data on how developers used Claude Code from March to September 2026. As model capabilities improve, developers have been deploying agents in increasingly sophisticated ways. The number of prompts per session has held steady, but what happens around each prompt has changed:

  • Claude works 3.3x longer on each prompt, with more than 40% more model calls per prompt. There are 68% fewer interruptions.
  • Developers are about twice as likely to have a tool server connected or use a skill, and a third less likely to paste text into a prompt.
  • Context per request has grown 2.6x. The input-to-output token ratio moved from 189:1 to 324:1.

All of this points to developers aiming a harder-working, better-informed Claude at bigger, more open-ended tasks. In these sessions, the economic impact of context engineering compounds, because more context is read on each of more calls.

Simply put, Claude reads more tokens. You need to make sure all the context you provide is necessary, and that as much of it as possible is read from cache.
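
To get a feel for how much more Claude reads, here is a rough sketch that combines the growth figures above. It assumes the averages can simply be multiplied, that each model call is one request, and that "context" means input tokens. Those are simplifications for illustration, not part of the measured data.

```python
# Growth figures from the usage data (March to September 2026).
CALLS_PER_PROMPT_GROWTH = 1.4     # "more than 40% more", taken as a lower bound
CONTEXT_PER_REQUEST_GROWTH = 2.6
RATIO_BEFORE, RATIO_AFTER = 189, 324  # input tokens per output token

# Assumption: one model call is one request, and the averages multiply.
input_per_prompt_growth = CALLS_PER_PROMPT_GROWTH * CONTEXT_PER_REQUEST_GROWTH

# Assumption: context equals input tokens, so output = input / ratio.
output_per_request_growth = CONTEXT_PER_REQUEST_GROWTH * RATIO_BEFORE / RATIO_AFTER

print(f"Input read per prompt: {input_per_prompt_growth:.2f}x")    # 3.64x
print(f"Output per request: {output_per_request_growth:.2f}x")     # 1.52x
```

Under those assumptions, input per request grew much faster than output per request, so the price of reading context increasingly drives the bill.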

What makes Opus 5.5 cost-effective for long, context-heavy sessions

Changes in three areas make long-running, context-heavy sessions more cost-effective: pricing, the Claude Code harness, and model behavior. Let’s look at each.

Cache is cheap

For usage billed by the token, we reduced the price of input and output tokens by 20% and the price of reading a cached token by 60%. The latter reduction is significant because cache reads make up the majority of the cost of agentic and coding work.
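
The two price cuts blend into a weighted average. This minimal sketch assumes token counts stay the same and that everything other than cache reads (including cache writes, which the figures above don't break out) gets the 20% cut. The function name and the example shares are hypothetical.

```python
CACHE_READ_CUT = 0.60  # price cut on cached reads
OTHER_CUT = 0.20       # price cut on input and output; assumed to cover all other spend


def blended_saving(cache_read_share: float) -> float:
    """Hypothetical helper: fraction saved, given the share of the old bill spent on cache reads."""
    if not 0.0 <= cache_read_share <= 1.0:
        raise ValueError("share must be between 0 and 1")
    return CACHE_READ_CUT * cache_read_share + OTHER_CUT * (1.0 - cache_read_share)


# Example shares are made up for illustration.
for share in (0.25, 0.50, 0.75):
    print(f"{share:.0%} cache reads -> {blended_saving(share):.0%} saved")
# 25% cache reads -> 30% saved
# 50% cache reads -> 40% saved
# 75% cache reads -> 50% saved
```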

And as we just discussed, context per request has increased roughly 2.6x in six months, so the savings grow as usage shifts. For those billed by token, the same price change saves more on today's Claude Code traffic than it would have six months ago, because more of the bill is now re-read context.
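
One way to see this is to price the March and September input-to-output ratios under the same cuts. The relative prices and hit rates in this sketch are assumptions chosen for illustration, not published rates, and cache writes are folded into the uncached input price.

```python
# Hypothetical relative prices per token before the cut (assumptions, not list prices).
PRICE_INPUT, PRICE_CACHE_READ, PRICE_OUTPUT = 1.0, 0.1, 5.0


def saving(input_per_output: float, hit_rate: float) -> float:
    """Hypothetical helper: fraction saved, computed per output token."""
    cached = input_per_output * hit_rate * PRICE_CACHE_READ
    other = input_per_output * (1.0 - hit_rate) * PRICE_INPUT + PRICE_OUTPUT
    # Cache reads drop 60%; uncached input and output drop 20%.
    new_cost = cached * 0.40 + other * 0.80
    return 1.0 - new_cost / (cached + other)


print(f"{saving(189, 0.95):.1%}")   # 42.2%  (March ratio, assumed 95% hit rate)
print(f"{saving(324, 0.95):.1%}")   # 43.7%  (September ratio, same hit rate)
print(f"{saving(324, 0.975):.1%}")  # 48.3%  (September ratio, half as many misses)
```

With these assumed prices, a higher ratio nudges the saving up, and a better hit rate moves it further.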

As of the publication date, a cached token on Opus 5.5 costs a fifth of what it does on competing models, and Opus 5.5 outperforms those models.

Claude Code is better at using the cache

This improvement is less specific to Opus 5.5 and more the result of the Claude Code features we’ve added in the last six months. Given the coding session trends we just discussed, you would expect a higher rate of cache misses, but the opposite is true: input that misses the cache decreased by more than 50%.

For example, we made it harder to break your cache unintentionally through small papercuts like refreshing a login. We did the same for larger actions, like adding instructions mid-conversation or loading tools on demand. With newer models like Opus 5.5 and Fable 5.1, you can now change effort levels during a session without resetting your cache.
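
A toy model helps show why these actions can break a cache at all. This sketch assumes the cache matches on an exact prefix of the request, so a change early on invalidates everything after it. The block names, token counts, and helper are hypothetical, and this is not how Claude Code is implemented.

```python
from typing import List, Tuple

Block = Tuple[str, int]  # (content, token count)


def cached_tokens(previous: List[Block], current: List[Block]) -> int:
    """Hypothetical helper: tokens in the leading blocks shared by both requests."""
    total = 0
    for old, new in zip(previous, current):
        if old != new:
            break  # assumption: the first difference ends the reusable prefix
        total += new[1]
    return total


# Made-up request layout and sizes.
previous = [("tool definitions", 8_000), ("system prompt", 3_000), ("history", 90_000)]

# Option 1: edit the system prompt in place to add an instruction.
edited = [previous[0], ("system prompt + new rule", 3_050), previous[2]]

# Option 2: append the instruction after the existing conversation.
appended = previous + [("new rule", 50)]

print(cached_tokens(previous, edited))    # 8000
print(cached_tokens(previous, appended))  # 101000
```

In this model the same 50-token instruction either discards the whole history or costs almost nothing, depending on where it lands.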

We also made the cache more useful for longer-running and delegated sessions. Developers on API keys and cloud providers can now set a one-hour cache lifetime (which subscribers already had), and forked subagents start from the parent's cache instead of paying for the same context again.
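
Both effects can be sketched with simple counting. The five-minute comparison lifetime, the rule that each cache read refreshes the cache, and the relative prices follow Opus 5.5's published pricing; the idle gaps are made up for illustration.

```python
from typing import Iterable


def expired_lookups(gaps_min: Iterable[float], lifetime_min: float) -> int:
    """Hypothetical helper: count requests that arrive after the cache expired.

    Reading the cache also refreshes it, so only the gap since
    the previous request matters.
    """
    return sum(gap > lifetime_min for gap in gaps_min)


def fork_cost(subagents: int, context_tokens: int, price_per_token: float) -> float:
    """Hypothetical helper: cost for each subagent to read the parent's context once."""
    return subagents * context_tokens * price_per_token


gaps = [2, 1, 12, 3, 25, 1, 45, 70]  # made-up idle minutes between requests
print(expired_lookups(gaps, 5))   # 4
print(expired_lookups(gaps, 60))  # 1

# Opus 5.5 relative prices: 1.0 per uncached token, 0.05 per cached token.
print(round(fork_cost(4, 100_000, 1.0)))   # 400000
print(round(fork_cost(4, 100_000, 0.05)))  # 20000
```

The sketch ignores cache write pricing, which may differ by lifetime, so check your provider's rates before drawing conclusions for short sessions.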

The same task, but with fewer turns

Opus 5.5 can finish the same task in fewer turns than other models. Zeta Labs saw fewer turns and tool calls per task than with Opus 5, at nearly half the cost and with twice as many of their hardest tasks completed.

This won't hold for every task. In "The cost of a task on Opus 5.5," Addy wrote, "On a well-scoped task, both models finish in about the same number of turns, and the price cut is all you get. The gap should be biggest on open-ended tasks, where a model can spend many turns on the wrong idea. No single number holds for every codebase, so measure it."

In other words, simple, short, mechanical tasks will take about the same number of turns, while longer, harder tasks give Opus 5.5 more room to avoid burning tokens on the wrong approach. An avoided turn saves even more than a cache hit: a cached token is discounted, but a token that is never processed costs nothing.
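
A small simulation suggests why cutting turns pays off more than proportionally: each turn re-reads everything before it, so the last turns are the most expensive. All token counts and turn counts here are hypothetical, the prices are Opus 5.5's list prices relative to its base input price, and the starting context is assumed to be cached already.

```python
# Opus 5.5 prices per token, relative to the base input price.
PRICE_INPUT, PRICE_CACHE_READ, PRICE_OUTPUT = 1.0, 0.05, 5.0


def session_cost(turns: int, start: int = 20_000,
                 new_input: int = 3_000, output: int = 500) -> float:
    """Hypothetical helper: total cost when prior context is always a cache hit."""
    context, cost = start, 0.0
    for _ in range(turns):
        cost += context * PRICE_CACHE_READ   # re-read everything so far
        cost += new_input * PRICE_INPUT      # fresh input such as tool results
        cost += output * PRICE_OUTPUT        # the model's reply
        context += new_input + output        # both join the next turn's context
    return cost


long_run, short_run = session_cost(40), session_cost(30)
print(round(long_run), round(short_run))        # 396500 271125
print(f"{1 - short_run / long_run:.0%} saved")  # 32% saved
```

With these inputs, 25% fewer turns cuts cost by about 32%. Swap in numbers from your own sessions to measure the effect on your codebase.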

Opus 5.5 also generates output more than 30% faster than Opus 5, which matters as Claude works longer unattended or uninterrupted. This doesn’t raise the cache hit rate or use fewer tokens, but it means less waiting on long runs.
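
Faster output doesn't translate one-for-one into less waiting. This sketch reads "30% faster" as 1.3x throughput and assumes time spent in tools is unchanged; the 40/20 minute split is made up.

```python
SPEEDUP = 1.3  # "more than 30% faster", read as a lower bound on throughput


def wall_clock(generation_min: float, tool_min: float, speedup: float = SPEEDUP) -> float:
    """Hypothetical helper: only generation time shrinks; tool time is assumed fixed."""
    return generation_min / speedup + tool_min


print(f"{1 - 1 / SPEEDUP:.0%} less generation time")  # 23% less generation time
print(f"{wall_clock(40, 20):.1f} min instead of 60")  # 50.8 min instead of 60
```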

Protect your cached reads

As agentic coding has matured, organizations have shifted from asking developers to scale at all costs to asking developers to scale efficiently. Run /usage in Claude Code to see how much of your usage is cached reads. Then protect that number:

  • Pick your model at the start of a session rather than switching midway,
  • Compact before you step away rather than after, and
  • If you're on an API key or cloud provider, set the one-hour cache lifetime for long sessions.
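
If you log token usage yourself, a similar number can be approximated per session. This sketch assumes records shaped like the usage fields of the Anthropic Messages API and that a cache is not shared across models. The values are made up, and /usage may compute its figure differently.

```python
from typing import Dict, List


def cache_read_share(records: List[Dict[str, int]]) -> float:
    """Hypothetical helper: share of all input tokens that were cache reads."""
    read = sum(r["cache_read_input_tokens"] for r in records)
    written = sum(r["cache_creation_input_tokens"] for r in records)
    uncached = sum(r["input_tokens"] for r in records)
    total = read + written + uncached
    return read / total if total else 0.0


# Made-up records: a warm request, and the first request after a model switch,
# which is assumed to rewrite the whole context.
warm = {"cache_read_input_tokens": 95_000,
        "cache_creation_input_tokens": 4_000, "input_tokens": 1_000}
cold = {"cache_read_input_tokens": 0,
        "cache_creation_input_tokens": 99_000, "input_tokens": 1_000}

print(f"{cache_read_share([warm] * 4):.0%}")           # 95%
print(f"{cache_read_share([warm] * 3 + [cold]):.0%}")  # 71%
```

In this example, a single cold request out of four is enough to pull the share down sharply, which is what the habits above aim to prevent.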

Point Opus 5.5 at the open-ended, context-heavy work where those habits compound, and see "What a task costs on Opus 5.5" for the worked numbers.
