Audit Claude Platform activity with the Compliance API

The Compliance API gives admins programmatic access to audit logs across their Claude Platform organization.

  • Product: Claude Platform
  • Date: March 30, 2026
  • Reading time: 3 min

The Compliance API is now available on the Claude Platform, giving admins programmatic access to audit logs across their organization. Security and compliance teams can track user activity, monitor configuration changes, and integrate Claude usage data into their existing compliance infrastructure.

Audit logging for your organization

Organizations in regulated industries, such as financial services, healthcare, and legal, need detailed records of who accessed what, when they accessed it, and what changed. Without programmatic access to this data, compliance teams must rely on manual exports and periodic reviews, which don't scale.

The Compliance API provides an activity feed that logs security-relevant events across your organization. Admins can fetch activity logs filtered by time range, user, or API key.
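
To make the time range and actor filters concrete, here is a minimal sketch of turning them into a query string. The activity feed takes the time window as `created_at.gte` and `created_at.lt`, and takes `actor_ids[]` once for each value. The sample IDs are placeholders.

```python
from datetime import datetime, timezone
from typing import Optional, Sequence
from urllib.parse import urlencode


def build_activity_query(
    start: datetime,
    end: datetime,
    actor_ids: Optional[Sequence[str]] = None,
) -> str:
    """Example helper: encode time and actor filters as a query string."""
    # Reject naive datetimes so the audit window is unambiguous.
    if start.tzinfo is None or end.tzinfo is None:
        raise ValueError("start and end must be timezone-aware")
    if start >= end:
        raise ValueError("start must be earlier than end")

    params = {
        "created_at.gte": start.astimezone(timezone.utc).strftime("%Y-%m-%dT%H:%M:%SZ"),
        "created_at.lt": end.astimezone(timezone.utc).strftime("%Y-%m-%dT%H:%M:%SZ"),
    }
    if actor_ids:
        params["actor_ids[]"] = list(actor_ids)

    # doseq=True repeats the key once per list item (actor_ids[]=a&actor_ids[]=b, with the brackets URL-encoded).
    return urlencode(params, doseq=True)


query = build_activity_query(
    start=datetime(2026, 4, 1, tzinfo=timezone.utc),
    end=datetime(2026, 4, 8, tzinfo=timezone.utc),
    actor_ids=["user_a", "user_b"],  # placeholder IDs
)
print(query)
```

Normalizing both bounds to UTC keeps consecutive pulls aligned even when they run from machines in different time zones.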

The API currently tracks two categories of activity:

  • Admin and system activities: Actions that change access to resources or their configuration, such as adding a member to a workspace, creating an API key, updating account settings, or modifying entity access.
  • Resource activities: User-driven actions that create, access, modify, or delete resource data, such as creating a file, downloading a file, or deleting a skill. This category covers actions that may affect data or give resources access to sensitive information, and excludes direct interactions with the model.

Together, these categories cover user login and logout events, account setting updates, workspace changes, and other organizational audit events. The API does not log inference activity, such as user interactions with the model or the model's own activity.
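
As a rough illustration of how a review pipeline might use these two categories, the sketch below sorts events into buckets. It maps only a few of the feed's activity types, such as creating an API key or downloading a file.

```python
from collections import Counter

ADMIN_SYSTEM_EVENTS = {
    "api_key_created",
}
RESOURCE_EVENTS = {
    "platform_file_uploaded",
    "platform_file_content_downloaded",
    "platform_file_deleted",
}


def categorize(event_type: str) -> str:
    """Hypothetical helper: map an activity type to one of the two activity categories."""
    if event_type in ADMIN_SYSTEM_EVENTS:
        return "admin_system"
    if event_type in RESOURCE_EVENTS:
        return "resource"
    # Label unknown events instead of dropping them from the audit trail.
    return "unclassified"


# Activity types of some sample events.
events = [
    "api_key_created",
    "platform_file_content_downloaded",
    "platform_file_uploaded",
    "magic_link_login_succeeded",
]
counts = Counter(categorize(event) for event in events)
print(dict(counts))  # {'admin_system': 1, 'resource': 2, 'unclassified': 1}
```

The `unclassified` bucket means an event type you haven't mapped yet still surfaces for review rather than disappearing.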

Getting started

Contact your account team to enable the Compliance API for your organization. Once it is enabled, create an admin API key and use it to query the activity feed endpoint. Logging begins when the API is enabled, so activity from before that point isn't available.
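
These steps might look roughly like the sketch below, which authenticates with an admin API key and queries the activity feed endpoint. The environment variable name is a placeholder.

```python
import json
import os
from urllib.parse import urlencode
from urllib.request import Request, urlopen


def build_request(feed_url: str, admin_key: str) -> Request:
    """Hypothetical helper: prepare a GET request for the activity feed."""
    query = urlencode({"limit": 50})
    headers = {"x-api-key": admin_key, "anthropic-version": "2026-10-21"}
    return Request(f"{feed_url}?{query}", headers=headers)


def fetch_activities(request: Request):
    """Send the request and decode the JSON body."""
    with urlopen(request, timeout=30) as response:
        return json.load(response)


# Hypothetical variable name; the network call runs only if it is set.
feed_url = "https://api.anthropic.com/v1/compliance/activities"
admin_key = os.environ.get("ADMIN_API_KEY")
if admin_key:
    print(fetch_activities(build_request(feed_url, admin_key)))
```

Recording the enablement date lets a report distinguish "no activity occurred" from "logging wasn't on yet." Reading the key from the environment keeps it out of source control.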

Organizations that already use the Compliance API for Claude Enterprise can add their Claude API organization to the same parent organization and filter activity across both from a single feed.

Read the documentation on the Anthropic Trust Center to learn more.
