Introducing the Claude Platform on AWS

  • Product: Claude Platform
  • Date: May 11, 2026
  • Reading time: 2 min

The Claude Platform on AWS is now generally available, giving AWS customers a new way to access the full set of Claude Platform features with AWS authentication, billing, and commitment retirement (usage counts toward existing AWS commitments). Claude also remains available on Amazon Bedrock, where AWS is the data processor.

Starting today, Claude Platform on AWS customers can deploy agents at scale with Claude Managed Agents and build with tools like code execution, skills, and the advisor strategy.

Access the complete Claude Platform via AWS

The Claude Platform on AWS brings the full set of Claude API features to AWS customers for the first time, with all new features and betas shipping the same day they go live on the native Claude API.

Authentication runs through AWS IAM, audit logging through CloudTrail, and billing through a single AWS invoice that fully retires against existing commitments. Customers use their existing AWS credentials and IAM policies, so teams stay within the tools and permissions they already manage.
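
Because callers are IAM identities and audit logs land in CloudTrail, a team could answer "who called Claude?" from the log files it already collects. Here is a minimal sketch, assuming your trail records these calls in the standard CloudTrail log format (a gzipped JSON file with a top-level Records list). The function name is hypothetical, and the eventSource value for the service is left as an input because this post does not state it.

```python
import gzip
import json
import sys
from collections import Counter


def calls_per_principal(log: dict, event_source: str) -> Counter:
    """Hypothetical helper: count events from one service, grouped by caller ARN."""
    return Counter(
        # Some identity types carry no ARN, so group those under "unknown".
        record.get("userIdentity", {}).get("arn", "unknown")
        for record in log.get("Records", [])
        if record.get("eventSource") == event_source
    )


if __name__ == "__main__" and len(sys.argv) == 3:
    # ASSUMPTION: argv[1] is a gzipped CloudTrail log file and argv[2] is the
    # eventSource string you observe for the service in your own trail.
    path, source = sys.argv[1], sys.argv[2]
    with gzip.open(path, "rt", encoding="utf-8") as f:
        log = json.load(f)
    for arn, count in calls_per_principal(log, source).most_common():
        print(f"{count}\t{arn}")
```

Grouping by ARN ties each call back to the same IAM users and roles the team already manages.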

The Claude Platform on AWS will be available in most AWS commercial regions and will support global and U.S. inference geographies.

What's included

The Claude Platform on AWS includes native platform features such as Claude Managed Agents, code execution, skills, and the advisor strategy.

Claude Platform on AWS customers also get access to the Claude Console, Anthropic's development environment for building and testing with Claude. The Console includes management for agents, skills, environments, and vaults, plus observability tools and more.

Claude Opus 4.7, Sonnet 4.6, and Haiku 4.5 are available, with new models shipping on the Claude Platform on AWS as they launch.

Choosing the right path for developers

Both the Claude Platform on AWS and Claude on Amazon Bedrock enable AWS customers to build on Claude models. The difference is in who operates the service and which features are available.

The Claude Platform on AWS is a first-of-its-kind offering for Anthropic, giving you all native Claude API features from day one. Anthropic operates the service, and data is processed outside the AWS boundary. This is a good option for companies that want the full Claude Platform experience.

Claude on Amazon Bedrock keeps AWS as the data processor and operates within the AWS boundary. This is a good fit for companies that have strict regional data residency requirements or need their data processed exclusively within AWS's infrastructure.
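
The choice between the two paths can be sketched as a simple rule. This is one possible reading of the guidance, not an official selection tool: it assumes data-handling requirements are hard constraints that take priority over feature coverage, and all type, field, and function names are hypothetical.

```python
from dataclasses import dataclass
from enum import Enum


class Offering(Enum):
    PLATFORM_ON_AWS = "Claude Platform on AWS"  # operated by Anthropic
    BEDROCK = "Claude on Amazon Bedrock"        # AWS is the data processor


@dataclass(frozen=True)
class Requirements:
    """Hypothetical summary of a team's data-handling constraints."""
    strict_regional_residency: bool = False
    aws_only_processing: bool = False


def choose_offering(req: Requirements) -> Offering:
    """Hypothetical helper that maps constraints to an offering."""
    # ASSUMPTION: either constraint rules out processing outside the AWS boundary.
    if req.strict_regional_residency or req.aws_only_processing:
        return Offering.BEDROCK
    # With no such constraint, prefer the path with all native API features.
    return Offering.PLATFORM_ON_AWS


print(choose_offering(Requirements()).value)
# Claude Platform on AWS
print(choose_offering(Requirements(aws_only_processing=True)).value)
# Claude on Amazon Bedrock
```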

Getting started

The Claude Platform on AWS is available today. To get started, visit the Claude Platform on AWS page or explore the documentation.

If you have an existing Bedrock private offer, please contact your Anthropic or AWS account executive before getting started with Claude Platform on AWS to ensure your discounts are applied correctly. Discounts cannot be applied retroactively to usage incurred before a Claude Platform private offer is accepted.
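
To see why the timing matters, here is a rough sketch of the non-retroactive rule. The dates, dollar amounts, flat 10% discount, and function name are made up for illustration, and treating usage on the acceptance date as discounted is an assumption; your offer's actual terms govern billing.

```python
from datetime import date
from decimal import Decimal


def billed_total(usage, accepted_on, discount):
    """Hypothetical helper: sum (day, list_cost) pairs under a flat discount."""
    total = Decimal("0")
    for day, cost in usage:
        # ASSUMPTION: the discount starts on the day the offer is accepted.
        # Earlier usage stays at list price because discounts are not retroactive.
        total += cost * (1 - discount) if day >= accepted_on else cost
    return total


# Illustrative values only, not real prices or offer terms.
usage = [
    (date(2026, 5, 12), Decimal("1000")),  # before acceptance: list price
    (date(2026, 5, 25), Decimal("1000")),  # after acceptance: discounted
]
print(billed_total(usage, date(2026, 5, 20), Decimal("0.10")))  # 1900.00
```

In this example, accepting the offer before any usage would bring the total to $1,800, so the early usage costs an extra $100.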
