Build and share AI-powered apps with Claude

Build and share AI-powered apps directly in Claude.

  • Product: Claude apps
  • Date: July 25, 2025
  • Reading time: 3 min

Update: Now available on Team and Enterprise plans. (July 31, 2025)

Update: Upload PDFs, images, and more into your artifact. (July 17, 2025)

Today, we’re introducing the ability to build, host, and share interactive AI-powered apps directly in the Claude app. Now developers can iterate faster on their AI apps without worrying about the complexity and cost of scaling for a growing audience.

Build and host Claude-powered apps

Here’s what we built: Claude can now create artifacts that call Claude through an API. This turns artifacts into AI-powered apps you can afford to share, because each user covers their own usage.

When someone uses your Claude-powered app:

  • They authenticate with their existing Claude account
  • Their API usage counts against their subscription, not yours
  • You pay nothing for their usage
  • No one needs to manage API keys

Claude writes real code that orchestrates complex AI functionality. You can see it, modify it, and share it freely.
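
To give a feel for what that code might look like, here is a minimal sketch of an app calling Claude without handling a key. It assumes the host hands the app a text-in, text-out function tied to the signed-in user. The names `Complete`, `summarize`, and `stubComplete` are hypothetical, not the actual artifact API.

```typescript
// Assumption: the host provides a text-in, text-out call for the signed-in user.
type Complete = (prompt: string) => Promise<string>;

// Hypothetical app logic. It takes no API key; authentication is the host's job.
async function summarize(complete: Complete, text: string): Promise<string> {
  const reply = await complete(`Summarize in one sentence:\n\n${text}`);
  return reply.trim();
}

// Stand-in with a canned reply so the sketch runs outside Claude.
const stubComplete: Complete = async () => "  A short summary.  ";

summarize(stubComplete, "Some long document").then((s) => console.log(s));
```

Passing the completion function in as a parameter keeps the app logic separate from credentials and makes it easy to test with a stub.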

Community ideas

Early users have already used interactive artifacts to build:

  • AI-powered games with NPCs that remember conversations and adapt to player choices
  • Learning tools that adjust to individual skill levels and provide personalized tutoring
  • Data analysis apps where users upload CSVs and ask follow-up questions in natural language
  • Writing assistants that help with everything from scripts to technical documentation
  • Agent workflows that orchestrate multiple Claude calls for complex tasks
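
An agent workflow like the last idea could be structured in many ways. One possible sketch is plan, fan out, then combine. It uses a placeholder type `Complete` for the text-based completion call, and subtasks that are independent of each other. The name `runWorkflow` and the prompts are illustrative.

```typescript
// Placeholder for a text-based completion call.
type Complete = (prompt: string) => Promise<string>;

// Hypothetical three-stage workflow: plan, fan out, combine.
async function runWorkflow(complete: Complete, task: string): Promise<string> {
  // Plan: one call breaks the task into subtasks, one per line.
  const plan = await complete(`List the subtasks, one per line:\n${task}`);
  const steps = plan
    .split("\n")
    .map((line) => line.trim())
    .filter((line) => line.length > 0);

  // Fan out: one call per subtask (assumes independence).
  const results: string[] = [];
  for (const step of steps) {
    results.push(await complete(`Do this subtask:\n${step}`));
  }

  // Combine: a final call merges the partial results into one answer.
  return complete(`Combine these results:\n${results.join("\n---\n")}`);
}
```

A plan with n subtasks makes n + 2 calls in total, all counted against the subscription of the person using the app.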

Getting started

To start building, enable this new interactive capability in the Claude app. Then describe what you want to create, and Claude will write the code for you.

As you work together, Claude can debug and improve its own code based on your feedback. Once your app is ready, you can share it instantly through a link, with no deployment process needed. Claude handles technical details like prompt engineering, error handling, and orchestration logic, so you can focus on bringing your idea to life.
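
As one example of the kind of error handling an app might contain, the sketch below asks for JSON and retries when the reply fails to parse. It is not necessarily what Claude will write for your app. `Complete`, `completeJson`, and the three-attempt default are assumptions made for illustration.

```typescript
// Assumption: a text-in, text-out completion call supplied by the host.
type Complete = (prompt: string) => Promise<string>;

// Hypothetical helper: request JSON and retry when the reply does not parse.
async function completeJson(
  complete: Complete,
  request: string,
  maxAttempts = 3
): Promise<unknown> {
  let nextPrompt = `${request}\nReply with JSON only.`;
  for (let attempt = 1; attempt <= maxAttempts; attempt++) {
    // Failures of the call itself propagate; only parse failures are retried.
    const reply = await complete(nextPrompt);
    try {
      return JSON.parse(reply);
    } catch {
      // Show the model its invalid reply so the next attempt can correct it.
      nextPrompt = `${request}\nThis reply was not valid JSON:\n${reply}\nReply with JSON only.`;
    }
  }
  throw new Error(`No valid JSON after ${maxAttempts} attempts`);
}
```

The return type is `unknown` on purpose: valid JSON can still have the wrong shape, so the caller should check the fields it needs.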

What you can do:

  • Use a Claude API within your artifacts
  • Process files and create rich UIs with React
  • See, fork, and customize any artifact
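
Processing a file can be as simple as reading it as text and placing it in the prompt. Here is a rough sketch for an uploaded CSV, assuming a hypothetical completion function `Complete` and any object with a `text()` method, such as a browser `File`. The names `buildCsvPrompt` and `askAboutCsv` and the 50-row cap are illustrative.

```typescript
// Assumption: a text-in, text-out completion call supplied by the host.
type Complete = (prompt: string) => Promise<string>;

// Hypothetical helper: keep the header plus the first maxRows data rows.
// Splitting on line breaks is naive and ignores newlines inside quoted fields.
function buildCsvPrompt(csv: string, question: string, maxRows = 50): string {
  const lines = csv.split(/\r?\n/).filter((line) => line.length > 0);
  const sample = lines.slice(0, maxRows + 1).join("\n");
  return `CSV data:\n${sample}\n\nQuestion: ${question}`;
}

// Read the uploaded file as text, then ask a question about it.
async function askAboutCsv(
  complete: Complete,
  file: { text(): Promise<string> },
  question: string
): Promise<string> {
  return complete(buildCsvPrompt(await file.text(), question));
}
```

In a React UI, `askAboutCsv` could be called from a submit handler with the file taken from a file input. Because of the row cap, answers reflect only the sampled rows.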

Current limitations:

  • No external API calls (yet)
  • No persistent storage
  • Limited to a text-based completion API
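
Within these limits, an app can still remember a conversation for the length of a session by keeping the transcript in memory and resending it as text. Below is a minimal sketch for a game NPC, assuming each completion call is stateless. `Complete`, `NpcChat`, and the transcript format are hypothetical.

```typescript
// Assumption: a stateless, text-in, text-out completion call.
type Complete = (prompt: string) => Promise<string>;

// Hypothetical NPC whose memory lives only in this object.
class NpcChat {
  private readonly complete: Complete;
  private readonly persona: string;
  private readonly turns: string[] = [];

  constructor(complete: Complete, persona: string) {
    this.complete = complete;
    this.persona = persona;
  }

  async say(message: string): Promise<string> {
    const playerTurn = `Player: ${message}`;
    // Resend the persona and the full transcript with every call.
    const fullPrompt = [this.persona, ...this.turns, playerTurn, "NPC:"].join("\n");
    const reply = (await this.complete(fullPrompt)).trim();
    // Record the exchange only after the call succeeds.
    this.turns.push(playerTurn, `NPC: ${reply}`);
    return reply;
  }
}
```

Without persistent storage, the transcript is lost when the app reloads. The prompt also grows with every turn, so a long session would need to trim or summarize older turns.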

This capability is available in beta to Free, Pro, Max, and Ultra plan users.
