Claude projects are now in beta on Team and Enterprise plans

Start one conversation, and Claude runs the work in parallel threads.

  • Date: November 30, 2026
  • Reading time: 5 min

We're bringing the redesigned projects experience to Team and Enterprise plans. Each project gives you one conversation for work that would otherwise take several chats, from research and documents to code.

Send Claude every ask and fix as it comes to you. It sorts each one into its own thread and runs the threads in parallel. New work builds on what the project already knows, so decisions you've made carry forward. You see what's finished and what needs you in one place.

Claude projects work on the web and in the desktop and mobile apps, so you can steer any thread from your computer or phone.

[Image: Claude replies to one launch ask by starting three threads in a project]

What changes for Team and Enterprise members

Until now, projects were folders that grouped your chats with files and instructions, and you started each chat yourself. Now each new project has a main chat, called the coordinator, where you describe the work and Claude creates threads to help manage it and guide it to completion.

You can follow progress in that chat or open any thread to direct the details. Every new thread gets a head start from the project's instructions. Cloud threads also draw on the project's memory, so they already know what you've decided, and they keep working after you close your laptop. Each new project opens from both the Chat and Code tabs and isn't shared with other members.
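If it helps to picture this in code, here is a rough mental model of the coordinator: one thread per ask, run in parallel, each starting from the project's instructions, with cloud threads also picking up its memory. It is a sketch, not how Claude is built. The names (Project, starting_context, run_thread, coordinate) and the sample text are hypothetical, and a Python thread pool stands in for whatever actually runs the work.

```python
from concurrent.futures import ThreadPoolExecutor
from dataclasses import dataclass, field


@dataclass
class Project:
    """Hypothetical stand-in for a project; not a real Claude API."""
    instructions: str
    memory: list[str] = field(default_factory=list)


def starting_context(project: Project, cloud: bool) -> list[str]:
    # Every thread starts from the instructions.
    context = [project.instructions]
    if cloud:
        # Only cloud threads also draw on the project's memory.
        context.extend(project.memory)
    return context


def run_thread(project: Project, ask: str, cloud: bool) -> dict:
    # Placeholder for real work: report what this thread started with.
    return {"ask": ask, "context": starting_context(project, cloud)}


def coordinate(project: Project, asks: list[tuple[str, bool]]) -> list[dict]:
    # Assumption: a thread pool models the parallel threads.
    with ThreadPoolExecutor() as pool:
        futures = [pool.submit(run_thread, project, ask, cloud) for ask, cloud in asks]
        # Collect results in the order the asks were sent.
        return [future.result() for future in futures]


# Made-up sample project and asks; the bool marks a cloud thread.
project = Project("Use plain language.", ["Launch name is decided."])
results = coordinate(project, [("Write the FAQ", True), ("Draft the email", False)])
for result in results:
    print(result["ask"], result["context"])
```

In this model the FAQ thread starts with both the instructions and the remembered decision, while the email thread starts with the instructions alone.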

Your existing projects are now called classic projects and keep working as they do today. Members can still create them, and both kinds appear in one list.

Upgrading a classic project is optional, and only the member who created it can do so. Shared projects and some others can't be upgraded, and organizations with custom data retention can't upgrade at launch. An upgrade archives the original, which you can restore later, but work done in the new project doesn't move back to it.
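The upgrade rules named here can be written as a short checklist. This is a minimal sketch with hypothetical names (ClassicProject, upgrade_blockers) and made-up members, not a Claude API, and it only covers the three conditions this post spells out.

```python
from dataclasses import dataclass


@dataclass(frozen=True)
class ClassicProject:
    """Hypothetical record of a classic project; not a real Claude API."""
    creator: str
    shared: bool


def upgrade_blockers(project: ClassicProject, member: str, custom_retention: bool) -> list[str]:
    # Collect every known reason this member can't upgrade this project.
    blockers = []
    if member != project.creator:
        blockers.append("only the creator can upgrade")
    if project.shared:
        blockers.append("shared projects can't be upgraded")
    if custom_retention:
        blockers.append("custom data retention can't upgrade at launch")
    return blockers


# Made-up example: someone other than the creator tries a shared project.
blockers = upgrade_blockers(ClassicProject("ana", shared=True), "ben", custom_retention=False)
print(blockers)
```

An empty list means none of these three rules applies. It doesn't guarantee an upgrade, since some other projects are excluded too.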

What you can do with a project

A project fits any job you'd otherwise split across several chats. A few ways to use one:

  • Get ready for a launch: ask Claude to prepare for a launch, and it builds the launch page, writes the support FAQ, and drafts the announcement email in separate threads.
  • Find patterns in support tickets: upload a ticket export and ask for the 10 most common integration mistakes, and Claude writes them up in the project so later threads can build on them.
  • Change every repository at once: ask Claude to bring every service up to a new lint config, and it runs a thread for each repository, each with its own pull request.
  • Work through a migration: ask Claude to move an app off a deprecated library, and it splits the work into threads that follow the project's instructions, while new bugs go into the same conversation.
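To make the support ticket example concrete, the ranking step amounts to grouping tickets by mistake and counting them. Here is a minimal sketch, assuming a CSV export where each ticket already has a "mistake" label. That column, the top_mistakes helper, and the sample rows are hypothetical, and this isn't necessarily how Claude would approach your export.

```python
import csv
import io
from collections import Counter
from typing import TextIO


def top_mistakes(export: TextIO, n: int = 10) -> list[tuple[str, int]]:
    # Assumption: the export has a hypothetical "mistake" column.
    reader = csv.DictReader(export)
    # Normalize spacing and case so identical labels are counted together.
    labels = (row["mistake"].strip().lower() for row in reader)
    # Skip unlabeled tickets, then return the n most frequent labels.
    return Counter(label for label in labels if label).most_common(n)


# Made-up sample export; ticket 4 has no label.
sample = io.StringIO(
    "ticket_id,mistake\n"
    "1,Expired token\n"
    "2,wrong endpoint\n"
    "3,expired token\n"
    "4,\n"
)
ranking = top_mistakes(sample)
print(ranking)  # [('expired token', 2), ('wrong endpoint', 1)]
```

A raw export may hold only free-text tickets, in which case deciding which mistake each one describes has to happen before any counting.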

What admins control

Projects aren't available to some organizations, including those with the HIPAA-ready configuration, zero data retention (Claude Code included), customer-managed encryption keys, some custom data retention settings, or access through a third-party provider, such as Amazon Bedrock.
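As a quick way to screen an organization against that list, here is a small sketch. The setting labels and the known_exclusions helper are hypothetical shorthand for the cases named in this post, not real configuration keys.

```python
# Hypothetical labels for the exclusions named in this post.
EXCLUDED = {
    "hipaa_ready",
    "zero_data_retention",
    "customer_managed_keys",
    "third_party_provider",
}
# Only some custom retention settings are excluded, so flag these for review.
NEEDS_REVIEW = {"custom_data_retention"}


def known_exclusions(settings: set[str]) -> dict[str, list[str]]:
    # Intersect the organization's settings with each group; sort for stable output.
    return {
        "excluded": sorted(settings & EXCLUDED),
        "review": sorted(settings & NEEDS_REVIEW),
    }


# Made-up organization settings.
report = known_exclusions({"hipaa_ready", "custom_data_retention"})
print(report)
```

The list isn't exhaustive, so two empty results only mean that none of the named cases applies.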

As the Project coordinator setting rolls out, Owners can turn on projects in Organization settings > Projects.

A project uses plan limits faster than a single chat does. Usage is billed according to where the project was created (as Cowork from the Chat tab or as Claude Code from the Code tab), and prices don't change on either plan. On Enterprise, the member who created a new project can add project tags (in beta), such as cost codes, with some limits. Projects upgraded after November 30 keep their tags.
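The billing rule is a lookup on the tab where a project was created. A minimal sketch follows, assuming hypothetical records with created_in and units fields. The usage_by_product helper, the unit of measure, and the numbers are all made up for illustration and don't reflect a real billing export.

```python
from collections import defaultdict

# From the rule in this post: the creation tab decides how use is billed.
BILLED_AS = {"Chat": "Cowork", "Code": "Claude Code"}


def usage_by_product(projects: list[dict]) -> dict[str, int]:
    # Assumption: each record has hypothetical "created_in" and "units" fields.
    totals: defaultdict[str, int] = defaultdict(int)
    for project in projects:
        # Add this project's use to the product tied to its creation tab.
        totals[BILLED_AS[project["created_in"]]] += project["units"]
    return dict(totals)


# Made-up records with placeholder units.
totals = usage_by_product([
    {"created_in": "Chat", "units": 3},
    {"created_in": "Code", "units": 5},
    {"created_in": "Chat", "units": 2},
])
print(totals)  # {'Cowork': 5, 'Claude Code': 5}
```

The sketch never looks at which tab a project is later opened from, because the rule depends only on where it was created.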

Getting started

Once an Owner turns projects on for your organization, open Projects in the sidebar on the web or in the Claude desktop or mobile app, and select New project. The Projects documentation covers setup and limits.
