Claude Security now scans continuously and tracks fixes

Claude Security now keeps up with your repositories as code changes, tracks findings until they’re fixed, learns from the context your team adds, and connects to your tools through an API and MCP. Available in public beta for Claude Enterprise customers.

  • Product: Claude Security
  • Date: October 21, 2026
  • Reading time: 5 min

Since Claude Security entered public beta in April, thousands of organizations have used it to find over a million vulnerabilities.

Instead of waiting for someone to start a scan, Claude Security now follows your repositories as your code changes, tracks which findings get fixed, and uses what your team tells it about your environment to decide what matters. Claude Security is powered by our full family of models, including Claude Mythos, with no Cyber Verification Program access required.

The latest version of Claude Security is available today in public beta for Claude Enterprise customers. Organizations receive $25,000 in free usage credits each month, for two months. The offer applies to usage through December 31, 2026. You can view full terms in the Help Center.

Continuous monitoring keeps up with your code

A scan captures one moment, and code changes every day. Teams told us they wanted coverage that stays current without anyone having to schedule it.

Create a project, connect your repositories through the Claude GitHub app (including GitHub Enterprise Server) or with an access token from GitLab and other Git providers, and choose the branch and scope for each. Claude runs a deep baseline scan, then regularly scans new changes based on their risk and complexity, so your list of findings stays close to the current state of your code.
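
To make "risk and complexity" concrete, here is a minimal sketch of one way to order pending changes for scanning. It is a simple keyword-and-size heuristic, not how Claude Security scores changes: the path markers, weights, and every name in it are hypothetical.

```python
from dataclasses import dataclass

# Hypothetical: these markers and the weights below are illustrative only.
SENSITIVE_MARKERS = ("auth", "crypto", "payment")


@dataclass(frozen=True)
class Change:
    name: str
    paths: tuple
    lines_changed: int


def priority(change):
    """Score a change; a higher score means scan it sooner."""
    # Risk: 10 points for each touched file whose path looks sensitive.
    sensitive_files = sum(
        any(marker in path.lower() for marker in SENSITIVE_MARKERS)
        for path in change.paths
    )
    # Complexity: 1 point per 100 changed lines, capped at 5.
    complexity = min(change.lines_changed // 100, 5)
    return 10 * sensitive_files + complexity


def scan_order(changes):
    return sorted(changes, key=priority, reverse=True)


pending = [
    Change("docs-update", ("docs/intro.md",), 400),
    Change("session-fix", ("src/auth/session.py",), 30),
    Change("report-refactor", ("src/report.py",), 900),
]
print([change.name for change in scan_order(pending)])
# ['session-fix', 'report-refactor', 'docs-update']
```

Capping the size score lets a small change to sensitive code outrank a large change elsewhere.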

A project can hold multiple repositories, so Claude can catch issues that live between services, like a backend that trusts input a client was supposed to validate.
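
As a toy illustration of that kind of issue, suppose a client repository checks an order quantity and a backend repository assumes the check already happened. The functions, field name, and price below are hypothetical.

```python
PRICE_CENTS = 1999  # hypothetical unit price


def is_valid_order(order):
    """Client repository: only submit whole quantities from 1 to 100."""
    quantity = order.get("quantity")
    return type(quantity) is int and 1 <= quantity <= 100


def total_trusting_client(order):
    """Backend repository, vulnerable: assumes the client validated the input."""
    return order["quantity"] * PRICE_CENTS


def total_validated(order):
    """Backend repository, fixed: repeats the check on the server side."""
    if not is_valid_order(order):
        raise ValueError("invalid quantity")
    return order["quantity"] * PRICE_CENTS


# An attacker skips the client and sends this straight to the backend.
forged = {"quantity": -3}
print(total_trusting_client(forged))  # -5997, a negative charge
```

Each side can look reasonable when read alone. The gap only shows once you see that nothing forces a request to pass through the client's check.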

[Image: Claude Security UI]

Findings are marked fixed when the fix ships

Most fixes happen outside the tool that found the issue. Claude Security checks open findings against the code that changed and marks them fixed when the fix lands, whether your team fixed it in Claude Code or in a separate process. If Claude Security finds the issue again later, the finding reopens automatically.
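
That lifecycle can be sketched as a small state update, assuming each scan reports which findings it rechecked and which it detected. The function, finding IDs, and status names are hypothetical and are not the product's data model.

```python
OPEN, FIXED = "open", "fixed"  # hypothetical status names


def reconcile(statuses, rechecked, detected):
    """Return updated finding statuses after one scan.

    statuses:  finding ID -> current status
    rechecked: IDs whose related code changed and was scanned again
    detected:  IDs this scan found
    """
    updated = dict(statuses)
    # Rechecked, previously open, and no longer detected: the fix landed.
    for finding_id in rechecked - detected:
        if updated.get(finding_id) == OPEN:
            updated[finding_id] = FIXED
    # Anything detected is open, which covers new and reopened findings.
    for finding_id in detected:
        updated[finding_id] = OPEN
    return updated


baseline = {"F-1": OPEN, "F-2": OPEN}
after_fix = reconcile(baseline, rechecked={"F-1"}, detected=set())
print(after_fix)  # {'F-1': 'fixed', 'F-2': 'open'}

after_regression = reconcile(after_fix, rechecked={"F-1"}, detected={"F-1"})
print(after_regression)  # {'F-1': 'open', 'F-2': 'open'}
```

F-2 stays open because it was never rechecked: absence from an incremental scan is not evidence of a fix.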

[Image: Claude Security UI]

Your team’s knowledge shapes the scan

Every environment has controls a scanner can’t see from the code alone. Teams wanted a way to tell Claude Security about those controls, and to look across services that depend on each other. Now, each project has a knowledge base where you can describe how your code is deployed, which security policies apply, and anything a new security engineer on your team would need to know.

[Image: Claude Security UI]

Claude Security also generates a threat model from your code, which your team can review and edit. Subsequent scans use that threat model to decide what’s worth flagging. Added context also helps Claude Security skip risks your environment already handles.
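
The effect of that context can be pictured with a rough sketch. It assumes controls are recorded as a lookup from a service and risk type to a note, which is a simplification for illustration rather than the knowledge base's format. All names and entries are hypothetical.

```python
# Hypothetical controls a scanner could not infer from the code alone.
CONTROLS = {
    ("orders-api", "no-rate-limit"): "The gateway enforces rate limits.",
    ("admin-ui", "no-login-check"): "Served only behind the SSO proxy.",
}


def triage(candidates, controls):
    """Split (service, risk) pairs into flagged and already-handled lists."""
    flagged, handled = [], []
    for candidate in candidates:
        note = controls.get(candidate)
        if note is None:
            flagged.append(candidate)
        else:
            # Keep the note so a reviewer can see why the risk was skipped.
            handled.append((candidate, note))
    return flagged, handled


candidates = [
    ("orders-api", "no-rate-limit"),
    ("orders-api", "sql-injection"),
    ("public-site", "no-login-check"),
]
flagged, handled = triage(candidates, CONTROLS)
print(flagged)
# [('orders-api', 'sql-injection'), ('public-site', 'no-login-check')]
```

Scoping each control to a service matters: the proxy in front of the admin UI says nothing about the public site, so that risk is still flagged.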

Severity and exploit paths for every finding

Each finding comes with a severity rating, judged against your project’s threat model, and an explanation of how an attacker could reach the vulnerable code, so teams can fix what’s actually reachable first. Findings can include a diagram of the attack path.
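
To show why reachability changes the order of work, this sketch uses a plain breadth-first search over a call graph to find a path from an entry point to the vulnerable code. The search is a stand-in technique, not how Claude Security builds exploit paths, and the graph, names, and numeric severity scale are hypothetical.

```python
from collections import deque


def attack_path(calls, entry_points, target):
    """Return a shortest path from any entry point to target, or None."""
    queue = deque([entry] for entry in entry_points)
    seen = set(entry_points)
    while queue:
        path = queue.popleft()
        if path[-1] == target:
            return path
        for callee in calls.get(path[-1], []):
            if callee not in seen:
                seen.add(callee)
                queue.append(path + [callee])
    return None


# Hypothetical call graph: caller -> functions it calls.
calls = {
    "POST /upload": ["save_file"],
    "save_file": ["run_converter"],
    "nightly_job": ["legacy_parser"],
}
entry_points = ["POST /upload"]  # reachable by an outside attacker

# Hypothetical findings: vulnerable function -> severity (higher is worse).
severity = {"legacy_parser": 9, "run_converter": 7}

# Reachable findings sort first, then by descending severity.
ranked = sorted(
    severity,
    key=lambda fn: (attack_path(calls, entry_points, fn) is None, -severity[fn]),
)
print(ranked)  # ['run_converter', 'legacy_parser']
print(" -> ".join(attack_path(calls, entry_points, "run_converter")))
# POST /upload -> save_file -> run_converter
```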

[Image: Claude Security UI]

Findings reach your tools, with controls for larger rollouts

The new API lets you integrate Claude Security into your existing workflows. You can list and read projects and findings, resolve or reopen findings, and create and manage projects and their repositories. Users can create a personal access token in Claude Security settings, and the token can see and change only what its user can. Webhooks can also notify your systems when a new finding lands.

Claude Security is also available as an MCP connector in Claude.ai and Claude Code. An engineer can pull up a finding, ask Claude about it, start the fix, and mark it resolved in the same session.

New role-based access controls let admins decide who can view projects, triage findings, and create projects. Organizations can open Claude Security to more of the teams that own the code without letting everyone create projects.
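
A small sketch shows how those three permissions might be split across roles, with a personal access token limited to what its user can do. The role names, permission names, users, and tokens are hypothetical.

```python
# Hypothetical roles built from the three permissions admins control.
ROLE_PERMISSIONS = {
    "viewer": {"view_projects"},
    "triager": {"view_projects", "triage_findings"},
    "admin": {"view_projects", "triage_findings", "create_projects"},
}
USER_ROLES = {"dana": "triager", "sam": "admin"}  # hypothetical users
TOKEN_OWNERS = {"token-1": "dana"}  # hypothetical token -> user mapping


def user_can(user, permission):
    """Deny by default when the user or role is unknown."""
    return permission in ROLE_PERMISSIONS.get(USER_ROLES.get(user), set())


def token_can(token, permission):
    """A token has no permissions of its own; it resolves to its owner's."""
    return user_can(TOKEN_OWNERS.get(token), permission)


print(token_can("token-1", "triage_findings"))  # True
print(token_can("token-1", "create_projects"))  # False
```

Because the check resolves through the owner on every call, changing a user's role in this sketch also changes what their token can do.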

Getting started

The latest version of Claude Security is available in public beta for Claude Enterprise customers starting today. Admins can enable it in the admin console and set who on their team can access it.

Use the Getting Started Guide to set up your first project, and visit the Help Center for more details.
