The Claude Tag guide for startups

How leading startups use Claude Tag to ship faster and scale operations

  • Product: Claude Tag
  • Authors: Michael Segner, Jacqueline Wibowo
  • Date: November 13, 2026
  • Reading time: 14 min

Startups move fast, with lean teams wearing many hats, and Claude Tag suits that way of working. You add @Claude to a Slack channel where your context lives, add connectors, and have your team assign and steer tasks together.

For startup teams new to Claude Tag, one of the most frequent questions is “which channels should I add Claude to first?” To help answer it, we spoke with eight high-growth startups to see how Claude Tag works inside their teams.

We heard from leaders at companies whose visions range from reinventing law firms to building the next generation of resource planning software. Some had added Claude to nearly every channel, while others had focused deeply on one or two specific use cases.

Use cases: On call, Thread to PR, Company brain, Self-serve data, Routine reporting

Company           Use cases marked (of 5)
Kikoff            ●●●●
NavigateAI        ●●●●
Campfire          ●●●
Flagler Health    ●●●
Moritz            ●●
Orderful          ●●●●
Valence           ●●●
Descript          ●●●

But everyone we spoke with shared an “aha!” moment when they realized a minutes-long Claude Tag conversation had replaced days of work or uncovered insights that would otherwise have remained hidden.

This guide collects the most common of those use cases, each with practical implementation details to help founders find and deploy the ones that will move the needle for their team. Here are some of the results the startups we spoke with reported:

  • 21 minutes from Slack mention to open PR
  • 134 pull requests merged from Slack threads
  • 5 minutes for the daily end-of-shift update, down from 1 hour
  • <1 hour from client ask to no-code solution
  • 2 days from Slack question to production
  • Days to hours of recurring reporting prep

The sections that follow cover the use cases, channels, and collective insights these startups shared about working with Claude Tag.


Top channels to tag Claude

The eight startups we spoke with use Claude Tag across Slack, but a handful of channels came up again and again as the best places to start.

01 Claude on call

Example setups:

Channels

#on-call #alerts-ci #deploy-watch #support-escalations

Connectors

GitHub, GitLab, Sentry, dbt, PagerDuty, Linear, Datadog, Jira, Grafana, incident.io

Threads and routines

Incident response, morning incident digest, Monday on-call handoff, daily health summary, hourly incident recap

Starter instruction

@Claude remember for this channel: monitor alerts and immediately triage each one in its own thread. Check for an existing ticket. Query the data first, then theorize, and separate what you verified from what you inferred. If it's real, name the likely root cause with links, tag the owner, and open a draft PR only if the fix is contained. If no action is needed, say so. After each incident, add what you learned to [lessons file].

Triage channels are notoriously noisy. Constant interruptions from Sentry errors, Datadog alerts, customer bug reports, and support requests make it difficult to separate signal from noise. Triage is usually the first task teams hand to Claude.

With Claude in the channel as a first responder, the first pass is often done before the on-call engineer opens their laptop. Claude reads each item as it lands, investigates the codebase and the tools it has access to, and shares what it found. If the fix is contained, it opens a draft PR; if not, it routes the issue to the right person with the investigation attached. In these setups, a person reviews each fix before it merges, and only genuinely new problems need someone to start the investigation themselves.
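To make the routing rules concrete, here is a minimal sketch of that first-pass decision in Python. It illustrates the logic of the starter instruction, not how Claude Tag is implemented; the `Finding` fields, the `next_steps` helper, and the owner handle are all hypothetical.

```python
from dataclasses import dataclass
from typing import Optional


@dataclass
class Finding:
    """Hypothetical summary of one investigated alert."""
    is_real: bool
    existing_ticket: Optional[str]
    fix_is_contained: bool
    owner: str


def next_steps(finding: Finding) -> list[str]:
    """Return the actions for one alert's thread (hypothetical helper)."""
    if not finding.is_real:
        # Say so explicitly instead of leaving the thread silent.
        return ["say no action is needed"]
    steps = []
    if finding.existing_ticket:
        steps.append(f"link {finding.existing_ticket}")
    steps.append(f"tag {finding.owner} with the investigation attached")
    if finding.fix_is_contained:
        # A draft PR only; merging is left to a person.
        steps.append("open a draft PR for review")
    return steps


# Made-up alert: real issue, no ticket yet, contained fix.
print(next_steps(Finding(True, None, True, "@backend-oncall")))
```

Merging never appears as an action, which keeps the human review step in place.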

At Campfire, which builds an AI-native ERP for finance teams, an engineer tagged Claude on a report that some of its AI agent’s finished answers weren’t reaching users. Claude had a PR open 21 minutes later, and it merged that afternoon.

Kikoff: A first responder in every triage channel

Kikoff is a fintech startup that helps consumers build credit, solve liquidity needs, and achieve financial security. Claude Tag is the first responder in triage channels across the company, including:

  • #deploys: Claude decides what to watch after each release and flags anything it broke.
  • #alerts-ci: When a build fails, Claude finds out why and proposes a fix as a draft PR.
  • #alerts-sentry-backend: Claude takes the first pass on Sentry exceptions and crashes.
  • #dog-fooding: Claude investigates what employees flag while dogfooding and tags the right owner.
  • #support: Claude takes the first pass on support tickets.

Kikoff started with Claude contributing to the conversation only when mentioned, and the biggest wins came once the team let it jump in on its own. When sign-up broke, Claude traced it to a backend change, sized the impact, named the team that owned the fix, and opened a draft PR so the app would fail softly in the meantime.

[Image: Slack message in which Claude flags that sign-up is broken and gives the cause, scope, fix owner, and a draft PR.]
Claude flags that sign-up is broken, traces it to a backend change, sizes the impact, names the team that owns the fix, and opens a draft PR so the app fails softly. A recreated conversation from Kikoff. Names and images have been modified. Used with permission from Kikoff.

“I’m always hyped when Claude catches an issue before a monitor or human does. One person can only personally manage so much context, Claude Tag helps us organize and own some context, and we manage the outcomes.”

Alex Dejeu, engineering manager at Kikoff

NavigateAI: Fixing bugs with fragmented context

NavigateAI builds AI copilots for construction field teams. It runs Claude Tag in about 90 channels for alert triage, bug bashes, quick feature building, and support escalations. Since June, Claude has opened about 223 PRs straight from Slack threads, and 134 have merged, with a median of two hours from open to merge.
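That works out to a merge rate of roughly 60% (134 of about 223). If you want to track the same two numbers for your own team, a small sketch follows, assuming you can export each PR's open and merge timestamps. The `merge_stats` helper and the sample records are hypothetical, not NavigateAI's data or tooling.

```python
from datetime import datetime
from statistics import median
from typing import Optional


def merge_stats(
    prs: list[tuple[datetime, Optional[datetime]]],
) -> tuple[float, Optional[float]]:
    """Return (merge rate, median hours from open to merge).

    Assumption: each PR is (opened, merged), with merged=None if unmerged.
    """
    hours = [
        (merged - opened).total_seconds() / 3600
        for opened, merged in prs
        if merged is not None
    ]
    rate = len(hours) / len(prs) if prs else 0.0
    # The median only covers merged PRs, so it is None when none merged.
    return rate, (median(hours) if hours else None)


# Made-up records for illustration only.
sample = [
    (datetime(2026, 6, 1, 9), datetime(2026, 6, 1, 10)),
    (datetime(2026, 6, 2, 9), datetime(2026, 6, 2, 12)),
    (datetime(2026, 6, 3, 9), None),
    (datetime(2026, 6, 4, 9), None),
]
print(merge_stats(sample))  # (0.5, 2.0)
```

A median is less sensitive than a mean to the occasional PR that waits days for review.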

Triage has been a particularly valuable use case for NavigateAI. Because Claude has so much context, it can find unintuitive root causes that a first look may miss.

“Our biggest ‘wow!’ moment with Claude Tag was when we were trying to debug a load issue, which seemed to be caused by a customer (since their calls were failing). A normal human response would be to continue chasing down that customer. But because Claude had access to so many other data sources, it actually found that it was from an uninstrumented internal cron job that was running during the same time.”

Mike Chen, head of engineering at NavigateAI
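One simple way to surface a suspect like that cron job is to check which scheduled jobs were running during the incident window. The sketch below assumes you have start and end times for each job run; the job names, times, and `overlapping_jobs` helper are hypothetical, and this is not necessarily how Claude reached its finding.

```python
from datetime import datetime

Window = tuple[datetime, datetime]


def overlapping_jobs(incident: Window, runs: dict[str, Window]) -> list[str]:
    """Return jobs whose run overlaps the incident (hypothetical helper)."""
    start, end = incident
    # Two intervals overlap when each one starts before the other ends.
    return [
        name
        for name, (run_start, run_end) in runs.items()
        if run_start < end and start < run_end
    ]


# Made-up incident window and job runs.
incident = (datetime(2026, 1, 5, 14, 0), datetime(2026, 1, 5, 14, 30))
runs = {
    "nightly_backup": (datetime(2026, 1, 5, 2, 0), datetime(2026, 1, 5, 3, 0)),
    "reindex": (datetime(2026, 1, 5, 13, 50), datetime(2026, 1, 5, 14, 20)),
}
print(overlapping_jobs(incident, runs))  # ['reindex']
```

An overlap is a lead, not proof; it still needs checking against load or error data.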

With Claude, mean time to resolve issues has improved. In one case, Claude had the root cause eight minutes after a Sentry alert fired, and the fix was merged 93 minutes after the alert.

“Fast-moving startups typically have to pick speed over structure. Claude Tag gives us both. It’s a brain that connects the dots across all our tools, so we get the structure without having to build it ourselves,” said Mike.

02 Thread to PR

Example setups:

Channels

#quick-wins #bug-bash #product-feedback #feature-requests #ux-papercuts #tech-debt #design-polish

Connectors

GitHub, GitLab, Linear, Jira, Confluence, Notion, Figma, Sentry

Threads and routines

One request per thread, weekly backlog sweep, daily PR roundup, weekly shipped recap

Starter instruction

@Claude remember for this channel: when someone describes a bug or small feature, work on it in its own thread. Check for an existing ticket and read the related code first. If details are missing, ask for them or for a real example instead of guessing. If the change is small and contained, open a draft PR with a short summary of what changed and how you tested it. Never merge; a person reviews and approves. If it's too big or risky, say why and suggest a ticket.

Speed is one of a startup’s biggest advantages, but small requests that would delight users often get lost in the shuffle. Customer-facing teams gather the feedback and post it in Slack, and, if it isn’t overlooked, it eventually makes its way to Linear or Jira, where it’s prioritized against hundreds of other tickets.

With Claude Tag, anyone can draft the PR, technical or not. Surface an idea in a thread, get live feedback from product, engineering, and GTM in the same place, and Claude turns the thread into a draft PR that reflects everyone’s input.

Many of the startups we spoke with used Claude Tag to ship “light and delight” features or remove papercuts: changes that are quick to review but would otherwise never get prioritized.
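The starter instruction leaves “small and contained” to your judgment. One way to agree on it as a team is to write it down as a rule. The sketch below does that under stated assumptions: the 200-line limit, the risky paths, and the `decide` helper are hypothetical placeholders, not Claude Tag settings.

```python
# Assumptions: tune both values to your own codebase.
MAX_CHANGED_LINES = 200
RISKY_PREFIXES = ("migrations/", "auth/", "billing/")


def decide(missing: list[str], changed_lines: int, paths: list[str]) -> str:
    """Choose the next step for a request thread (hypothetical helper)."""
    if missing:
        # Ask for details or a real example instead of guessing.
        return "ask for: " + ", ".join(missing)
    risky = [p for p in paths if p.startswith(RISKY_PREFIXES)]
    if risky:
        return "suggest a ticket: touches " + ", ".join(risky)
    if changed_lines > MAX_CHANGED_LINES:
        return f"suggest a ticket: {changed_lines} lines is too big"
    return "open a draft PR for a person to review"


# Made-up request: a small UI fix with nothing missing.
print(decide([], 40, ["web/export_button.tsx"]))
```

Missing details are checked first because size and risk can’t be judged until the request is clear.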

Orderful: From Slack exchange to production feature in two days

Orderful is an EDI platform that connects companies with their trading partners, through an API or straight from the browser. Its customers trade standard documents with their partners through the platform.

One document type, the 753, wasn’t supported in Orderful’s web app. The request had sat in the backlog, and shipments for one large retailer were delayed.

When an account manager followed up in Slack, the PM tagged Claude in: “@Claude, you should build one.” Claude asked for real examples of the document so it could build to the actual format, then opened a draft PR adding 753 support.

[Image: Slack thread in which Claude confirms a print view fix works on a real 753 transaction, and a teammate reacts.]
Claude confirms a fix works on a real 753 transaction. Names and images have been changed. Used with permission from Orderful.

The next morning, Claude filed a ticket for the accompanying 754, the retailer’s response, and opened a second PR. Both were in production about two days after the Slack exchange.

“Something that took weeks or months before just took a Slack conversation,” said Piers MacDonald, CTO at Orderful. “Light features with hard-to-prove value used to get stuck in the backlog. Now they have a way out.”

Valence: From feature request to rollout

Valence works with the world’s largest employers to connect enterprise talent and performance with Nadia, an AI coach. When a Valence engineer explained in Slack how to make an urgent product change for an important client, Claude didn’t just follow directions. It noticed that the same configuration lived in two places and identified the additional changes required. Without Claude, the initial change would have been incomplete.

[Image: Slack exchange in which a Valence engineer asks Claude to confirm a change, and Claude replies that it is two changes.]
Claude calls out that a requested change is actually two changes. Used with permission from Valence.

“It didn’t just agree with the expert. It caught duplicated configuration, the kind of thing humans lose track of.”

Sameer Bansal, principal AI engineer at Valence
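Duplicated configuration is also something you can check for directly. As a rough sketch, assuming each config file has already been parsed into a flat dictionary, the code below lists every key defined in more than one place. The file names, keys, and `duplicated_keys` helper are hypothetical, not Valence’s setup.

```python
from collections import defaultdict


def duplicated_keys(configs: dict[str, dict]) -> dict[str, dict]:
    """Map each key set in 2+ files to {file: value} (hypothetical helper)."""
    seen = defaultdict(dict)
    for path, settings in configs.items():
        for key, value in settings.items():
            seen[key][path] = value
    return {key: where for key, where in seen.items() if len(where) > 1}


# Made-up files: one copy was updated and the other was missed.
configs = {
    "web/settings.json": {"session_minutes": 45, "theme": "light"},
    "worker/settings.json": {"session_minutes": 30},
}
print(duplicated_keys(configs))
```

Returning the value per file shows both where a change has to land and whether the copies have already drifted apart.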

In another case, a client urgently asked for a customization. Claude checked the code and, working with an engineer, confirmed it could ship with no code change. In under an hour, a teammate had a solution ready for the client.

03 Company brain

Example setups:

Channels

#ask-anything #company-wiki #product-questions

Connectors

GitHub, Notion, Google Drive, Linear, Jira, Confluence, Granola, Metabase

Threads and routines

One question per thread, decision log updates, weekly stale doc check, repeat questions recap

Starter instruction

@Claude remember for this channel: answer questions from our code, docs and past threads, and link your sources. If sources disagree, check the code, give the current answer, and flag the stale doc. If you aren’t sure, say so and tag the owner. When a thread reaches a decision, record it in [docs location]. Anything going to a client needs a human check first.

At a startup, institutional knowledge often lives in people's heads, from the intricacies of product billing codes to where the onboarding docs are hosted.

For many of the startups we spoke with, Claude Tag has become the company brain. Claude cites the source with each answer and tags the owner when it isn't confident. It keeps that knowledge current too: when a thread reaches a decision, Claude can record it in your docs the same day and flag docs that have gone stale.
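The starter instruction’s rule for conflicting sources (trust the code, flag the stale doc, escalate when unsure) can be sketched as follows. This assumes each source boils down to one comparable claim, which is a simplification; `Source`, `resolve`, and the sample links are hypothetical and do not describe Claude Tag’s internals.

```python
from dataclasses import dataclass


@dataclass
class Source:
    """Hypothetical source: kind is 'code', 'doc', or 'thread'."""
    kind: str
    link: str
    claim: str


def resolve(sources: list[Source], owner: str) -> dict:
    """Pick the current answer, cite it, and flag docs that disagree."""
    claims = {s.claim for s in sources}
    if len(claims) != 1:
        # Sources disagree (or none exist): fall back to what the code says.
        claims = {s.claim for s in sources if s.kind == "code"}
    if len(claims) != 1:
        # Still no single answer, so hand off to the owner.
        return {"answer": None, "tag": owner}
    current = claims.pop()
    return {
        "answer": current,
        "cite": [s.link for s in sources if s.claim == current],
        "stale": [s.link for s in sources
                  if s.kind == "doc" and s.claim != current],
    }


# Made-up question: how long is the trial?
print(resolve([Source("code", "billing.py", "14 days"),
               Source("doc", "wiki/pricing", "30 days")], "@billing-owner"))
```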

[Image: Slack channel in which a teammate asks Claude what got decided, and Claude summarizes the channel.]
Example exchange.

Moritz: A live source of truth from intake to staffing

Moritz is an AI-native law firm that promises a same-day turnaround on contracts, against what Moritz cites as an industry standard of at least three weeks. Everything around the legal work, from intake and quoting to staffing and follow-up, lives in Slack, with a thread per matter and a channel per client.

Now everyone from the CEO to paralegals asks Claude first. Questions that took up to 30 minutes of searching in Slack get answered in under two. The end-of-shift update, now drafted from the day’s threads, went from about an hour of assembly to a five-minute edit.

That time goes back to legal work. Claude Tag handles the administrative work around a case, like follow-up questions, reminders, and status updates. It can’t access client documents or privileged conversations with Moritz’s lawyers.

“A firm working across 44 countries generates hundreds of one-off questions a month that no one will ever build a feature for. Claude Tag answers them from our own history in Slack. Every answer is a thread with links, so institutional memory compounds.”

Stefan Mandaric, co-founder and CTO at Moritz

Campfire: Customer experience on demand

At Campfire, one Slack channel in particular “exploded in popularity”: the customer experience (CX) channel. Sales uses it “to validate certain functionality during prospect conversations,” rather than having to “ping 10 different people.”

This type of channel is particularly effective because sales can answer in the moment, while the customer is paying attention, and can handle early customer conversations with more independence and confidence.

“Claude Tag basically acts as our central knowledge base.”

Nancy Jin, AI engineering manager at Campfire

04 Self-serve data

Example setups:

Channels

#data-requests #ask-revops #metric-definitions

Connectors

dbt, GitHub, Metabase, BigQuery, Snowflake, Databricks, Notion

Threads and routines

One question per thread, weekly pre-standup readout, launch and experiment readouts, pipeline failure triage, new question triage

Starter instruction

@Claude remember for this channel: answer from our governed models and the definitions in [data skills repo]. If the data isn’t covered there, say it’s unvalidated instead of guessing. Lead with the answer, then give the number, what’s driving it, and any caveat. Check recent incidents, releases, and Slack discussions before explaining a change. If a metric’s definition is unclear, ask which one we mean. For anything important, share your plan or SQL before you run it. Separate what you verified from what you assumed, and list any open data quality warnings at the end of your answer. If someone finds a mistake, draft a fix for a data team member to review. If a question comes up twice, suggest scheduling it.

At a fast-growing startup, every function wants numbers, and the data team has to decide whose request comes first. With Claude Tag connected to your data, anyone can ask in plain English without waiting in the data team’s queue.

We have adopted this use case at Anthropic as well. Over one month in one of our data channels, Claude Tag answered more than 75% of the questions people posted, typically within a minute or two. It works from governed data and the same definitions analysts use, which live in a versioned repo that Claude re-reads in every conversation.

[Diagram: Claude Tag combines what moved (from the warehouse) with why (from a knowledge index) into one answer about a dip in sign-ups.]
From “Self-service data analytics in Slack: how Anthropic deploys Claude Tag for ad-hoc questions.”

Descript: Answering ad-hoc data requests

Descript is an AI-powered video editing platform. Claude Tag is now the first line of support for data requests and initial analyses. Product, growth, RevOps, and finance ask questions in Slack and get answers grounded in Descript’s dbt models.

“I used to write complicated SQL and refresh the numbers by hand every week or month. Now I’ve replaced several data-team dashboards with my own Claude artifacts, and I no longer refresh them by hand.”

Daisy Zhang, head of growth marketing at Descript

Daisy’s recurring reporting prep went from days to hours.

The growth team, for example, asks why lifecycle subscriptions dropped, whether paid search is losing last-touch credit to other channels, or how long a self-serve account takes to become an enterprise opportunity. The data team tracks the artifacts Claude generates to see which data assets matter most across teams, and spends its own time on strategic questions and on building the context that makes self-serve work.

“The promise of business intelligence has always been self-serve for business users. I’d never seen it actually realized until we had Claude Tag set up with immense context for our data.”

Jen Huhn, monetization PM at Descript

Orderful: From question to dashboard

At Orderful, self-serve analytics spans conversational questions and full data builds: anyone can go from a question in Slack to a dashboard merged to production. The key is a semantic layer that encodes agreed definitions and metrics, so every answer and every build computes them the same way.

“We trust the output because a semantic layer constrains the SQL, CI gates the builds, and there’s a process for agreeing on definitions. Without those, you get confident-looking wrong answers. Once those guardrails were in place, connecting Claude Tag took under 30 minutes. Now teammates build together in shared Slack threads instead of solo sessions.”

Piers MacDonald, CTO at Orderful
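To show what it means for a semantic layer to constrain SQL, here is a toy sketch using Python’s built-in SQLite module. The table, metrics, dimensions, and `build_sql` helper are all hypothetical; real semantic layers are far richer, and this is not Orderful’s implementation.

```python
import sqlite3

# Assumption: agreed definitions, reviewed and kept under version control.
METRICS = {"signups": "COUNT(*)", "paid_signups": "SUM(is_paid)"}
DIMENSIONS = {"channel", "region"}


def build_sql(metric: str, dimension: str) -> str:
    """Build a query only from agreed definitions (hypothetical helper)."""
    if metric not in METRICS or dimension not in DIMENSIONS:
        # Refuse instead of guessing at a definition.
        raise ValueError(f"unvalidated: {metric} by {dimension}")
    return (
        f"SELECT {dimension}, {METRICS[metric]} FROM signups "
        f"GROUP BY {dimension} ORDER BY {dimension}"
    )


# Made-up rows for illustration only.
conn = sqlite3.connect(":memory:")
conn.execute("CREATE TABLE signups (channel TEXT, region TEXT, is_paid INTEGER)")
conn.executemany(
    "INSERT INTO signups VALUES (?, ?, ?)",
    [("email", "us", 1), ("email", "eu", 0), ("search", "us", 1), ("search", "us", 1)],
)
rows = conn.execute(build_sql("paid_signups", "channel")).fetchall()
print(rows)  # [('email', 1), ('search', 2)]
```

Each metric’s SQL lives in one place, so two people asking the same question get the same calculation, and anything undefined fails loudly instead of producing a confident-looking wrong answer.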

05 Reporting and handoffs

Example setups:

Channels

#sales-pipeline #customer-handoffs #standup-summary #qbr-prep

Connectors

Notion, Google Drive, Gong, Salesforce, Gainsight

Threads and routines

End-of-day status draft, pre-QBR brief, deal handoff

Starter instruction

@Claude remember for this channel: draft each recurring report from our threads, docs, and data, and link your sources. Lead with what changed and what needs a decision. Separate what you verified from what you assumed, and flag anything missing instead of filling the gap. Post the draft in its own thread for [owner] to edit. Nothing goes out until a person approves it. If a report keeps getting the same edits, suggest updating these instructions.

Many of the examples we’ve covered are reactive: something happens, Claude responds. Routine reporting is work Claude owns on a schedule, the way a teammate owns a recurring deliverable.

[Image: Slack exchange in which a teammate asks Claude for a Monday pipeline update, and Claude posts a weekly digest with a chart.]
Example of using Routines in Claude Tag.

You describe the outcome once; Claude runs it every time and posts the result where the team already works.
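The reporting rules in the starter instruction (lead with changes and decisions, flag gaps, hold for approval) can be sketched as a small draft object. The section names and the `Draft` class are hypothetical illustrations, not a Claude Tag or Routines API.

```python
from dataclasses import dataclass
from typing import Optional

# Assumption: changes and decisions come first in every report.
SECTIONS = ["What changed", "Needs a decision", "Verified", "Assumed"]


@dataclass
class Draft:
    """Hypothetical recurring report awaiting review."""
    content: dict[str, str]
    approved_by: Optional[str] = None

    def render(self) -> str:
        # Flag empty sections instead of filling the gap.
        return "\n".join(
            f"{name}: {self.content.get(name) or '[missing]'}"
            for name in SECTIONS
        )

    def publish(self) -> str:
        # Nothing goes out until a person approves it.
        if self.approved_by is None:
            raise PermissionError("draft needs approval")
        return self.render()


# Made-up content for illustration only.
draft = Draft({"What changed": "Two deals moved to contract"})
print(draft.render())
```

The owner edits the rendered draft in its thread; `publish` only succeeds once `approved_by` is set.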

Valence: Deal reviews and handoffs

Valence is setting Claude up to brief the team before every quarterly business review, covering customer health, open deals, blockers, and next steps. The team is also working to smooth the handoff from sales to customer success when a deal closes. Claude saves time by aggregating details from across the engagement, and it often finds key items the team may have missed.

“When a deal closes, Tag builds the handoff from the deal history, calls and contract: who’s who, what was promised, what’s customized, and what’s still open. Customer success then reviews it before their kickoff,” said Sameer.

06 Getting started checklist

The checklist below pulls together these startup teams’ best practices so you can apply them to your own workflows.

Before launch

Deployment

[Image: Two Slack messages from Valence employees thanking a colleague for working through a question with Claude in the open.]
Two Valence employees thank a colleague after watching them work through a question with Claude in the open. Used with permission from Valence.

Not sure where to go next? Tag Claude and ask what it has learned about your org and which use cases it would expand to.

Moritz’s co-founder and CTO, Stefan Mandaric, asked Claude to recommend use cases for each team. Fifteen minutes later, it had read the firm’s Slack channels, Linear issues, Notion SOPs, Drive, and Metabase dashboards, and published 25 recommendations. “18 of 25 worked with no further setup. That became our rollout plan,” he said.


Last word: what we learned from the wow moments

The wow moments weren’t always about speed. Often, Claude found something no one had asked it to look for. Sometimes the surprise was restraint, and sometimes it was an unexpected exchange. “Eventually you get used to Claude jumping in on jokes, and you soon appreciate that it’s an easy audience and the first one to laugh,” said Piers MacDonald, CTO at Orderful.

[Image: Slack thread with an image reply and reactions.]
Recreated Orderful conversation in Slack. Used with permission from Orderful.

We hope you found this guide useful. Special thanks to Campfire, Descript, Flagler Health, Kikoff, Moritz, NavigateAI, Orderful, and Valence for sharing their experiences and insights.

