Claude Tag now reads even more of the room

Claude has more context to decide when to proactively collaborate in Slack (and when not to)

  • Product: Claude Tag
  • Date: August 13, 2026
  • Reading time: 5 min

Claude Tag lets you add Claude to a Slack channel, where it works alongside your team. Claude responds when you @-mention it, or proactively when it thinks it can be helpful.

Before, Claude saw only one message at a time, so it decided whether to act proactively based on that message alone, without the wider conversation around it.

Now, Claude uses context from across the channel, as well as its memory and the standing instructions you have given it, to determine when to contribute to the conversation.

As a result, Claude is now roughly 30% better at determining when, and when not, to proactively respond.
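To make those three inputs concrete, here is a minimal sketch of how channel history, memory, and standing instructions could be bundled before each decision. The class name, its fields, and the sample strings are all hypothetical; this is not Claude Tag's actual data model.

```python
from dataclasses import dataclass, field


# Hypothetical structure for illustration, not Claude Tag's data model.
@dataclass
class DecisionContext:
    channel_history: list[str]
    memory: list[str] = field(default_factory=list)
    instructions: list[str] = field(default_factory=list)

    def render(self) -> str:
        """Join the non-empty inputs into one block of text, one line each."""
        sections = [
            ("Instructions", self.instructions),
            ("Memory", self.memory),
            ("Channel", self.channel_history),
        ]
        return "\n".join(
            f"{title}: {' | '.join(items)}" for title, items in sections if items
        )


# Made-up sample data. Memory is empty, so that section is omitted.
context = DecisionContext(
    channel_history=["first message", "second message"],
    instructions=["Jump in on deploys"],
)
print(context.render())
# Instructions: Jump in on deploys
# Channel: first message | second message
```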

This update comes at no additional cost today. Holding more context does increase Claude Tag’s usage, but that additional context does not count toward usage or spend limits on any plan.

From passive responder to active participant

Previously, a lightweight classifier decided when Claude should act. It looked at each new message on its own and made one yes-or-no call.

For example, here are two engineers chasing the same bug from opposite ends. Neither has a free hour to run it down, and neither message asks for anything.

[Figure: Priya has a theory. Devon has the evidence. Neither message is for Claude, and neither asks for anything.]

Read one at a time, neither message is for Claude, so the classifier correctly does nothing, twice. Read together, they describe an obvious piece of work: one engineer has a theory, the other has the evidence for it, and nobody has time to check.
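A toy sketch shows why the per-message call misses this. It assumes each message arrives already labeled with a topic and a kind, which is a hypothetical shortcut standing in for the judgment a model would make. The labels, function names, and matching rule are ours, not the real classifier's.

```python
from collections import defaultdict
from dataclasses import dataclass


# Hypothetical labels: real Slack messages do not arrive tagged like this.
@dataclass(frozen=True)
class Message:
    author: str
    topic: str
    kind: str  # "theory", "evidence", or "request"


def act_on_single(msg: Message) -> bool:
    """One message, one yes-or-no call (assumed rule: act only on requests)."""
    return msg.kind == "request"


def find_open_work(window: list[Message]) -> list[str]:
    """Return topics where a theory and evidence both appear in the window."""
    kinds_by_topic: defaultdict[str, set[str]] = defaultdict(set)
    for msg in window:
        kinds_by_topic[msg.topic].add(msg.kind)
    return [
        topic
        for topic, kinds in kinds_by_topic.items()
        if {"theory", "evidence"} <= kinds
    ]


channel = [Message("Priya", "bug", "theory"), Message("Devon", "bug", "evidence")]
print([act_on_single(m) for m in channel])  # [False, False]
print(find_open_work(channel))  # ['bug']
```

No tuning of the single-message rule recovers the second result, because the signal exists only in the pair.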

With the classifier removed, Claude uses context across the channel to make one of four moves:

  • Reply inline, when the answer is short, verifiable, and something the channel doesn't already know.
  • Start deeper work in a thread, when a message deserves real time.
  • Route the message to work it has in flight, when it adds to a workstream Claude already has open.
  • Say nothing, when nothing is called for.

Here's the same conversation with Claude Tag using additional context. Claude picks the second move, even without being @-mentioned. It sees Priya's hypothesis and Devon's evidence, opens a thread with the investigation already running, and pulls both engineers in. It acts within the boundaries of the permissions, tools, and scope you have configured.

[Figure: Same thread, two minutes later. Claude reads the two messages together and starts the work. No @-mention.]

The conversations aren't walled off from each other. When Devon posts an update, it lands in the right workstream. When two investigations turn out to be the same bug, Claude makes that connection.

Because Claude now reads all the messages in a channel, it has the full context it needs to judge more accurately whether to join a conversation unprompted.

How Claude decides when not to speak

An annoying agent is worse than an unhelpful one. We built Claude Tag to speak up only when it's useful, and in most channels, on most messages, that means saying nothing.

We do this by grading Claude’s channel-by-channel choices against a rubric built on questions like how useful the comment is, how confident Claude is in the response, and whether a person is better suited to respond.

Claude also knows when to stop paying attention, much as people do in Slack. It follows a few channels closely and pays less attention to others until someone tags it in. In a channel where, message after message, Claude keeps concluding it has nothing to add, it goes to sleep. An @-mention wakes it instantly.

You can also steer its response behavior in plain language: "Never respond here unless someone tags you," or "Feel free to jump in on anything about the deploy pipeline."

And if you'd rather Claude only spoke in a channel when someone tags it, any member can switch ‘Respond automatically’ off.
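One way these controls might layer, as a sketch: a mention always gets a response, the switch rules out everything else, and plain-language instructions inform the remaining judgment. The settings object, the `judge` callback, and this precedence are assumptions, not a Claude Tag API.

```python
from collections.abc import Callable
from dataclasses import dataclass, field


# Hypothetical settings object, not a real Claude Tag API.
@dataclass
class ChannelSettings:
    respond_automatically: bool = True
    instructions: list[str] = field(default_factory=list)


def will_respond(
    settings: ChannelSettings,
    mentioned: bool,
    judge: Callable[[list[str]], bool],  # stands in for the model's judgment
) -> bool:
    if mentioned:
        return True
    if not settings.respond_automatically:
        return False  # the switch is off, so the judge is never consulted
    return judge(settings.instructions)


def eager_judge(instructions: list[str]) -> bool:
    """Stub that always wants to speak, so the switch's effect is visible."""
    return True


off = ChannelSettings(respond_automatically=False)
print(will_respond(off, mentioned=False, judge=eager_judge))  # False
print(will_respond(off, mentioned=True, judge=eager_judge))  # True
```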

The first reply is faster

The additional context also allows Claude to respond more quickly. It acknowledges you in seconds instead of operating silently while it starts up. The work itself takes as long as it always did; what's gone is the silent first minute when you couldn't tell whether it heard you.
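The general pattern here is acknowledge first, deliver later. This sketch uses Python's asyncio to show the ordering; the function names, the message text, and the short delay standing in for real work are all hypothetical.

```python
import asyncio

posted: list[str] = []


async def post(text: str) -> None:
    """Hypothetical stand-in for sending a message to the channel."""
    posted.append(text)


async def do_work() -> str:
    await asyncio.sleep(0.05)  # assumed delay standing in for the real task
    return "Here's what I found."


async def handle_mention() -> None:
    task = asyncio.create_task(do_work())  # schedule the work
    await post("On it.")  # acknowledge without waiting for the result
    await post(await task)  # the result arrives when the work finishes


asyncio.run(handle_mention())
print(posted)  # ['On it.', "Here's what I found."]
```

The task takes the same time either way; only the first message moves earlier.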

Live today

This update is now live across Claude Tag, which is available to Claude Teams and Enterprise customers. Claude now acts as a more effective collaborator, one that can follow the conversation and decide for itself when to act and when to stay out of the way.

Add Claude to one channel and watch what it brings to your conversations.
