Claude Tag now supports personal connectors in channels

Claude Tag can now use your connectors for requests you make in a channel. Nobody else can use them, and you control how the output is presented.

  • Product: Claude Tag
  • Date: September 24, 2026
  • Reading time: 5 min

Claude Tag (beta) lets you add Claude to a Slack channel, where it works alongside your team. Until now, Claude could only use the connectors an admin attached to the channel, and most organizations keep that list short on purpose: they want access to follow the person, not the channel.

Now Claude can use your own connectors for a request you make in a channel: your calendar, your drive, your assigned accounts in the CRM, or your staging deploys, for example. If you have connected a tool to your Claude account, you can access it in the channel.

You decide how information is surfaced when you ask Claude to access your connectors. In review mode, you see each response before it posts. In auto mode, responses post automatically unless Claude determines they contain sensitive content that needs your review. On Enterprise plans, admins will be able to require review for everyone.
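
The posting rules above reduce to a small decision. Here is a minimal sketch, not Claude Tag's actual code: the names Mode and needs_review are hypothetical, the sensitivity check is treated as a yes/no input, and it assumes an admin's review requirement overrides a member's choice of auto mode.

```python
from enum import Enum


class Mode(Enum):  # hypothetical names for the two posting options
    REVIEW = "review"  # the requester sees every response before it posts
    AUTO = "auto"      # responses post unless flagged as sensitive


def needs_review(mode: Mode, flagged_sensitive: bool,
                 admin_requires_review: bool = False) -> bool:
    """Hypothetical helper: True if a response waits for the requester."""
    # Assumption: an admin requirement takes precedence over the user's mode.
    if admin_requires_review or mode is Mode.REVIEW:
        return True
    # Auto mode holds only what the sensitivity screen flagged.
    return flagged_sensitive


print(needs_review(Mode.AUTO, flagged_sensitive=False))    # False
print(needs_review(Mode.AUTO, flagged_sensitive=True))     # True
print(needs_review(Mode.REVIEW, flagged_sensitive=False))  # True
```

Under these assumptions, a response posts without you seeing it in only one case: auto mode, nothing flagged, and no admin requirement.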

Personal connectors give admins more governance options. Admins can provide access to a shared set of tools under an agent identity, limit channel members to personal connectors so that existing role-based access applies, or decide tool by tool.
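
One way to picture the three options is as a per-tool policy that decides whose identity a call runs under. This is an illustrative sketch, not the admin settings format: the policy dictionaries, the tool keys, the "agent" label, and acting_identity are all assumptions.

```python
from typing import Optional

# Hypothetical policies, one per governance option. The format is an assumption.
POLICIES = {
    "shared only": {"github": "shared", "drive": "shared"},
    "personal only": {"github": "personal", "drive": "personal"},
    "tool by tool": {"github": "shared", "drive": "personal"},
}


def acting_identity(policy: dict, tool: str, requester: str,
                    connected: dict) -> Optional[str]:
    """Hypothetical helper: the identity a call uses, or None if unavailable."""
    access = policy.get(tool)
    if access == "shared":
        return "agent"  # placeholder label for the agent identity
    # A personal tool works only if this requester has connected it.
    if access == "personal" and tool in connected.get(requester, set()):
        return requester
    return None


connected = {"member": {"drive"}}  # placeholder member and connector
policy = POLICIES["tool by tool"]
print(acting_identity(policy, "github", "member", connected))  # agent
print(acting_identity(policy, "drive", "member", connected))   # member
print(acting_identity(policy, "drive", "other", connected))    # None
```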

Personal connectors in Claude Tag are rolling out now on Team plans, with Enterprise to follow.

Using personal connectors

Most of what people need in a channel sits behind their own login: a time that works on your calendar, your open deals, a plan only you can open. Now you can ask for those in the channel too.

For example, here's Priya in #checkout-migration, a channel connected to GitHub. She asks: "@Claude check my Google Drive doc 'Checkout migration, Q3' against what we've shipped. What's still open?"

[Image: Priya asks Claude in #checkout-migration to check her plan against what shipped. The channel reaches GitHub. Only Priya can open the doc.]

Claude reads the merged pull requests through the channel's GitHub connector. Only Priya can open the doc, so until now Claude would have stopped there.

Now Claude reads the doc through Priya's Google Drive connector, separately from the channel's work, and posts what shipped and what's left. Priya's plan isn't sensitive, so she uses auto mode and Claude screens the comparison before it posts. For a document she'd rather check first, she can switch to review mode and see the response before the channel does.

[Image: The same thread, with Claude's reply containing the comparison and the review prompt showing what will post before it does.]
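
Priya's request combines two reads with different owners. As a rough sketch, assuming plan items can be matched to merged work by name: the data is made-up placeholder data, and read_plan and compare are hypothetical stand-ins, not Google Drive or GitHub API calls.

```python
# Placeholder data, invented for illustration.
PLAN_DOC = {"owner": "priya", "items": ["item-a", "item-b", "item-c"]}
MERGED = {"item-a", "item-c"}  # stands in for the channel's GitHub connector


def read_plan(requester: str) -> list:
    """Hypothetical personal-connector read: only the owner can open the doc."""
    if requester != PLAN_DOC["owner"]:
        raise PermissionError(f"{requester} cannot open this document")
    return PLAN_DOC["items"]


def compare(requester: str) -> dict:
    """Split the plan into shipped and open items, keeping plan order."""
    plan = read_plan(requester)
    # Assumption: an item counts as shipped if its name appears in MERGED.
    return {
        "shipped": [item for item in plan if item in MERGED],
        "open": [item for item in plan if item not in MERGED],
    }


print(compare("priya"))  # {'shipped': ['item-a', 'item-c'], 'open': ['item-b']}
```

In this sketch, the same request from anyone else fails at read_plan, because the doc sits behind Priya's login.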

Everything Claude does through your connector appears in that tool's own log under your account, the way your direct-message work does today. The channel's own work stays under its service account, the one your security team already follows.
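
The attribution rule can be sketched as follows. Each tool keeps its own log in its own format, so the tuple entries, the service account name, and record here are assumptions for illustration only.

```python
from collections import defaultdict
from typing import Optional

SERVICE_ACCOUNT = "channel-service-account"  # hypothetical name
tool_logs = defaultdict(list)  # stand-in for each tool's own log


def record(tool: str, action: str, personal_owner: Optional[str] = None) -> None:
    """Hypothetical helper: append an action to the log of the tool it touched."""
    # Personal connector: the owner's account. Otherwise: the service account.
    actor = personal_owner or SERVICE_ACCOUNT
    tool_logs[tool].append((actor, action))


record("github", "read pull requests")
record("drive", "read doc", personal_owner="priya")
print(tool_logs["github"])  # [('channel-service-account', 'read pull requests')]
print(tool_logs["drive"])   # [('priya', 'read doc')]
```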

You decide what Claude reaches and what the channel sees, the same as when you use your connectors in a direct message, and you can disconnect a connector at any time.

Where the channel's own connectors still matter

Personal connectors don't run unattended. Scheduled routines, and anything Claude starts on its own, use the connectors an admin attached to the channel. Set up shared connectors for any tool that unattended actions need or that the entire channel relies on.
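
In other words, what starts the work determines which connectors are in reach. A minimal sketch, assuming three kinds of trigger; Trigger, usable_connectors, and the connector names are hypothetical.

```python
from enum import Enum, auto


class Trigger(Enum):  # hypothetical categories
    USER_REQUEST = auto()      # a member asks Claude in the channel
    SCHEDULED = auto()         # a scheduled routine
    CLAUDE_INITIATED = auto()  # anything Claude starts on its own


def usable_connectors(trigger: Trigger, shared: set, personal: set) -> set:
    """Hypothetical helper: connectors available for one piece of work."""
    if trigger is Trigger.USER_REQUEST:
        # The requester's own connectors join the channel's shared ones.
        return shared | personal
    # Unattended work gets only what an admin attached to the channel.
    return set(shared)


shared, personal = {"github"}, {"drive"}  # placeholder connector names
print(sorted(usable_connectors(Trigger.USER_REQUEST, shared, personal)))  # ['drive', 'github']
print(sorted(usable_connectors(Trigger.SCHEDULED, shared, personal)))     # ['github']
```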

For example, you may want to add Claude to your #on-call channel to help with CI triage and response. Claude can identify and help remediate issues (even after work hours) if you set up shared connectors to your runbook, monitoring tools, and deployment history.

A channel that relies solely on personal connectors suits closely supervised work. For example, collaboratively drafting an RFP response may require pulling data from pricing or other sensitive sources that are not provisioned to the entire channel. Keep in mind that anything Claude posts is visible to everyone in the channel.

What's next

There's nothing to install. When a request of yours needs one of your connectors, Claude asks you the first time, then uses it in the thread.
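
Asking the first time and then using the connector in the thread might look like the sketch below, which covers one thread. It is not the product's implementation: ConsentStore and its methods are hypothetical.

```python
from typing import Callable


class ConsentStore:  # hypothetical, for illustration
    def __init__(self) -> None:
        self._granted = set()

    def allow(self, user: str, connector: str,
              ask: Callable[[str, str], bool]) -> bool:
        """Prompt only if there is no stored approval; report whether to proceed."""
        key = (user, connector)
        if key not in self._granted and ask(user, connector):
            self._granted.add(key)
        return key in self._granted


prompts = []


def approve(user: str, connector: str) -> bool:
    prompts.append((user, connector))  # count how often the user is asked
    return True


store = ConsentStore()
store.allow("priya", "drive", approve)
store.allow("priya", "drive", approve)
print(len(prompts))  # 1
```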

Ask @Claude in a channel for what only you can reach. Learn more about Claude Tag.
