Updates to Claude Team

  • Product: Claude apps
  • Date: January 28, 2026
  • Reading time: 2 min

Today, we're making the Claude Team plan more accessible for growing teams by lowering prices and introducing an annual discount for premium seats.

Lower pricing

  • Standard seats are now $20 per month with the annual discount, or $25 per month billed monthly
  • Premium seats are now $100 per month with the new annual discount, or $125 per month billed monthly

Every Team seat includes more usage than the Pro plan, and premium seats include five times the usage of standard seats. If power users need even more, admins can purchase additional capacity for their team.
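To see what these prices could mean for a team's budget, here is a minimal sketch that compares a full year under each billing option. Only the four prices come from this announcement. The function name and the example team (eight standard seats, two premium seats) are hypothetical, and the sketch assumes prices are per seat, seat counts stay fixed for twelve months, and taxes and additional capacity are excluded.

```python
# Monthly price in dollars for each seat type, keyed by billing option.
# Assumption: the announced prices apply per seat.
PRICES = {
    "standard": {"annual": 20, "monthly": 25},
    "premium": {"annual": 100, "monthly": 125},
}


def yearly_cost(seats: dict[str, int], billing: str) -> int:
    """Hypothetical helper: cost of twelve months for a fixed seat mix.

    Assumption: no taxes, seat changes, or additional capacity purchases.
    """
    per_month = sum(PRICES[kind][billing] * count for kind, count in seats.items())
    return per_month * 12


# Hypothetical team, chosen only for illustration.
team = {"standard": 8, "premium": 2}

billed_monthly = yearly_cost(team, "monthly")
billed_annually = yearly_cost(team, "annual")
savings = billed_monthly - billed_annually

print(billed_monthly)   # 5400
print(billed_annually)  # 4320
print(f"{savings / billed_monthly:.0%}")  # 20%
```

Because the annual discount takes 20% off both seat types ($25 to $20, and $125 to $100), the percentage saved under these assumptions is the same for any mix of seats.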

Built for how teams work

The Team plan gives your teammates a shared workspace where everyone can collaborate with Claude on projects and access internal knowledge through connectors. Every seat includes Claude Code, whether you're a developer shipping features or a product manager automating workflows.

Centralized admin controls and billing make it easy to manage your team. Your data stays private: by default, we don't train Claude on your content.

Getting started

These changes are available now. Get started with the Team plan, or visit our Help Center for more information.
