Bringing Code Review to Claude Code

Code Review sends a team of agents to every pull request to find, verify, and rank bugs before they reach production.

  • Product: Claude Code
  • Date: March 9, 2026
  • Reading time: 5 min

Update: Code Review is now generally available.

Today we're introducing Code Review, which dispatches a team of agents on every PR to catch the bugs that a quick skim misses. It's built for depth, not speed, and it's the system we run on nearly every PR at Anthropic. It's now generally available for Team and Enterprise plans.

Managing the review bottleneck

Code output per Anthropic engineer has grown 200% in the last year. Code review has become a bottleneck, and we hear the same from customers every week. They tell us developers are stretched thin, and many PRs get skims rather than deep reads.

We needed a reviewer we could trust on every PR. Code Review is the result: deep, multi-agent reviews that catch bugs human reviewers often miss. It's a more thorough (and more expensive) option than our existing Claude Code GitHub Action, which remains open source and available.

We run Code Review on nearly every PR at Anthropic. Before we adopted it, 16% of PRs got substantive review comments. Now 54% do. It won't approve PRs (that's still a human call), but it closes the gap between how much code ships and how much reviewers can actually cover.

How it works

When a PR is opened, Code Review dispatches a team of agents. The agents look for bugs in parallel, verify each one to filter out false positives, and rank what remains by severity. The result lands on the PR as a single high-signal overview comment, plus in-line comments for specific bugs.
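To make that find, verify, rank flow concrete, here is a minimal sketch of its shape, not the actual Code Review implementation. Every name (Finding, review, the stub agents, the verifier) is hypothetical, and plain functions on a thread pool stand in for agents.

```python
from concurrent.futures import ThreadPoolExecutor
from dataclasses import dataclass


@dataclass(frozen=True)
class Finding:
    # Hypothetical record; in this sketch, a higher severity means a worse bug.
    path: str
    line: int
    severity: int
    message: str


def review(diff, finders, verify):
    """Hypothetical pipeline: find in parallel, verify, then rank."""
    with ThreadPoolExecutor() as pool:
        # Each finder examines the same diff concurrently.
        batches = list(pool.map(lambda find: find(diff), finders))
        candidates = [f for batch in batches for f in batch]
        # Each candidate gets its own verification pass.
        verdicts = list(pool.map(lambda f: verify(diff, f), candidates))

    # Keep only verified findings, most severe first.
    confirmed = [f for f, ok in zip(candidates, verdicts) if ok]
    ranked = sorted(confirmed, key=lambda f: f.severity, reverse=True)

    # One overview comment plus one in-line comment per finding.
    overview = f"{len(ranked)} verified finding(s)"
    inline = [(f.path, f.line, f.message) for f in ranked]
    return overview, inline


# Hypothetical stubs standing in for real agents.
def logic_agent(diff):
    return [
        Finding("util.py", 4, 1, "off-by-one in loop bound"),
        Finding("util.py", 9, 2, "false alarm"),
    ]


def auth_agent(diff):
    return [Finding("auth.py", 12, 3, "token check inverted")]


def stub_verify(diff, finding):
    # Rejects the planted false positive.
    return finding.message != "false alarm"


overview, inline = review("example diff", [logic_agent, auth_agent], stub_verify)
print(overview)  # 2 verified finding(s)
```

Verifying before ranking means a false positive is dropped no matter how severe it looked, which helps keep the overview comment high-signal.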

Reviews scale with the PR. Large or complex changes get more agents and a deeper read; trivial ones get a lightweight pass. Based on our testing, the average review takes around 20 minutes.

Code Review in action

We've been running Code Review internally for months. On large PRs (over 1,000 lines changed), 84% get findings, averaging 7.5 issues. On small PRs (under 50 lines), 31% get findings, averaging 0.5 issues. Engineers largely agree with what it surfaces: less than 1% of findings are marked incorrect.
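A PR with findings has at least one issue, so the 0.5 average for small PRs must include PRs with no findings at all. A rough sketch (issues_per_flagged_pr is a hypothetical helper) gives the implied average among only the small PRs that get findings.

```python
def issues_per_flagged_pr(avg_all_prs: float, share_flagged: float) -> float:
    # Hypothetical helper. avg_all_prs counts PRs with zero
    # findings, so dividing by the flagged share removes those zeros.
    return avg_all_prs / share_flagged


small = round(issues_per_flagged_pr(0.5, 0.31), 1)
print(small)  # 1.6
```

The inputs are rounded, so this derived figure is approximate.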

In one case, a one-line change to a production service looked routine and was the kind of diff that normally gets a quick approval. But Code Review flagged it as critical. The change would have broken authentication for the service, a failure mode that’s easy to read past in the diff but obvious once pointed out. It was fixed before merge, and the engineer shared afterwards that they wouldn't have caught it on their own.

Early access customers have seen similar patterns. On a ZFS encryption refactor in TrueNAS's open-source middleware, Code Review surfaced a pre-existing bug in adjacent code: a type mismatch that was silently wiping the encryption key cache on every sync. It was a latent issue in code the PR happened to touch, the kind of thing a human reviewer scanning the changeset wouldn't immediately go looking for.
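To show how a type mismatch can empty a cache without raising an error, here is a minimal sketch of the general failure class. It is not the TrueNAS code: the function names, the string-keyed cache, and the integer IDs are all hypothetical assumptions.

```python
def prune_buggy(key_cache: dict, live_ids: list) -> dict:
    # Hypothetical bug: cache keys are strings but live_ids holds integers,
    # so the membership test never matches and every entry is dropped.
    return {k: v for k, v in key_cache.items() if k in live_ids}


def prune_fixed(key_cache: dict, live_ids: list) -> dict:
    # Converting the IDs to the cache's key type keeps live entries.
    live = {str(i) for i in live_ids}
    return {k: v for k, v in key_cache.items() if k in live}


# Assumption: placeholder cache contents for illustration only.
cache = {"1": b"key-a", "2": b"key-b"}
print(prune_buggy(cache, [1, 2]))  # {}
print(prune_fixed(cache, [1, 2]))  # {'1': b'key-a', '2': b'key-b'}
```

Both versions run cleanly and look nearly identical, which is why this kind of bug can stay latent.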

Cost and control

Code Review optimizes for depth and is more expensive than lighter-weight solutions like the Claude Code GitHub Action. Reviews are billed on token usage and generally average $15–25 each, scaling with PR size and complexity.

Admins have several ways to control spend and usage:

  • Monthly organization caps: Define total monthly spend across all reviews
  • Repository-level control: Enable reviews only on the repositories you choose
  • Analytics dashboard: Track PRs reviewed, acceptance rate, and total review costs
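For a rough sense of how repository selection and a monthly cap interact with the $15–25 average, here is a back-of-the-envelope sketch. The function names, repository names, PR counts, and cap amount are hypothetical, and it assumes one review per PR at the average price; actual billing depends on token usage.

```python
# Average cost range per review, in US dollars.
LOW, HIGH = 15, 25


def monthly_range(prs_per_month: dict, enabled: set) -> tuple:
    # Hypothetical helper. Assumption: one review per PR, and only
    # enabled repositories are reviewed.
    reviews = sum(n for repo, n in prs_per_month.items() if repo in enabled)
    return reviews * LOW, reviews * HIGH


def reviews_covered(cap: int) -> tuple:
    # Hypothetical helper: whole reviews a cap pays for at each end of the range.
    return cap // HIGH, cap // LOW


# Assumption: placeholder repositories and monthly PR counts.
prs = {"api": 120, "web": 80, "docs": 40}
print(monthly_range(prs, {"api", "web"}))  # (3000, 5000)
print(reviews_covered(4000))               # (160, 266)
```

In this example, a $4,000 cap would cover all 200 reviews near the low end of the range but only about 160 near the high end.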

Getting started

Code Review is now generally available for Team and Enterprise plans.

  • For admins: Enable Code Review in your Claude Code settings, install the GitHub App, and select repositories you’d like to run reviews on.
  • For developers: Once enabled, reviews run automatically on new PRs. No configuration needed.

Explore the docs for more information.
