Code Review is now generally available

Catch more bugs before they reach production.

  • Product: Claude Code
  • Date: October 15, 2026
  • Reading time: 3 min

Code Review is out of research preview and available to Claude Team and Enterprise organizations.

Eligible Claude Enterprise organizations can claim at least $10,000 in Code Review credits by January 15, 2027. Credits expire 30 days after you claim them. Terms apply.
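
Because the 30-day window starts when you claim, your claim date sets your expiry date. Here is a minimal sketch of that date math, assuming calendar days, an inclusive January 15 deadline, and no time zone effects. The `credit_expiry` helper is hypothetical, and the offer terms decide the exact cutoff.

```python
from datetime import date, timedelta

CLAIM_DEADLINE = date(2027, 1, 15)    # last day to claim (assumed inclusive)
CREDIT_LIFETIME = timedelta(days=30)  # assumed to be calendar days


def credit_expiry(claimed_on: date) -> date:
    """Hypothetical helper: estimate the expiry date for a given claim date."""
    if claimed_on > CLAIM_DEADLINE:
        raise ValueError("claim date is after the deadline")
    return claimed_on + CREDIT_LIFETIME


print(credit_expiry(date(2026, 10, 15)))  # 2026-11-14
print(credit_expiry(CLAIM_DEADLINE))      # 2027-02-14
```

Under these assumptions, it may make sense to claim once your repositories are ready for review, so setup time doesn't use up the 30 days.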

What's new in Code Review

Coding agents keep increasing the pace at which teams write code, and the review bottleneck hasn't eased. For general availability, we made Code Review faster, better at finding the bugs that matter, and easier to tune to each of your repositories.

Since we released the research preview, Code Review has gotten sharper, catching more of the bugs that would otherwise reach production. We also run Code Review on pull requests at Anthropic, which shows us where reviews slow our own engineers down. Teams using Code Review during the preview told us the rest: it was catching real issues before a human reviewer looked at the PR, but they wanted reviews that were quieter, sized to each change, and faster. Here’s what we shipped:

  • Speed: Most reviews now finish about 3x faster (~20 minutes down to 6-10 minutes) compared to during preview.
  • Quality: Reviews find more of the bugs that matter, and each finding states the problem, what triggers it, and the fix in a few clear sentences.
  • Flexibility: Admins choose Quick, Standard (default), or Deep for each repository, so routine codebases get a quick pass and the most critical ones get a deep review. Every level delivers high-quality reviews.
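
The speed figures above can be turned into a rough speedup range. This sketch assumes a flat 20-minute preview baseline, and the symbols $S$ (speedup), $t_{\text{preview}}$, and $t_{\text{GA}}$ (review time at general availability) are introduced here only for illustration.

$$
S = \frac{t_{\text{preview}}}{t_{\text{GA}}}, \qquad
S_{\min} = \frac{20}{10} = 2, \qquad
S_{\max} = \frac{20}{6} \approx 3.3
$$

Under that assumption, a review finishes about 10 to 14 minutes sooner than it did during the preview.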

Get started

Code Review is now generally available for Team and Enterprise plans.

  • For admins: Enable Code Review in your Claude Code settings, install the GitHub App, and select the repositories you want reviewed.
  • For developers: Once enabled, reviews run automatically on new PRs. No configuration needed.

Explore the docs for more information.