Code w/ Claude London 2026: Rethinking how we build

Couldn't make it to London? Recordings of the keynotes and breakout sessions are now available.

  • Product: Claude Code, Claude Platform
  • Date: May 26, 2026
  • Reading time: 4 min

This week in London, we brought Code w/ Claude to Europe. Builders, developers, and founders joined us for two days of keynotes, breakout sessions, and workshops with the teams building Claude.

[Photo: Cat Wu, Head of Product, Claude Code, chats with an attendee between sessions.]

Boris Cherny, Head of Claude Code, kicked off the keynote by describing the first time he felt the “magic” of coding. In secondary school, he wrote TI-83 programs that solved his math homework and tests, and taught himself HTML to make his eBay listings for Pokémon cards sell better. He learned by tinkering, and when something ran, it was exciting.

Somewhere along the way, he suggested, programming got complicated. Compilers, typecheckers, build systems: each layer stretched the distance between “I have an idea” and “it runs” a little further. With agents, that distance is collapsing again: you describe a problem, and the program shows up. It's the calculator feeling, except the calculator can write a distributed system.

In workshops on topics ranging from going beyond the basics with Claude Code to optimizing thinking budgets and effort levels across our models, we showed how Anthropic and customers like Spotify, Base44, and Legora are already recapturing this experience.

What was announced

[Photo: Katelyn Lesse, Head of Engineering, Claude Developer Platform, and Angela Jiang, Head of Product, Claude Developer Platform, demo some of our new Claude Managed Agents features during Code w/ Claude London.]

At the conference, we announced that Claude Managed Agents can now operate in a sandbox you control and connect to your private Model Context Protocol (MCP) servers. Both the environment where an agent executes tools and the services it reaches can run within your enterprise's established boundaries. These two new capabilities are available on the Claude Platform:

  • Self-hosted sandboxes (public beta). Tool execution moves to an environment you configure (your own infrastructure or a managed provider like Cloudflare, Daytona, Modal, or Vercel), while the agent loop that handles orchestration, context management, and error recovery stays on Anthropic's infrastructure. Your network policies, audit logging, and security tooling apply; files and repositories don't leave your perimeter; and you control compute sizing and the runtime image for compute-heavy work.
  • MCP tunnels (research preview). Your agents reach MCP servers inside your private network without exposing them to the public internet. A lightweight gateway you deploy makes a single outbound connection: no inbound firewall rules, no public endpoints, and traffic encrypted end to end. MCP tunnels are supported in Managed Agents and the Messages API, and are managed from the Claude Console by organization admins.
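
How can requests reach a private server with no inbound firewall rules? Here is a minimal sketch of the general outbound-only pattern, not the MCP tunnels gateway itself: the gateway dials out once, and requests then travel back down that same connection. The names (`run_gateway`, `call_through_tunnel`, `private_mcp_server`, `lookup_order`), the newline-delimited JSON framing, and the loopback address are all hypothetical. The sketch also omits the authentication and encryption a real tunnel needs.

```python
import json
import socket
import threading


def send(conn, message):
    """Write one message. Newline-delimited JSON is an assumed framing."""
    conn.sendall((json.dumps(message) + "\n").encode("utf-8"))


def private_mcp_server(request):
    """Hypothetical stand-in for an MCP server with no public endpoint."""
    reply = {"jsonrpc": "2.0", "id": request["id"]}
    if request["method"] == "tools/list":
        tool = {"name": "lookup_order", "inputSchema": {"type": "object"}}
        reply["result"] = {"tools": [tool]}
    else:
        reply["error"] = {"code": -32601, "message": "Method not found"}
    return reply


def run_gateway(relay_address):
    """Hypothetical private side: dials out and never listens on a port."""
    with socket.create_connection(relay_address) as conn:
        with conn.makefile("r", encoding="utf-8") as reader:
            for line in reader:  # the loop ends when the relay hangs up
                send(conn, private_mcp_server(json.loads(line)))


def call_through_tunnel(requests):
    """Hypothetical hosted side: accepts the gateway's single connection."""
    with socket.create_server(("127.0.0.1", 0)) as listener:
        gateway = threading.Thread(
            target=run_gateway, args=(listener.getsockname(),)
        )
        gateway.start()
        conn, _ = listener.accept()
        replies = []
        with conn, conn.makefile("r", encoding="utf-8") as reader:
            for request in requests:
                send(conn, request)  # reuses the connection the gateway opened
                replies.append(json.loads(reader.readline()))
    gateway.join()
    return replies


replies = call_through_tunnel([
    {"jsonrpc": "2.0", "id": 1, "method": "tools/list"},
    {"jsonrpc": "2.0", "id": 2, "method": "unknown/method"},
])
print(replies)
```

In this sketch, only the hosted side opens a listening socket, so the private network needs to allow just one outbound connection.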

Teams including Amplitude, Clay, and Rogo are already building on Managed Agents with self-hosted sandboxes. To get started, explore the docs, follow our cookbooks, or request access to MCP tunnels.
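
To picture the division of labor behind self-hosted sandboxes, here is a minimal sketch, not the Managed Agents API. The loop keeps context and moves on after errors, while the sandbox touches the files, enforces policy, and writes the audit log. `Sandbox`, `agent_loop`, the `count_lines` tool, and the file names are hypothetical; a scripted plan stands in for the model, and a plain function call stands in for the network hop between the two sides.

```python
import tempfile
from pathlib import Path


class Sandbox:
    """Hypothetical customer side: owns the files, the policy, and the log."""

    def __init__(self, root):
        self.root = Path(root).resolve()
        self.audit_log = []

    def execute(self, call):
        target = (self.root / call["path"]).resolve()
        # Assumed policy: one known tool, and only paths inside the workspace.
        allowed = call["tool"] == "count_lines" and self.root in target.parents
        self.audit_log.append((call["tool"], call["path"], allowed))
        if not allowed:
            return {"ok": False, "error": "denied by policy"}
        try:
            text = target.read_text(encoding="utf-8")
        except OSError as exc:
            return {"ok": False, "error": type(exc).__name__}
        # Only the tool's result is returned, not the file contents.
        return {"ok": True, "lines": len(text.splitlines())}


def agent_loop(plan, execute):
    """Hypothetical hosted side: tries each call until one succeeds."""
    context = []
    for call in plan:
        result = execute(call)
        context.append(result)  # failures stay in context too
        if result["ok"]:
            break
    return context


with tempfile.TemporaryDirectory() as workspace:
    Path(workspace, "app.py").write_text("a = 1\nb = 2\n", encoding="utf-8")
    sandbox = Sandbox(workspace)
    plan = [
        {"tool": "count_lines", "path": "../secrets.txt"},  # outside the root
        {"tool": "count_lines", "path": "missing.py"},      # does not exist
        {"tool": "count_lines", "path": "app.py"},          # succeeds
    ]
    context = agent_loop(plan, sandbox.execute)

print(context)
print(sandbox.audit_log)
```

In this sketch, the loop sees only what a tool returns, so the sandbox side decides both which calls run and how much information each result carries back.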

In case you missed it

[Photo: Lisa Crofoot, Research Product Manager, presents during the Code w/ Claude London keynote.]

If you missed the livestream, check out our keynote and breakout session recordings.

Code w/ Claude heads to Tokyo next (June 5–6). All Day 1 keynotes and breakout sessions will be streamed live.

Stay tuned for technical tutorials, guides, and customer stories inspired by our talks.
