Code w/ Claude SF 2026 recap: Building on the AI exponential

Missed our SF Code w/ Claude developer conference? Keynotes and breakout sessions are now on YouTube.

  • Product: Claude Code, Claude Platform
  • Date: May 12, 2026
  • Reading time: 4 min

This week in San Francisco, we hosted Code w/ Claude, our annual developer conference. The event brought together developers, engineers, and founders for two days of keynotes, breakout sessions, and workshops with the teams building Claude.

From prompting and model selection to architecting skills and scaling AI-native engineering teams, every session circled the same shift: the distance between an idea and production software is narrowing, and the teams getting the most leverage are designing for the AI exponential rather than reacting to it.

Live coding sessions, customer deep dives, and hands-on tutorials showed what that shift looks like in practice today.

[Photo: Daniela Amodei, Co-founder and President, and Dario Amodei, Co-founder and CEO, participate in a fireside chat moderated by Ami Vora, CPO.]

What we announced

At the conference, we announced that we doubled rate limits on Claude Code and raised API limits for Claude Opus so developers, startups, and enterprises can build more reliably at scale. Both changes are now live.

We also added new capabilities to Claude Managed Agents on the Claude Platform to help teams build and deploy cloud-hosted agents at scale. Four new features are now available to all developers:

  • Dreaming. A scheduled process that reviews past agent sessions, surfaces patterns, and curates memory, so agents improve between runs. Recurring mistakes, shared workflows, and team preferences get pulled into a more useful memory store.
  • Multiagent orchestration. A lead agent can delegate to specialist subagents working in parallel on a shared filesystem, each with its own model, prompt, and tools. The whole flow is traceable in the Claude Console.
  • Outcomes. Developers define a rubric for what a good output looks like. A separate grader evaluates each result in its own context window and sends the agent back to revise until it meets the bar. On our internal benchmarks, outcomes lifted task success by up to 10 points on the hardest problems.
  • Webhooks. Once you’ve defined an outcome, you can let the agent run and get notified by a webhook when it’s done.
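To get a feel for how outcomes and webhooks fit together, here is a minimal sketch of the pattern: draft, grade against a rubric, revise, then notify. It is not the Claude Managed Agents API. Every name here (`grade`, `run_with_outcome`, `toy_agent`, `max_attempts`), the payload fields, and the status strings are hypothetical. Plain Python checks stand in for the model-based grader, and a callback stands in for the webhook's HTTP request.

```python
import json
from typing import Callable

# Assumption: a rubric maps each criterion name to a pass/fail check.
Rubric = dict[str, Callable[[str], bool]]
# Assumption: an agent takes (task, previous draft, unmet criteria).
Agent = Callable[[str, str, list[str]], str]


def grade(output: str, rubric: Rubric) -> list[str]:
    """Hypothetical grader: sees only the output and the rubric, never the
    agent's history, and returns the criteria that are still unmet."""
    return [name for name, check in rubric.items() if not check(output)]


def run_with_outcome(task: str, agent: Agent, rubric: Rubric,
                     notify: Callable[[str], None],
                     max_attempts: int = 5) -> str:
    """Hypothetical loop: revise until the rubric passes or attempts run out."""
    if max_attempts < 1:
        raise ValueError("max_attempts must be at least 1")
    draft, unmet, attempts = "", [], 0
    while attempts < max_attempts:
        attempts += 1
        draft = agent(task, draft, unmet)  # unmet criteria act as feedback
        unmet = grade(draft, rubric)
        if not unmet:
            break
    # Stand-in for the webhook: one JSON message when the run ends.
    # The field names and status values are illustrative assumptions.
    notify(json.dumps({
        "status": "needs_review" if unmet else "satisfied",
        "attempts": attempts,
        "unmet": unmet,
    }))
    return draft


def toy_agent(task: str, draft: str, feedback: list[str]) -> str:
    """Hypothetical agent that addresses one unmet criterion per revision."""
    if not feedback:
        return task  # first draft is just the title
    return f"{draft}\n{feedback[0]}: done"


# Each criterion passes once its name appears in the output.
rubric: Rubric = {
    name: (lambda text, key=name: key in text) for name in ("Summary", "Risks")
}
events: list[str] = []
result = run_with_outcome("Release notes", toy_agent, rubric, events.append)
print(events[0])  # {"status": "satisfied", "attempts": 3, "unmet": []}
```

Keeping `grade` blind to the agent's history mirrors the idea of a grader working in its own context window: it judges the result itself, not the reasoning that produced it. The attempt cap is this sketch's own safeguard so that an unreachable rubric still ends in a notification.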

In case you missed it

[Photo: Boris Cherny, creator of Claude Code, presents during Code w/ Claude 2026 in San Francisco.]

If you missed the livestream, check out our keynote and breakout session recordings on YouTube.

Our talks go behind the scenes with the Anthropic teams building Claude and share how customers like Asana, Cursor, GitHub, Replit, and Vercel are designing production-ready agents and pushing the boundaries of agentic development.

We’ll be taking Code w/ Claude to London (May 20-21) and Tokyo (June 5-6). All Day 1 keynotes and breakout sessions will be streamed live.

Stay tuned for technical tutorials, guides, and customer stories inspired by our talks.
