Code with Claude comes to San Francisco, London, and Tokyo

Technical sessions, live demos of new capabilities, and office hours with Anthropic engineers. Watch live or apply to attend in person.

  • Product: Claude Code
  • Date: March 18, 2026
  • Reading time: 2 min

Anthropic’s developer conference, Code with Claude, expands to three cities this spring. We launched the event in San Francisco last year, and this year we’re also bringing it to London and Tokyo for the first time.

It’s a full day built for developers and founders, with live workshops, demos of the latest capabilities, and 1:1 office hours with the teams behind Claude.

This year’s agenda includes an expanded lineup of technical sessions and talks from Anthropic engineers and from developers at startups and enterprises shipping with Claude. Check back in early April for a preview of the full agenda.

Dates

  • San Francisco: May 6, 2026
  • London: May 19, 2026
  • Tokyo: June 10, 2026

In-person space is limited in all three cities. Applications open today. Attendees will be selected by random drawing, and applicants will be notified in early April. Livestream access and session recordings will be available to everyone.

Register for the livestream or apply for an in-person seat here.
