Collaborate with Claude across Excel, PowerPoint, Word and Outlook
One conversation that carries context across all four apps
Starting today, Claude for Excel, PowerPoint, and Word are generally available, and Claude for Outlook is now in public beta for all paid plans. As Claude moves between tasks in your Microsoft apps, it keeps the full context of your conversation.
One conversation across four apps
Most work doesn't live in one application, so Claude moves between apps as you do. Triage an email in Outlook, open the attachment in Word to draft a memo in your team's template, build the supporting analysis in Excel, and turn it into a deck in PowerPoint, all without re-explaining what you're working on. Adjust an assumption in Excel, and both the chart in PowerPoint and the number in your Word memo update automatically.
Claude works across open files, so keep the spreadsheet, deck, and memo open side by side and changes will flow between them.
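One way to picture this flow is a single assumption with several dependents that refresh when it changes. The following is a minimal sketch of that idea (an observer pattern), not how the add-ins are actually built; `Assumption`, `BASE_REVENUE`, `deck`, `memo`, and all figures are hypothetical.

```python
from dataclasses import dataclass, field
from typing import Callable, List


@dataclass
class Assumption:
    """Hypothetical stand-in for an input cell in a spreadsheet."""
    value: float
    dependents: List[Callable[[float], None]] = field(default_factory=list)

    def link(self, refresh: Callable[[float], None]) -> None:
        # Register a dependent and populate it with the current value.
        self.dependents.append(refresh)
        refresh(self.value)

    def set(self, value: float) -> None:
        # Store the new value, then refresh every linked dependent.
        self.value = value
        for refresh in self.dependents:
            refresh(value)


BASE_REVENUE = 200.0  # illustrative figure, in millions
deck = {}             # hypothetical stand-in for the open PowerPoint file
memo = {}             # hypothetical stand-in for the open Word file


def refresh_chart(growth: float) -> None:
    deck["chart"] = [BASE_REVENUE, BASE_REVENUE * (1 + growth)]


def refresh_memo(growth: float) -> None:
    memo["text"] = f"Projected revenue: ${BASE_REVENUE * (1 + growth):.0f}M"


growth = Assumption(0.10)
growth.link(refresh_chart)
growth.link(refresh_memo)
growth.set(0.25)  # one change updates both the chart and the memo
print(memo["text"])
```

In this sketch only linked dependents are refreshed.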
Conversations persist with each file, so you can close the sidebar, reopen it the next day, and pick up where you left off by typing or speaking.
Claude for Outlook
Claude for Outlook brings Claude into your inbox. Ask it to triage your mail, and it sorts messages by what needs your response, what it can draft for you, and what's noise. Replies land as drafts in Outlook's compose pane with recipients, subject, and body filled in. For calendar invites, Claude checks attendee availability and opens the invite in Outlook's native event form.
Open an attachment in Word or Excel, and Claude already knows what the sender asked for. You review every reply and calendar invite, and nothing goes out until you click send.
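The triage-then-review workflow can be sketched as three buckets plus a send gate that only the user can open. This is a rough illustration, not the add-in's implementation: the `is_bulk` and `is_routine` flags are hypothetical stand-ins for the model's judgment, and every class, function, and address here is made up.

```python
from dataclasses import dataclass
from enum import Enum


class Bucket(Enum):
    NEEDS_RESPONSE = "needs your response"
    DRAFTABLE = "can be drafted"
    NOISE = "noise"


@dataclass
class Message:
    sender: str
    subject: str
    is_bulk: bool = False     # hypothetical signal, e.g. a newsletter
    is_routine: bool = False  # hypothetical signal, e.g. a scheduling request


@dataclass
class Draft:
    to: str
    subject: str
    body: str
    sent: bool = False  # drafts always start unsent


def triage(message: Message) -> Bucket:
    # Simple flag checks stand in for the model's classification (assumption).
    if message.is_bulk:
        return Bucket.NOISE
    if message.is_routine:
        return Bucket.DRAFTABLE
    return Bucket.NEEDS_RESPONSE


def draft_reply(message: Message, body: str) -> Draft:
    # Fill in recipient, subject, and body without sending anything.
    return Draft(to=message.sender, subject=f"Re: {message.subject}", body=body)


def send(draft: Draft, user_clicked_send: bool) -> bool:
    # The draft is marked sent only after an explicit user action.
    if user_clicked_send:
        draft.sent = True
    return draft.sent


request = Message("pat@example.com", "Sync next week?", is_routine=True)
reply = draft_reply(request, "Tuesday works for me.")
print(triage(request).value, reply.sent)
```

Keeping drafting and sending as separate steps means no drafting code path can send mail on its own.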
Deploying Claude for Microsoft 365 across your organization
Claude for Excel, PowerPoint, and Word are now generally available, with the controls IT admins and organizations need. One AppSource listing covers Excel, PowerPoint, and Word, and a separate listing adds Outlook in beta. Admins can deploy both from the Microsoft admin center.
Enterprise admins can configure OpenTelemetry to stream prompts, tool calls, and document references to their own collector, so security teams see exactly what Claude does across every app. The Analytics API breaks out activity per user, per app, per day.
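To show what a per-user, per-app, per-day breakdown looks like, here is a minimal sketch that rolls up events a team has already exported from its own collector. The field names (`user`, `app`, `kind`, `timestamp`), the sample records, and the choice of UTC days are assumptions; they are not the actual telemetry schema or the Analytics API's response format.

```python
from collections import Counter
from datetime import datetime, timezone

# Hypothetical records; the real telemetry schema may differ.
events = [
    {"user": "ana", "app": "excel", "kind": "prompt",
     "timestamp": "2025-01-06T09:15:00+00:00"},
    {"user": "ana", "app": "excel", "kind": "tool_call",
     "timestamp": "2025-01-06T09:16:00+00:00"},
    {"user": "ana", "app": "word", "kind": "document_reference",
     "timestamp": "2025-01-06T10:02:00+00:00"},
    {"user": "ben", "app": "outlook", "kind": "prompt",
     "timestamp": "2025-01-06T23:30:00-05:00"},
]


def daily_activity(records):
    """Count events per (user, app, day), bucketing days in UTC (assumption)."""
    counts = Counter()
    for record in records:
        # Normalize to UTC so events from different time zones share one calendar.
        moment = datetime.fromisoformat(record["timestamp"]).astimezone(timezone.utc)
        counts[(record["user"], record["app"], moment.date().isoformat())] += 1
    return counts


activity = daily_activity(events)
for (user, app, day), count in sorted(activity.items()):
    print(user, app, day, count)
```

The day boundary is a design choice: in this sketch, the late-evening Outlook event at UTC-5 counts toward the next UTC day.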
Organizations can access all four add-ins with a Claude account, or route traffic through an existing LLM gateway to Claude models running on Amazon Bedrock, Google Cloud’s Vertex AI, or Microsoft Foundry.
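The two access paths come down to one configuration decision, which can be sketched as follows. `OrgConfig`, `resolve_route`, the backend identifiers, and the example URL are all hypothetical; real gateways and the add-ins' settings will likely look different.

```python
from dataclasses import dataclass
from enum import Enum
from typing import Optional


class Backend(Enum):
    # Hypothetical identifiers for the three platforms that host Claude models.
    BEDROCK = "bedrock"
    VERTEX_AI = "vertex-ai"
    FOUNDRY = "foundry"


@dataclass(frozen=True)
class OrgConfig:
    """Hypothetical organization-level settings."""
    gateway_url: Optional[str] = None
    backend: Optional[Backend] = None


def resolve_route(config: OrgConfig) -> str:
    # No gateway configured: use a Claude account directly.
    if config.gateway_url is None:
        return "claude-account"
    # A gateway needs to know which platform to forward traffic to.
    if config.backend is None:
        raise ValueError("a gateway route requires a backend")
    return f"gateway {config.gateway_url} -> {config.backend.value}"


print(resolve_route(OrgConfig()))
print(resolve_route(OrgConfig("https://llm-gateway.example.com/", Backend.BEDROCK)))
```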
Microsoft 365 Copilot customers can also work with Claude AI models directly within Excel and PowerPoint.
How organizations use Claude for Microsoft 365
“We can instruct Claude to build a style guide from an executive's prior written communications so our EAs can draft their emails in their voice. That's high-leverage work the team would never have time to set up by hand.”
“Claude for M365 is being rapidly adopted by ServiceNow. Claude does the work in Excel itself, instead of asking us to move content between tools, driving [a] step change in productivity.”
“Our investment professionals live in data and analytical models, and Claude for Excel meets them there. Analysts are using it to build and update coverage models, separate signal from noise, and pressure-test their work — all with a step-change in efficiency.”
“Claude in Excel allows my teams to build an initial version of complex models faster, enabling them to focus on refining the model, pressure testing inputs and assumptions, and exploring more scenarios and trade-offs. This helps us have richer and deeper discussions with our clients earlier.”
“Claude enables a seamless transition from rough ideas to polished, branded deliverables across presentation, document and spreadsheet applications without disrupting the workflow. That end-to-end consistency has been a significant time-saver, especially when quality, formatting, and speed all matter.”
Getting started
All Mac and Windows users on paid plans can access Claude for Microsoft 365, with Claude for Outlook available in beta. Admins can deploy the add-ins from Microsoft AppSource through the Microsoft admin center.