Common workflow patterns for AI agents—and when to use them

Practical guidance on how to structure agent tasks using three common workflow patterns, with tradeoffs and benefits for each.

  • Product: Claude Platform
  • Date: March 5, 2026
  • Reading time: 13 min

AI agents make decisions autonomously, and workflows are how you bring structure to that autonomy. A workflow defines the execution pattern, so you can apply agents to complex problems that need coordinated steps, predictable outcomes, and control over timing.

When you need multiple agents working together, the real decision is which pattern fits your problem.

We've worked with dozens of teams building AI agents, and in production, three patterns cover the vast majority of use cases: sequential, parallel, and evaluator-optimizer.

Each solves different problems, and picking the wrong one costs you in latency, tokens, or reliability. This piece breaks down all three, with guidance on when each fits and how to combine them.

How workflows and agents work together

If you've managed a team, you already understand workflows.

Think of a manufacturing assembly line: each station has a skilled worker making decisions about their specific tasks, but the overall flow is designed ahead of time—even when individual steps involve dynamic decisions like routing or retries.

Agent workflows operate the same way.

Understanding workflows vs. autonomous agents

Workflows don't replace agent autonomy; they shape where and how agents apply it.

A fully autonomous agent decides everything: which tools to use, what order to execute tasks, and when to stop.

A workflow provides structure: it establishes the overall flow, defines checkpoints, and sets boundaries for how agents operate at each step, while still allowing dynamic behavior within those boundaries.

Each step in a workflow can still draw on an agent's reasoning and tool use, but the overall orchestration follows a defined path. A workflow pattern gives you agent intelligence within each step and a predictable process across the entire task.
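
Here's a minimal sketch of that difference in Python. Every name in it (run_autonomous, run_workflow, the two tools, the checkpoints) is hypothetical, and plain functions stand in for model calls. The thing to watch is who controls the order of steps.

```python
from typing import Callable

# Assumption: all names are hypothetical; plain functions stand in for model calls.
Step = Callable[[str], str]


def run_autonomous(task: str, choose_action: Step, tools: dict[str, Step],
                   max_turns: int = 10) -> str:
    """The agent picks which tool to use, in what order, and when to stop."""
    state = task
    for _ in range(max_turns):  # safety cap on the number of turns
        action = choose_action(state)
        if action == "stop":
            break
        state = tools[action](state)
    return state


def run_workflow(task: str, steps: list[tuple[Step, Callable[[str], bool]]]) -> str:
    """Your code fixes the order and checks a checkpoint after each step."""
    state = task
    for agent, checkpoint in steps:
        state = agent(state)
        if not checkpoint(state):
            raise ValueError(f"checkpoint failed on: {state!r}")
    return state


def research(state: str) -> str:
    return state + " +notes"


def write(state: str) -> str:
    return state + " +draft"


def choose_action(state: str) -> str:
    # Stub for the agent's own decision about what to do next.
    if "+notes" not in state:
        return "research"
    return "stop" if "+draft" in state else "write"


autonomous = run_autonomous("topic", choose_action, {"research": research, "write": write})
structured = run_workflow("topic", [
    (research, lambda s: "+notes" in s),
    (write, lambda s: "+draft" in s),
])
print(autonomous)  # topic +notes +draft
print(structured)  # topic +notes +draft
```

Both runs reach the same result here, but only the workflow guarantees the order and stops at the first step that fails its checkpoint.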

Agent workflow patterns

In production, we see three workflow patterns come up most often. Think of these as building blocks rather than rigid templates—you'll often combine or nest them as your requirements evolve:

  1. Sequential workflows — for executing tasks in a fixed order
  2. Parallel workflows — for running independent tasks across agents simultaneously
  3. Evaluator-optimizer workflows — for outputs that need iterative refinement

Each workflow type solves specific problems and comes with clear tradeoffs around complexity, cost, and performance.

| Pattern | Problem it solves | When to use | Tradeoff | Benefit |
| --- | --- | --- | --- | --- |
| Sequential | Tasks have dependencies: step B needs step A's output | Multi-stage processes, data pipelines, draft-review-polish cycles | Adds latency (each step waits for the previous one) | Can improve accuracy by letting each agent focus on one thing |
| Parallel | Tasks are independent, but doing them one at a time is slow | Evaluations across multiple dimensions, code review, document analysis | Costs more (multiple concurrent API calls) and requires an aggregation strategy | Can lead to faster completion and separation of concerns across engineering teams |
| Evaluator-optimizer | First-draft quality isn't good enough | Technical documentation, customer communications, code generation against specific standards | Multiplies token usage and adds iteration time | Can generate better outputs through structured feedback loops |

Start with the simplest pattern that solves your problem. Default to sequential. Move to parallel when latency is the bottleneck and tasks are independent. Add evaluator-optimizer loops only when you can measure the quality improvement.

Sequential workflows

Sequential workflows execute tasks in a predetermined order.

The agent at each stage processes its input, makes decisions, and calls tools as needed, then passes its result to the next stage. The result is a clear chain of operations in which outputs flow linearly through the system.
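
A minimal sketch of that chain, assuming each stage is one focused instruction sent to a model along with the previous stage's output. The function names and prompts are hypothetical, and fake_model is a stub you'd swap for a real model call.

```python
from typing import Callable


def run_sequential(call_model: Callable[[str], str],
                   instructions: list[str], text: str) -> list[str]:
    """Feed each stage's output into the next stage and keep every result."""
    outputs = []
    for instruction in instructions:
        text = call_model(f"{instruction}\n\n{text}")
        outputs.append(text)
    return outputs


def fake_model(prompt: str) -> str:
    # Assumption: stub for a model call. It wraps the input in the
    # instruction's first word so the hand-offs are visible.
    instruction, body = prompt.split("\n\n", 1)
    return f"{instruction.split()[0].lower()}({body})"


# Hypothetical draft-review-polish stages.
outputs = run_sequential(fake_model, [
    "Draft marketing copy for this product.",
    "Review the copy and fix factual errors.",
    "Polish the wording.",
], "water bottle")
print(outputs[-1])  # polish(review(draft(water bottle)))
```

Keeping the intermediate outputs makes it easier to see which stage introduced a problem.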

When to use: Sequential workflows excel when tasks naturally break down into distinct stages with clear dependencies. You're trading some latency for higher accuracy by focusing each agent on a specific subtask instead of trying to handle everything at once.

Use sequential workflows for:

  • Multi-stage processes where each step depends on the previous output
  • Data transformation pipelines where each stage adds specific value
  • Tasks that can't be parallelized due to inherent dependencies
  • Staged improvement passes, such as draft-review-polish cycles

When to avoid: Skip sequential workflows when a single agent can handle the entire task effectively, or when agents need to collaborate rather than hand off work sequentially. If you're forcing a task into sequential steps when it doesn't naturally fit that structure, you're adding unnecessary complexity.

Example: Sequential workflows work well when each step involves genuinely different work:

  • Generating marketing copy, then translating it into multiple languages
  • Extracting data from documents, validating it against a schema, and loading it into a database
  • Moderating content: extract the content, classify it, apply moderation rules, then route it appropriately
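
The moderation example might look something like this sketch. The labels, the 0.9 confidence cutoff, and the queue names are all assumptions, and classify is a keyword stub standing in for an agent.

```python
import re

# Assumption: queue names, labels, and thresholds are hypothetical.
ROUTES = {"allow": "publish", "block": "remove", "escalate": "human_review"}


def extract(raw: str) -> str:
    # Rough tag stripping for illustration; use an HTML parser in practice.
    return re.sub(r"<[^>]+>", "", raw).strip()


def classify(text: str) -> tuple[str, float]:
    # Stub for an agent call that returns a label and a confidence.
    lowered = text.lower()
    if "free money" in lowered:
        return "spam", 0.95
    if "http" in lowered:
        return "spam", 0.6
    return "ok", 0.99


def apply_rules(label: str, confidence: float) -> str:
    # Block confident violations; send uncertain ones to a person.
    if label == "ok":
        return "allow"
    return "block" if confidence >= 0.9 else "escalate"


def moderate(raw: str) -> str:
    """Extract, classify, apply rules, then route."""
    label, confidence = classify(extract(raw))
    return ROUTES[apply_rules(label, confidence)]


print(moderate("<p>Great post!</p>"))             # publish
print(moderate("<p>Free money now</p>"))          # remove
print(moderate("<p>See http://example.com</p>"))  # human_review
```

Not every stage needs a model: here only classification would, while the rules and routing stay ordinary code.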

Pro tip: First try your pipeline as a single agent, where the steps are just part of the prompt. If that's good enough, you've solved the problem without additional complexity. Only split into a multi-step workflow when a single agent can't handle it reliably.

Parallel workflows

Parallel workflows distribute independent tasks across multiple agents that execute simultaneously. Instead of waiting for one agent to finish before starting the next, you run multiple agents at once and merge their results.

When tasks don't depend on each other, this can cut total latency to roughly the time of the slowest agent plus aggregation, rather than the sum of every agent's time.

The approach resembles the fan-out/fan-in pattern from distributed systems. You send the same or related work to multiple agents, each processes independently, then you aggregate or synthesize their outputs.

Agents don't hand off work to each other—they operate autonomously and produce results that contribute to the overall task.
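
A minimal fan-out/fan-in sketch using Python's asyncio. The roles and function names are hypothetical, and call_agent only sleeps briefly to stand in for a network call to a model.

```python
import asyncio


async def call_agent(role: str, document: str) -> str:
    # Assumption: stub for an async model call.
    await asyncio.sleep(0.01)
    return f"{role} findings for {document}"


async def fan_out_fan_in(document: str, roles: list[str]) -> dict[str, str]:
    # Fan out: every agent gets the document and none sees another's output.
    results = await asyncio.gather(*(call_agent(role, document) for role in roles))
    # Fan in: gather returns results in input order, so they line up with roles.
    return dict(zip(roles, results))


report = asyncio.run(fan_out_fan_in("report.txt", ["themes", "sentiment", "facts"]))
print(report["sentiment"])  # sentiment findings for report.txt
```

The fan-in step here just collects results by role; in practice it could also be a model call that synthesizes them.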

When to use: Parallelization makes sense when you can divide work into independent subtasks that benefit from simultaneous processing, or when you need multiple perspectives on the same problem. It also enables separation of concerns: different engineers can own and optimize individual agents independently without their work interfering with each other. For complex tasks, handling each consideration with a separate AI call often outperforms trying to juggle everything in one call.

Consider parallel workflows for:

  • Sectioning approaches where different agents handle different aspects (like one processing queries while another screens for safety issues)
  • Evaluation scenarios where each agent assesses different quality dimensions
  • Voting patterns where multiple agents analyze the same content and you aggregate their assessments
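
As a sketch of the sectioning case, one agent could draft an answer while another screens the same query, with the screen deciding whether the answer is released. Both agents are hypothetical stubs, and the keyword check is a placeholder, not a real safety filter.

```python
import asyncio


async def draft_answer(query: str) -> str:
    await asyncio.sleep(0.01)  # Assumption: stub for a model call
    return f"Answer to: {query}"


async def is_safe(query: str) -> bool:
    await asyncio.sleep(0.01)  # Assumption: stub for a screening model call
    return "steal" not in query.lower()


async def respond(query: str) -> str:
    # Both sections run concurrently on the same input.
    answer, safe = await asyncio.gather(draft_answer(query), is_safe(query))
    # The screening result gates whether the drafted answer is returned.
    return answer if safe else "Request declined."


allowed = asyncio.run(respond("How do I reset my password?"))
blocked = asyncio.run(respond("How do I steal a password?"))
print(allowed)  # Answer to: How do I reset my password?
print(blocked)  # Request declined.
```

The tradeoff is that you pay for the drafted answer even when the screen discards it.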

When to avoid: Don't use parallel workflows when agents need cumulative context or must build on each other's work. Skip this pattern when resource constraints like API quotas make concurrent processing inefficient, or when you lack clear strategies for handling contradictory results from different agents. If result aggregation becomes too complex or degrades output quality, parallelization isn't worth it.

Example: Parallel workflows work well for:

  • Automated evaluations (each agent checks different quality metrics)
  • Code review (multiple agents examine different vulnerability categories)
  • Document analysis (extract key themes, analyze sentiment, and verify facts in parallel, then combine the insights)

Pro tip: Design your aggregation strategy before implementing parallel agents. Will you take the majority vote? Average confidence scores? Defer to the most specialized agent? Having a clear plan for synthesizing results prevents you from collecting conflicting outputs with no way to resolve them.
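
The choice matters because the three strategies can disagree on the same inputs, as this sketch shows. The Verdict type, agent names, and confidence values are made up for illustration, and treating a tie as unresolved is one reasonable policy among several.

```python
from collections import Counter, defaultdict
from dataclasses import dataclass
from statistics import mean
from typing import Optional


@dataclass
class Verdict:  # Assumption: hypothetical shape of one agent's output
    agent: str
    label: str
    confidence: float


def majority_vote(verdicts: list[Verdict]) -> Optional[str]:
    ranked = Counter(v.label for v in verdicts).most_common()
    if len(ranked) > 1 and ranked[0][1] == ranked[1][1]:
        return None  # tie: leave unresolved so the caller can escalate
    return ranked[0][0]


def highest_average_confidence(verdicts: list[Verdict]) -> str:
    scores = defaultdict(list)
    for v in verdicts:
        scores[v.label].append(v.confidence)
    return max(scores, key=lambda label: mean(scores[label]))


def defer_to_specialist(verdicts: list[Verdict], specialist: str) -> Optional[str]:
    for v in verdicts:
        if v.agent == specialist:
            return v.label
    return majority_vote(verdicts)  # specialist missing: fall back to a vote


verdicts = [
    Verdict("style", "approve", 0.7),
    Verdict("performance", "approve", 0.6),
    Verdict("security", "reject", 0.9),
]
print(majority_vote(verdicts))                    # approve
print(highest_average_confidence(verdicts))       # reject
print(defer_to_specialist(verdicts, "security"))  # reject
```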

Evaluator-optimizer workflows

Evaluator-optimizer workflows pair two agents in an iterative cycle: one generates content, another evaluates it against specific criteria, and the generator refines based on that feedback. This continues until the output meets your quality threshold or hits a maximum iteration count.

The key insight is that generation and evaluation are different cognitive tasks. Separating them lets each agent specialize—the generator focuses on producing content, the evaluator focuses on applying consistent quality criteria.
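
A minimal sketch of the loop, assuming the evaluator returns a list of issues and an empty list means the draft passes. The function names and required sections are hypothetical, and both agents are stubs.

```python
from typing import Callable


def evaluator_optimizer(task: str,
                        generate: Callable[[str, str, list[str]], str],
                        evaluate: Callable[[str], list[str]],
                        max_iterations: int = 5) -> tuple[str, int, bool]:
    """Return the last draft, the iterations used, and whether it passed."""
    draft, feedback = "", []
    for iteration in range(1, max_iterations + 1):
        draft = generate(task, draft, feedback)  # create or revise the draft
        feedback = evaluate(draft)               # apply the quality criteria
        if not feedback:
            return draft, iteration, True
    return draft, max_iterations, False


REQUIRED = ["Parameters:", "Returns:"]  # Assumption: example criteria


def generate(task: str, draft: str, feedback: list[str]) -> str:
    # Stub generator: writes a first draft, then fixes one issue per round.
    if not draft:
        return f"Docs for {task}."
    return f"{draft}\n{feedback[0]} described here."


def evaluate(draft: str) -> list[str]:
    # Stub evaluator: reports each required section that is still missing.
    return [section for section in REQUIRED if section not in draft]


docs, rounds, passed = evaluator_optimizer("get_user", generate, evaluate)
print(rounds, passed)  # 3 True
```

Returning a pass flag lets the caller treat "ran out of iterations" differently from "met the bar."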

When to use: This pattern works when you have clear, measurable quality criteria that an AI evaluator can apply consistently, and when the gap between first-attempt and final quality is meaningful enough to justify the extra tokens and latency.

Consider evaluator-optimizer workflows for:

  • Code generation with specific requirements (security standards, performance benchmarks, style guidelines)
  • Professional communications where tone and precision matter
  • Any scenario where first-draft quality consistently falls short of requirements

When to avoid: Skip evaluator-optimizer workflows when first-attempt quality already meets your needs—you're burning tokens on unnecessary iterations. Don't use this pattern for real-time applications requiring immediate responses, simple routine tasks like basic classification, or when evaluation criteria are too subjective for an AI evaluator to apply consistently. If deterministic tools exist (like linters for code style), use those instead. Also avoid this pattern when resource constraints outweigh quality improvements.
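
One way to apply the point about deterministic tools is to run them first and call the AI evaluator only for what they can't check. In this sketch, a syntax and docstring check built on Python's ast module stands in for a linter; the function names and the model_review stub are hypothetical.

```python
import ast
from typing import Callable


def deterministic_issues(source: str) -> list[str]:
    """Cheap, repeatable checks that need no model call."""
    try:
        tree = ast.parse(source)
    except SyntaxError as err:
        return [f"syntax error: {err.msg}"]
    return [
        f"{node.name} has no docstring"
        for node in ast.walk(tree)
        if isinstance(node, ast.FunctionDef) and ast.get_docstring(node) is None
    ]


def evaluate(source: str, model_review: Callable[[str], list[str]]) -> list[str]:
    # The model is consulted only when the deterministic checks find nothing.
    return deterministic_issues(source) or model_review(source)


reviewed = []


def model_review(source: str) -> list[str]:
    # Assumption: stub for an AI evaluator; records each call and approves.
    reviewed.append(source)
    return []


first = evaluate("def add(a, b):\n    return a + b\n", model_review)
second = evaluate('def add(a, b):\n    """Add."""\n    return a + b\n', model_review)
print(first, second, len(reviewed))  # ['add has no docstring'] [] 1
```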

Example: Evaluator-optimizer workflows work well for:

  • Generating API documentation (generator writes docs, evaluator checks for completeness, clarity, and accuracy against the codebase)
  • Creating customer communications (generator drafts email, evaluator assesses tone and policy compliance)
  • Producing SQL queries (generator writes query, evaluator checks for efficiency and security issues)

Pro tip: Set clear stopping criteria before you start iterating. Define maximum iteration counts and specific quality thresholds. Without these guardrails, you can end up in expensive loops where the evaluator keeps finding minor issues and the generator keeps tweaking, but quality plateaus well before you stop iterating. Know when good enough is good enough.
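
Those guardrails could be written as one small check that runs after each evaluation. This sketch assumes the evaluator scores drafts from 0 to 100; the function name, default values, plateau rule, and sample scores are all illustrative.

```python
from typing import Optional


def stop_reason(scores: list[int], threshold: int = 90,
                max_iterations: int = 5, min_gain: int = 2) -> Optional[str]:
    """Given one score per iteration so far, return why to stop, or None."""
    # Assumption: the defaults are placeholders to tune per task.
    if scores[-1] >= threshold:
        return "threshold"
    if len(scores) >= max_iterations:
        return "max_iterations"
    # Plateau: the latest draft barely beats (or falls below) the best earlier one.
    if len(scores) >= 2 and scores[-1] - max(scores[:-1]) < min_gain:
        return "plateau"
    return None


print(stop_reason([60, 75]))              # None
print(stop_reason([60, 92]))              # threshold
print(stop_reason([60, 75, 76]))          # plateau
print(stop_reason([50, 60, 70, 80, 85]))  # max_iterations
```

Logging the reason shows you whether loops usually end by meeting the bar or by running out of budget.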

Choosing the right workflow pattern

The right workflow pattern depends on your task structure, quality requirements, and resource constraints.

Before choosing a pattern, try the task as a single agent call. If that meets your quality bar, you're done. If not, identify where it falls short, because that tells you which pattern to reach for.

Here are a few questions to help you decide:

  • Can a single agent handle this task effectively? If yes, don't use workflows at all.
  • Does the task have clear sequential dependencies? Use sequential workflows.
  • Can subtasks be processed independently and simultaneously, and would faster completion help? Consider parallel workflows.
  • Does quality improve meaningfully with iterative refinement? Consider evaluator-optimizer patterns.
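
Read as code, the questions might look like this sketch. The function and parameter names are hypothetical, and returning a list is an assumption that reflects cases where more than one answer is yes.

```python
def choose_patterns(*, single_agent_suffices: bool,
                    has_dependencies: bool = False,
                    independent_subtasks: bool = False,
                    speed_matters: bool = False,
                    refinement_helps: bool = False) -> list[str]:
    """Map the four questions to candidate patterns (hypothetical helper)."""
    if single_agent_suffices:
        return []  # no workflow needed
    patterns = []
    if has_dependencies:
        patterns.append("sequential")
    # Parallel needs both independent subtasks and a benefit from speed.
    if independent_subtasks and speed_matters:
        patterns.append("parallel")
    if refinement_helps:
        patterns.append("evaluator-optimizer")
    return patterns


print(choose_patterns(single_agent_suffices=True))  # []
print(choose_patterns(single_agent_suffices=False,
                      has_dependencies=True,
                      refinement_helps=True))  # ['sequential', 'evaluator-optimizer']
```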

Once you've selected a pattern, consider:

  • Failure handling: Define fallback behavior and retry logic for each step.
  • Latency and cost constraints: These determine how many agents you can run and how many iterations you can afford.
  • Measuring improvement: Set a baseline with a single agent so you can tell whether the workflow actually helps.
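
For failure handling, a minimal sketch is to wrap each step with bounded retries and a fallback. Exponential backoff is one common choice rather than a requirement; TransientError, run_step, and the default values are hypothetical.

```python
import time
from typing import Callable


class TransientError(Exception):
    """Hypothetical error for retryable failures such as timeouts."""


def run_step(step: Callable[[str], str], payload: str,
             fallback: Callable[[str], str],
             attempts: int = 3, base_delay: float = 0.01) -> str:
    for attempt in range(attempts):
        try:
            return step(payload)
        except TransientError:
            if attempt < attempts - 1:
                time.sleep(base_delay * 2 ** attempt)  # exponential backoff
    return fallback(payload)  # every attempt failed


calls = []


def flaky_step(payload: str) -> str:
    # Assumption: stub agent that fails twice, then succeeds.
    calls.append(payload)
    if len(calls) < 3:
        raise TransientError()
    return f"done: {payload}"


def broken_step(payload: str) -> str:
    raise TransientError()  # stub agent that never succeeds


recovered = run_step(flaky_step, "job", lambda p: f"queued: {p}")
degraded = run_step(broken_step, "job", lambda p: f"queued: {p}")
print(recovered)  # done: job
print(degraded)   # queued: job
```

Only retryable errors are caught, so bugs and invalid inputs still surface immediately.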

Combining patterns: These patterns aren't mutually exclusive. You can nest them as complexity demands.

  • An evaluator-optimizer workflow might use parallel evaluation where multiple evaluators assess different quality dimensions simultaneously.
  • A sequential workflow might include parallel processing at certain stages where multiple independent operations happen before moving to the next step.
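
Here's a sketch of the first combination: an evaluator-optimizer loop whose evaluation step runs two evaluators in parallel. The customer email scenario, criteria, and function names are assumptions, and every agent is a stub.

```python
import asyncio

# Assumption: all three agents are hypothetical stubs for model calls.


async def generate(request: str, draft: str, feedback: list[str]) -> str:
    text = draft or f"About your {request}."
    if "greeting" in feedback:
        text = "Hi! " + text
    if "policy" in feedback:
        text += " See our refund policy."
    return text


async def check_tone(draft: str) -> list[str]:
    return [] if draft.startswith("Hi") else ["greeting"]


async def check_policy(draft: str) -> list[str]:
    return [] if "refund policy" in draft else ["policy"]


async def write_email(request: str, max_iterations: int = 3) -> tuple[str, int]:
    draft, feedback = "", []
    for iteration in range(1, max_iterations + 1):
        draft = await generate(request, draft, feedback)
        # Parallel step: each evaluator covers one quality dimension.
        reviews = await asyncio.gather(check_tone(draft), check_policy(draft))
        # Aggregation: merge all issues; the draft passes only if none remain.
        feedback = [issue for review in reviews for issue in review]
        if not feedback:
            return draft, iteration
    return draft, max_iterations


email, rounds = asyncio.run(write_email("refund request"))
print(email)   # Hi! About your refund request. See our refund policy.
print(rounds)  # 2
```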

The key is matching pattern complexity to actual requirements. Don't add parallel processing just because you can; add it when concurrent execution provides clear benefits. Don't implement evaluator-optimizer loops unless they improve output quality in a way you can measure.

Evolve your workflows thoughtfully

Our best advice: start with the simplest pattern that works. If a sequential workflow handles your use case, don't add parallelization. If first-attempt quality is good enough, skip the evaluator-optimizer loop.

These three patterns give you clear upgrade paths as requirements change. A sequential workflow can incorporate parallel processing at bottleneck stages. An existing agent or workflow can add an evaluation step when quality standards tighten. And because the patterns are modular, these upgrades don't require complete rewrites.

For implementation guidance, detailed examples, and advanced patterns including hybrid approaches, check out our full white paper: Building effective AI agents: architecture patterns and implementation frameworks.

Build on the Claude Developer Platform today.
