A complete guide to building skills for Claude

Skills let you teach Claude your workflows once and have it apply them consistently. This guide covers how to build, test, and distribute them, whether for standalone workflows or MCP-enhanced integrations.

  • Product: Claude Code
  • Date: January 29, 2026
  • Reading time: 3 min

Since launching Skills in October, we've seen strong interest from four groups: developers who want Claude to follow specific workflows consistently; power users automating repeatable tasks like document creation or research; teams looking to standardize how Claude operates across their organization; and MCP connector builders pairing their integrations with reliable workflows.

The common thread: people want more detailed guidance on building effective skills, from planning and structure to testing and distribution, for both standalone workflows and MCP-enhanced integrations.

We put together this guide to fill that gap. It covers technical requirements, skill structure, testing approaches, and common troubleshooting patterns. The guidance applies whether you're building standalone skills that work with Claude's built-in capabilities or enhancing an MCP integration, and there's a dedicated section on MCP + Skills for those who want it.

What you'll learn:

  • Technical requirements and best practices for skill structure
  • Patterns for standalone skills and MCP-enhanced workflows
  • Patterns that have worked across different use cases
  • How to test, iterate, and distribute your skills
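
To make "skill structure" concrete, here's a minimal sketch that scaffolds a skill and runs a basic structural check on it. It assumes a skill is a folder holding a SKILL.md file that opens with YAML frontmatter (a name and a description) followed by Markdown instructions, and that names use lowercase words joined by hyphens; check the guide for the actual requirements. The helpers scaffold_skill and check_skill and the "weekly-report" skill are hypothetical, not part of the skill-creator or any official tooling.

```python
import json
import re
import tempfile
from pathlib import Path

# Assumption: skill names are lowercase words or digits joined by hyphens.
NAME_PATTERN = re.compile(r"[a-z0-9]+(?:-[a-z0-9]+)*")


def scaffold_skill(root: Path, name: str, description: str, steps: list) -> Path:
    """Hypothetical helper: write <root>/<name>/SKILL.md and return the folder."""
    if not NAME_PATTERN.fullmatch(name):
        raise ValueError(f"invalid skill name: {name!r}")
    skill_dir = root / name
    skill_dir.mkdir(parents=True)
    # Quote the description so a colon inside it doesn't break the YAML.
    quoted = json.dumps(description, ensure_ascii=False)
    body = "\n".join(f"{i}. {step}" for i, step in enumerate(steps, start=1))
    # Assumed layout: YAML frontmatter, then Markdown instructions.
    text = f"---\nname: {name}\ndescription: {quoted}\n---\n\n# Instructions\n\n{body}\n"
    (skill_dir / "SKILL.md").write_text(text, encoding="utf-8")
    return skill_dir


def check_skill(skill_dir: Path) -> list:
    """Hypothetical helper: return structural problems (empty list if none)."""
    path = skill_dir / "SKILL.md"
    if not path.is_file():
        return ["missing SKILL.md"]
    match = re.match(r"---\n(.*?)\n---\n", path.read_text(encoding="utf-8"), re.DOTALL)
    if not match:
        return ["missing frontmatter"]
    # Simplified parsing: handles single-line "key: value" pairs only.
    fields = {}
    for line in match.group(1).splitlines():
        key, _, value = line.partition(":")
        fields[key.strip()] = value.strip().strip('"')
    return [f"missing field: {k}" for k in ("name", "description") if not fields.get(k)]


with tempfile.TemporaryDirectory() as tmp:
    skill = scaffold_skill(
        Path(tmp),
        "weekly-report",  # hypothetical example skill
        "Drafts a weekly status report. Use when the user asks for a weekly update.",
        ["Collect this week's notes.", "Group them by project.", "Draft the report."],
    )
    print(check_skill(skill))  # prints []
```

A check like this only confirms that the files are well formed. Whether Claude follows the workflow as intended is something you'd still test by running real requests against the skill.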

If you already know the top 2-3 workflows you want to automate, expect to spend about 15-30 minutes building and testing your first working skill with the skill-creator.

Who this is for:

  • Developers who want Claude to follow specific workflows consistently
  • MCP connector builders adding workflow knowledge to their integrations
  • Power users automating repeatable tasks
  • Teams looking to standardize how Claude works across their organization

Download the guide here.
