Compliance API coverage extends to Claude Cowork and Claude Code

  • Product: Claude Enterprise, Claude apps, Claude Code, Claude Cowork
  • Date: August 11, 2026
  • Reading time: 3 min

Update (August 26, 2026): Compliance API coverage for Cowork (desktop, web, and mobile) and Claude Code (CLI and desktop) is now generally available. Coverage for Microsoft 365 add-ins (Excel, Word, PowerPoint, and Outlook) and Claude Science is in beta.

Claude's Compliance API now covers Cowork across the desktop app, web, and mobile, as well as Claude Code in the CLI and desktop app. At launch, coverage is in beta for Claude Enterprise customers. Compliance and security teams can pull session content and metadata from both products through the same Compliance API interface they already use for Claude chats.

The new endpoints are additive: nothing changes about the data you already pull from the Compliance API today.

For audits and eDiscovery, security and compliance teams rely on the Compliance API to see how Claude is used across their organization without deploying separate logging infrastructure for each surface. Extending coverage to Cowork and Claude Code closes a gap: those sessions now show up alongside Claude chats.

How it works

The new session endpoints return a consolidated, server-hosted transcript for each Cowork and Claude Code session, so prompts, responses, and tool activity come back together in a single session record.

Each session record carries two kinds of data:

  • Session content: prompts and responses, tool call content (web and MCP), and skill and artifact content captured as transcript text.
  • Session metadata: verified user ID and email address, organization ID, session and per-message IDs, and timestamps.
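
To make the two kinds of data concrete, here is a minimal sketch of how you might model a session record on your side and run a typical eDiscovery filter (one user, one time window). All class, field, and function names and the sample values are hypothetical; they mirror the list above, not the API's actual response schema.

```python
from dataclasses import dataclass, field
from datetime import datetime, timezone


# Hypothetical local model; field names are NOT the API's schema.
@dataclass
class TranscriptEntry:
    message_id: str      # metadata: per-message ID
    timestamp: datetime  # metadata
    kind: str            # e.g. "prompt", "response", "tool_call"
    text: str            # content, captured as transcript text


@dataclass
class SessionRecord:
    session_id: str
    organization_id: str
    user_id: str
    user_email: str
    entries: list[TranscriptEntry] = field(default_factory=list)


def entries_for_user(records, email, start, end):
    """Return (session_id, entry) pairs for one user in [start, end), oldest first."""
    hits = [
        (record.session_id, entry)
        for record in records
        if record.user_email.lower() == email.lower()
        for entry in record.entries
        if start <= entry.timestamp < end
    ]
    return sorted(hits, key=lambda pair: pair[1].timestamp)


def utc(day, hour):
    """Helper for building sample timestamps."""
    return datetime(2026, 8, day, hour, tzinfo=timezone.utc)


# Made-up sample data for illustration only.
records = [
    SessionRecord("s1", "org1", "u1", "ana@example.com", [
        TranscriptEntry("m2", utc(12, 10), "tool_call", "web search"),
        TranscriptEntry("m1", utc(12, 9), "prompt", "Summarize the report"),
    ]),
    SessionRecord("s2", "org1", "u2", "bo@example.com", [
        TranscriptEntry("m3", utc(12, 11), "prompt", "Fix the build"),
    ]),
]

matches = entries_for_user(records, "ANA@example.com", utc(12, 0), utc(13, 0))
for session_id, entry in matches:
    print(session_id, entry.message_id, entry.kind)
```

The metadata selects which sessions and messages are in scope, and the content is what reviewers then read.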

This beta doesn't include Claude Code on the web, Claude Code accessed through the Claude Platform, or sessions run on Amazon Bedrock, Google Cloud's Vertex AI, or Microsoft Foundry.
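
One way to apply these boundaries is to check an inventory of how your teams use Claude against the covered surfaces and exclusions described in this post. The sketch below uses its own labels for products, surfaces, and access routes.

```python
# Labels chosen for this sketch.
COVERED_SURFACES = {
    "cowork": {"desktop", "web", "mobile"},
    "claude_code": {"cli", "desktop"},  # Claude Code on the web is excluded
}
EXCLUDED_CLOUDS = {"amazon_bedrock", "vertex_ai", "microsoft_foundry"}


def is_covered(product, surface, route="claude_enterprise"):
    """Return True if this usage falls within the coverage described above."""
    if route in EXCLUDED_CLOUDS:
        return False  # sessions run on these clouds are excluded
    if product == "claude_code" and route == "claude_platform":
        return False  # Claude Code through the Claude Platform is excluded
    return surface in COVERED_SURFACES.get(product, set())


# Made-up inventory of (product, surface, route) combinations.
inventory = [
    ("cowork", "mobile", "claude_enterprise"),
    ("claude_code", "cli", "claude_enterprise"),
    ("claude_code", "web", "claude_enterprise"),
    ("claude_code", "cli", "amazon_bedrock"),
]

gaps = [item for item in inventory if not is_covered(*item)]
print(gaps)
```

Anything left in `gaps` would not appear in the new session endpoints and would need another record source for audits.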

If your organization already exports OpenTelemetry data, you can keep that export running: the Compliance API works alongside it and requires no infrastructure on your side.

Getting started

Coverage for Cowork and Claude Code is available today and is included with the Compliance API. It uses your existing Compliance Access Key, so there’s no separate integration to build. If the Compliance API is already enabled for your organization, query the new session endpoints directly. If not, review the Compliance API documentation to enable it.
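
As a rough starting point, a query could look like the sketch below. This post does not list the endpoint URL, the authentication header, or the response format, so the URL and header name are left as inputs to take from the documentation. A GET request with a JSON response is an assumption, and the function and environment variable names are hypothetical.

```python
import json
import os
import urllib.request


def build_request(endpoint_url, auth_header, auth_value):
    """Build a GET request; the URL and header come from the official docs."""
    if not endpoint_url.startswith("https://"):
        raise ValueError("refusing to send a credential over a non-HTTPS URL")
    request = urllib.request.Request(
        endpoint_url, headers={"Accept": "application/json"}, method="GET"
    )
    # An unredirected header is not forwarded if the server redirects.
    request.add_unredirected_header(auth_header, auth_value)
    return request


def fetch_sessions(endpoint_url, auth_header, auth_value):
    """Send the request and decode the body (assumed to be JSON)."""
    request = build_request(endpoint_url, auth_header, auth_value)
    with urllib.request.urlopen(request, timeout=30) as response:
        return json.load(response)


# Hypothetical variable names; the call runs only when the URL is configured.
url = os.environ.get("COMPLIANCE_SESSIONS_URL")
if url:
    data = fetch_sessions(
        url,
        os.environ["COMPLIANCE_AUTH_HEADER"],
        os.environ["COMPLIANCE_AUTH_VALUE"],  # built from your Compliance Access Key
    )
    print(json.dumps(data, indent=2))
```

Reading the key from the environment keeps it out of source control. A production client would also need pagination and retry handling as the documentation specifies.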
