Claude now works with more security and compliance tools

  • Product: Claude Enterprise, Claude Platform
  • Date: May 21, 2026
  • Reading time: 4 min

Update: We've expanded to over 100 security and compliance partner integrations. See the full list in our Help Center.

Today we're introducing 28 integrations with notable security and compliance tools. IT and security teams can now govern Claude across our platform and suite of products the same way they govern other applications in their stack.

How it works

All of these new integrations are powered by the Claude Compliance API, which gives enterprise security and compliance teams programmatic access to two types of data:

  • Conversation content from Claude Enterprise (including chats, uploaded files, and projects), so admin teams can apply to Claude the same security, monitoring, and data loss prevention (DLP) policies they already use for other workplace applications.
  • Activity events across both Claude Enterprise and the Claude Platform (user logins, admin actions, and configuration changes), so security teams get a unified view of how Claude is used across the organization.
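
As a rough illustration of how a team might use each type of data, here is a minimal sketch that runs conversation content through DLP-style rules and rolls activity events up into a single view. The record classes, field names, label values, rules, and sample data are all hypothetical. They are not the Compliance API's schema, and simple regular expressions stand in for a real DLP engine.

```python
import re
from collections import Counter
from dataclasses import dataclass


# Assumption: hypothetical record shapes, not the Compliance API's schema.
@dataclass(frozen=True)
class ContentRecord:
    kind: str  # hypothetical values: "chat", "file", or "project"
    user: str
    text: str


@dataclass(frozen=True)
class ActivityEvent:
    product: str  # hypothetical values: "enterprise" or "platform"
    action: str   # hypothetical values: "login", "admin_action", "config_change"
    actor: str


# Assumption: toy regex rules standing in for an existing DLP policy.
DLP_RULES = {
    "us_ssn_format": re.compile(r"\b\d{3}-\d{2}-\d{4}\b"),
    "confidential_label": re.compile(r"\bconfidential\b", re.IGNORECASE),
}


def scan_content(records: list[ContentRecord]) -> list[tuple[str, str, str]]:
    """Return (user, kind, rule name) for every rule a record matches."""
    return [
        (record.user, record.kind, name)
        for record in records
        for name, pattern in DLP_RULES.items()
        if pattern.search(record.text)
    ]


def summarize_activity(events: list[ActivityEvent]) -> Counter:
    """Count events per (product, action) pair across both products."""
    return Counter((event.product, event.action) for event in events)


# Made-up sample data for illustration only.
content = [
    ContentRecord("chat", "ana@example.com", "Draft a team offsite agenda."),
    ContentRecord("file", "ben@example.com", "Employee ID sheet: 000-12-3456"),
]
activity = [
    ActivityEvent("enterprise", "login", "ana@example.com"),
    ActivityEvent("enterprise", "login", "ben@example.com"),
    ActivityEvent("platform", "config_change", "admin@example.com"),
]

findings = scan_content(content)
summary = summarize_activity(activity)
print(findings)  # [('ben@example.com', 'file', 'us_ssn_format')]
print(summary[("enterprise", "login")])  # 2
```

In this sketch a finding records only the user, content type, and rule name, so the matched text is not copied into downstream alerts.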

Claude Compliance API integrations

Integrations are available now from over 100 security and compliance providers across the categories enterprises rely on: DLP, secure access service edge (SASE), data security, security information and event management (SIEM) and security operations, identity, eDiscovery, AI security posture management, and AI observability and telemetry infrastructure.

New integrations include: Above Security, Air, Airia, aizome, Akeyless Security, Akto, Alignmt AI, Apiiro, Artemis Security, Axonius, Bay, Beacon Security, BigID, Bloom Security, Bluebear Security, Bold Security, Brava Security, C1.ai, Capsule Security, Cato Networks, Check Point, CloudEagle.ai, Cloudflare, Clover Security, Concentric AI, Cribl, CrowdStrike, Cyberhaven, Cyera, Dash Security, Datadog, Daylight Security, Elastic, Eon, eSentire, Evoke Security, Exaforce, ForceAI Security, Forcepoint, Fortinet, Geordie AI, Glow, Grip Security, Hadrius, Harmonic Security, IBM Guardium, Island, KnowBe4, Lasso Security, Linx Security, Microsoft Purview, Mimecast, Mind Security, Mint Security, Netskope, Nightfall AI, Noma Security, Obsidian Security, Okta, Onyx Security, Opal Security, Opsin, Orca Security, Origin, Palo Alto Networks, Pi Security, Pluto Security, Proofpoint, Reco, RelativityOne, ReliaQuest, Reva.ai, Rubrik, Safeguard, SailPoint, Salt Security, Saviynt, SentinelOne, Sentra, Shield, Silverfort, Smarsh, Snyk, Sola Security, Splunk, Strac, Straiker, Sumo Logic, Surf AI, Sysdig, Tenable, Theta Lake, Token Security, Torch Security, Trellix, TrendAI, Twine Security, Valence Security, Vanta, Varonis, Vega, Vero Security, Willow, WithWings, Wiz, Zenity, and Zscaler.

If your organization already uses one of these security and compliance platforms, extending its coverage to Claude is straightforward: connect and configure your Claude instance, and the data flows into the same dashboards and alerting workflows you use for everything else.

Getting started

For Claude customers: To connect your Claude instance to a supported partner platform, visit our Help Center and review the Compliance API documentation for Claude Enterprise and the Claude Platform.

For security partners: If you've built a Compliance API integration for your security, compliance, or IT platform, apply here to join the network.
