Build production agents with computer use, the Skills API, and the Files API
Computer use, the Skills API, and the Files API are generally available on the Claude Platform today. Computer use also gains a new browser use tool for agents that work in web applications. Together, these capabilities let you build agents that operate software, apply your team's expertise, and return finished files.
Building agents on the Claude Platform
Computer use lets you build agents that operate software they can see. Given a screenshot, the agent clicks, types, and scrolls the way someone at the keyboard would. That lets it work in applications that were never built for automation. The new browser use tool extends this to the web. Alongside the screenshot, the agent reads the structure of the page and acts on a specific field or button rather than a position on screen.
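One way to see the difference between the two targeting styles is a page whose layout shifts after the agent picks its target. This is a toy simulation, not the tool's actual interface: `Element`, `click_at`, `click_ref`, the element names, and the coordinates are all hypothetical.

```python
from dataclasses import dataclass, replace


@dataclass(frozen=True)
class Element:
    """Hypothetical stand-in for one node in the page structure."""
    ref: str
    x: int
    y: int
    width: int
    height: int


def click_at(page, x, y):
    """Pixel targeting (hypothetical): hit whatever element covers (x, y)."""
    for el in page:
        if el.x <= x < el.x + el.width and el.y <= y < el.y + el.height:
            return el.ref
    return None


def click_ref(page, ref):
    """Structure targeting (hypothetical): hit the element named by ref."""
    for el in page:
        if el.ref == ref:
            return el.ref
    return None


# Assumed layout: two stacked buttons. (140, 255) is the center of "submit".
page = [Element("cancel", 100, 200, 80, 30), Element("submit", 100, 240, 80, 30)]

# A banner loads and pushes every element down by 40 pixels.
shifted = [replace(el, y=el.y + 40) for el in page]

print(click_at(page, 140, 255))      # submit
print(click_at(shifted, 140, 255))   # cancel
print(click_ref(shifted, "submit"))  # submit
```

The same coordinates land on the wrong button once the page moves, while the reference still resolves to the intended one.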
The Skills API and the Files API let you give that agent your expertise and your documents. A skill is a folder of instructions, scripts, and templates that Claude loads only when a task calls for it. With the Skills API, you upload and version your own skills, then attach them to any request. Skills run in Claude's code execution sandbox, so there is nothing for you to host.
The Files API is storage for the documents an agent reads and writes: upload a PDF or spreadsheet once, reference it by ID in later requests instead of re-sending it, and download the files the agent creates.
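As a rough sketch, a request that uses both carries two IDs rather than the skill folder and the document bytes. `build_request` and every ID are hypothetical placeholders, and nothing is sent over the network.

```python
import json


def build_request(model, prompt, file_id, skill_id, skill_version="latest"):
    """Hypothetical helper: assemble a request body that refers to an
    uploaded file and an uploaded skill by ID."""
    return {
        "model": model,
        "max_tokens": 4096,
        # Attach a custom skill, optionally pinned to a version.
        "container": {
            "skills": [
                {"type": "custom", "skill_id": skill_id, "version": skill_version}
            ]
        },
        # Skills run in the code execution sandbox.
        "tools": [{"type": "code_execution_20250825", "name": "code_execution"}],
        "messages": [
            {
                "role": "user",
                "content": [
                    # Only the ID travels, not the PDF itself.
                    {"type": "document", "source": {"type": "file", "file_id": file_id}},
                    {"type": "text", "text": prompt},
                ],
            }
        ],
    }


# Placeholder IDs, standing in for values returned by earlier uploads.
first = build_request("MODEL_ID", "Summarize this.", "file_example", "skill_example")
second = build_request("MODEL_ID", "List the dates.", "file_example", "skill_example")

print(json.dumps(first, indent=2))
```

Both requests point at the same file ID, so the document is uploaded once no matter how many questions follow.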
Say you're building a claims agent. It reads the intake document from the Files API, follows a skill that encodes the team's filing procedure, completes the submission in an insurer's web portal with the browser use tool, and saves the confirmation back as a file. Code execution and web search, already generally available, fit into the same loop.
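The data flow of that agent can be sketched with in-memory fakes. Everything named here (`FileStore`, `Portal`, `FILING_PROCEDURE`, `file_claim`, the fields and values) is hypothetical. In a real agent Claude decides each step; a fixed function stands in for it so the four stages are easy to follow.

```python
import json


class FileStore:
    """Hypothetical in-memory stand-in for the Files API."""

    def __init__(self):
        self._files = {}

    def upload(self, data):
        file_id = f"file_{len(self._files) + 1}"
        self._files[file_id] = data
        return file_id

    def download(self, file_id):
        return self._files[file_id]


class Portal:
    """Hypothetical stand-in for the insurer's portal behind the browser use tool."""

    def __init__(self):
        self.fields = {}

    def fill(self, ref, value):
        self.fields[ref] = value

    def submit(self):
        return f"Received claim for policy {self.fields['policy-field']}"


# Hypothetical stand-in for a skill: maps intake keys to portal fields.
FILING_PROCEDURE = {"policy_number": "policy-field", "amount": "amount-field"}


def file_claim(store, portal, intake_id):
    """Hypothetical driver that walks the four stages in order."""
    intake = json.loads(store.download(intake_id))  # read the intake document
    for key, ref in FILING_PROCEDURE.items():       # follow the procedure
        portal.fill(ref, intake[key])
    confirmation = portal.submit()                  # complete the submission
    return store.upload(confirmation)               # save the confirmation


store, portal = FileStore(), Portal()
intake_id = store.upload(json.dumps({"policy_number": "P-100", "amount": 250}))
confirmation_id = file_claim(store, portal, intake_id)
print(store.download(confirmation_id))  # Received claim for policy P-100
```

The task takes a file ID in and hands a file ID back, and the filing procedure lives apart from the driver, so a team can revise it without touching the rest.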
What's new with general availability
- Computer use: the updated tool lets Claude take several actions per model call instead of one, so tasks finish in fewer calls and less time. Computer use is also now eligible for HIPAA-regulated workloads under our Business Associate Agreement (BAA).
- Browser use tool: a new addition to computer use, launching today. It uses the same multi-action turns and adds page structure, so agents target web elements more reliably than with pixels alone.
- Skills API: a simpler API for uploading and versioning your own skills.
- Files API: automatic file expiration, 5x higher rate limits, and 1 TB of storage per organization.
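A back-of-the-envelope model shows why multi-action turns save calls and time. The `estimate` helper, the task length, the batch size, and both timings are illustrative assumptions, not measurements, and the model assumes every turn uses a full batch until the actions run out.

```python
import math


def estimate(num_actions, actions_per_call, call_seconds=3.0, action_seconds=1.0):
    """Hypothetical model: return (model calls, total seconds) for a task.

    The default timings are made-up values for illustration only.
    """
    calls = math.ceil(num_actions / actions_per_call)
    # Batching removes model round trips; the actions themselves still run.
    seconds = calls * call_seconds + num_actions * action_seconds
    return calls, seconds


single = estimate(num_actions=12, actions_per_call=1)
batched = estimate(num_actions=12, actions_per_call=4)

print(single)   # (12, 48.0)
print(batched)  # (3, 21.0)
```

Calls drop in proportion to the batch size, but total time drops by less, because only the round trips are saved.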
“Our agents work inside healthcare and insurance systems that have no API. On the new computer use tool, our longest claims workflow went from 32 minutes to 13, cost per task fell about 30% across every workflow we tested, and completion hit 100%, with no changes to our prompts.”
“The Skills API gave us a straightforward way to build specialized document creation into Box Agent. For a bank, a skill captures the firm's credit methodology and approved memo format; Box Agent applies it to the financial statements and deal documents already in Box and produces a source-grounded credit memo for analyst review. Banks get agents for complex workflows without building each one from scratch.”
Getting started
The computer use tool, the browser use tool, the Skills API, and the Files API are available now on the Claude Platform. The Skills API and the Files API are also available through Microsoft Foundry, and the updated computer use tool and the new browser use tool are coming soon to Google Cloud's Vertex AI. Existing beta integrations keep working while you migrate. To get started, see the documentation for computer use, the browser use tool, the Skills API, and the Files API.