Let users sign up and connect to your plugin with their Claude account

Developers can now add Claude as a sign-in option for their plugin. Available today in beta.

  • Product: Claude apps
  • Date: December 16, 2026
  • Reading time: 3 min

Starting today, users can sign up for or sign in to supported plugins with their Claude account. Plugins connect Claude to apps and tools. When Claude suggests a relevant plugin in chat, like a research database for citing sources, new users often need an account before they can use it. Now they can create one with their Claude account, which makes plugins easier to add and leaves fewer logins to manage.

Sign in with Claude for plugins

For plugin developers: reach more Claude users

Claude can suggest a plugin to users at the moment they need it. If they’re new to the product, the sign-up step is often where they drop off. To make that step simpler, developers can now add Claude as a sign-in option from their plugin’s MCP server.

This helps developers:

  • Acquire new users. Reduce drop-off at sign-up by making it easier for Claude users to try a product for the first time.
  • Get more existing users connected. Users who already have an account with a plugin can link it to their Claude account.
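
On the plugin’s side, these two cases come down to one decision: create an account or link an existing one. Here is a minimal sketch, assuming the sign-in flow gives the plugin a stable, already verified user identifier and an email address. That assumption and every name here (AccountStore, resolve_sign_in, claude_user_id and the status strings) are hypothetical, not part of a Claude API.

```python
import uuid
from dataclasses import dataclass, field


@dataclass
class AccountStore:
    """Hypothetical in-memory stand-in for a plugin's user database."""
    users_by_email: dict = field(default_factory=dict)  # email -> plugin user ID
    links: dict = field(default_factory=dict)  # Claude identifier -> plugin user ID


def resolve_sign_in(store, claude_user_id, email, session_user_id=None):
    """Hypothetical helper that returns (status, plugin user ID or None).

    Assumption: claude_user_id and email come from a verified sign-in.
    session_user_id is set only if the user is logged in to the plugin.
    """
    # Returning user: this Claude account is already linked.
    if claude_user_id in store.links:
        return "signed_in", store.links[claude_user_id]

    # Existing user who is logged in to the plugin: link the two accounts.
    if session_user_id is not None:
        store.links[claude_user_id] = session_user_id
        return "linked", session_user_id

    # The email belongs to an existing account: ask for a login before linking.
    email = email.strip().lower()
    if email in store.users_by_email:
        return "login_required", None

    # New user: create the account and link it in one step.
    user_id = uuid.uuid4().hex
    store.users_by_email[email] = user_id
    store.links[claude_user_id] = user_id
    return "created", user_id
```

The sketch doesn’t link accounts on a matching email alone. Asking the user to log in to the existing account first confirms they own it.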

Beyond plugins, developers can add Claude as a sign-in option on the login page of their own app or website. If their customers use Claude Platform, developers can also let eligible organizations link their billing.

Signing in with Claude works alongside auto-connect, which lets Team and Enterprise admins connect plugins for everyone in their organization. Supporting both extends a plugin’s reach by making it easier for individuals and organizations alike to connect.

For Claude users: manage fewer logins

Whether users are signing up for a new app or connecting a plugin, signing in with Claude gives them one less login to manage. Users can now sign in with Claude to plugins from Airtable, Apollo, Clerk, Consensus, Descript, Evernote, Harvest, HyperFrames, Lucid, monday.com, Netlify, Runway, Sentry, Supabase, Supermetrics, Vercel, vidIQ, Webflow, Wix, WordPress.com, Zapier and Zoho, with HubSpot and Plaud coming soon.

Sign in with Claude is available on supported plugins

Getting started

The beta is available on Free, Pro, Max, Ultra and Team plans. Signing in with Claude is for account creation and login only and doesn’t include Claude credits or usage from a Claude plan.

Developers can add support for signing in with Claude by creating an app in Claude Console and following the steps in the docs.
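
The docs are the source of truth for the actual setup. As a rough picture of how signing in with Claude starts, here is a minimal sketch of the OAuth 2.0 authorization code flow with PKCE. The redirect URL, client ID and function names are hypothetical placeholders, not Claude values.

```python
import base64
import hashlib
import secrets
from urllib.parse import urlencode

# CLIENT_ID and REDIRECT_URI are hypothetical placeholders; use your app's own.
AUTHORIZE_URL = "https://auth.claude.com/oauth/authorize"
CLIENT_ID = "hypothetical-client-id"
REDIRECT_URI = "https://plugin.example.com/callback"


def pkce_challenge(verifier):
    """Derive the S256 code challenge: unpadded base64url of SHA-256."""
    digest = hashlib.sha256(verifier.encode("ascii")).digest()
    return base64.urlsafe_b64encode(digest).rstrip(b"=").decode("ascii")


def start_sign_in():
    """Return the URL to redirect to, plus three values to keep in the session."""
    state = secrets.token_urlsafe(16)     # ties the callback to this session
    nonce = secrets.token_urlsafe(32)
    verifier = secrets.token_urlsafe(32)  # 43 characters, the PKCE minimum
    query = urlencode({
        "response_type": "code",
        "client_id": CLIENT_ID,
        "redirect_uri": REDIRECT_URI,
        "scope": "openid email",
        "state": state,
        "nonce": nonce,
        "code_challenge": pkce_challenge(verifier),
        "code_challenge_method": "S256",
    })
    return f"{AUTHORIZE_URL}?{query}", state, nonce, verifier


def state_matches(expected, received):
    """Compare the stored state with the callback's state in constant time."""
    return secrets.compare_digest(expected.encode(), received.encode())
```

In this kind of flow, the app checks the returned state on the callback and then sends the stored verifier when it exchanges the authorization code for tokens. The verifier never appears in the redirect URL, so an intercepted code can’t be redeemed without it.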
