Discover tools that work with Claude

Browse your favorite apps and tools, and connect them to Claude with one click.

  • Product: Claude apps
  • Date: July 14, 2025
  • Reading time: 3 min

Today, we are introducing a new directory of tools that connect to Claude, which you can explore and try with a single click. We are also featuring new connectors built by our partners, both for remote services like Notion, Canva, and Stripe and for local desktop applications like Figma, Socket, and Prisma.

Now Claude can access the same tools, data, and context that you do. That transforms it from a helpful assistant into an informed AI collaborator, one that gives you more relevant responses and can work with you directly in your tools.

Context changes everything

Most AI interactions start with you explaining everything: your project details, your deadlines, your tools, over and over again. It's like starting from scratch every time.

You might ask Claude to "write release notes for our latest features" and get a helpful template. Connect Claude to a tool like Linear, and you can instead ask it to "write release notes for our latest sprint from Linear." Claude then pulls your actual Linear tickets and generates professional release notes that are ready to publish.
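To make the difference concrete, here is a minimal sketch of what the model has to work with in each case. It is an illustration only, not how Claude's connectors or Linear's API are implemented: the Ticket fields, the function names, the text format, and the sample tickets are all hypothetical, and treating only completed tickets as release-note material is an assumption.

```python
from dataclasses import dataclass


@dataclass(frozen=True)
class Ticket:
    """Hypothetical ticket record; these fields are not Linear's schema."""
    title: str
    label: str
    sprint: int
    done: bool


# Made-up sample data standing in for a connected workspace.
SAMPLE_TICKETS = [
    Ticket("Add dark mode", "feature", sprint=1, done=True),
    Ticket("Export reports to CSV", "feature", sprint=2, done=True),
    Ticket("Fix login timeout", "bug", sprint=2, done=True),
    Ticket("Redesign settings page", "feature", sprint=2, done=False),
]


def latest_sprint_tickets(tickets: list[Ticket]) -> list[Ticket]:
    """Hypothetical connector call: completed tickets in the newest sprint."""
    if not tickets:
        return []
    latest = max(t.sprint for t in tickets)
    # Assumption: only finished work belongs in release notes.
    return [t for t in tickets if t.sprint == latest and t.done]


def model_input(request: str, tickets: list[Ticket]) -> str:
    """Hypothetical helper: the request plus any tickets that were fetched."""
    if not tickets:
        return request  # No connected data, so only the request is available.
    lines = [f"- [{t.label}] {t.title}" for t in tickets]
    return request + "\n\nTickets:\n" + "\n".join(lines)


if __name__ == "__main__":
    # Without a connection: just the request.
    print(model_input("write release notes for our latest features", []))
    print()
    # With a connection: the request plus the sprint's completed tickets.
    print(model_input(
        "write release notes for our latest sprint from Linear",
        latest_sprint_tickets(SAMPLE_TICKETS),
    ))
```

In the first call there is nothing specific to describe, so a generic template is the best possible answer. In the second, the two completed sprint 2 tickets arrive alongside the request without you having to paste them in.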

Here are some ways you could use Claude with connected tools:

  • Ship faster: Turn Claude discussions into organized Notion roadmaps
  • Create designs: Transform creative briefs into Canva social media posts
  • Go from design to code: Turn Figma files into production-ready code
  • Manage payments: Access Stripe customer data and payment information

Getting started

You can explore our directory of recommended tools at claude.ai/directory. Click "Connect" to authenticate (or "Install" for desktop extensions), and Claude gains access to your work context. You can also browse featured tools at anthropic.com/partners/mcp.

[Screenshot: the connectors dialog box in the Claude app, showing tools and services users can explore and connect to Claude.]

The directory is available now to all Claude users on web and desktop. Local desktop extensions are available through the Claude Desktop app. Connectors to remote apps and services are available to paid plan users only.
