New connectors in Claude for everyday life

  • Product: Claude apps
  • Date: April 23, 2026
  • Reading time: 4 min

Today we’re expanding what you can connect to Claude. Alongside the work tools you already use, you can now connect the apps you rely on throughout your week, including AllTrails, Instacart, Audible, Tripadvisor, Intuit TurboTax, and more.

How people have been using connectors

Since launching in July 2025, the Claude directory has grown to over 200 connectors, spanning popular design, finance, productivity, and health apps that millions of people use every day. We’ve found that people often connect multiple apps and use them together in a single conversation with Claude. For example, a product manager might pull a query from Amplitude, turn it into a Canva deck, and drop the link into Asana for the team, all without leaving the conversation.

This expansion brings the same functionality to more of the tools you use outside of work. Starting today, Claude connects to AllTrails, Audible, Booking.com, Instacart, Intuit Credit Karma, Intuit TurboTax, Resy, Spotify, StubHub, Taskrabbit, Thumbtack, Tripadvisor, Uber, Uber Eats, and Viator, with more on the way.

Connectors dynamically show up in conversations

We’ve also changed how connectors show up in conversations. Claude now suggests the right app for what you’re doing, whether that’s finding a reservation, adding to a grocery cart, or identifying a flight. It works from what you’ve told it: your preferences, your context, and the conversation so far.

This all happens inside your conversation. Ask Claude to recommend a weekend hike, and AllTrails will surface trails nearby that match your preferences. You can then refine the recommendations by asking for something shorter, more scenic, or dog-friendly without leaving the thread. When more than one connected app could help answer your question, Claude shows them all and lets you choose.

You control what you see and share

Claude is ad-free and will stay that way. There are no paid placements or sponsored answers in conversations with Claude. When two connectors could help, you see both, ranked by what’s most useful to you.
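To make that idea concrete, here is a minimal sketch of ranking by usefulness alone. It is not Claude’s actual ranking logic: the Connector type, the app names, the topic tags, and the topic-overlap score are all hypothetical stand-ins. The point is that every relevant connector is returned, and the order depends only on how well each one fits the request.

```python
from dataclasses import dataclass


# Hypothetical model of a connected app. There is no sponsorship field to rank on.
@dataclass(frozen=True)
class Connector:
    name: str
    topics: frozenset


def suggest(connected, request_topics):
    """Return the names of all relevant connectors, most relevant first."""
    # Assumption: relevance is the number of topics shared with the request.
    scored = [(len(c.topics & request_topics), c.name) for c in connected]
    # Keep every connector that matches at least one topic.
    matches = [(score, name) for score, name in scored if score > 0]
    # Sort by score (highest first), breaking ties alphabetically.
    matches.sort(key=lambda m: (-m[0], m[1]))
    return [name for _, name in matches]


# Hypothetical apps and topic tags, for illustration only.
apps = [
    Connector("travel-app", frozenset({"hotel", "restaurant"})),
    Connector("grocery-app", frozenset({"groceries"})),
    Connector("dining-app", frozenset({"restaurant", "reservation"})),
]

print(suggest(apps, {"restaurant", "reservation"}))  # ['dining-app', 'travel-app']
```

The function returns a list rather than a single winner, so the final choice stays with the user.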

Connecting a service gives Claude access to it on your behalf. Your data from that app isn’t used to train our models, and the app doesn’t see your other conversations with Claude. You can also disconnect it at any time.

Claude suggests connectors and makes recommendations, but you stay in control of its actions: before it books or purchases something on your behalf, it’s designed to check with you first.
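One common way to picture this behavior is a confirmation gate. The minimal sketch below is not how Claude is implemented: the Action type, the action kinds, and the confirm and execute callbacks are hypothetical. It assumes that lookups can run right away, while bookings and purchases wait for an explicit yes.

```python
from dataclasses import dataclass
from typing import Callable

# Assumption: these hypothetical action kinds require the user's approval.
NEEDS_CONFIRMATION = {"book", "purchase"}


@dataclass(frozen=True)
class Action:
    kind: str
    summary: str


def run_action(
    action: Action,
    confirm: Callable[[str], bool],
    execute: Callable[[Action], None],
) -> str:
    """Execute an action, asking the user first if it books or buys something."""
    if action.kind in NEEDS_CONFIRMATION and not confirm(action.summary):
        return "cancelled"  # The user declined, so nothing is executed.
    execute(action)
    return "done"


# Record executed actions in a list and simulate a user who always declines.
executed = []


def decline(summary: str) -> bool:
    return False


print(run_action(Action("search", "Find a table for two"), decline, executed.append))  # done
print(run_action(Action("book", "Reserve the table"), decline, executed.append))  # cancelled
```

In this example the search runs without a prompt, while the declined booking never reaches the execute step.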

Getting started

The more apps you connect, the more Claude can do. As you work, Claude suggests relevant connectors, which you can install with a click on desktop or a few taps on mobile. Once connected, a service is available in every conversation.

Connectors are available on all plans, with mobile support in beta. See the full list at claude.ai/directory/connectors. If you build a product that would be useful in Claude, submit it to our directory.

For more information on getting started with connectors, along with security and privacy best practices when connecting data sources to Claude, visit our Help Center.
