Managing context on the Claude Developer Platform

Introducing context editing and the memory tool to help developers build more effective agents that handle long-running tasks.

  • Product: Claude Platform
  • Date: September 29, 2025
  • Reading time: 5 min

Today, we’re introducing new capabilities for managing your agents’ context on the Claude Developer Platform: context editing and the memory tool.

Paired with our latest model, Claude Sonnet 4.5, these capabilities let developers build AI agents that perform better on long-running tasks without hitting context limits or losing critical information.

Context windows have limits, but real work doesn’t

As production agents handle more complex tasks and generate more tool results, they often exhaust their effective context windows, leaving developers to choose between cutting agent transcripts and accepting degraded performance. Context management addresses this in two ways: it keeps only relevant data in context, and it preserves valuable insights across sessions.

Context editing automatically clears stale tool calls and results from the context window as the conversation approaches its token limit. As your agent executes tasks and accumulates tool results, context editing removes stale content while preserving the flow of the conversation, extending how long agents can run without manual intervention. It also improves effective model performance, because Claude focuses only on relevant context.
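To make the idea concrete, here is a minimal sketch of one way such a clearing policy could work, assuming a token threshold and a "keep the most recent N results" rule. It is an illustration rather than the platform's implementation: the Message type, the placeholder text, the four-characters-per-token estimate, and the parameter names are all hypothetical, and only tool results (not the calls themselves) are cleared.

```python
from dataclasses import dataclass, replace

PLACEHOLDER = "[tool result cleared]"  # hypothetical marker text


@dataclass(frozen=True)
class Message:
    """Hypothetical, simplified transcript entry."""
    role: str  # "user", "assistant", or "tool_result"
    text: str


def estimate_tokens(messages):
    # Assumption: roughly four characters per token, not a real tokenizer.
    return sum(len(m.text) // 4 + 1 for m in messages)


def clear_stale_tool_results(messages, trigger_tokens, keep_recent):
    """Blank out all but the newest tool results once the trigger is exceeded."""
    if estimate_tokens(messages) <= trigger_tokens:
        return list(messages)
    tool_indices = [i for i, m in enumerate(messages) if m.role == "tool_result"]
    cutoff = max(len(tool_indices) - keep_recent, 0)
    stale = set(tool_indices[:cutoff])
    # Messages stay in place, so the order of the conversation is unchanged.
    return [
        replace(m, text=PLACEHOLDER) if i in stale else m
        for i, m in enumerate(messages)
    ]


# Example: five large file reads, of which only the last two are kept.
history = [Message("user", "Find the failing test")]
for n in range(5):
    history.append(Message("assistant", f"Reading file {n}"))
    history.append(Message("tool_result", "x" * 4000))

edited = clear_stale_tool_results(history, trigger_tokens=2000, keep_recent=2)
```

Replacing a stale result with a short placeholder, instead of deleting the message, leaves a trace that the step happened while freeing most of its tokens.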

The memory tool lets Claude store and consult information outside the context window through a file-based system. Claude can create, read, update, and delete files in a dedicated memory directory that lives in your infrastructure and persists across conversations. Agents can use it to build up knowledge bases over time, maintain project state across sessions, and refer back to what they learned earlier without keeping everything in context.
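A minimal sketch of such a directory, assuming a local filesystem, might look like the following. The MemoryStore class, its method names, and the file name are hypothetical and simply mirror the four operations described above; they are not the memory tool's actual interface.

```python
import tempfile
from pathlib import Path


class MemoryStore:
    """Hypothetical file-backed store for an agent's memory directory."""

    def __init__(self, root):
        self.root = Path(root).resolve()
        self.root.mkdir(parents=True, exist_ok=True)

    def _path(self, name):
        # Reject names such as "../secrets" that resolve outside the directory.
        path = (self.root / name).resolve()
        if self.root not in path.parents:
            raise ValueError(f"path escapes memory directory: {name}")
        return path

    def create(self, name, text):
        path = self._path(name)
        path.parent.mkdir(parents=True, exist_ok=True)
        path.write_text(text, encoding="utf-8")

    def read(self, name):
        return self._path(name).read_text(encoding="utf-8")

    def update(self, name, old, new):
        # Require exactly one match so an edit cannot land in the wrong place.
        text = self.read(name)
        if text.count(old) != 1:
            raise ValueError("expected exactly one match")
        self._path(name).write_text(text.replace(old, new), encoding="utf-8")

    def delete(self, name):
        self._path(name).unlink()


# Two stores opened on one directory stand in for two conversations.
directory = tempfile.mkdtemp()
first_session = MemoryStore(directory)
first_session.create("project/state.txt", "migration: in progress")
first_session.update("project/state.txt", "in progress", "done")

second_session = MemoryStore(directory)
recalled = second_session.read("project/state.txt")
```

Because the file names come from the model, the path check keeps every operation confined to the memory directory.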

The memory tool operates entirely client-side through tool calls. Developers manage the storage backend, so they have complete control over where the data is stored and how it’s persisted.
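In practice, "client-side" means your application receives a tool call, runs it against storage you chose, and sends the result back. The sketch below illustrates that division of labor using SQLite as an example backend. Both definitions are simplifications that handle only two of the memory tool's six commands, `create` and `view`.

```python
import sqlite3


class SqliteBackend:
    """Hypothetical backend that stores each memory file as one table row."""

    def __init__(self, db_path):
        self.db = sqlite3.connect(db_path)
        self.db.execute(
            "CREATE TABLE IF NOT EXISTS files "
            "(path TEXT PRIMARY KEY, text TEXT NOT NULL)"
        )

    def write(self, path, text):
        with self.db:  # commits on success, rolls back on error
            self.db.execute(
                "INSERT OR REPLACE INTO files VALUES (?, ?)", (path, text)
            )

    def read(self, path):
        row = self.db.execute(
            "SELECT text FROM files WHERE path = ?", (path,)
        ).fetchone()
        if row is None:
            raise FileNotFoundError(path)
        return row[0]


def handle_tool_call(call, backend):
    """Run one memory request locally."""
    args = call["input"]
    result = {"type": "tool_result", "tool_use_id": call["id"]}
    try:
        if args["command"] == "create":
            backend.write(args["path"], args["file_text"])
            content = "ok"
        elif args["command"] == "view":
            content = backend.read(args["path"])
        else:
            raise ValueError(f"unknown command: {args['command']}")
    except (FileNotFoundError, ValueError) as err:
        # Report failures as results so the agent can react to them.
        return {**result, "content": str(err), "is_error": True}
    return {**result, "content": content, "is_error": False}


backend = SqliteBackend(":memory:")  # pass a file path to persist the data
write = {
    "command": "create",
    "path": "/memories/notes.txt",
    "file_text": "use v2 schema",
}
written = handle_tool_call({"id": "1", "input": write}, backend)
read = {"command": "view", "path": "/memories/notes.txt"}
fetched = handle_tool_call({"id": "2", "input": read}, backend)
```

Any object with the same read and write methods could replace the SQLite class without changing the handler.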

Claude Sonnet 4.5 enhances both capabilities with built-in context awareness: it tracks available tokens throughout a conversation so it can manage context more effectively.
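As a rough analogy for why tracking the remaining budget helps, consider a counter that changes strategy when space runs low. This is not how the model does it internally; the TokenBudget class, the window size, the 20% threshold, and the action names are assumptions chosen for illustration.

```python
from dataclasses import dataclass


@dataclass
class TokenBudget:
    """Hypothetical tracker for how much of a context window is left."""
    window: int
    used: int = 0

    @property
    def remaining(self):
        return max(self.window - self.used, 0)

    def record(self, tokens):
        self.used += tokens

    def next_action(self, low_fraction=0.2):
        # Assumption: save progress once less than 20% of the window remains.
        if self.remaining < low_fraction * self.window:
            return "save_progress"
        return "continue"


budget = TokenBudget(window=100_000)  # illustrative size
actions = []
for turn_tokens in (30_000, 35_000, 20_000):
    budget.record(turn_tokens)
    actions.append(budget.next_action())
```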

Together, these updates improve agent performance by letting you:

  • Enable longer conversations by automatically removing stale tool results from context
  • Boost accuracy by saving critical information to memory and carrying it across successive agentic sessions
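The two points above depend on ordering: anything worth keeping has to reach memory before the result that contained it is cleared. Here is a small sketch of that save-then-clear loop, assuming a JSON file as memory. The run_session function is hypothetical, and the "FINDING:" prefix is a stand-in for the model's own judgment about what matters.

```python
import json
import tempfile
from pathlib import Path


def run_session(tool_results, memory_file, keep_recent=2):
    """Hypothetical session loop: persist findings first, then trim context."""
    notes = json.loads(memory_file.read_text()) if memory_file.exists() else []
    context = []
    for result in tool_results:
        context.append(result)
        # Assumption: lines tagged "FINDING:" are the critical information.
        notes.extend(
            line for line in result.splitlines() if line.startswith("FINDING:")
        )
        memory_file.write_text(json.dumps(notes))
        # Drop the oldest results only after their findings have been written.
        while len(context) > keep_recent:
            context.pop(0)
    return context, notes


memory = Path(tempfile.mkdtemp()) / "notes.json"
context_one, _ = run_session(
    ["log a\nFINDING: cache key is stale", "log b", "log c"], memory
)
# A later session starts with an empty context but inherits the saved notes.
context_two, notes_two = run_session(["log d\nFINDING: fix verified"], memory)
```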

Building long-running agents

Claude Sonnet 4.5 is the best model in the world for building agents. These features unlock new possibilities for long-running agents, such as processing entire codebases, analyzing hundreds of documents, or maintaining extensive tool interaction histories. Context management helps agents use this expanded capacity efficiently while still handling workflows that extend beyond any fixed limit. Use cases include:

  • Coding: Context editing clears old file reads and test results while memory preserves debugging insights and architectural decisions, enabling agents to work on large codebases without losing progress.
  • Research: Memory stores key findings while context editing removes old search results, enabling agents to build knowledge bases that improve performance over time.
  • Data processing: Agents store intermediate results in memory while context editing clears raw data, enabling workflows that would otherwise exceed token limits.
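The data processing case can be sketched as a checkpointed loop: only one batch of raw data is held at a time, while a small running summary lives in memory. The process function, the state fields, and the sample numbers below are hypothetical, and plain arithmetic stands in for the work an agent would do.

```python
import json
import tempfile
from pathlib import Path


def process(batches, memory_file, max_batches):
    """Hypothetical worker that resumes from the state saved in memory."""
    if memory_file.exists():
        state = json.loads(memory_file.read_text())
    else:
        state = {"next_batch": 0, "count": 0, "total": 0}
    stop = min(state["next_batch"] + max_batches, len(batches))
    for index in range(state["next_batch"], stop):
        raw = batches[index]  # the only raw data in "context" at this step
        state["count"] += len(raw)
        state["total"] += sum(raw)
        state["next_batch"] = index + 1
        # Checkpoint the intermediate result so the raw batch can be dropped.
        memory_file.write_text(json.dumps(state))
    return state


batches = [[1, 2, 3], [4, 5], [6]]  # made-up sample data
checkpoint = Path(tempfile.mkdtemp()) / "state.json"
partial = process(batches, checkpoint, max_batches=2)  # first session stops early
final = process(batches, checkpoint, max_batches=2)    # second session resumes
mean = final["total"] / final["count"]
```

The saved state keeps the same three fields no matter how many batches pass through, which is what lets the total workload exceed any single context window.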

Performance improvements with context management

On an internal evaluation set for agentic search, we tested how context management affects agent performance on complex, multi-step tasks. Combining the memory tool with context editing improved performance by 39% over baseline, and context editing alone delivered a 29% improvement.

In a 100-turn web search evaluation, context editing enabled agents to complete workflows that would otherwise fail from context exhaustion, and it reduced token consumption by 84%.
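One way to read these figures, assuming each percentage is a relative change from its baseline rather than a difference in percentage points, is worked out below. The symbols are introduced here for illustration: S is the agentic search score, T is token consumption in the web search evaluation, and the subscript 0 marks the baseline.

```latex
% Assumption: all percentages are relative to the baseline values S_0 and T_0.
\begin{aligned}
S_{\text{edit}} &= (1 + 0.29)\,S_0 = 1.29\,S_0 \\
S_{\text{edit+memory}} &= (1 + 0.39)\,S_0 = 1.39\,S_0 \\
\frac{S_{\text{edit+memory}}}{S_{\text{edit}}} &= \frac{1.39}{1.29} \approx 1.078 \\
T_{\text{edit}} &= (1 - 0.84)\,T_0 = 0.16\,T_0 \\
\frac{T_0}{T_{\text{edit}}} &= \frac{1}{0.16} = 6.25
\end{aligned}
```

Under that reading, memory adds roughly 8% on top of context editing alone, and the baseline consumes about 6.25 times as many tokens as the edited run.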

Getting started

These capabilities are available today in public beta, both natively on the Claude Developer Platform and through Amazon Bedrock and Google Cloud’s Vertex AI. Explore the documentation for context editing and the memory tool, or visit our cookbook to learn more.
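As a starting point, a request that turns on both features might be assembled roughly as follows. The sketch only builds the payload and does not send it. The model ID, beta header value, type strings, field names, and threshold values are assumptions to check against the documentation, since beta identifiers can change; build_request is a hypothetical helper.

```python
import json


def build_request(prompt, trigger_tokens=100_000, keep_tool_uses=3):
    """Hypothetical helper. Verify every identifier below against the docs."""
    headers = {"anthropic-beta": "context-management-2025-06-27"}  # assumption
    body = {
        "model": "claude-sonnet-4-5",  # assumption
        "max_tokens": 4096,
        "messages": [{"role": "user", "content": prompt}],
        # Assumption: this entry declares the client-side memory tool.
        "tools": [{"type": "memory_20250818", "name": "memory"}],
        # Assumption: this edit clears old tool results past the trigger.
        "context_management": {
            "edits": [
                {
                    "type": "clear_tool_uses_20250919",
                    "trigger": {"type": "input_tokens", "value": trigger_tokens},
                    "keep": {"type": "tool_uses", "value": keep_tool_uses},
                }
            ]
        },
    }
    return headers, json.dumps(body)


headers, payload = build_request("Audit this repository for flaky tests")
```

Authentication and version headers are left out for brevity, and your application still needs to execute the memory tool calls that come back.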

Anthropic is not affiliated with, endorsed by, or sponsored by CATAN GmbH or CATAN Studio. The CATAN trademark and game are the property of CATAN GmbH.
