Understand Claude Code’s impact with contribution metrics

  • Product: Claude Code
  • Date: January 29, 2026
  • Reading time: 3 min

Today, we're introducing contribution metrics in Claude Code, available in public beta. Engineering teams can now measure how Claude Code affects their velocity by tracking the pull requests (PRs) shipped and code committed with Claude's help.

How we're shipping at Anthropic

Engineering teams at Anthropic use Claude Code extensively, and contribution data has helped us quantify its impact. As Claude Code adoption has increased internally, we've seen a 67% increase in PRs merged per engineer per day. Across teams, 70–90% of code is now being written with Claude Code assistance.
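
To see why a figure like this is expressed per engineer per day, here is a minimal sketch of the arithmetic. It assumes the rate is simply merged PRs divided by engineer working days, which may differ from how the figure above was derived. The function names and team numbers are hypothetical and are not Anthropic's data.

```python
def prs_per_engineer_per_day(merged_prs: int, engineers: int, working_days: int) -> float:
    """Assumed definition: merged PRs divided by total engineer working days."""
    engineer_days = engineers * working_days
    if engineer_days <= 0:
        raise ValueError("engineers and working_days must be positive")
    return merged_prs / engineer_days


def percent_change(before: float, after: float) -> float:
    """Change relative to the earlier value, as a percentage."""
    return (after - before) / before * 100


# Hypothetical team that grew from 10 to 12 engineers between two periods.
before = prs_per_engineer_per_day(merged_prs=120, engineers=10, working_days=20)
after = prs_per_engineer_per_day(merged_prs=216, engineers=12, working_days=20)

print(f"Raw PR count: +{percent_change(120, 216):.0f}%")              # +80%
print(f"Per engineer per day: +{percent_change(before, after):.0f}%")  # +50%
```

Normalizing this way keeps headcount growth from being mistaken for a productivity gain: in this made-up example, the raw count rises 80% while the per-engineer rate rises 50%.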

While pull requests alone are an incomplete measure of developer velocity, we’ve found them to be a close proxy for what engineering teams care about: shipping features, fixing bugs, and delighting users faster.

The new contribution metrics in Claude Code help you measure this impact in your own organization.

Measure velocity with Claude Code

By integrating with GitHub, contribution metrics surface the following data points:

  • Pull requests merged: Track PRs created with and without Claude Code assistance
  • Code committed: See lines of code committed to your repositories with and without Claude Code assistance
  • Per-user contribution data: Identify adoption patterns across your team
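
One way to picture how these three data points relate is as roll-ups of the same underlying records. The sketch below is illustrative only: the MergedPR record, its fields, the sample users, and the rule that a PR counts as assisted when it contains any assisted line are all assumptions, not the dashboard's actual schema or logic.

```python
from collections import Counter, defaultdict
from dataclasses import dataclass


@dataclass(frozen=True)
class MergedPR:
    """Hypothetical record for one merged pull request."""
    author: str
    assisted_lines: int
    unassisted_lines: int


def summarize(prs):
    """Return (organization totals, per-user totals)."""
    per_user = defaultdict(Counter)
    for pr in prs:
        stats = per_user[pr.author]
        # Assumption: any assisted line marks the whole PR as assisted.
        key = "prs_assisted" if pr.assisted_lines > 0 else "prs_unassisted"
        stats[key] += 1
        stats["lines_assisted"] += pr.assisted_lines
        stats["lines_unassisted"] += pr.unassisted_lines

    # Organization totals are the sum of every user's counts.
    org = Counter()
    for stats in per_user.values():
        org.update(stats)
    return org, dict(per_user)


# Made-up sample data.
org, per_user = summarize([
    MergedPR("alice", assisted_lines=80, unassisted_lines=20),
    MergedPR("alice", assisted_lines=0, unassisted_lines=15),
    MergedPR("bob", assisted_lines=30, unassisted_lines=5),
])
print(org["prs_assisted"], org["prs_unassisted"])      # 2 1
print(org["lines_assisted"], org["lines_unassisted"])  # 110 40
```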

We calculate contribution data by matching Claude Code session activity with GitHub commits and PRs. The matching is conservative: code counts as assisted only when we have high confidence that Claude Code was involved.

The metrics appear in your existing Claude Code analytics dashboard, which is accessible to workspace admins and owners. No external tools or data pipelines are required: install our GitHub App and authenticate to your organization's GitHub account, and the dashboard populates automatically.

Contribution metrics are designed to complement your existing engineering KPIs. Use them alongside DORA metrics, sprint velocity, or other measures to understand directional changes from bringing Claude Code to your team.
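
A directional read can be as simple as comparing each KPI before and after rollout while remembering that for some measures, such as lead time for changes, lower is better. The sketch below assumes you gather the numbers yourself; the function, the 5% noise threshold, and all values are hypothetical.

```python
def direction(before: float, after: float, higher_is_better: bool,
              tolerance: float = 0.05) -> str:
    """Label a KPI's movement, ignoring relative changes below the tolerance."""
    change = (after - before) / before  # assumes a positive baseline
    if abs(change) < tolerance:
        return "flat"
    return "better" if (change > 0) == higher_is_better else "worse"


# Made-up values: (before rollout, after rollout, higher is better).
kpis = {
    "PRs merged per engineer per day": (0.6, 0.9, True),
    "Deployments per week": (10, 12, True),
    "Lead time for changes (hours)": (30, 24, False),
    "Change failure rate": (0.100, 0.102, False),
}

report = {name: direction(*values) for name, values in kpis.items()}
for name, label in report.items():
    print(f"{name}: {label}")
```

Pairing a throughput measure with a stability measure such as change failure rate helps show whether faster shipping came at the cost of quality. A before-and-after comparison indicates direction only; it does not establish cause.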

Getting started

Contribution metrics are available now in public beta for Claude Team and Enterprise customers. To enable them:

  1. Install the Claude GitHub App for your organization
  2. Navigate to Admin settings > Claude Code and toggle on GitHub Analytics
  3. Authenticate to your GitHub organization

Metrics begin populating automatically as your team uses Claude Code. View the documentation for detailed setup instructions and guidance on interpreting your metrics.
