Making Claude Cowork ready for enterprise

  • Product: Claude Enterprise
  • Date: April 9, 2026
  • Reading time: 5 min

Claude Cowork is now generally available on all paid plans. Within companies, Claude Cowork has become a key part of how teams operate: handling tasks, drafting project deliverables, and keeping teams up to date.

Today, we’re introducing organization controls to help teams deploy Claude Cowork company-wide: role-based access controls for Enterprise, group spend limits, expanded OpenTelemetry observability, and usage analytics that show admins how Claude Cowork is being adopted.

Early signals

Claude Code helped developers move from asking Claude questions to handing it whole tasks, and we’re seeing the same pattern across the entire organization with Claude Cowork: the vast majority of its usage comes from outside engineering teams. Importantly, functions like operations, marketing, finance, and legal are not handing Claude their core work, but rather the work that surrounds their most critical tasks, such as project updates, collaboration decks, and research sprints.

Once early enterprise adopters of Claude Cowork see this pattern emerge in one team, they often want to roll it out more broadly. That raises new questions: who gets access, how to manage spend, and how to see what’s happening across teams.

Controls for organization-wide deployment

Deploying agents with Claude Cowork’s capabilities across an organization requires governance and visibility for admin teams. Today, we’re adding more of the controls organizations need:

Role-based access controls. Admins on Claude Enterprise can now organize users into groups (manually or via SCIM from your identity provider) and assign each group a custom role defining which Claude capabilities its members can use. Turn Claude Cowork on for specific teams and adjust as adoption grows.
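
To make the user, group, and role relationship concrete, here is a minimal sketch of how access could be resolved. The role names, group names, capability labels, and the capabilities function are all hypothetical.

```python
# All names below are hypothetical; this is not the admin console's data model.
ROLE_CAPABILITIES = {
    "cowork-pilot": {"chat", "cowork"},
    "chat-only": {"chat"},
}

# Each group is assigned one custom role.
GROUP_ROLES = {"finance": "cowork-pilot", "support": "chat-only"}

# Membership could be maintained by hand or synced from an identity provider.
USER_GROUPS = {"ana": "finance", "ben": "support"}


def capabilities(user: str) -> set:
    """Return every capability granted by the role of the user's group."""
    return ROLE_CAPABILITIES[GROUP_ROLES[USER_GROUPS[user]]]


print("cowork" in capabilities("ana"))  # True
print("cowork" in capabilities("ben"))  # False
```

In this model, turning Claude Cowork on for another team means changing one group’s role rather than editing each user.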

Group spend limits. Set per-team budgets from the admin console to keep costs predictable, and adjust them as you learn what each team needs.
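
The bookkeeping behind a per-team budget might look like the rough sketch below. The group names, amounts, and helper functions are made up for illustration, and the sketch makes no claim about what the product does when a limit is reached.

```python
# Hypothetical budgets and charges, in cents to avoid floating-point rounding.
LIMITS = {"finance": 50_000, "marketing": 20_000}
CHARGES = [("finance", 12_500), ("marketing", 15_000), ("marketing", 6_000)]


def remaining_budget(limits: dict, charges: list) -> dict:
    """Subtract each charge from its group's limit."""
    remaining = dict(limits)  # copy so the configured limits stay unchanged
    for group, cents in charges:
        remaining[group] -= cents
    return remaining


def exhausted_groups(limits: dict, charges: list) -> list:
    """List groups that have spent their full budget or more."""
    remaining = remaining_budget(limits, charges)
    return sorted(group for group, cents in remaining.items() if cents <= 0)


print(exhausted_groups(LIMITS, CHARGES))  # ['marketing']
```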

Usage analytics. Claude Cowork activity now appears in the admin dashboard and the Analytics API. From the dashboard, admins can track Claude Cowork sessions and active users across different date ranges. The Analytics API goes deeper, reporting per-user Claude Cowork activity, skill and connector invocations, and daily, weekly, and monthly active users (DAU/WAU/MAU) alongside existing Chat and Claude Code figures. See which teams are adopting Claude Cowork, which workflows are catching on, and where to invest next.
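
As a minimal sketch of what DAU, WAU, and MAU measure, the snippet below counts distinct users over trailing windows. The (user, date) record shape, the sample data, and the 1, 7, and 30 day windows are assumptions; the Analytics API may define and return these figures differently.

```python
from datetime import date, timedelta

# Hypothetical per-user activity records, not real Analytics API output.
ACTIVITY = [
    ("u1", date(2026, 4, 9)),
    ("u1", date(2026, 4, 8)),
    ("u2", date(2026, 4, 5)),
    ("u3", date(2026, 3, 20)),
]


def active_users(activity: list, as_of: date, days: int) -> int:
    """Count distinct users seen in the trailing window that ends on as_of."""
    start = as_of - timedelta(days=days - 1)  # the window includes as_of itself
    return len({user for user, day in activity if start <= day <= as_of})


today = date(2026, 4, 9)
# Assumption: DAU, WAU, and MAU use trailing 1, 7, and 30 day windows.
dau, wau, mau = (active_users(ACTIVITY, today, n) for n in (1, 7, 30))
print(dau, wau, mau)  # 1 2 3
```

Because the count is over a set, a user who is active on several days in a window is counted once.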

Expanded OpenTelemetry support. Claude Cowork now emits events for tool and connector calls, files read or modified, skills used, and whether each AI-initiated action was approved manually or automatically. Events are compatible with standard SIEM pipelines like Splunk and Cribl, and a shared user account identifier lets you correlate OpenTelemetry events with Compliance API records. OpenTelemetry support is available on Team and Enterprise plans.
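
One way to picture the correlation is as a join on the shared identifier, sketched below for automatically approved actions. Every field name (account_id, action, approval, record_id) and every sample value is a hypothetical placeholder, not the real event or Compliance API schema.

```python
from collections import defaultdict

# Hypothetical field names and values; real schemas will differ.
OTEL_EVENTS = [
    {"account_id": "a1", "action": "file_modified", "approval": "auto"},
    {"account_id": "a2", "action": "connector_call", "approval": "manual"},
]
COMPLIANCE_RECORDS = [
    {"account_id": "a1", "record_id": "r1"},
    {"account_id": "a1", "record_id": "r2"},
    {"account_id": "a2", "record_id": "r3"},
]


def correlate_auto_approved(events: list, records: list) -> list:
    """Pair each auto-approved event with the record IDs for the same account."""
    # Index records once so each event needs only a dictionary lookup.
    by_account = defaultdict(list)
    for record in records:
        by_account[record["account_id"]].append(record["record_id"])
    return [
        (event["action"], by_account.get(event["account_id"], []))
        for event in events
        if event["approval"] == "auto"
    ]


print(correlate_auto_approved(OTEL_EVENTS, COMPLIANCE_RECORDS))
# [('file_modified', ['r1', 'r2'])]
```

In practice this kind of join would likely run inside the SIEM and be narrowed by a time window as well as by account.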

Zoom MCP connector. Claude Cowork integrates with the tools your teams already use. Today, Zoom is launching a connector that brings meeting content directly into Cowork. The connector delivers AI Companion meeting summaries and action items alongside transcripts and smart recordings, so teams can use their Zoom conversations to create agentic workflows in Cowork. Add Zoom from the connector directory in Claude's settings.

Per-tool connector controls. Admins can now restrict which actions are available within each MCP connector, for example by allowing read access while disabling write operations. Permissions apply org-wide and are configured from the admin console.
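
A read-but-not-write policy can be sketched as a per-connector table of enabled tools. The connector name, tool names, and is_allowed helper are hypothetical.

```python
# Hypothetical org-wide policy: connector name -> tool name -> enabled flag.
POLICY = {
    "issue-tracker": {
        "search_issues": True,   # read
        "get_issue": True,       # read
        "create_issue": False,   # write
        "update_issue": False,   # write
    },
}


def is_allowed(connector: str, tool: str) -> bool:
    """Check whether a tool is enabled for a connector."""
    return POLICY[connector][tool]


print(is_allowed("issue-tracker", "get_issue"))     # True
print(is_allowed("issue-tracker", "create_issue"))  # False
```

The check takes no user argument, which mirrors the fact that these permissions apply across the whole organization.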

How organizations use Claude Cowork

Zapier connected Cowork to its org database, Slack, and Jira to surface engineering bottlenecks, and got back a dashboard, team-by-team analyses, and a prioritized roadmap that Product and Design Ops then copied for themselves. Jamf turned a seven-facet performance review into a 45-minute guided self-evaluation, then built similar workflows for vendor reviews and incident response. Airtree, a venture firm, built a board prep workflow that pulls from a portfolio company's Drive, Slack updates, and competitor news, then cross-references them against the previous prep.

Getting started

Claude Cowork and Claude Code on Desktop are generally available today on all paid plans on macOS and Windows. Download the Claude desktop app at claude.com/download.

Admins deploying Claude across an organization can configure role-based access controls, group spend limits, and OpenTelemetry from the admin console. Claude Cowork usage data is available in the admin dashboard, and the Analytics API is documented here.

For a deployment walkthrough, join our April 16th webinar with PayPal.
