Claude Cowork and chat are now one Claude

You don’t have to choose where a task goes. Claude does more of the work.

  • Product: Claude apps, Claude Cowork
  • Date: September 16, 2026
  • Reading time: 4 min

Starting today, Claude Cowork and chat are merging into one Claude. Bring a quick question or hand over a report due at noon, and Claude takes it from there, even after you’ve closed your laptop. The change is rolling out on Pro, Max, and Ultra plans over the next few weeks, with more plans to follow.

What Claude makes doesn’t need its own place either. Claude Docs and Claude Slides are new today, and Claude Design now works inside your conversations too. Ask for a document, and you and Claude write it together. Ask for a presentation, and Claude drafts the slides. You can edit them directly, present straight from Claude, or download them as PowerPoint or PDF. Docs, Slides, and Design are all in beta on paid plans, and Enterprise admins choose when to turn them on. If you use Claude Design on its own, it keeps working as before.

We built Cowork as a separate place for bigger work, and Design for visual work. People used both and told us the frustrating part was deciding where a task belonged. Work they’d started in one also didn’t carry over to the other. So we stopped making you choose. Claude can now figure out what a task needs, which means everything Cowork and Design can do is available from any conversation, with the context, skills, and connectors you already have.

“I could have Claude pull up [my legal research database], and it would pull all the cases, read them, figure out which other cases I might need, download them, and store them in a folder for my personal review.”
Andrew Keller, Senior Economist

What it looks like

A weekly report is due at noon. Before you head out, you ask Claude what moved in the pipeline last week, then add: “Write it the way we always do, flag anything that slipped, and put the highlights in five slides for the leadership meeting.” If something’s unclear, Claude asks. You can check progress from your phone on the way to the office.

By the time you’re at your desk, the report is waiting as a doc with notes from your teammate, and the slides are ready to open, adjust, and download as PowerPoint. Both came out of the same conversation, so the slides already match the report. You fix a line yourself, leave a comment for Claude on a slide, and share the result. Schedule the task for every Monday, and Claude starts on the report without being asked.

Anything you make with Claude Design, Slides, or Docs lives at one shareable link you can open on your phone. You can select an element and move it, or tell Claude what you want changed.

You can choose how Claude checks in with you. By default, Claude asks before taking an action. If you’d rather it keep working and check in only when something needs a closer look, you can turn that option on. Either way, you keep the final say.

Getting started

If you mostly use chat, you don’t have to do anything differently. When you want to hand over something bigger, try the next report or deck you’d normally build yourself. If you’ve been working in Cowork, your chats, projects, artifacts, connectors, and skills are all still there. Open the app and pick up where you left off.

The unified experience is rolling out first to new and existing users on Pro, Max, and Ultra plans over the coming weeks, in the Claude app on web, desktop, and mobile. There’s nothing to turn on. Team and Free plans will follow soon, and Enterprise admins will hear from us at least 30 days before anything changes for their organizations.

Update, October 23: the unified experience is now generally available for Claude Enterprise.

Update, November 12: the unified experience is now generally available for Claude Team.

The full list of capabilities is in the Help Center. If you’ve been saving up a big messy project, now’s the time.
