Customize Cowork with plugins

We built Cowork to bring the power of Claude Code to everyone. Today, we're adding support for plugins, which let you bundle skills, connectors, slash commands, and sub-agents to turn Claude into a specialist for your role, team, and company.

With Cowork, you set the goal and Claude delivers finished, professional work. Plugins let you go further: tell Claude how you like work done, which tools and data to pull from, how to handle critical workflows, and which slash commands to expose, so your team gets better, more consistent outcomes.

Using Cowork with plugins

Plugins work for any use case, but they're especially powerful for tailoring Claude to specific job functions like sales, legal, and financial analysis.

A sales plugin, for example, could connect Claude to your CRM and knowledge base, teach it your sales process, and give you commands for everything from prospect research to call follow-ups. You define what goes in the plugin once, and Claude pulls from that context whenever it's relevant.
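To make "define it once" concrete, here's a minimal sketch of how a team might write down one such command, a call follow-up, as reusable text. The SlashCommand class, the command name, the steps, and the Markdown-with-front-matter output format are all assumptions for illustration, not a Cowork API.

```python
from dataclasses import dataclass


@dataclass
class SlashCommand:
    """Hypothetical model of one slash command in a sales plugin."""

    name: str
    description: str
    steps: list[str]

    def to_markdown(self) -> str:
        # Assumption: a command is stored as Markdown with a front-matter header.
        header = f"---\ndescription: {self.description}\n---"
        # Number the steps so the process is followed in a fixed order.
        body = "\n".join(f"{i}. {step}" for i, step in enumerate(self.steps, start=1))
        return f"{header}\n\n{body}\n"


# Hypothetical command capturing a team's follow-up process.
follow_up = SlashCommand(
    name="call-follow-up",
    description="Draft a follow-up after a sales call",
    steps=[
        "Look up the account in the CRM.",
        "Check the knowledge base for answers to questions raised on the call.",
        "Draft a follow-up email that matches our sales process.",
    ],
)

print(follow_up.to_markdown())
```

Because the steps live in the command rather than in each person's prompt, everyone who runs it starts from the same process.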

As your team builds and shares plugins, Claude becomes a cross-functional expert. The rich context you share gets baked into every relevant interaction, so leaders and admins can spend less time enforcing processes and more time improving them.

Plugin marketplace

To get you started, we're open-sourcing 11 plugins built and used by our own team:

  • Productivity — Manage tasks, calendars, daily workflows, and personal context
  • Enterprise search — Find information across your company's tools and docs
  • Plugin Create/Customize — Create and customize new plugins from scratch
  • Sales — Research prospects, prep deals, and follow your sales process
  • Finance — Analyze financials, build models, and track key metrics
  • Data — Query, visualize, and interpret datasets
  • Legal — Review documents, flag risks, and track compliance
  • Marketing — Draft content, plan campaigns, and manage launches
  • Customer support — Triage issues, draft responses, and surface solutions
  • Product management — Write specs, prioritize roadmaps, and track progress
  • Biology research — Search literature, analyze results, and plan experiments

Install these directly from Cowork, browse the full collection on our website, or upload your own plugin (which you can build with Plugin Create). The collection is also available on GitHub for developers. Every plugin component (skills, connectors, slash commands, and sub-agents) is file-based, so plugins are easy to build, edit, and share. Try using Claude to customize each plugin so it's just right for you and your team.
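To give a feel for what "file-based" can mean in practice, here's a rough sketch that writes one placeholder file per component type, plus a manifest, into a folder. The directory layout, file names, JSON fields, and the scaffold_plugin helper are assumptions for illustration; the open-source plugins on GitHub are the place to check the exact structure.

```python
import json
import tempfile
from pathlib import Path


def scaffold_plugin(root: Path, name: str) -> list[str]:
    """Hypothetical helper: write a skeleton plugin and list the files in it."""
    # Assumption: these paths and fields are illustrative, not a confirmed spec.
    files = {
        # Manifest identifying the plugin.
        ".claude-plugin/plugin.json": json.dumps({"name": name}, indent=2),
        # Connectors: left empty here, to be filled in with your own tools.
        ".mcp.json": json.dumps({"mcpServers": {}}, indent=2),
        # One placeholder skill, slash command, and sub-agent.
        "skills/sales-process/SKILL.md": "# Sales process\n\nDescribe each stage.",
        "commands/prospect-research.md": "Research the named prospect.",
        "agents/deal-prep.md": "You help prepare for upcoming deals.",
    }

    plugin_dir = root / name
    for relative_path, text in files.items():
        path = plugin_dir / relative_path
        path.parent.mkdir(parents=True, exist_ok=True)  # create subfolders as needed
        path.write_text(text + "\n", encoding="utf-8")

    # Report the files on disk, relative to the plugin folder.
    return sorted(
        p.relative_to(plugin_dir).as_posix()
        for p in plugin_dir.rglob("*")
        if p.is_file()
    )


# Use a temporary folder so the example leaves nothing behind.
with tempfile.TemporaryDirectory() as tmp:
    created = scaffold_plugin(Path(tmp), "my-sales-plugin")
    print("\n".join(created))
```

Since everything in a folder like this is plain text, it can be edited in any editor and tracked in version control.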

Getting started

Plugin support in Cowork is available today as a research preview for all paid Claude users. Start with a plugin from our open-source collection, customize it, or build something entirely new.

Plugins are currently saved locally on your machine. Better support for org-wide sharing and management, including private plugin marketplaces, is coming in the weeks ahead.
