Cowork and plugins for teams across the enterprise

Admins can now create private plugin marketplaces, with better control over plugins, connectors, and skills. We've also added new plugins and connectors across more departments.

  • Product: Claude Enterprise
  • Date: February 24, 2026
  • Reading time: 7 min

Today, we're introducing updates to Cowork and plugins that help enterprises tailor Claude to the way they work. Plugins turn Claude into specialized agents for every role and department. Now, you can build private marketplaces to distribute them across your organization.

This release also makes plugins easier to build and customize, gives admins more control over marketplaces and connectors, and adds new plugins and connectors across a wider range of job functions. Claude can now also orchestrate work across Excel and PowerPoint, handling tasks end-to-end and passing context between the two apps.

Silvern Capital is a fictional company. Most teams in the demo work in Cowork, while the legal team works in Thomson Reuters CoCounsel Legal, a purpose-built legal agent reimagined from the ground up using the Claude Agent SDK.

Upgrading the plugin experience

Today we're launching a suite of updates that make it easier to create, use, and manage plugins across your organization.

Admins can now set up plugins from starter templates or build them from scratch. Claude guides them through setup, asking questions to tailor skills, commands, and connectors (built on the Model Context Protocol, or MCP) to their company. All of this lives in a new unified menu called 'Customize,' which consolidates plugins, skills, and connectors so admins can see and manage everything in one place.

The connector experience has been overhauled too, with an improved directory, streamlined admin controls, and easier management of which connectors are bundled into plugins. Admins also get more control over which plugins their teams can access, through org-specific marketplaces, private GitHub repositories as plugin sources (in private beta), per-user provisioning, and auto-install.

On the user side, slash commands now launch with structured forms, so running a workflow like 'generate report' or 'dashboard' feels as intuitive as filling out a brief. And Cowork now features company branding throughout, including a redesigned home experience tailored to your organization.

Additionally, we're adding OpenTelemetry support, letting admins track usage, costs, and tool activity across their teams.

New connectors and plugins

Cowork handles complex tasks best when connected to the tools you already use. Connectors bring Claude closer to where your work lives, helping you move faster across tools without replacing the expertise or software you rely on.

New connectors from popular enterprise software providers are now available, including Google Workspace (Calendar, Drive, Gmail), Docusign, Apollo, Clay, Outreach, Similarweb, MSCI, LegalZoom, FactSet, WordPress, and Harvey. Companies like Slack by Salesforce, LSEG, S&P Global, Apollo, Common Room, and Tribe AI (see below) have also built plugins for joint customers to explore.

We're also expanding the library of pre-built plugin templates so more knowledge workers can find value in Cowork. Each was designed with practitioners in the relevant field, so workflows, terminology, and outputs reflect how that work actually gets done. New plugins include:

  • HR: Support people operations across the employee lifecycle, from drafting offer letters and building onboarding plans to writing performance reviews and running compensation analyses.
  • Design: Accelerate design workflows by generating critique frameworks, drafting UX copy, running accessibility audits, and structuring user research plans.
  • Engineering: Streamline day-to-day engineering workflows like writing standup summaries, coordinating incident response, building deploy checklists, and drafting postmortems.
  • Operations: Manage core business operations, including process documentation, vendor evaluations, change request tracking, and runbook creation.
  • Brand voice (by Tribe AI): Analyze your existing documents, marketing materials, and conversations to distill your brand's voice into clear, enforceable guidelines.
  • Financial analysis: Support the baseline workflows every finance analyst needs, from market and competitive research to financial modeling, PowerPoint template creation, and quality checking.
  • Investment banking: Accelerate deal workflows, including reviewing transaction documents, building comparable company analyses, and preparing pitch materials.
  • Equity research: Streamline research workflows like parsing earnings transcripts, updating financial models with new guidance, and drafting research notes.
  • Private equity: Support deal sourcing and diligence by reviewing large document sets, extracting standardized financial data, modeling scenarios, and scoring opportunities against investment criteria.
  • Wealth management: Help advisors analyze portfolios, identify drift and tax exposure, and generate rebalancing recommendations at scale.

Plugins are simple, portable collections of files that you own. They work across Cowork and anything built on the Claude Agent SDK, making it easy to create private plugin marketplaces across teams and with industry experts.
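Because a plugin is just files, a short script can scaffold one. The sketch here assumes a layout with a .claude-plugin/plugin.json manifest, Markdown commands, a SKILL.md per skill, and a .mcp.json file for connectors; treat those paths and fields as assumptions to check against the current plugin documentation. The plugin name, file contents, and scaffold_plugin helper are hypothetical.

```python
import json
import tempfile
from pathlib import Path


def scaffold_plugin(root, name, description):
    """Write a minimal plugin folder and return its file paths, sorted."""
    # Assumed layout: manifest, one command, one skill, connector config.
    files = {
        ".claude-plugin/plugin.json": json.dumps(
            {"name": name, "description": description}, indent=2
        ),
        "commands/standup.md": "Summarize yesterday's work as a standup update.\n",
        "skills/postmortem/SKILL.md": (
            "---\nname: postmortem\n"
            "description: Draft an incident postmortem.\n---\n"
            "Cover the timeline, impact, root cause, and follow-ups.\n"
        ),
        # No connectors bundled yet; MCP servers would be listed here.
        ".mcp.json": json.dumps({"mcpServers": {}}, indent=2),
    }
    plugin_dir = Path(root) / name
    for relative_path, content in files.items():
        path = plugin_dir / relative_path
        path.parent.mkdir(parents=True, exist_ok=True)
        path.write_text(content, encoding="utf-8")
    # List what is actually on disk, relative to the plugin folder.
    return sorted(
        p.relative_to(plugin_dir).as_posix()
        for p in plugin_dir.rglob("*") if p.is_file()
    )


with tempfile.TemporaryDirectory() as tmp:
    # "eng-workflows" is a hypothetical plugin name.
    for created in scaffold_plugin(tmp, "eng-workflows", "Engineering workflows"):
        print(created)
```

A folder like this can be versioned, reviewed, and shared like any other set of files, for example from a private GitHub repository.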

“Three waves have reshaped professional work: productivity tools, cloud and search, and now agentic AI. PwC is partnering with Anthropic to bring enterprise-grade agents into the office of the CFO, making finance teams an even more strategic and valuable function by giving every team member the tools to do more ambitious work, make better decisions, and grow the business in ways that weren't possible before.” - Sanjay Subramanian, Anthropic Alliance Leader, PwC

“For two years, the market has been hyping us up about AI agents like they would be digital employees that work around the clock on a specific, discrete workflow. What Anthropic built is so much better.” - Mark Hines, COO, Blank Metal

Working across apps

Claude can now also handle multi-step tasks end-to-end across Excel and PowerPoint. It passes context from one Office add-in to the other, so you can assign it larger projects, like running an analysis in Excel and turning it into a presentation in PowerPoint. This is an early research preview that points toward Claude working across apps just like we do.

Getting started

All user experience updates for plugins are available to all Cowork users. Team and Enterprise admins can access company branding, provisioning, and MCP controls.

Claude working across Excel and PowerPoint is now available in research preview for all paid plans on Mac and Windows. Download the Claude in Excel and Claude in PowerPoint add-ins to get started.

To learn more about Cowork and plugins for financial services, see our companion blog post.
