Cowork and plugins for finance

New plugins built for how finance actually works, plus cross-app workflows that move with you from Excel to PowerPoint to final deliverable.

Today we’re announcing updates to Cowork, including new plugins, so teams across the enterprise can mold Claude to how they want to work. As part of this release, we’re building on recent updates to expand what Claude can do for financial services.

Claude now works across Excel and PowerPoint, carrying context between apps to complete multi-step finance tasks end to end. We’re also introducing five new finance plugins, new MCP connectors for FactSet and MSCI, and partner-created plugins from LSEG and S&P Global.

For finance professionals, this means an end-to-end workflow, from researching across market data providers to updating a model and building the deck, can now happen in a single session, without switching tools or losing context along the way.

From data to deliverable

Finance work lives in many different places. A deal memo pulls from a model, a model pulls from data, and data feeds back into a presentation. Claude can now move between Excel and PowerPoint without losing context, retrieving data, updating models, and building deliverables as a single continuous task.

An equity analyst can ask Claude to analyze earnings, update a financial model, and build a summary slide, all without switching tools. When inputs change, Claude automatically updates the rest of the workflow.
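
To make that chain of dependencies concrete, here is a minimal sketch in which the slide is derived from the model and the model from the inputs, so one revised assumption flows through to the deliverable. It illustrates the idea rather than how Claude works internally, and every name and figure in it is hypothetical.

```python
from dataclasses import dataclass, replace


# Hypothetical inputs; all figures are made up for illustration ($ millions).
@dataclass(frozen=True)
class Inputs:
    revenue: float
    growth: float
    operating_margin: float


def update_model(inputs: Inputs) -> dict:
    """Hypothetical one-year model: project revenue and operating income."""
    revenue = inputs.revenue * (1 + inputs.growth)
    return {"revenue": revenue, "operating_income": revenue * inputs.operating_margin}


def build_slide(model: dict) -> str:
    """Hypothetical slide text, derived only from the model's outputs."""
    return (
        f"Revenue ${model['revenue']:,.0f}M, "
        f"operating income ${model['operating_income']:,.0f}M"
    )


base = Inputs(revenue=1000.0, growth=0.10, operating_margin=0.20)
revised = replace(base, growth=0.15)  # new guidance changes a single input

print(build_slide(update_model(base)))     # Revenue $1,100M, operating income $220M
print(build_slide(update_model(revised)))  # Revenue $1,150M, operating income $230M
```

Because the slide text is computed from the model rather than typed in by hand, rerunning the chain keeps the two consistent.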

Claude working across Excel and PowerPoint is now available in research preview for all paid plans on Mac and Windows.

New finance plugins

We’re introducing five new Anthropic-built plugins and several plugins built by partners. Each brings the domain expertise, expected output quality, and workflow patterns that reflect how its finance function actually operates.

The five Anthropic-developed plugins are all available now in our public repository.

  • First, the financial analysis plugin supports the baseline workflows all finance analysts need: market and competitive research, financial modeling, and PowerPoint template creation and quality checking.

Additional plugins support workflows specific to key finance functions:

  • Investment banking helps bankers with deal workflows: reviewing transaction documents, building comparable company analyses, and preparing pitch materials.
  • Equity research accelerates research workflows: parsing earnings transcripts, updating financial models with new guidance, and drafting research notes.
  • Private equity is built for deal sourcing and diligence. Claude can review large document sets, extract standardized financial data, model scenarios, and score opportunities against investment criteria.
  • Wealth management helps advisors analyze portfolios, identify drift and tax exposure, and generate rebalancing recommendations at scale.
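
As an example of the arithmetic behind one of these workflows, here is a minimal sketch of the drift check and rebalancing step in wealth management. It assumes a simple threshold rule (rebalance fully to target once any asset class drifts past a band) and ignores taxes and trading costs. The function names, holdings, targets, and band are hypothetical, not the plugin’s own logic.

```python
def drift(holdings: dict, targets: dict) -> dict:
    """Hypothetical helper: current weight minus target weight per asset class."""
    total = sum(holdings.values())
    return {k: holdings[k] / total - targets[k] for k in targets}


def rebalance(holdings: dict, targets: dict, band: float) -> dict:
    """Hypothetical helper: dollar trades back to target (positive = buy).

    Returns no trades while every asset class stays within the band.
    """
    if all(abs(d) <= band for d in drift(holdings, targets).values()):
        return {}
    total = sum(holdings.values())
    return {k: round(targets[k] * total - holdings[k], 2) for k in targets}


# Assumed example portfolio and a 5-percentage-point band (illustrative only).
holdings = {"equities": 70_000.0, "bonds": 25_000.0, "cash": 5_000.0}
targets = {"equities": 0.60, "bonds": 0.35, "cash": 0.05}

trades = rebalance(holdings, targets, band=0.05)
print(trades)
```

Here equities sit 10 points above target and bonds 10 points below, so the rule sells $10,000 of equities and buys $10,000 of bonds.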

Beyond these five plugins, finance professionals also rely on proprietary data and specialized platforms that no general-purpose plugin can replicate. Our partners have built their own connectors and plugins that bring institutional data directly into Claude’s context, so user workflows are grounded in the exact sources their teams already trust.

Partner-led connectors and plugins

In addition to the financial MCP connectors we already support, two new connectors give Claude direct access to institutional data platforms.

  • The FactSet connector brings real-time market data, fundamental analysis, earnings estimates, and research insights into Claude, supporting financial analysis and investment research workflows with trusted, institutional-quality data.
  • The MSCI connector brings MSCI’s trusted, proprietary index data into Claude, so users can quickly gain insights into index performance, exposures, constituents, and methodologies.

Several partners are also launching their own plugins, which can be found in the same financial services plugins repository mentioned above.

  • The S&P Global plugin brings Capital IQ Pro into Claude’s context. Skills include company tear sheets, industry transaction summaries, and earnings call previews.
  • The LSEG plugin gives financial professionals direct access to LSEG’s market data and analytics from within Claude. Build DCF models with live yield curves, draft morning notes with real-time news, rebalance portfolios with current cross-asset pricing, and analyze deals with actual financing economics. Available for users with active LSEG data entitlements.
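
To show why a live yield curve matters for a DCF, here is a minimal sketch that discounts each year’s cash flow at that year’s spot rate plus a flat risk premium, with a Gordon growth terminal value. That discounting convention is an assumption for illustration, and the rates and cash flows are made-up placeholders rather than LSEG data or the plugin’s method.

```python
def dcf_value(cash_flows: list, spot_rates: list, premium: float, growth: float) -> float:
    """Hypothetical DCF: cash_flows[i] and spot_rates[i] are for year i + 1."""
    rates = [s + premium for s in spot_rates]  # assumed: flat premium over the curve
    if rates[-1] <= growth:
        raise ValueError("final discount rate must exceed terminal growth")

    # Present value of the explicit forecast, one spot rate per maturity.
    pv = sum(
        cf / (1 + r) ** year
        for year, (cf, r) in enumerate(zip(cash_flows, rates), start=1)
    )

    # Gordon growth terminal value at the final year, discounted back to today.
    terminal = cash_flows[-1] * (1 + growth) / (rates[-1] - growth)
    return pv + terminal / (1 + rates[-1]) ** len(cash_flows)


# Placeholder inputs (illustrative only, not market data).
fcf = [100.0, 110.0, 120.0]
curve = [0.040, 0.041, 0.042]

base_value = dcf_value(fcf, curve, premium=0.05, growth=0.02)
shifted_value = dcf_value(fcf, [s + 0.01 for s in curve], premium=0.05, growth=0.02)
print(f"base: {base_value:,.1f}, curve +100 bp: {shifted_value:,.1f}")
```

Shifting the curve up lowers the valuation, mostly through the terminal value, so a stale curve can move the result noticeably.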

Getting started

All Anthropic-developed plugins (financial analysis, investment banking, equity research, private equity, and wealth management) are available today in our public finance plugin repository, as are the partner-developed plugins from LSEG and S&P Global. You can install them directly or use them as a starting point to customize for your firm’s specific workflows, terminology, and needs.

To connect Claude to FactSet, MSCI, or your other enterprise data sources, visit the connector directory in Claude’s settings. From there, admins can authorize connections and bundle them into plugins for their teams.

To get started with Claude working across Excel and PowerPoint, download the Claude in Excel and Claude in PowerPoint add-ins. For a broader look at Cowork and plugin updates across every function, see the companion blog post.
