Claude Cowork is coming to mobile and web

Your work goes everywhere with you, and keeps going without you.

  • Product: Claude Cowork
  • Date: July 7, 2026
  • Reading time: 4 min

Claude Cowork is coming to mobile and web, so your sessions and files go where you go, on any device. Beta access rolls out over the next several weeks, starting with Max users, with more plans to follow.

The work around the work

Cowork is where you hand Claude a task, and it works across your files, calendar, email, messaging app, the web, and the other tools you connect until the job is done.

AI agents made their name writing code. But when we looked at how people use Claude Cowork, more than 90% of usage wasn’t software development. Most of it was everyday knowledge work, and the largest categories were business operations and content creation: reconciling the quarter’s spend and drafting the variance memo, turning a folder of contracts into a renewals tracker with the risks flagged, building tomorrow’s client deck from call transcripts and pipeline data. Together, those two categories make up roughly half of all usage. It’s the work around the work: rarely in anyone’s job description, but a large share of everyone’s week.

What changes today

Everyone asks AI for answers. Handing it the work is different, and people keep giving Claude bigger jobs. Work like that doesn’t fit in one sitting. It accumulates overnight, between meetings, on the train. Until today, Cowork lived on your laptop, so the work stopped when you stepped away. Now it doesn’t. Three things change:

Your work follows you. Start a task at your desk, check on it from your phone, and pick up the finished output anywhere.

Work continues in the background. Close the laptop and head to your meeting; Claude keeps going. Scheduled tasks now run with no device online. Set Monday’s client prep for 6 am: Claude works through the email threads, transcripts, and recent news, builds the briefing doc, and leaves the follow-up email drafted but unsent. Review it over coffee.

The decisions still come to you. When Claude reaches a call only you can make, it asks, and the question reaches your phone. You can redirect a draft mid-meeting, and Claude keeps going on the right path. Nothing ships until you’ve reviewed and approved it.
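
One way to picture how these three changes fit together is a session that advances on its own, pauses when it needs a decision, and holds its output until you approve it. Here is a minimal sketch of that pattern, assuming the session's progress is kept off your device. Every name in it (Step, Session, run, answer, approve) and the sample question are hypothetical; this is not the Cowork API or how Cowork is built.

```python
# Hypothetical model for illustration only; not the Cowork API or implementation.
from dataclasses import dataclass, field
from typing import Optional


@dataclass
class Step:
    name: str
    question: Optional[str] = None  # set when only the user can decide


@dataclass
class Session:
    # Assumption: this state lives off-device, so any device can resume it.
    steps: list
    done: list = field(default_factory=list)
    answers: dict = field(default_factory=dict)
    approved: bool = False

    def run(self) -> str:
        """Advance as far as possible without the user, then report status."""
        while len(self.done) < len(self.steps):
            step = self.steps[len(self.done)]
            if step.question and step.name not in self.answers:
                return "waiting: " + step.question  # pause for a decision
            self.done.append(step.name)
        return "shipped" if self.approved else "drafted, awaiting review"

    def answer(self, step_name: str, reply: str) -> None:
        """Record the user's decision so the paused step can proceed."""
        self.answers[step_name] = reply

    def approve(self) -> None:
        """Approve the output; refuse if steps are still unfinished."""
        if len(self.done) < len(self.steps):
            raise RuntimeError("nothing to approve yet")
        self.approved = True


session = Session([
    Step("read email threads"),
    Step("build briefing doc", question="Lead with pricing or timeline?"),
    Step("draft follow-up email"),
])

first = session.run()    # stops at the question
session.answer("build briefing doc", "timeline")
second = session.run()   # finishes the steps but sends nothing
session.approve()
third = session.run()    # released only after approval

print(first)   # waiting: Lead with pricing or timeline?
print(second)  # drafted, awaiting review
print(third)   # shipped
```

In this sketch, answering a question and approving the output are separate actions: a reply lets the work continue, but only approval releases it.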

“I built a dashboard to track my clients while traveling. I started on my laptop and picked the session up on my phone while waiting for my bag to come out. It just held the thread.” - Armmand Hosseini, Customer Success, Ramp

Desktop remains the place for deep work and the full Cowork experience: there, Claude can also use your local files and browser. Users who couldn’t install a desktop app can now use Cowork on web and mobile.

Two more changes you’ll notice: on web and desktop, chat and Cowork now share one home, and your projects and artifacts live together across both. Delegating is now as easy as asking.

Getting started

On the web, start a Cowork session from the home screen at claude.ai. On mobile, open Cowork from the sidebar of the Claude app for iOS and Android. For the full experience, download the Claude desktop app. For what’s available on each surface, see the Help Center.

Start with something already on your plate: point Claude at the folder, the thread, or the half-finished deck, and describe what done looks like. To mark the launch, we’re extending doubled Cowork usage limits through August 5, so there’s plenty of room to try bigger tasks.
