Claude can now create and edit files

Describe what you need and get back ready-to-use spreadsheets, documents, presentations, and PDFs instead of just text responses.

  • Product: Claude apps, Claude Enterprise
  • Date: September 9, 2025
  • Reading time: 4 min

Editor's note: Mentions of Max in this post from before October 30, 2026 include what are now the Max and Ultra plans.

Update: Now generally available for paid plans with network and egress controls (October 21, 2025).

Claude can now create and edit Excel spreadsheets, documents, PowerPoint slide decks, and PDFs directly in Claude.ai and the desktop app. This transforms how you work with Claude: instead of receiving only text responses or in-app artifacts, you can describe what you need, upload relevant data, and get ready-to-use files in return.

File creation is now available as a preview for Max, Team, and Enterprise plan users. Pro users will get access in the coming weeks.

What you can do

Claude creates actual files from your instructions, whether it is working from uploaded data, researching information, or building from scratch. Here are just a few examples:

  • Turn data into insights: Give Claude raw data and get back polished outputs with cleaned data, statistical analysis, charts, and written insights explaining what matters.
  • Build spreadsheets: Describe what you need, such as a financial model with scenario analysis, a project tracker with an automated dashboard, or a budget template with variance calculations. Claude builds it with working formulas and multiple sheets.
  • Work across formats: Upload a PDF report and get PowerPoint slides. Share meeting notes and get a formatted document. Upload invoices and get organized spreadsheets with calculations. Claude handles the tedious work and presents the information in the format you need.
[Image: three prompts with the resulting Excel, document, and PDF files]
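
To make "working formulas" concrete, here is a minimal sketch of a budget template whose variance cells are formulas rather than precomputed numbers. It is an illustration, not the code Claude runs: the column layout, the function names (`budget_rows`, `to_csv`), and the figures are all hypothetical, and it writes CSV instead of a multi-sheet Excel file so that it needs only the Python standard library.

```python
import csv
import io


def budget_rows(items):
    """Hypothetical helper: build header, line-item, and total rows.

    `items` is a non-empty list of (category, budget, actual) tuples.
    """
    rows = [["Category", "Budget", "Actual", "Variance", "Variance %"]]

    def variance_cells(r):
        # Variance = Actual - Budget; the IF avoids dividing by a zero budget.
        return [f"=C{r}-B{r}", f'=IF(B{r}=0,"",D{r}/B{r}*100)']

    # Spreadsheet row 1 is the header, so line items start at row 2.
    for r, (category, budget, actual) in enumerate(items, start=2):
        rows.append([category, budget, actual, *variance_cells(r)])

    last = len(items) + 1  # spreadsheet row of the final line item
    rows.append(["Total", f"=SUM(B2:B{last})", f"=SUM(C2:C{last})",
                 *variance_cells(last + 1)])
    return rows


def to_csv(rows):
    """Hypothetical helper: serialize rows to CSV text."""
    buffer = io.StringIO()
    csv.writer(buffer).writerows(rows)
    return buffer.getvalue()


# Made-up figures, for illustration only.
sheet = budget_rows([("Travel", 5000, 5600), ("Software", 3000, 2750)])
print(to_csv(sheet))
```

Because the variance and total cells refer to other cells, a spreadsheet app that evaluates them as formulas will recalculate them when a budget or actual value changes.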

Whether you need a customer segmentation analysis, a sales forecast, or a budget tracker, Claude handles the technical work and produces the files. File creation turns projects that normally require programming expertise, statistical knowledge, and hours of effort into minutes of conversation.
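
As a rough picture of the statistical work behind a request like a sales forecast, the sketch below fits a straight-line trend by ordinary least squares and extends it forward. The choice of a linear trend is an assumption made for brevity, not a description of the method Claude would pick; the name `linear_forecast` and the sales figures are hypothetical.

```python
def linear_forecast(sales, periods_ahead):
    """Hypothetical helper: fit y = intercept + slope * x, then extrapolate.

    Assumes one value per evenly spaced period, indexed 0, 1, 2, ...
    """
    n = len(sales)
    if n < 2:
        raise ValueError("need at least two periods to fit a trend")

    mean_x = (n - 1) / 2
    mean_y = sum(sales) / n
    # Least-squares slope: co-variation of x and y over the variation of x.
    sxy = sum((x - mean_x) * (y - mean_y) for x, y in enumerate(sales))
    sxx = sum((x - mean_x) ** 2 for x in range(n))
    slope = sxy / sxx
    intercept = mean_y - slope * mean_x

    # Evaluate the fitted line at the periods after the last observation.
    return [intercept + slope * x for x in range(n, n + periods_ahead)]


# Made-up monthly sales that grow by 10 each period.
forecast = linear_forecast([100, 110, 120, 130], periods_ahead=2)
print(forecast)  # [140.0, 150.0]
```

A straight line ignores seasonality, so context you supply in chat (such as a holiday spike) would likely change which model is appropriate.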

How it works: Claude’s computer

Over the past year we've seen Claude move from answering questions to completing entire projects, and now we're making that power more accessible. We've given Claude access to a private computer environment where it can write code and run programs to produce the files and analyses you need.
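
The internals of that environment are not described here, but the general pattern (write a program, run it, hand back whatever files it produces) can be sketched in a few lines. Everything below is an assumption for illustration: the function `run_and_collect`, the `task.py` and `outputs` names, and the timeout are hypothetical, and a temporary directory stands in for the private environment.

```python
import subprocess
import sys
import tempfile
from pathlib import Path


def run_and_collect(script, timeout_s=30):
    """Hypothetical helper: run `script` and return {filename: bytes}."""
    with tempfile.TemporaryDirectory() as workdir:
        work = Path(workdir)
        outputs = work / "outputs"  # assumed location for deliverables
        outputs.mkdir()
        (work / "task.py").write_text(script, encoding="utf-8")

        # Run in a separate process; check=True raises if the script fails.
        subprocess.run(
            [sys.executable, "task.py"],
            cwd=work,
            check=True,
            capture_output=True,
            timeout=timeout_s,
        )

        # Read the files before the temporary directory is deleted.
        return {p.name: p.read_bytes() for p in outputs.iterdir() if p.is_file()}


# Stand-in for code written in response to a request.
generated = """
from pathlib import Path
Path("outputs/report.txt").write_text(f"total={sum([1, 2, 3])}")
"""

files = run_and_collect(generated)
print(files)  # {'report.txt': b'total=6'}
```

A temporary directory only keeps files tidy; it is not a security boundary, so a real system would need much stronger isolation than this sketch provides.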

This environment transforms Claude from an advisor into an active collaborator. You bring the context and strategy; Claude handles the technical implementation behind the scenes. It also shows where we’re headed: making sophisticated, multi-step work accessible through conversation. As these capabilities expand, the gap between idea and execution will keep shrinking.

Getting started

To start creating files:

  1. Enable "Upgraded file creation and analysis" under Settings > Features > Experimental
  2. Upload relevant files or describe what you need
  3. Guide Claude through the work via chat
  4. Download your completed files or save them directly to Google Drive
[Image: the toggle that turns the feature on]

Start with straightforward tasks like data cleaning or simple reports, then work up to complex projects like financial models once you're comfortable with how Claude handles files.
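
For a sense of what a small data-cleaning task involves, here is a minimal sketch, assuming a CSV with hypothetical `order_id`, `region`, and `amount` columns. The cleaning rules, the name `clean_orders`, and the sample rows are illustrative assumptions, not the steps Claude would necessarily take.

```python
import csv
import io
import statistics


def clean_orders(raw_csv):
    """Hypothetical helper: return (kept_rows, rejected_rows)."""
    kept, rejected, seen_ids = [], [], set()
    for record in csv.DictReader(io.StringIO(raw_csv)):
        order_id = record["order_id"].strip()
        if order_id in seen_ids:
            rejected.append((order_id, "duplicate"))
            continue
        try:
            amount = float(record["amount"])
        except (TypeError, ValueError):  # missing or non-numeric value
            rejected.append((order_id, "bad amount"))
            continue
        seen_ids.add(order_id)
        # Normalize spacing and capitalization so regions group together.
        region = record["region"].strip().title()
        kept.append({"order_id": order_id, "region": region, "amount": amount})
    return kept, rejected


# Made-up input with a duplicate row, a bad value, and inconsistent labels.
raw = """order_id,region,amount
1, north ,120
2,South,80
2,South,80
3,south,n/a
4,NORTH,100
"""

kept, rejected = clean_orders(raw)
print(rejected)  # [('2', 'duplicate'), ('3', 'bad amount')]
print(statistics.mean(row["amount"] for row in kept))  # 100.0
```

Returning the rejected rows alongside the kept ones makes the result easy to check, which is one reason a task like this is a good place to begin.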

This feature gives Claude internet access to create and analyze files, which may put your data at risk. Monitor chats closely when using it.
