Build live dashboards and animate explainers with Claude 

Claude Dashboards and Claude Motion are now in beta. Docs, Slides, and Design are out of beta and on every Claude plan, including Free.

  • Product: Claude apps, Claude Design, Claude Cowork, Claude Code
  • Date: October 8, 2026
  • Reading time: 6 min

Starting today, Claude can turn your data into a dashboard that stays current, and your ideas into an animated explainer for your next presentation. Claude Dashboards connects to a data platform like BigQuery, Databricks or Snowflake, or a CRM tool like Salesforce, and is in beta on paid plans. Claude Motion is in beta on Team and Enterprise. Claude Docs, Slides, and Design are out of beta and available on every plan, including Free.

Asking questions about company data usually means filing a ticket or writing SQL, and ideas that would land better in motion usually end up as another static slide. So people wait, or go without. Claude could already help with parts of this work. Now you can ask for the dashboard or the animation itself, and see how Claude made it. Each chart shows the query behind it, and each animation is built as code you can edit. Claude makes the first version, and you decide what gets shared.

Claude Dashboards: ask quick questions of your company’s data

Connect your company’s data platform, such as Amazon Redshift, BigQuery, ClickHouse, Databricks, or Snowflake, and ask a question in plain language. Claude pulls answers from your data, builds the dashboard, and keeps it current as the data changes. It works with your other connectors too. For example, you can ask for a dashboard of your Salesforce opportunities.

Dashboards work well for quick, exploratory questions, like how this week’s signups compare with last month’s. Click any number to see the query behind it, or ask Claude to explain it. Each chart shows when its data was last refreshed.
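
To make “the query behind a number” concrete, here’s a minimal sketch of the idea, not how Claude Dashboards is built. It assumes a hypothetical `signups` table with one ISO date per row, uses SQLite as a stand-in for your data platform, and treats “this week” as the last seven days. The `Tile` class, the SQL, and the sample rows are all made up for illustration.

```python
import sqlite3
from dataclasses import dataclass
from datetime import datetime, timezone
from typing import Optional

# Assumption: a hypothetical table signups(signup_date) holding ISO dates.
# Average signups per day over the half-open range [start_day, end_day).
DAILY_AVG_SQL = """
SELECT COUNT(*) * 1.0 / (julianday(:end_day) - julianday(:start_day))
FROM signups
WHERE signup_date >= :start_day AND signup_date < :end_day
"""


@dataclass
class Tile:
    """Hypothetical dashboard number that keeps its query and refresh time."""
    title: str
    query: str
    params: dict
    value: Optional[float] = None
    refreshed_at: Optional[datetime] = None

    def refresh(self, conn: sqlite3.Connection) -> None:
        # Re-run the stored query and record when the value was fetched.
        (self.value,) = conn.execute(self.query, self.params).fetchone()
        self.refreshed_at = datetime.now(timezone.utc)


# Placeholder rows: 2 signups a day in September, 3 a day on October 1-7.
conn = sqlite3.connect(":memory:")
conn.execute("CREATE TABLE signups (signup_date TEXT)")
rows = [(f"2026-09-{day:02d}",) for day in range(1, 31)] * 2
rows += [(f"2026-10-{day:02d}",) for day in range(1, 8)] * 3
conn.executemany("INSERT INTO signups VALUES (?)", rows)

this_week = Tile("This week", DAILY_AVG_SQL,
                 {"start_day": "2026-10-01", "end_day": "2026-10-08"})
last_month = Tile("Last month", DAILY_AVG_SQL,
                  {"start_day": "2026-09-01", "end_day": "2026-10-01"})

for tile in (this_week, last_month):
    tile.refresh(conn)
    print(f"{tile.title}: {tile.value:.1f} signups/day")
# This week: 3.0 signups/day
# Last month: 2.0 signups/day
```

The sketch compares daily averages because a week and a month cover different numbers of days. That kind of choice is what you can check when the query stays attached to the number.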

Claude builds a bike share dashboard from a year of ride data, with trip totals and charts of rides per day and by hour.

Dashboards work alongside your BI and analytics tools. When a question needs deeper analysis, send the dashboard from Claude straight to Amplitude, Grafana, Hex, Mixpanel, Omni, Perplexity, PostHog, or Sigma and continue from there. Databricks Genie, Looker, monday.com, and Tableau are coming soon.

Claude Motion: explain your ideas with animation

Ask Claude to turn a quarterly report into a 30-second explainer for an all-hands, add motion to a chart in a board deck, or make a product walkthrough for customer onboarding. Claude builds an animation from your prompt, and it plays like a short video. You can adjust it in the editor or ask Claude to change it, then download it as an MP4 file.

Typing “/motion” in the Claude message box brings up the Motion option.

Claude Motion is built for explaining your own work. Claude writes code that animates your text, charts, shapes, and images, so you can change any word, number, or timing. It doesn’t use a video generation model, so there’s no generated footage and no AI-generated people. When you want to take an animation further, open it in Adobe, Descript, HeyGen, Higgsfield, invideo, Luma AI, or Runway. Canva and Captions are coming soon.
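
Here’s a minimal sketch of why an animation written as code stays editable. It isn’t the code Claude Motion produces: the `Bar` class, the SVG output, the 30 frames per second, the smoothstep easing, and the sample values are all assumptions for illustration. Each frame is computed from a label, a number, and a timing, so changing any of them changes the animation.

```python
from dataclasses import dataclass
from xml.sax.saxutils import escape

FPS = 30          # assumed frame rate
MAX_WIDTH = 400   # assumed width of the longest bar, in pixels


@dataclass
class Bar:
    """Hypothetical animated bar: a word, a number, and its timing in seconds."""
    label: str
    value: float
    start: float
    duration: float


def progress(bar: Bar, t: float) -> float:
    """How far the bar has grown at time t, from 0 to 1, with smoothstep easing."""
    x = min(max((t - bar.start) / bar.duration, 0.0), 1.0)
    return x * x * (3 - 2 * x)


def render_frame(bars: list, t: float) -> str:
    """Draw every bar at time t as one standalone SVG image."""
    top = max(bar.value for bar in bars)
    parts = [f'<svg xmlns="http://www.w3.org/2000/svg" '
             f'width="{MAX_WIDTH + 100}" height="{40 * len(bars)}">']
    for row, bar in enumerate(bars):
        # Final width is proportional to the value; progress scales it over time.
        width = MAX_WIDTH * (bar.value / top) * progress(bar, t)
        y = 40 * row
        parts.append(f'<text x="0" y="{y + 22}">{escape(bar.label)}</text>')
        parts.append(f'<rect x="80" y="{y + 5}" width="{width:.1f}" height="24"/>')
    parts.append("</svg>")
    return "".join(parts)


# Placeholder values: edit a label, value, start, or duration and re-render.
bars = [Bar("Q1", 80, start=0.0, duration=1.0),
        Bar("Q2", 120, start=0.5, duration=1.0)]

length = max(bar.start + bar.duration for bar in bars)
frames = [render_frame(bars, i / FPS) for i in range(round(length * FPS) + 1)]
print(len(frames))  # 46
```

Encoding the frames as a video file would be a separate step, left out of the sketch.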

Docs, Slides, and Design are ready for everyday work

Since we introduced Docs, Slides, and Design in every Claude conversation, people have made more than 45 million docs, decks, and designs in Claude. Most of what we’ve shipped since then came from your feedback, and it makes all three easier to use every day. So we’re taking the beta label off.

  • Ready for enterprise. Artifacts now support customer-managed encryption keys (CMEK), and admins choose which artifact templates their organization uses.
  • Edit with your team. Your team and Claude can work on the same doc, deck, design, or dashboard.
  • Share beyond your team. Share slides, designs, dashboards, and animations with people outside your organization, or with anyone who has the link, if your admin allows it.
  • Exports that keep your formatting. PowerPoint and PDF downloads look like what you made in the editor, and decks go straight to Google Slides as editable files.
  • Edit on your phone. Change a doc, deck, or design in the Claude mobile app.

Claude Design has moved into Claude

Claude Design started at its own URL, claude.ai/design. Since September 16, Design has also worked inside every Claude conversation, where it can use your context, files, and connectors. Running two versions slows down fixes for both, so we’re folding the standalone site into Claude. The standalone version stays at claude.ai/design until December 14, so you have time to move over.

  • Migrate your design systems today. On the Artifacts page in Claude, click “Migrate team design systems.” One migration brings over every design system in your organization, and the originals stay unchanged in the standalone version until it closes.
  • Your projects need nothing from you yet. They keep working in the standalone version until it closes.
  • Save your chats and comments. Chats with Claude and comments on your projects stay in the standalone version and won’t be available after it closes. Public links to standalone projects stop working then too.

Read the migration guide for more information.

Getting started

Open Claude and ask for what you need, like “Build a dashboard of this quarter’s revenue by region,” “Animate how our pricing plans compare for the sales kickoff,” or “Turn these notes into a deck for Monday.” Start with the dashboard you’d otherwise wait for, or the report that needs more than a slide.

For Enterprise admins: Dashboards and Motion are off by default, and you can turn them on in Organization settings > Artifacts. Docs, Slides, and Design will be on by default starting October 15, or you can turn them on today.
