Deploying AI from pilot to production

In this guide, written with Accenture, we share seven considerations for taking enterprise AI from pilot to production, and the decisions leadership needs to make to get there.

  • Category: Perspectives
  • Product: Claude Enterprise
  • Date: September 14, 2026
  • Reading time: 3 min

A successful AI pilot doesn’t guarantee a successful rollout to the rest of the organization. According to Accenture’s Pulse of Change report (July 2026), only 23% of C-suite leaders report having achieved sustained, enterprise-wide impact from their AI initiatives.

Pilots are designed for success. Teams are handpicked, often for enthusiasm and capability, and work on a defined scope with clear timelines. Budgets are often protected and insulated from normal organizational dynamics. As a result, pilots don’t represent the conditions under which AI programs run in production.

Accenture’s September 2026 Tokenomics research found that 42% of organizations rely on shared IT and finance accountability, with no single owner responsible for AI costs and outcomes. Without that owner, it becomes difficult to measure success, make tradeoffs, and maintain accountability as an AI program scales.

To help CIOs and technical leaders move AI programs from pilot into production, we worked with Accenture on a practical blueprint. It draws on what we’ve observed in enterprise deployments built on Claude and what Accenture has seen in the implementations it has guided across industries and geographies.

In this guide, we share:

  • Seven considerations to settle in chronological order: before the pilot begins, during the pilot, and in production
  • At the end of each consideration, “work out” questions for the cross-functional team, plus the ownership decisions a CIO or business leader must make before the program advances
  • A four-part definition of the job the AI will do (user, task, output, and a measurable quality threshold), and a lightweight total cost of ownership model to build before the pilot
  • A four-tier oversight model (automated, sampled, reviewed, and advisory) that matches human review to the risk of each output, with example tasks and a review cadence for each tier
  • A transition blueprint laying out what to decide, when to decide it, and who needs to own each decision
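To make two of these items concrete, here is a minimal sketch of how a team might record the four-part job definition and route outputs to an oversight tier. Only the four fields and the four tier names come from the list above. Everything else is an assumption for illustration rather than the guide’s method: the class and function names, treating the quality threshold as a pass rate, the 0 to 1 risk score and its cutoffs, the ordering of tiers from lowest to highest risk, and the example job.

```python
from dataclasses import dataclass
from enum import Enum


class Tier(Enum):
    """The four oversight tiers. Ordering by increasing risk is an assumption."""
    AUTOMATED = "automated"
    SAMPLED = "sampled"
    REVIEWED = "reviewed"
    ADVISORY = "advisory"


@dataclass(frozen=True)
class JobDefinition:
    """Hypothetical record of the four-part job definition."""
    user: str
    task: str
    output: str
    quality_threshold: float  # assumption: minimum pass rate, from 0 to 1

    def meets_threshold(self, passed: int, total: int) -> bool:
        """Return True if the evaluated pass rate reaches the threshold."""
        if total <= 0:
            raise ValueError("need at least one evaluated output")
        return passed / total >= self.quality_threshold


def tier_for_risk(risk: float) -> Tier:
    """Map a hypothetical 0-1 risk score to a tier using placeholder cutoffs."""
    if not 0.0 <= risk <= 1.0:
        raise ValueError("risk must be between 0 and 1")
    if risk < 0.25:
        return Tier.AUTOMATED
    if risk < 0.5:
        return Tier.SAMPLED
    if risk < 0.75:
        return Tier.REVIEWED
    return Tier.ADVISORY


# Hypothetical job, not taken from the guide.
job = JobDefinition(
    user="support agent",
    task="draft a reply to a billing ticket",
    output="reply draft",
    quality_threshold=0.95,
)
print(job.meets_threshold(passed=96, total=100))  # True
print(tier_for_risk(0.6).value)  # reviewed
```

Writing the threshold down as a number before the pilot starts gives the program’s owner a pass-or-fail check instead of a judgment call after the fact.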

Read the guide.
