Deploying Claude across financial services

In this guide, we share how financial services firms are using Claude to compress their most time-consuming work, along with customer examples and a practical adoption roadmap.

  • Product: Claude Cowork, Claude Enterprise
  • Date: May 5, 2026
  • Reading time: 3 min

Across the financial services industry, firms are running Claude in research, deal work, underwriting, claims, model reviews, and month-end close. Most are running more than one Claude product to do it:

  • Claude for chat and research
  • Claude Cowork for project-level work that spans files and apps
  • Claude Code for quantitative and engineering teams
  • Claude for Microsoft 365 for the hours spent in Excel, PowerPoint, Word, and Outlook
  • The Claude Platform and Claude Managed Agents for building and deploying custom applications and agents

To help leaders chart their rollout, we put together a practical deployment guide for financial services. It covers each product, the pre-built finance agent reference architectures Anthropic has shipped, and a three-phase adoption playbook firms can start following today.

In this guide, we share:

  • A product matrix for when to use Claude Chat, Cowork, Code, the Microsoft 365 add-ins, the Claude Platform, and Claude Managed Agents
  • 10 pre-built finance agent templates, including pitch builders, market researchers, KYC screeners, general ledger reconcilers, and month-end closers
  • Customer stories from AIG, Commonwealth Bank of Australia, IG Group, and Moody's
  • A three-phase adoption playbook (foundation, pilot, scale) with the actions and pro tips that work at each stage
  • Use cases organized by sector, across investment banking and private equity, wealth and asset management, and retail and commercial banking

The guide is built for AI leaders deciding where Claude fits inside their firm and for the engineers who will roll it out.

Check it out here.

Get started with Claude for Financial Services today.
