Deploying Claude across the legal industry

We share how legal professionals are using Claude to accelerate their most tedious workflows, covering which product to use when, new connectors, practice-area plugins, and a three-phase adoption roadmap.

  • Product: Claude Cowork
  • Date: May 15, 2026
  • Reading time: 3 min

A 2026 FTI Consulting / Relativity General Counsel Report found that 87% of general counsel now report generative AI use within their teams, up from 44% the prior year and just 20% in 2023. At the same time, the work is getting more demanding: matters are more complex, and clients expect faster turnaround. The firms and legal departments pulling ahead are the ones embedding agentic AI into how their lawyers actually practice.

Across the industry, legal teams are using Claude for contract review and redlining, M&A diligence, privacy impact assessments, regulatory monitoring, litigation prep, and outside counsel oversight. Most rely on more than one Claude product to do this work:

  • Chat for conversational work and research;
  • Claude Cowork for matter-level work that spans files and apps;
  • Claude for Microsoft 365 for the hours spent in Word, Excel, PowerPoint, and Outlook;
  • Claude Platform for building and deploying custom legal applications.

To help leaders chart their rollout, we put together a practical deployment guide for the legal industry. It covers each Claude product, the connectors and practice-area plugins purpose-built for legal work, and a three-phase adoption plan teams can run today.

In the guide, we share:

  • A product matrix showing when to use Chat, Claude Cowork, the Claude for Microsoft 365 add-ins, and Claude Platform
  • The connectors, skills, subagents, and plugins that tailor Claude to a firm's or in-house team's playbooks, precedent, and house style
  • 12 pre-built practice-area plugins spanning Commercial, Corporate, Employment, Privacy, Product, Regulatory, AI Governance, IP, and Litigation work
  • Use cases organized across in-house departments, transactional practice, litigation and disputes, and compliance and regulatory
  • How Anthropic's own legal team uses Claude to accelerate its most tedious processes, such as contract redlining and marketing content review
  • Answers to the questions CIOs and IT leaders ask about hosting, retention, privilege protection, SSO, and audit

Check out the guide here.

Get started with Claude for the legal industry.
