Put Claude to work on your computer
In Claude Cowork and Claude Code, Claude can use your computer to point, click, and complete tasks. Dispatch lets you assign them from your phone.
Update, December 11, 2026: Dispatch in Claude Cowork is now retired. Claude Cowork can now run in the cloud, so you can start and check on tasks from web, desktop, or mobile.
In Claude Cowork and Claude Code, you can now let Claude use your computer to complete tasks. When Claude doesn’t have access to the tools it needs, it will point, click, and navigate what’s on your screen to perform the task itself. It can open files, use the browser, and run dev tools automatically, with no setup required.
This feature is now available in research preview for Claude Pro, Max, and Ultra subscribers. It works especially well with Dispatch, which lets you assign Claude tasks from your phone.
How Claude uses your computer
Claude will reach for the most precise tool first, starting with connectors to services like Slack or Google Calendar. When there isn’t a connector, Claude can directly control your browser, mouse, keyboard, and screen to complete tasks. It will scroll, click to open, and explore as needed, always asking for your explicit permission first.
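That order of preference can be sketched in a few lines of Python. This is only an illustration, assuming connectors can be looked up by service name; route_task, control_screen, ask_permission, and the example tasks are hypothetical and are not a real Claude API.

```python
from typing import Callable, Dict

# Hypothetical: a handler takes a task description and returns a result.
Handler = Callable[[str], str]


def route_task(service: str, task: str, connectors: Dict[str, Handler],
               control_screen: Handler,
               ask_permission: Callable[[str], bool]) -> str:
    """Prefer a connector; fall back to screen control only with consent."""
    connector = connectors.get(service)
    if connector is not None:
        # The most precise tool is available, so use it.
        return connector(task)
    # No connector: ask the user before taking over mouse and keyboard.
    if not ask_permission(f"Control the screen to work in {service}?"):
        return "declined"
    return control_screen(task)


def fake_screen(task: str) -> str:
    # Stand-in for scrolling, clicking, and typing.
    return f"screen: {task}"


# Hypothetical connector table with a single entry.
connectors = {"slack": lambda task: f"connector: {task}"}

print(route_task("slack", "post the update", connectors,
                 fake_screen, lambda question: True))
# connector: post the update
print(route_task("photo editor", "crop the image", connectors,
                 fake_screen, lambda question: True))
# screen: crop the image
```

In this sketch, screen control is the last resort and never runs unless the permission prompt is approved.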
We’ve built this capability with safeguards that minimize risks, including the risk of prompt injection. When Claude uses your computer, our system automatically scans activations within the model to detect prompt injection attempts. You can also stop Claude at any point, and Claude will always request permission before accessing new applications.
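To give a feel for what scanning activations can mean, here is a toy sketch that uses a linear probe, one common way to classify activation vectors. The probe is a swapped-in technique chosen for illustration, not a description of the production detector; the function names, weights, bias, threshold, and two-dimensional vectors are all hypothetical.

```python
import math
from typing import Sequence


def injection_score(activation: Sequence[float],
                    weights: Sequence[float], bias: float) -> float:
    """Linear probe (assumed technique): sigmoid of a weighted sum."""
    if len(activation) != len(weights):
        raise ValueError("activation and weights must have the same length")
    z = sum(a * w for a, w in zip(activation, weights)) + bias
    # Two branches keep math.exp from overflowing for large |z|.
    if z >= 0:
        return 1.0 / (1.0 + math.exp(-z))
    e = math.exp(z)
    return e / (1.0 + e)


def flagged(activations: Sequence[Sequence[float]],
            weights: Sequence[float], bias: float,
            threshold: float = 0.5) -> bool:
    """Flag the sequence if any single activation reaches the threshold."""
    return any(injection_score(a, weights, bias) >= threshold
               for a in activations)


# Made-up parameters; a real probe would learn these from labeled examples.
WEIGHTS, BIAS = [2.0, -1.0], -1.0

print(flagged([[0.0, 1.0]], WEIGHTS, BIAS))              # False
print(flagged([[0.0, 1.0], [2.0, 0.0]], WEIGHTS, BIAS))  # True
```

Lowering the threshold in a detector like this catches more attacks at the cost of more false alarms.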

Computer use is still less mature than Claude’s ability to code or work with text. Claude can make mistakes, and while we continue to improve our safeguards, threats are constantly evolving. We recommend starting with apps you trust and keeping sensitive data out of these tasks. For the same reason, some apps are off-limits by default. You can learn more by reading the safety best practices.
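The app-level controls (a default block list, a permission prompt for new applications, and a stop control) could fit together roughly as in this minimal sketch. The AppGate class, the app names, and the choice to remember an approval once it is given are assumptions for illustration, not Claude’s actual implementation.

```python
from typing import Callable, Iterable, List, Set


class AppGate:
    """Hypothetical gate checked before every action in an app."""

    def __init__(self, blocked: Iterable[str],
                 ask: Callable[[str], bool]) -> None:
        self.blocked: Set[str] = set(blocked)  # off-limits by default
        self.approved: Set[str] = set()        # assumption: approvals persist
        self.ask = ask
        self.stopped = False

    def stop(self) -> None:
        # The user can halt everything at any point.
        self.stopped = True

    def allow(self, app: str) -> bool:
        if self.stopped or app in self.blocked:
            return False
        if app not in self.approved:
            # First access to this app: ask before proceeding.
            if not self.ask(app):
                return False
            self.approved.add(app)
        return True


prompts: List[str] = []


def approve_and_record(app: str) -> bool:
    # Stand-in for a permission dialog that the user accepts.
    prompts.append(app)
    return True


# Hypothetical app names.
gate = AppGate(blocked={"sensitive app"}, ask=approve_and_record)
print(gate.allow("browser"), gate.allow("browser"))  # True True
print(gate.allow("sensitive app"))                   # False
gate.stop()
print(gate.allow("browser"))                         # False
print(prompts)                                       # ['browser']
```

Checking the stop flag and the block list first means an earlier approval can never override either one.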
Message Claude from anywhere
Last week, we released Dispatch: a new feature in Claude Cowork (and now available in Claude Code) that lets you have one continuous conversation with Claude from your phone or your desktop. You can assign Claude a task on your phone, turn your attention to something else, then open up the finished work on your computer.

With Dispatch, you can tell Claude to automatically check your email every morning or pull metrics every week. You can also have it spin up a Claude Cowork or Claude Code session to produce a report or a pull request.
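As a rough mental model, recurring requests like these amount to a prompt plus a schedule. The sketch below is an assumption about how one might represent them, not how Dispatch stores them; RecurringTask, due_tasks, and the choice of Monday for the weekly task are hypothetical.

```python
from dataclasses import dataclass
from datetime import date
from typing import List, Optional


@dataclass(frozen=True)
class RecurringTask:
    """Hypothetical record: what to do and which day to do it."""
    prompt: str
    weekday: Optional[int] = None  # None = daily; 0 = Monday ... 6 = Sunday

    def due_on(self, day: date) -> bool:
        return self.weekday is None or day.weekday() == self.weekday


def due_tasks(tasks: List[RecurringTask], day: date) -> List[str]:
    """Return the prompts that should run on the given day."""
    return [t.prompt for t in tasks if t.due_on(day)]


tasks = [
    RecurringTask("check email"),              # every day
    RecurringTask("pull metrics", weekday=0),  # assumption: Mondays
]

print(due_tasks(tasks, date(2024, 1, 1)))  # ['check email', 'pull metrics']
print(due_tasks(tasks, date(2024, 1, 2)))  # ['check email']
```

January 1, 2024 was a Monday, so both tasks are due that day and only the daily one is due the day after.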
Claude’s new computer use capability makes Dispatch even more helpful, because Claude can now use your computer on your behalf while you’re away. For example, it can create a morning briefing while you’re on the train; make changes in your IDE, run tests, and put up a PR; or keep your 3D printing project moving according to your initial plan.
Getting started
Claude’s computer use capability in Claude Cowork and Claude Code is in research preview. It won’t always work perfectly: complex tasks sometimes need a second try, and working through your screen is slower than using a direct integration. We’re sharing it early, just as we did with Claude Cowork, because we want to learn where it works and where it falls short.
It is available now for Claude Pro, Claude Max, and Claude Ultra subscribers, and computer use in Claude Code is in beta on Team and Enterprise plans. Computer use is supported on macOS and Windows, and you'll need to enable it in the desktop app settings. You’ll also need to make sure your desktop app is awake and running. From there, you can pair it with the mobile app and try handing off a task from your phone.