Don't let infrastructure slow down your agent build

Enterprise agent projects are rarely delayed because the agent is too hard to build. More often, they are blocked on data, access, and infrastructure.

  • Product: Claude Platform
  • Author: Alexander Bricken
  • Date: December 14, 2026
  • Reading time: 20 min

In our Notes from the Field series, Anthropic forward deployed engineers and technical deployment leads share best practices from real customer deployments.

An agent is production-ready when it reaches systems through one governed route, records a transcript of every run, and has strong eval results on realistic business data.

In our experience, the agent itself is rarely what slows a project down. The delays come from the infrastructure around it, which usually belongs to several different teams. We learned this the hard way: when we started building agents, we ran into the same coordination problems and didn't know what to ask for either. It's still the pattern we see most often.

When we asked 15 of our forward deployed engineers about their recent deployments, 14 said the infrastructure the agent needed wasn't in place when work began. On one project, data access took about five months; on another, production MCP servers took about two.

The same issue shows up in the types of agents that get built. Earlier this year we analyzed nearly a million tool calls made by agents on our public API. Almost half were for software engineering. Finance, sales, and customer service were each only a few percent.

We think part of the reason is that software teams already have what an agent needs: code it can read, a place to run, and tests that show whether the work is right. Most teams in an enterprise don't start with these.

Requesting dependencies early accelerates the development life cycle.

The challenge is that each requirement (expert knowledge, production data, access to internal systems, etc.) often depends on another team. Those waits accumulate, and they can add months to the time it takes to bring an agent to production.

In this post, we describe the main pieces of infrastructure an enterprise needs and how teams can gather them so they don't discover what's missing on the first eval run.

Sample project

Throughout this post we follow a hypothetical agent helping the accounts payable team at a manufacturer. It investigates invoice exceptions, which are supplier invoices that don't match the purchase order or the goods receipt behind them.

For each exception, it reads all three documents, looks up the supplier's contract terms, decides on a cause (a missing receipt, a freight charge, a duplicate invoice), and proposes a resolution.
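
To make the example concrete, here is a minimal sketch of what could flag an invoice as an exception in the first place. The field names, the single-line documents, and the exact-match rule are our own simplifying assumptions; a real system would have line items and tolerances.

```python
from dataclasses import dataclass
from typing import Optional


# Hypothetical, simplified documents. Amounts are in cents to avoid float rounding.
@dataclass(frozen=True)
class PurchaseOrder:
    quantity: int
    total_cents: int


@dataclass(frozen=True)
class GoodsReceipt:
    quantity: int


@dataclass(frozen=True)
class Invoice:
    quantity: int
    total_cents: int


def find_mismatches(
    invoice: Invoice, po: PurchaseOrder, receipt: Optional[GoodsReceipt]
) -> list[str]:
    """Return the ways the invoice disagrees with the other two documents."""
    mismatches = []
    if receipt is None:
        mismatches.append("no_goods_receipt")
    elif receipt.quantity != invoice.quantity:
        mismatches.append("quantity_differs_from_receipt")
    if invoice.total_cents != po.total_cents:
        mismatches.append("total_differs_from_po")
    return mismatches


# An invoice that is $15 over the purchase order, with matching quantities.
print(find_mismatches(Invoice(10, 101_500), PurchaseOrder(10, 100_000), GoodsReceipt(10)))
# ['total_differs_from_po']
```

Detecting the mismatch is the easy part. Deciding whether that overage is a freight charge allowed by the contract is the judgment the agent is there to make.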

The difference between a single LLM call, a workflow, and an agent.

Figure 2. A single call can be tested by comparing its output with an expected one. A workflow follows a path set in code, so each step can be tested the same way. An agent acts on systems over many steps, so a test needs tools to call, data behind those tools, and a way to check what changed.

The production-ready stack

A production-ready agent and its evals depend on the following pieces of infrastructure.

  1. Backend access and capacity give the agent a way to call your systems through APIs without overloading them.
  2. A test case schema and data intake let experts contribute the first test cases right away. Frozen copies of real data then add realistic inputs and expected outputs in the same schema.
  3. An MCP gateway gives the agent one governed way to reach systems, and decides whether a call goes to a frozen copy or to production.
  4. An agent runtime runs your agent at scale, the same way in evals and in production.
  5. An observability platform keeps every transcript, recorded with the versions that produced it, and lets experts read them and say what went wrong. This can be used during evaluations or in production.
  6. An evaluation harness runs every task through the agent, grades the results, and reports a score. It can also gate each release and score the agent in shadow mode, where it runs alongside the human process without making real decisions.
  7. An agent release CI/CD pipeline runs newly tagged versions of your agent against regression eval sets prior to release, only promoting agents that pass the thresholds you're comfortable with.
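
The promotion check in the release pipeline can be small. This is a minimal sketch, assuming the harness has already produced one score per regression eval set; the set names, thresholds, and scores are hypothetical.

```python
# Hypothetical eval set names and minimum pass rates.
THRESHOLDS = {"core_exceptions": 0.90, "past_incidents": 1.00}


def release_failures(
    scores: dict[str, float], thresholds: dict[str, float]
) -> list[str]:
    """Return the reasons a version should not be promoted (empty means promote)."""
    failures = []
    for eval_set, minimum in thresholds.items():
        score = scores.get(eval_set)
        if score is None:
            # A set that never ran blocks the release instead of passing silently.
            failures.append(f"{eval_set}: no score")
        elif score < minimum:
            failures.append(f"{eval_set}: {score:.2f} < {minimum:.2f}")
    return failures


# Illustrative scores for a candidate version.
print(release_failures({"core_exceptions": 0.93, "past_incidents": 0.95}, THRESHOLDS))
# ['past_incidents: 0.95 < 1.00']
```

In a CI job, a non-empty list would translate into a non-zero exit code, so the tagged version is not promoted.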

Security, governance, and compliance requirements also apply. We don't cover them in depth in this article, because most enterprises settle them when they first adopt Claude, not when they build a particular agent.

The production-ready stack runs the agent, and expert feedback goes into the next run.

Figure 3. The production-ready stack. Closed cases from the frozen copy load into the test case schema beside the ones experts wrote (1). The evaluation harness takes the test cases and an agent config (2) and starts trials in the runtime (3). The agent's tool calls go through the gateway to the frozen copy (4). Transcripts are stored in the observability platform (5), experts review them there (6), and their new test cases and rule fixes go into the next run (7). Backend access and capacity apply to the live systems on the production route.

What each component does and what happens without it

1. Backend access and capacity

Without API access to a system, the agent has no tool to call in a production environment. Exposing that access is the system owner's work, and it can take months depending on the organization.

In our experience, capacity is frequently overlooked, because most internal systems were built for humans and haven't been exposed via APIs. Their rate limits leave room for a person clicking through screens, but not for many concurrent tool calls from agents.
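
One common way to stay under a system's limit is to throttle tool calls before they reach it. Here is a minimal sketch using a token bucket; the class and the rate and burst values are assumptions, and the real numbers would come from the system owner.

```python
import threading
import time
from typing import Callable


class TokenBucket:
    """Allows short bursts while capping the sustained call rate."""

    def __init__(
        self,
        rate_per_s: float,
        burst: int,
        clock: Callable[[], float] = time.monotonic,
    ) -> None:
        self.rate = rate_per_s
        self.burst = burst
        self.clock = clock
        self.tokens = float(burst)
        self.updated = clock()
        self.lock = threading.Lock()  # many agent runs share one bucket

    def try_acquire(self) -> bool:
        """Take one token if available; the caller should back off on False."""
        with self.lock:
            now = self.clock()
            # Refill in proportion to elapsed time, never above the burst size.
            self.tokens = min(self.burst, self.tokens + (now - self.updated) * self.rate)
            self.updated = now
            if self.tokens >= 1:
                self.tokens -= 1
                return True
            return False


# Hypothetical limit: 2 calls per second, bursts of 5.
# A frozen clock simulates 20 tool calls arriving at the same instant.
bucket = TokenBucket(rate_per_s=2.0, burst=5, clock=lambda: 0.0)
allowed = sum(bucket.try_acquire() for _ in range(20))
print(allowed)  # 5
```

This bucket only coordinates threads in one process. With many containers, the limit would need to live somewhere all calls pass through.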

2. A test case schema and data intake

Before any production launch, you need to evaluate the agent. You gain confidence in it by running evals on realistic data, through the same gateway and runtime it will use in production. Evals also give you a set of target outcomes and a bar to build against as you iterate on your agent's specification in a process known as "hillclimbing."

We cover many of the best practices and mechanics of agent evals in Demystifying evals for AI agents, so here we focus on the main dependency: expert judgment.

A common challenge is that experts can rarely put years of professional judgment into words on request. In our example, if we asked the accounts payable team to document everything they know on the spot, they would struggle. What a team like this can do, though, is look at a specific exception, read what the agent concluded, and say "that's wrong, a small overage from this supplier is always the freight surcharge."

When AI applications were simpler, test cases were easy to write. Demystifying evals for AI agents says that 20 to 50 simple tasks drawn from real failures is a great start. That still holds.

But as models have improved, production agents have become more complex, and so have their test cases. An expert can't write a strong test case without realistic data to base it on, and that data is often unavailable. A representative sample of the process is hard to assemble, and your operations team has to label cases by hand. That work competes with running the business, so it gets postponed, and the agent you built waits to be evaluated.

When collecting data, agree on a schema with your experts first, because a schema improvised for the first five test cases often has to be redone later. Then give the team an approved channel to submit test cases in that format. Make sure test cases drawn from historical data and those handwritten by experts follow the same schema, so they form one coherent test set.
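
As an illustration, a schema for the invoice agent might look like the sketch below. The causes come from our example; the class name, fields, identifiers, and validation rules are assumptions to settle with your own experts.

```python
from dataclasses import dataclass

CAUSES = {"missing_receipt", "freight_charge", "duplicate_invoice"}
SOURCES = {"expert", "historical"}  # hypothetical labels for where a case came from


@dataclass(frozen=True)
class EvalCase:
    """One hypothetical schema shared by handwritten and historical cases."""

    case_id: str
    source: str
    invoice_id: str           # input: the invoice the agent investigates
    expected_cause: str       # expected output: one of CAUSES
    expected_resolution: str  # expected output: what the expert would do
    notes: str = ""           # free text for the expert's reasoning

    def __post_init__(self) -> None:
        # Reject bad submissions at intake, not halfway through an eval run.
        if self.source not in SOURCES:
            raise ValueError(f"unknown source: {self.source}")
        if self.expected_cause not in CAUSES:
            raise ValueError(f"unknown cause: {self.expected_cause}")


case = EvalCase(
    case_id="expert-001",
    source="expert",
    invoice_id="INV-1001",
    expected_cause="freight_charge",
    expected_resolution="approve",
    notes="A small overage from this supplier is always the freight surcharge.",
)
```

Keeping a source field lets you report scores on expert and historical cases separately while still running them as one set.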

This often means discovering the process the business already uses to record its inputs and outputs. For example, in accounts payable, an exception arrives, a person investigates it, and the resolution they choose is saved in the same system. Every closed case is a worked example, so the test set grows from a few handwritten test cases to a representative sample without a redesign.
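
A rough sketch of that conversion, assuming each exception is a row with a status and a recorded decision (the column names and sample rows are hypothetical):

```python
def closed_cases_to_tests(rows: list[dict]) -> list[dict]:
    """Turn each closed exception into a test case with an input and an expected output."""
    return [
        {
            "case_id": f"hist-{row['exception_id']}",
            "source": "historical",
            "input": {"invoice_id": row["invoice_id"]},
            # The person's recorded decision becomes the ground truth.
            "expected": {"cause": row["cause"], "resolution": row["resolution"]},
        }
        for row in rows
        if row["status"] == "closed"  # open cases have no decision to learn from yet
    ]


# Hypothetical rows from the exceptions table.
rows = [
    {"exception_id": 1, "invoice_id": "INV-1001", "status": "closed",
     "cause": "duplicate_invoice", "resolution": "reject"},
    {"exception_id": 2, "invoice_id": "INV-1002", "status": "open",
     "cause": None, "resolution": None},
]
tests = closed_cases_to_tests(rows)
print([t["case_id"] for t in tests])  # ['hist-1']
```

Past decisions can be wrong, so it is worth having an expert spot-check a sample before treating them as the expected answer.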

This can be hard in practice, especially with large data volumes and PII. We recommend starting with only the tables your process reads and writes and agreeing with data owners on how often to copy them and who can see them.

Often, you must work with engineering teams to set up staging or user acceptance testing (UAT) environments that automatically create time-stamped replicas of the backend data your evals need. On one forward deployed engineering (FDE) engagement, the eval data held customer PII, so we agreed to work with it only inside the customer's network.
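
A minimal sketch of a time-stamped replica limited to an agreed list of tables. SQLite stands in for the real database here, and the table names and helper functions are hypothetical; your platform will likely have its own snapshot mechanism.

```python
import sqlite3
import tempfile
from datetime import datetime, timezone
from pathlib import Path

# Hypothetical allowlist agreed with the data owners.
ALLOWED_TABLES = ("purchase_orders", "invoices")


def take_snapshot(source: sqlite3.Connection, out_dir: Path, now: datetime) -> Path:
    """Copy the allowed tables into a new file named after the snapshot time (UTC)."""
    path = out_dir / f"snapshot-{now:%Y%m%dT%H%M%SZ}.db"
    if path.exists():
        raise FileExistsError(path)  # never overwrite a frozen copy
    source.execute("ATTACH DATABASE ? AS snap", (str(path),))
    try:
        with source:  # commits on success, rolls back on error
            source.execute("BEGIN")  # one transaction keeps the tables consistent
            for table in ALLOWED_TABLES:
                source.execute(f"CREATE TABLE snap.{table} AS SELECT * FROM main.{table}")
    finally:
        source.execute("DETACH DATABASE snap")
    return path


def open_frozen(path: Path) -> sqlite3.Connection:
    """Open a snapshot read-only so an eval run cannot change it."""
    return sqlite3.connect(f"{path.resolve().as_uri()}?mode=ro", uri=True)


# A stand-in source database, including one table that is not on the allowlist.
db = sqlite3.connect(":memory:")
for name in (*ALLOWED_TABLES, "employee_records"):
    db.execute(f"CREATE TABLE {name} (id INTEGER)")
db.execute("INSERT INTO invoices VALUES (1001)")
db.commit()

stamp = datetime(2026, 1, 5, tzinfo=timezone.utc)
snapshot = take_snapshot(db, Path(tempfile.mkdtemp()), stamp)
frozen = open_frozen(snapshot)
```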

The data is then labeled and transformed into eval examples that follow the agreed schema, often with feedback from subject matter experts. When you run the agent on these examples, hide each case's resolution and anything recorded after it, so the agent can't look up the answer.
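
One way to apply that rule is to filter by time and strip the answer fields before any record reaches the agent. This sketch assumes every record carries a reliable recorded_at timestamp; the field names and records are hypothetical.

```python
from datetime import datetime

# Hypothetical fields that would give the answer away.
ANSWER_FIELDS = {"cause", "resolution", "resolved_at"}


def agent_view(records: list[dict], resolved_at: datetime) -> list[dict]:
    """Return only what was known before the case was resolved."""
    return [
        # Drop answer fields, since older rows may have been updated in place.
        {key: value for key, value in record.items() if key not in ANSWER_FIELDS}
        for record in records
        if record["recorded_at"] < resolved_at  # hide the resolution and later records
    ]


records = [
    {"type": "exception", "recorded_at": datetime(2026, 3, 1), "resolution": "approve"},
    {"type": "payment", "recorded_at": datetime(2026, 3, 9)},
]
visible = agent_view(records, resolved_at=datetime(2026, 3, 5))
print([r["type"] for r in visible])  # ['exception']
```

Both filters matter: a later payment record reveals the outcome as clearly as the resolution field does.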

A snapshot turns past decisions into ground truth.

Figure 4. Every closed case already holds an input and a human decision. A frozen copy captures both, so ground truth exists before the agent does. Without one, the operations team has to recreate it by hand.

3. An MCP gateway

An agent reaches your systems through MCP servers. Without an MCP gateway, every system is a separate integration with a separate approval, and that overhead grows as you add agents. You also have no single place to control which data the agent can reach, so moving it from historical data in evals to live data in production means reconfiguring each connection separately.

In the worked example, our invoice agent needs to call three MCP servers:

  • Purchasing: purchase orders and goods receipts
  • Invoices: invoice lines and payment status
  • Supplier master: supplier details and contract terms

Connected directly, each one needs its own credential, its own security review, and its own audit log.

A gateway puts one authenticated endpoint in front of all of them. Give the agent one URL and a separate credential for each environment, and let the gateway check identity, authorize each tool, log every call, and pick the route based on that credential. Keep each credential in your company's secrets vault, so the runtime fetches it at start and it is never written into the agent's code or config.
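
Those four steps can be sketched as plain routing logic. This leaves out the MCP protocol, transport, and real authentication; the classes, tool name, credentials, and backends are all hypothetical stand-ins.

```python
from dataclasses import dataclass
from typing import Any, Callable


@dataclass(frozen=True)
class Identity:
    name: str
    route: str                     # "snapshot" or "production"
    allowed_tools: frozenset[str]


class Gateway:
    def __init__(
        self,
        identities: dict[str, Identity],
        backends: dict[str, dict[str, Callable[..., Any]]],
    ) -> None:
        self.identities = identities  # credential -> identity
        self.backends = backends      # route -> tool name -> handler
        self.audit_log: list[dict] = []

    def call(self, credential: str, tool: str, args: dict) -> Any:
        # Check identity. The credential itself is never written to the log.
        identity = self.identities.get(credential)
        if identity is None:
            self.audit_log.append({"who": None, "tool": tool, "outcome": "denied"})
            raise PermissionError("unknown credential")
        # Authorize this specific tool.
        if tool not in identity.allowed_tools:
            self.audit_log.append({"who": identity.name, "tool": tool, "outcome": "denied"})
            raise PermissionError(f"{identity.name} may not call {tool}")
        # Log the call, then pick the route from the identity, not from the agent.
        self.audit_log.append(
            {"who": identity.name, "tool": tool, "outcome": "allowed", "route": identity.route}
        )
        return self.backends[identity.route][tool](**args)


# Placeholder credentials; real ones would be fetched from the secrets vault at start.
tools = frozenset({"get_invoice"})
gateway = Gateway(
    identities={
        "eval-token": Identity("invoice-agent-eval", "snapshot", tools),
        "prod-token": Identity("invoice-agent-prod", "production", tools),
    },
    backends={
        "snapshot": {"get_invoice": lambda invoice_id: f"frozen:{invoice_id}"},
        "production": {"get_invoice": lambda invoice_id: f"live:{invoice_id}"},
    },
)
print(gateway.call("eval-token", "get_invoice", {"invoice_id": "INV-1001"}))  # frozen:INV-1001
print(gateway.call("prod-token", "get_invoice", {"invoice_id": "INV-1001"}))  # live:INV-1001
```

Because the route is tied to the credential, the agent's code and tool calls stay identical in both environments, and an eval run has no way to ask for production data.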

The same gateway can serve every AI tool in the company, such as Claude.ai, so the work benefits far more than this one agent. Having a gateway also gives you a single point that every tool call passes through, so you can record each call and its response there and add them to your logs and transcripts.

An MCP gateway controls access to the snapshot and to production systems.

Figure 5. The agent makes the same tool call in both environments. The gateway routes calls, but the tools behind it decide how well the agent works. Writing effective tools for agents covers this in detail.

4. An agent runtime

The first version of an agent usually runs on an engineer's laptop. That works for a demo, but not for a full eval: for the invoice agent, 100 test cases with five trials each is already 500 runs.

Without a shared runtime, a few hundred runs in sequence take too long, state is hard to preserve when a run errors, and nobody else can reproduce the result. The score also means less, because the environment you tested is not the one you deploy.
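
A rough estimate shows the gap. Let $N$ be the number of test cases, $k$ the trials per case, $t$ the time per run, and $c$ the number of runs in parallel. We assume every run takes the same time, and the values $t = 3$ minutes and $c = 25$ are illustrative, not measured.

$$
T_{\text{sequential}} = N k t = 100 \cdot 5 \cdot 3\ \text{min} = 1500\ \text{min} = 25\ \text{h}
$$

$$
T_{\text{parallel}} = \left\lceil \frac{N k}{c} \right\rceil t = \left\lceil \frac{500}{25} \right\rceil \cdot 3\ \text{min} = 60\ \text{min}
$$

Under these assumptions, an eval goes from taking more than a day to something you can rerun several times in one.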

A runtime lets you pin the harness, package it in a container, and set a network policy and resource limits. In most enterprises, that policy sends the runtime's outbound traffic through the company's egress proxy, which has to allow each host the agent calls. Both your eval runs and your production agent should run here. Claude Managed Agents is one option if you don't want to build it yourself.
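
It can help to write these settings down as one spec that evals and production share. This is a minimal sketch rather than any platform's configuration format; the field names, hosts, limits, and image digest are placeholders.

```python
from dataclasses import dataclass
from urllib.parse import urlsplit


@dataclass(frozen=True)
class RuntimeSpec:
    """Hypothetical description of where and how the agent runs."""

    image: str                    # container image holding the pinned harness
    cpu_cores: float
    memory_mb: int
    timeout_s: int
    allowed_hosts: frozenset[str]  # the list the egress proxy has to allow

    def __post_init__(self) -> None:
        # A tag can be moved to a new build; a digest always names the same one.
        if "@sha256:" not in self.image:
            raise ValueError("pin the image by digest")

    def egress_allowed(self, url: str) -> bool:
        """Check a URL against the allowlist using an exact hostname match."""
        parts = urlsplit(url)
        return parts.scheme == "https" and parts.hostname in self.allowed_hosts


spec = RuntimeSpec(
    image="registry.example.com/invoice-agent@sha256:" + "0" * 64,  # placeholder digest
    cpu_cores=1.0,
    memory_mb=2048,
    timeout_s=900,
    allowed_hosts=frozenset({"gateway.example.com"}),
)
print(spec.egress_allowed("https://gateway.example.com/mcp"))  # True
print(spec.egress_allowed("https://erp.example.com/api"))      # False
```

The proxy and the container platform do the actual enforcement. The spec gives security one short document to review.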

5. An observability platform

Without an observability platform, you can't explain an eval or production failure, which means you can't fix it either.

Every agent run produces a transcript: each tool call the agent made, what came back, and what it decided next. An observability platform provides a common schema for processing agent transcripts across your business. Each transcript is written to durable, searchable storage, alongside the test case (or the ID of the real record) it ran on and the versions of everything that produced it. When a result disagrees with what you expected, you can open the transcript and debug the agent version behind it.
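
A transcript record might look like the following sketch. The field names, version labels, and JSON Lines format are assumptions, and an in-memory buffer stands in for durable storage.

```python
import io
import json
from dataclasses import asdict, dataclass
from typing import Any, Iterable, TextIO


@dataclass
class Step:
    tool: str
    args: dict
    result: Any
    decision: str  # what the agent chose to do next


@dataclass
class Transcript:
    run_id: str
    case_id: str               # test case ID, or the ID of the real record
    versions: dict[str, str]   # everything that produced this run
    steps: list[Step]


def write_transcript(transcript: Transcript, sink: TextIO) -> None:
    """Append one transcript as a single JSON line."""
    sink.write(json.dumps(asdict(transcript), sort_keys=True) + "\n")


def find_runs(lines: Iterable[str], case_id: str) -> list[dict]:
    """Return every stored run for one case."""
    return [run for run in map(json.loads, lines) if run["case_id"] == case_id]


store = io.StringIO()  # stand-in for approved, durable storage
write_transcript(
    Transcript(
        run_id="run-1",
        case_id="expert-001",
        versions={"agent": "v3", "prompt": "p7", "snapshot": "2026-01-05"},
        steps=[Step("get_invoice", {"invoice_id": "INV-1001"}, {"total": 1015}, "fetch PO")],
    ),
    store,
)
runs = find_runs(store.getvalue().splitlines(), "expert-001")
print(runs[0]["versions"]["agent"])  # v3
```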

It is also where experts review the agent's work. Engineers can't judge whether an exception was resolved correctly, and experts won't read raw JSON.

In many of our FDE engagements, an observability platform has helped us catch problems we would otherwise have missed, because it lets us drill down quickly to the step where the agent is struggling.

On one engagement, the agent was getting cases wrong, and its summaries only said that some of the data wasn't available. The traces showed that the tool fetching that data was failing on every call because an input key needed to be trimmed. We fixed it with one line of code.
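
A simple aggregate over stored traces can surface this kind of bug early. This sketch assumes each step records the tool name and whether the call succeeded, and the tool names and data are made up.

```python
from collections import Counter


def tool_failure_rates(transcripts: list[list[dict]]) -> dict[str, float]:
    """Return the fraction of failed calls per tool across all transcripts."""
    calls: Counter = Counter()
    failures: Counter = Counter()
    for steps in transcripts:
        for step in steps:
            calls[step["tool"]] += 1
            if not step["ok"]:
                failures[step["tool"]] += 1
    return {tool: failures[tool] / count for tool, count in calls.items()}


# Hypothetical traces: one tool fails on every call.
traces = [
    [{"tool": "get_invoice", "ok": True}, {"tool": "get_contract", "ok": False}],
    [{"tool": "get_invoice", "ok": True}, {"tool": "get_contract", "ok": False}],
]
print(tool_failure_rates(traces))  # {'get_invoice': 0.0, 'get_contract': 1.0}
```

A rate at or near 1.0 usually points to the integration rather than the agent's reasoning.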

A mock-up of a lightweight frontend for viewing and labeling eval runs, test cases, and transcripts.

Figure 6. A mock of an observability platform. Each run has a score. An expert opens a run, picks a failed test case, reads the transcript and the agent's reasoning down to the step that went wrong, and leaves a verdict and a comment.

Transcripts also make self-improving loops possible, and many of the agents we deploy use one. In this loop, a second agent looks for common failure modes across many transcripts and turns the most important ones into evals. It then hillclimbs on those evals by adjusting the first agent or its architecture. Keep some evals out of this loop as a holdout set, so you can tell whether the agent is improving or overfitting. Automating eval design and hillclimbing with Claude shows how to set this up with Claude Code.
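
One way to keep the holdout set stable as new evals arrive is to assign each case by hashing its ID. This is a sketch under our own assumptions: the 20% split, the function names, and the simple overfitting check are illustrative.

```python
import hashlib


def is_holdout(case_id: str, holdout_pct: int = 20) -> bool:
    """Assign a case to the holdout set; the same ID always gets the same answer."""
    bucket = int(hashlib.sha256(case_id.encode()).hexdigest(), 16) % 100
    return bucket < holdout_pct


def looks_overfit(before: dict[str, float], after: dict[str, float]) -> bool:
    """Flag a change that raised the loop score without raising the holdout score."""
    return after["loop"] > before["loop"] and after["holdout"] <= before["holdout"]


case_ids = [f"case-{i}" for i in range(1000)]
holdout = [c for c in case_ids if is_holdout(c)]      # never shown to the second agent
loop = [c for c in case_ids if not is_holdout(c)]     # used for hillclimbing

# Illustrative scores: the loop set improved, the holdout set did not.
print(looks_overfit({"loop": 0.70, "holdout": 0.68}, {"loop": 0.85, "holdout": 0.67}))  # True
```

Hashing means adding cases never moves an existing one across the boundary. Scores are noisy on small sets, so a real check would also allow for run-to-run variation.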

Stored transcripts let a second agent improve the first.

Figure 7. A self-improving loop. A second agent reads transcripts from the observability platform, turns common failures into evals, and uses those evals to improve the first agent.

The observability platform also needs approvals of its own. Transcripts contain whatever the agent read, so compliance will want to decide where they are stored, who can open them, and how long they are kept. The review page shows the same records, so it has to be hosted inside your network, with single sign-on and a deployment approval.

6. An evaluation harness

An evaluation harness runs your test cases against the agent and scores the results at scale.

Without it, an eval is an engineer running tasks by hand and pasting answers into a spreadsheet. That fails at scale, and runs stop being comparable because each one was done slightly differently.

The evaluation harness loads each test case and starts a trial on the agent runtime. When the agent finishes, the harness runs the graders and writes the results to the observability platform. During an eval, the agent's changes are saved to a log instead of your real systems, and the graders check that log. You should be able to do all of this with one command.
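
The core loop can be sketched as follows. A stub function stands in for the agent runtime, results are returned rather than written to an observability platform, and the case format, grader, and $50 rule are hypothetical.

```python
from typing import Callable

Write = Callable[[dict], None]


def run_eval(
    cases: list[dict],
    agent: Callable[[dict, Write], None],
    grader: Callable[[dict, list[dict]], bool],
    trials: int = 5,
) -> list[dict]:
    """Run every case several times and grade what the agent tried to change."""
    results = []
    for case in cases:
        for trial in range(trials):
            write_log: list[dict] = []  # fresh per trial; real systems are never touched
            try:
                agent(case["input"], write_log.append)
                passed = grader(case["expected"], write_log)
            except Exception:
                passed = False  # a crash counts as a failed trial
            results.append({"case_id": case["id"], "trial": trial, "passed": passed})
    return results


def stub_agent(task: dict, write: Write) -> None:
    # Hypothetical stand-in: treats any overage up to $50 as freight.
    cause = "freight_charge" if task["overage_cents"] <= 5000 else "unknown"
    write({"action": "propose_resolution", "cause": cause})


def cause_grader(expected: dict, write_log: list[dict]) -> bool:
    # Pass only if the agent made exactly one write and it names the expected cause.
    return len(write_log) == 1 and write_log[0]["cause"] == expected["cause"]


cases = [
    {"id": "a", "input": {"overage_cents": 1500}, "expected": {"cause": "freight_charge"}},
    {"id": "b", "input": {"overage_cents": 0}, "expected": {"cause": "duplicate_invoice"}},
]
results = run_eval(cases, stub_agent, cause_grader)
score = sum(r["passed"] for r in results) / len(results)
print(score)  # 0.5
```

Grading the log checks what the agent did rather than what it said it did. A real harness would also run trials in parallel and store the error behind each crash.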

We recommend building the harness on synthetic data in parallel with work on the rest of the stack. After launch, you can reuse it as a regression test whenever you change the model, the prompt, or a tool.

It's also worth sampling production runs and turning new failures into test cases, which grows your test set over time. The evals themselves need maintenance to keep giving a high-quality signal. When the business process changes, we recommend refreshing the frozen copy and the test cases. Experts should also check regularly that the graders still score correctly.
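
One lightweight way to run that check is to compare grader verdicts with expert verdicts on a sample of runs. A minimal sketch, assuming both are simple pass or fail labels keyed by run ID (the function name and labels are hypothetical):

```python
def grader_agreement(
    grader: dict[str, bool], expert: dict[str, bool]
) -> tuple[float, list[str]]:
    """Return the agreement rate and the runs where the two verdicts differ."""
    shared = sorted(grader.keys() & expert.keys())  # only runs both have judged
    if not shared:
        raise ValueError("no runs were judged by both")
    disagreements = [run for run in shared if grader[run] != expert[run]]
    return 1 - len(disagreements) / len(shared), disagreements


# Illustrative verdicts for a small reviewed sample.
grader_verdicts = {"r1": True, "r2": True, "r3": False, "r4": False, "r5": True}
expert_verdicts = {"r1": True, "r2": False, "r3": False, "r4": False}
print(grader_agreement(grader_verdicts, expert_verdicts))  # (0.75, ['r2'])
```

The list of disagreements is often more useful than the rate, because each entry is either a grader bug or a rule the experts haven't written down yet.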

What to request in week one

| Request | What to ask for | Who usually owns it | What can slow it down |
| --- | --- | --- | --- |
| Production data access | Read-only access to workstream input and output data sources | Business unit IT or central platform infrastructure teams | Approvals and sign-offs from requisite teams |
| Backend access and capacity | API access to each live system the agent will call, its connection and rate limits, and a replica to load test with bursts and retries before the first production run | System owners | Exposing an API, provisioning the replica |
| Test case schema and data intake | An agreed schema for test inputs and expected answers, and 5 test cases written by experts | Business sponsor, experts, data governance, system owners | Expert availability, data access sign-off |
| MCP gateway | One endpoint for all systems, with a separate service identity and route for evals and for production | Platform, security | Designing authentication, opening a network path to private systems |
| Agent runtime | A place to run the agent (usually a sandboxed container), plus the agent harness and the infrastructure that starts and manages runs | Platform, security | Security review of the sandbox and its outbound network access |
| Observability platform | Approved storage for transcripts, a policy on who can see them and how long they're kept, and a place to host the platform | Compliance, platform | Deciding how sensitive the transcripts are, getting approval to deploy |
| Evaluation harness | A named engineer with time to build the runner and the first graders | The team building the agent | Lack of dedicated engineering bandwidth |
| Security and compliance requirements | A written list of the information security, privacy, and audit requirements for the agent and each component, before design starts | Security, compliance, audit | Requirements spread across several teams |

A few questions tell you quickly how far from production-ready you are:

  • Can the agent read realistic data today in an eval environment, without touching production? Can it retrieve production data?
  • If you run the same test case twice, a week apart, will the inputs be identical?
  • Does switching from eval to production require any change to the agent itself?
  • Can someone other than the agent's author start a full run of an evaluation?
  • Is there an approved place to deploy the agent, with its network policy reviewed?
  • For a failed test case from last week, can you open the transcript and name the agent version that produced it?
  • Do your experts know how many test cases to write, in what format, and by when?
  • Do you have the security and compliance requirements in writing?
  • Do you know how much agent traffic each live system can handle?
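
The question about identical inputs can be checked mechanically. One approach, sketched here with a hypothetical helper and made-up data, is to store a fingerprint of each test case's inputs with every run and compare it the next time.

```python
import hashlib
import json


def input_fingerprint(inputs: dict) -> str:
    """Hash JSON-serializable inputs; key order does not affect the result."""
    canonical = json.dumps(inputs, sort_keys=True, separators=(",", ":"))
    return hashlib.sha256(canonical.encode()).hexdigest()


last_week = input_fingerprint({"invoice_id": "INV-1001", "status": "open"})
frozen_today = input_fingerprint({"status": "open", "invoice_id": "INV-1001"})
live_today = input_fingerprint({"invoice_id": "INV-1001", "status": "paid"})

print(last_week == frozen_today)  # True: the inputs are unchanged
print(last_week == live_today)    # False: the data moved, so scores aren't comparable
```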

It helps to agree on the ownership of these outcomes. We suggest a simple split: the team building the agent owns the evaluation harness and the observability platform. System owners own the MCP servers in front of their systems and the capacity behind them. Security and data governance own access and retention. The business owns the test set and the expert time to review results.

We also recommend asking the information security, privacy, and audit teams for their requirements before you start building for production.

When you don't need all of this

You won't always need all of the infrastructure described above. Here are some cases where you might not ask for everything up front.

  • You're still deciding whether the use case is worth it. Build the prototype on mock data and show it as quickly as possible. Claude is very good at working backwards from prototypes, so we generally recommend starting with one. A live demo that looks real will also persuade your teams more than any architecture diagram.
  • The task is a single model call with no tools. A spreadsheet of inputs and expected outputs and a short script are enough. There is no environment to isolate.
  • The agent only reads static documents. For work over static data, we recommend using one of our agentic products, like Claude Code.
  • You're looking for an early win. You can achieve a lot with scheduled tasks in Claude.ai or other simple workflows and agents. You don't need all of this infrastructure if you want quick results and the security and compliance risks are low.
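
For the single-call case, the short script could be as small as this sketch. It assumes the spreadsheet is exported as CSV with input and expected columns and that exact match is a fair test; call_model is a hypothetical stub to replace with your real model call.

```python
import csv
import io
from typing import Callable, TextIO


def score_csv(source: TextIO, call_model: Callable[[str], str]) -> float:
    """Return the fraction of rows where the output matches the expected value."""
    rows = list(csv.DictReader(source))
    correct = sum(
        # Ignore case and surrounding whitespace when comparing.
        call_model(row["input"]).strip().lower() == row["expected"].strip().lower()
        for row in rows
    )
    return correct / len(rows)


def call_model(text: str) -> str:
    # Hypothetical stub so the example runs without network access.
    return "freight" if "shipping" in text else "other"


# Stand-in for an exported spreadsheet.
sheet = io.StringIO("input,expected\nshipping fee added,Freight\nsame invoice twice,duplicate\n")
accuracy = score_csv(sheet, call_model)
print(accuracy)  # 0.5
```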

We recommend prioritizing value over building a holistic system that covers all use cases. On one recent engagement, a customer asked us for help with agent platform infrastructure. We agreed with them to pick a few real agent use cases first, and to use those to decide and validate the platform work.

Acknowledgements

Written by Alexander Bricken. I'm grateful for contributions from Alex Paris, Mikaela Grace, Tobias Harrison, Michael Segner, and Willem Pienaar. This work reflects the collective efforts of our Applied AI and Forward Deployed Engineering teams at Anthropic.
