Eight trends defining how software gets built in 2026

How is AI changing the way software gets built, and what should engineering leaders expect in 2026? We analyzed the patterns emerging across the industry.

  • Category: Insights
  • Product: Claude Code
  • Date: January 21, 2026
  • Reading time: 4 min

Coding agents are now collaborators.

In 2025, engineering teams discovered AI could handle entire implementation workflows: writing tests, debugging failures, navigating complex codebases. In 2026, we predict these capabilities will expand significantly.

Our new report identifies eight trends we expect to define agentic coding this year, organized into three categories: foundation trends that change how development happens, capability trends that expand what agents can accomplish, and impact trends that affect business outcomes.

The organizations pulling ahead aren't removing engineers from the loop; they're making engineering expertise count where it matters most.

What we're seeing

The software development lifecycle is undergoing one of its most significant changes since the arrival of the graphical user interface. Engineers are shifting from writing code to coordinating agents that write it, focusing their own expertise on architecture, system design, and strategic decisions.

A critical nuance has emerged from studying how developers actually work with AI: this transformation relies on active collaboration.

Research from our Societal Impacts team reveals that while developers use AI in roughly 60% of their work, they report being able to "fully delegate" only 0-20% of tasks. AI serves as a constant collaborator, but using it effectively requires supervision, validation, and human judgment.

What this looks like in practice

Organizations across industries are putting these patterns into practice, balancing agent autonomy with human oversight to ship faster without sacrificing quality.

Rakuten engineers tested Claude Code on a complex technical task: implementing an activation vector extraction method in vLLM, a 12.5-million-line codebase. Claude Code finished the job in seven hours of autonomous work, achieving 99.9% numerical accuracy.
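Numerical accuracy can be defined in several ways, and the metric Rakuten used isn't specified here. As a minimal sketch of one plausible definition, you could compare the extracted activation vector against a trusted reference and count how many elements agree within a tolerance. The function name `numerical_accuracy`, the tolerance values, and the sample vectors are all hypothetical; this is not Rakuten's evaluation code or part of vLLM.

```python
import math


def numerical_accuracy(
    candidate: list[float],
    reference: list[float],
    rel_tol: float = 1e-3,  # assumption: illustrative relative tolerance
    abs_tol: float = 1e-6,  # assumption: covers values at or near zero
) -> float:
    """Hypothetical metric: fraction of elements that match the reference."""
    if not reference or len(candidate) != len(reference):
        raise ValueError("vectors must be non-empty and the same length")
    # Each True counts as 1, so the sum is the number of matching elements.
    matches = sum(
        math.isclose(c, r, rel_tol=rel_tol, abs_tol=abs_tol)
        for c, r in zip(candidate, reference)
    )
    return matches / len(reference)


# Made-up activation vectors; only the third element falls outside tolerance.
reference = [0.5, -1.25, 2.0, 0.0]
candidate = [0.5001, -1.25, 2.1, 0.0]
print(f"{numerical_accuracy(candidate, reference):.1%}")  # 75.0%
```

A check like this gives an agent a concrete target to work toward, while choosing the reference and the tolerances remains a human decision.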

TELUS teams created over 13,000 custom AI solutions, shipped engineering code 30% faster, and saved more than 500,000 hours in total.

Zapier achieved 89% AI adoption across its entire organization, with more than 800 agents deployed internally.

The path forward

For organizations planning their 2026 priorities, four areas demand immediate attention: mastering multi-agent coordination, scaling human-agent oversight through AI-automated review, extending agentic coding beyond engineering teams, and embedding security architecture from the earliest stages.
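To make coordination, oversight, and early security checks concrete, here is a rough sketch of how they might fit together: run several agent tasks in parallel, screen each result automatically, and send engineers only the changes that need their judgment. Every name here (`Change`, `review`, `coordinate`, `stub_agent`, the sensitive path prefixes) is hypothetical. Simple rules stand in for an AI reviewer, and canned results stand in for a real coding agent.

```python
from collections.abc import Callable
from concurrent.futures import ThreadPoolExecutor
from dataclasses import dataclass

# Assumption: paths an organization might treat as security-sensitive.
SENSITIVE_PREFIXES = ("auth/", "billing/")


@dataclass(frozen=True)
class Change:
    """Hypothetical summary of what an agent produced for one task."""
    task: str
    files: tuple[str, ...]
    tests_pass: bool


def review(change: Change) -> str:
    """Rule-based stand-in for AI-automated review; returns a queue name."""
    if not change.tests_pass:
        return "retry"  # flag for another agent attempt
    if any(path.startswith(SENSITIVE_PREFIXES) for path in change.files):
        return "human"  # escalate security-sensitive edits to an engineer
    return "auto"  # passing, non-sensitive changes proceed automatically


def coordinate(tasks: list[str], agent: Callable[[str], Change]) -> dict[str, list[str]]:
    """Run agent tasks concurrently, then route each result by review outcome."""
    with ThreadPoolExecutor(max_workers=4) as pool:
        changes = list(pool.map(agent, tasks))  # results keep task order
    queues: dict[str, list[str]] = {"auto": [], "human": [], "retry": []}
    for change in changes:
        queues[review(change)].append(change.task)
    return queues


def stub_agent(task: str) -> Change:
    """Hypothetical agent that returns canned results for the demo."""
    canned = {
        "fix typo": (("docs/readme.txt",), True),
        "rotate tokens": (("auth/tokens.py",), True),
        "refactor parser": (("src/parser.py",), False),
    }
    files, tests_pass = canned[task]
    return Change(task, files, tests_pass)


result = coordinate(["fix typo", "rotate tokens", "refactor parser"], stub_agent)
print(result)
# {'auto': ['fix typo'], 'human': ['rotate tokens'], 'retry': ['refactor parser']}
```

Because the escalation rule lives in one place, a team can tighten or relax it as confidence in its agents changes.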

Organizations that treat agentic coding as a strategic priority will define what becomes possible.

Read the full 2026 Agentic Coding Trends Report for all eight trends.
