Centrally manage authorization for MCP connectors

  • Product: Claude Enterprise, Claude apps
  • Date: June 18, 2026
  • Reading time: 4 min

Update (August 24, 2026): Enterprise-managed authorization is now generally available. It now supports Datadog, Notion, and Slack in addition to Asana, Atlassian, Canva, Figma, Granola, Linear, and Supabase. Support for Exa, Miro, and Zoom is coming soon.

Admins can now provision MCP connectors for their whole organization through their identity provider, starting with Okta. Users get connector access automatically on first login, with authorization configured centrally by their organization.

Connectors make Claude more useful at work by giving it the context it needs from the tools your teams already use. Until now, turning them on took two steps: an admin enabled a connector for the organization, and then each user authorized it individually.

Enterprise-managed authorization streamlines that second step. Admins authorize a connector once, users inherit access through the identity provider (IdP) groups and roles they already have, and the connector is there the first time someone opens Claude. The result is zero-touch connector setup for the end user.
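
As a rough picture of what inheriting access through groups means, here is a minimal sketch. It assumes an admin's choices boil down to a mapping from each connector to the IdP groups allowed to use it. The mapping, the group names, and the function name are hypothetical, not Claude's or Okta's actual configuration format.

```python
# Hypothetical admin policy: connector name -> IdP groups that grant it.
CONNECTOR_POLICY = {
    "asana": {"all-employees"},
    "figma": {"design", "product"},
    "linear": {"engineering", "product"},
}


def connectors_for(user_groups, policy=CONNECTOR_POLICY):
    """Return the connectors a user inherits from their IdP groups (hypothetical helper)."""
    groups = set(user_groups)
    # A connector is granted when the user belongs to at least one allowed group.
    return sorted(name for name, allowed in policy.items() if allowed & groups)


print(connectors_for(["all-employees", "engineering"]))  # ['asana', 'linear']
```

In this model, nothing is stored per user: moving someone between groups in the IdP is enough to change which connectors they see.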

Enterprise-managed auth is the first implementation of the Enterprise-Managed Authorization extension to the Model Context Protocol (MCP). Because it's built on an open standard, any connector can support it, including the custom connectors your own teams build, and they all work the same way for every Claude customer.
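
To give a sense of how a client might get connector access without prompting the user, here is a minimal sketch of two OAuth request bodies. It assumes a flow built from OAuth 2.0 Token Exchange (RFC 8693) at the IdP followed by a JWT bearer grant (RFC 7523) at the connector's authorization server. That flow, the id-jag token type, the URLs, and the function names are assumptions for illustration; the extension's text is the authority on the exact parameters. Client authentication and the HTTP calls are left out.

```python
from urllib.parse import urlencode


def idp_exchange_body(id_token, audience, resource):
    """Step 1 (assumed): ask the IdP to trade the user's ID token for a signed grant."""
    return urlencode({
        "grant_type": "urn:ietf:params:oauth:grant-type:token-exchange",
        # Assumed token type for an identity assertion grant.
        "requested_token_type": "urn:ietf:params:oauth:token-type:id-jag",
        "subject_token": id_token,
        "subject_token_type": "urn:ietf:params:oauth:token-type:id_token",
        "audience": audience,  # the connector's authorization server
        "resource": resource,  # the MCP server the user wants to reach
    })


def access_token_body(grant_jwt):
    """Step 2 (assumed): present the IdP's grant in exchange for an access token."""
    return urlencode({
        "grant_type": "urn:ietf:params:oauth:grant-type:jwt-bearer",
        "assertion": grant_jwt,
    })


# Hypothetical placeholder tokens and URLs.
step1 = idp_exchange_body("ID_TOKEN", "https://auth.example.com", "https://mcp.example.com")
step2 = access_token_body("GRANT_JWT")
```

Under these assumptions, the IdP makes the access decision in the first step, so no consent screen from the connector is needed.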

How it works

Connect your identity provider to Claude and choose which MCP connectors to enable for your organization. When an employee logs in, their connectors are already there. Access stays consistent across Claude chat, Claude Code, and Cowork.

For admins, this folds MCP access management into the same workflow that governs the rest of your stack: provision once, scope by group, and manage revocation through the IdP. Because rechecking access with the IdP is frictionless for users, admins can shorten access token lifetimes without hurting productivity. When someone is deprovisioned, their connector access expires quickly instead of lingering on an old token. And because access runs through the identity provider you already trust, connectors fall under the same security and access controls as everything else rather than becoming a separate surface to monitor.
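
A small model shows why token lifetime matters for deprovisioning. This is a minimal sketch, assuming a token stays usable until it expires and that every renewal goes back to the IdP. The names and the lifetimes (24 hours and 5 minutes) are hypothetical, not product defaults.

```python
from dataclasses import dataclass


@dataclass(frozen=True)
class AccessToken:
    user: str
    expires_at: int  # seconds on a simulated clock


def issue_token(user, active_users, now, ttl):
    """Hypothetical issuer: only users the IdP still lists as active get a token."""
    if user not in active_users:
        return None
    return AccessToken(user, now + ttl)


def lingering_seconds(token, deprovisioned_at):
    """Seconds an already-issued token stays usable after deprovisioning."""
    return max(0, token.expires_at - deprovisioned_at)


active = {"dana"}  # hypothetical user
long_lived = issue_token("dana", active, now=0, ttl=24 * 60 * 60)
short_lived = issue_token("dana", active, now=0, ttl=5 * 60)

active.remove("dana")  # deprovisioned in the IdP at t = 60 seconds
print(lingering_seconds(long_lived, 60))              # 86340
print(lingering_seconds(short_lived, 60))             # 240
print(issue_token("dana", active, now=300, ttl=300))  # None
```

In this model, leftover access can never exceed the token's lifetime, so a shorter lifetime directly caps the exposure window.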

Admins can also require that a connector connect only through the IdP. This keeps work and personal use cleanly separated and prevents anyone from accidentally linking a personal account to a work tool.
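
The rule amounts to a simple check at connection time. Here is a minimal sketch, assuming each connection attempt is labeled with how it was authorized. The setting, the labels, and the function name are hypothetical and do not reflect Claude's admin settings.

```python
# Hypothetical setting: connectors that may connect only through the IdP.
IDP_ONLY_CONNECTORS = {"figma", "linear"}


def may_connect(connector, auth_method, idp_only=IDP_ONLY_CONNECTORS):
    """Allow or reject a connection; auth_method is "idp" or "user" (assumed labels)."""
    if connector in idp_only:
        # Accounts the user signs in to directly, including personal ones, are rejected.
        return auth_method == "idp"
    return auth_method in {"idp", "user"}


print(may_connect("linear", "idp"))   # True
print(may_connect("linear", "user"))  # False
print(may_connect("asana", "user"))   # True
```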

Built with an ecosystem

Enterprise-managed authorization works across three groups: the identity providers that govern access, the MCP providers that support the standard, and the Claude customers deploying managed connections across their teams.

Identity providers. Okta is supported at launch, with additional identity providers coming soon.

MCP providers. Asana, Atlassian, Canva, Figma, Granola, Linear, and Supabase support enterprise-managed auth at launch, with Slack coming soon.

Claude customers. HubSpot, Ramp, and Webflow are among the organizations rolling out enterprise-managed auth across their teams.

Getting started

At launch, enterprise-managed auth is available in beta for customers on the Claude Team and Enterprise plans. Learn more in our Help Center and apply for access to get started.

Any identity or MCP provider can add support for enterprise-managed auth by implementing the open extension to the MCP authorization spec. Submit your interest to join the beta.
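
For MCP providers, part of that work is likely deciding whether to trust what the IdP asserts. Here is a minimal sketch, assuming the IdP's grant arrives as a JWT and is checked against the basic claim rules of RFC 7523 (issuer, subject, audience, expiry). The URLs and function name are hypothetical, the signature is assumed to be verified already, and the extension may require further checks.

```python
# Hypothetical values a provider would configure.
TRUSTED_ISSUERS = {"https://idp.example.com"}
OUR_AUDIENCE = "https://auth.example.com"


def claims_acceptable(claims, now):
    """Check claims from a JWT whose signature has ALREADY been verified (assumed)."""
    audience = claims.get("aud", [])
    if isinstance(audience, str):
        audience = [audience]  # "aud" may be a single string or a list
    return (
        claims.get("iss") in TRUSTED_ISSUERS  # issued by a trusted IdP
        and bool(claims.get("sub"))           # identifies a user
        and OUR_AUDIENCE in audience          # intended for this server
        and now < claims.get("exp", 0)        # not yet expired
    )


grant = {
    "iss": "https://idp.example.com",
    "sub": "user-123",
    "aud": "https://auth.example.com",
    "exp": 1000,
}
print(claims_acceptable(grant, now=900))   # True
print(claims_acceptable(grant, now=1000))  # False
```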
