Evaluate prompts in the developer console

Generate, test, and evaluate prompts directly in the Anthropic Console with automatic test case generation and side-by-side output comparison.

  • Product: Claude Platform
  • Date: July 9, 2024
  • Reading time: 4 min

When you build AI-powered applications, prompt quality significantly affects results. But crafting high-quality prompts is challenging: it requires deep knowledge of your application's needs and expertise with large language models. To speed up development and improve outcomes, we've streamlined this process so that high-quality prompts are easier to produce.

You can now generate, test, and evaluate your prompts in the Anthropic Console. We've added new features, including automatic test case generation and output comparison, that help you get the best responses from Claude for your needs.

Generate prompts

Writing a great prompt can be as simple as describing a task to Claude. The Console offers a built-in prompt generator, powered by Claude 3.5 Sonnet, that lets you describe your task (e.g., “Triage inbound customer support requests”) and have Claude generate a high-quality prompt for you.

App screen of Anthropic Console prompt generator

You can use Claude’s new test case generation feature to generate values for your prompt’s input variables (for instance, an inbound customer support message) and then run the prompt to see Claude’s response. Alternatively, you can enter test cases manually.

App screen of prompt generation and Claude response
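
To make the relationship between a prompt and a test case concrete, here is a minimal sketch: the prompt contains named input variables, and a test case supplies a value for each one. The template wording, the double-brace placeholder syntax, the variable name SUPPORT_REQUEST, and the fill_template helper are all assumptions for illustration, not the Console's implementation.

```python
import re

# Hypothetical template: the wording and the {{NAME}} syntax are assumptions.
TEMPLATE = (
    "Triage the following inbound customer support request.\n"
    "Request: {{SUPPORT_REQUEST}}\n"
    "Reply with one priority level: low, medium, or high."
)

# Matches {{NAME}} and captures NAME.
PLACEHOLDER = re.compile(r"\{\{(\w+)\}\}")


def fill_template(template: str, variables: dict[str, str]) -> str:
    """Hypothetical helper: replace each {{NAME}} with its test case value."""
    missing = sorted(set(PLACEHOLDER.findall(template)) - set(variables))
    if missing:
        raise ValueError(f"missing variables: {missing}")
    # A function replacement inserts each value literally, backslashes included.
    return PLACEHOLDER.sub(lambda match: variables[match.group(1)], template)


# One test case is one set of values for the input variables.
test_case = {"SUPPORT_REQUEST": "I was charged twice for my subscription."}
prompt = fill_template(TEMPLATE, test_case)
print(prompt)
```

Raising an error on a missing variable keeps a half-filled prompt from being sent to the model and mistaken for a real result.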

Generate a test suite

Testing a prompt against a range of real-world inputs helps you build confidence in its quality before you deploy it to production. With the new Evaluate feature, you can do this directly in the Console instead of manually managing tests across spreadsheets or code.

Add test cases manually, import them from a CSV, or ask Claude to generate them for you with the ‘Generate Test Case’ feature. Modify the test cases as needed, then run them all in one click. For finer-grained control over the test cases Claude generates, view and adjust its understanding of the generation requirements for each variable.
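
For a sense of the workflow the Console handles for you, here is a rough sketch of importing a CSV and running every test case. It assumes one column per input variable and one row per test case, which may differ from the layout the Console expects. The column names, sample rows, placeholder syntax, and helper functions are hypothetical, and fake_model is a keyword-matching stand-in for a real call to Claude.

```python
import csv
import io
from typing import Callable

# Assumed layout: header row = variable names, each later row = one test case.
CSV_TEXT = """PRODUCT,SUPPORT_REQUEST
Mobile app,The app crashes every time I log in.
Billing portal,How do I change my billing address?
"""

# Hypothetical template with assumed {{NAME}} placeholders.
TEMPLATE = "Triage this {{PRODUCT}} request as low or high: {{SUPPORT_REQUEST}}"


def load_test_cases(text: str) -> list[dict[str, str]]:
    """Hypothetical helper: parse CSV text into one dict per test case."""
    return list(csv.DictReader(io.StringIO(text)))


def run_suite(
    template: str,
    cases: list[dict[str, str]],
    call_model: Callable[[str], str],
) -> list[str]:
    """Hypothetical helper: fill the template per case and collect responses."""
    responses = []
    for case in cases:
        prompt = template
        for name, value in case.items():
            prompt = prompt.replace("{{" + name + "}}", value)
        responses.append(call_model(prompt))
    return responses


def fake_model(prompt: str) -> str:
    """Stand-in for a model call (assumption): flags crash reports as high."""
    return "high" if "crashes" in prompt else "low"


cases = load_test_cases(CSV_TEXT)
responses = run_suite(TEMPLATE, cases, fake_model)
print(responses)  # ['high', 'low']
```

Passing the model call in as a function keeps the test data separate from the prompt, so the same cases can be reused when the prompt changes.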

App screen of comparison mode of different prompt responses

Evaluate model responses and iterate on prompts

Refining your prompt now takes fewer steps: create a new version of the prompt, re-run the test suite, and iterate quickly on the results. You can also compare the outputs of two or more prompts side by side.
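
Conceptually, a side-by-side comparison runs every prompt version on the same inputs and lines up the outputs by test case. The sketch below illustrates that idea under stated assumptions: the version names, templates, placeholder syntax, and compare function are hypothetical, and fake_model is a canned stand-in for Claude rather than a real API call.

```python
from typing import Callable

# Hypothetical prompt versions with an assumed {{REQUEST}} placeholder.
VERSIONS = {
    "v1": "Triage this request: {{REQUEST}}",
    "v2": "Triage this request in one word: {{REQUEST}}",
}

INPUTS = ["The app crashes on login.", "Can I change my avatar?"]


def compare(
    versions: dict[str, str],
    inputs: list[str],
    call_model: Callable[[str], str],
) -> list[dict[str, str]]:
    """Hypothetical helper: one row per input, one column per prompt version."""
    rows = []
    for text in inputs:
        row = {"input": text}
        for name, template in versions.items():
            row[name] = call_model(template.replace("{{REQUEST}}", text))
        rows.append(row)
    return rows


def fake_model(prompt: str) -> str:
    """Stand-in (assumption): terse only when the prompt asks for one word."""
    label = "high" if "crashes" in prompt else "low"
    return label if "one word" in prompt else f"This looks {label} priority."


rows = compare(VERSIONS, INPUTS, fake_model)
for row in rows:
    print(" | ".join(row.values()))
```

Holding the inputs fixed makes it easier to attribute a difference within a row to the prompt change, although a real model's output can also vary between runs.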

You can even have subject matter experts grade responses on a 5-point scale to see whether your changes have improved quality. Together, side-by-side comparison and grading offer a faster, more accessible way to improve model performance.
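
One simple way to read those grades, sketched here as an illustration rather than as the Console's own reporting, is to compare the average for each prompt version and count the test cases that improved or regressed. It assumes grades run from 1 to 5 with higher meaning better; the summarize function is hypothetical and the grades are made-up placeholders.

```python
from statistics import mean


def summarize(before: list[int], after: list[int]) -> dict[str, float]:
    """Hypothetical helper: compare paired grades for two prompt versions."""
    if not before or len(before) != len(after):
        raise ValueError("need one grade per test case for each version")
    # Assumption: the 5-point scale runs from 1 (worst) to 5 (best).
    if any(not 1 <= grade <= 5 for grade in before + after):
        raise ValueError("grades must be between 1 and 5")
    deltas = [new - old for old, new in zip(before, after)]
    return {
        "mean_before": mean(before),
        "mean_after": mean(after),
        "improved": sum(delta > 0 for delta in deltas),
        "regressed": sum(delta < 0 for delta in deltas),
    }


# Placeholder grades, not real results; position i is test case i in both lists.
summary = summarize(before=[3, 2, 4, 3], after=[4, 4, 3, 5])
print(summary)
```

The per-case counts matter because a higher average can hide a regression: in the placeholder grades, the third test case drops from 4 to 3 even though the mean rises.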

Get started

Test case generation and output comparison features are available to all users on the Anthropic Console. To learn more about how to generate and evaluate prompts with Claude, check out our docs.
