Expanding Claude for Nonprofits

Our Claude for Nonprofits plugin brings new skills to every verified nonprofit organization, taking on the operational work that stretches small teams across fundraising, marketing, and hiring.

  • Date: October 26, 2026
  • Reading time: 7 min

Today, we're releasing the Claude for Nonprofits plugin, a set of skills and connectors built with ~30 nonprofits. It helps teams set up Claude responsibly with their organization's context and policies, supports fundraising from research through reporting, and takes on the operational work that stretches small teams. We're also planning to extend Claude Corps, our program for placing early-career fellows in U.S. nonprofits, through a partnership with Taproot.

As a public benefit corporation, Anthropic has a responsibility to make sure our products are accessible and useful to organizations working on the world’s hardest problems. Last December, we launched Claude for Nonprofits with discounts of up to 75%, connectors for Blackbaud, Candid, and Benevity, and a free AI Fluency course built with GivingTuesday. More than 25,000 nonprofits now use Claude in their work. Most of those organizations are small, local operations: more than 75% of them have fewer than 10 Claude seats. We think today's update will have the biggest impact on these organizations.

Katherine Rodrigues, who leads AI Transformation at the International Rescue Committee (IRC), explains how Claude helped the organization spot a spike in pneumonia cases and mobilize its response.

We’ve spent the last year working directly with nonprofits to meet their needs. We expanded nonprofit plans to include the same models as our standard Team and Enterprise plans, opened the Team plan to organizations with as few as two people, and included Claude Code in nonprofit plans at no additional cost. And during the United Nations General Assembly in September, we launched a new discount of ~90% for verified nonprofits in low- and middle-income countries, bringing standard Team seats to $3/user/month.

Cost is only one barrier. Nonprofits told us two others stood in the way: a lack of people with the skills to put AI to work, and a lack of tools built specifically for how nonprofits operate.

  • Too few people with AI skills. Claude Corps is placing 1,000 early-career fellows in at least 400 U.S. nonprofits to build with Claude alongside their teams. Hosts range from large organizations to small, local teams, and include food banks, art museums, and veteran support organizations. We’re now planning to extend this program through a partnership with Taproot, which would match nonprofits with experienced pro bono consultants for shorter, project-based work. A growing group of partners can support nonprofit adoption, including Accenture, Boston Consulting Group (BCG), The Bridgespan Group, Civis Analytics, Deloitte, fusionSpan, Idealist Consulting, Myridius, SapienAI, Slalom, v4c.ai, and Vera Solutions. And for teams getting started on their own, we’re hosting two live webinars: Claude for Nonprofits: An Admin's Guide to Data Handling and AI Use Policy, for admins, on November 10, and Claude for Nonprofits: A Staff Guide to Making Claude Useful on Day One, for staff, on November 12.
  • Too few tools built to meet nonprofits where they are. We built the skills we're releasing today with the nonprofits in our Design Partner Circle. The group includes ~30 organizations, from small teams serving one region of the United States to international organizations operating in dozens of countries, working on education, economic mobility, health, humanitarian response, and more. Many are funders themselves. This fall, fundraisers, operations leads, and chiefs of staff at many of these organizations tried early versions of our skills on real work and told us what wasn't working. We brainstormed, iterated, and revised the skills based on what we heard.

What's in the plugin

We’re starting with three areas nonprofits told us were most urgent, especially as year-end fundraising picks up.

Extend your team

Many nonprofits told us the same thing: there are more jobs to do than people to do them, so everyone covers several roles at once. Claude extends your team, so a small staff can work like a bigger one and spend more of its time on the mission.

  • Marketing: plan a campaign sized to your team’s bandwidth, teach Claude to draft in your organization’s voice, and get a second read on your content before it goes out.
  • Hiring and people: build a job post with an interview guide and scoring rubric, plan a new hire's first 90 days, and answer staff questions from your own handbook.
  • Board and leadership: see what skills your board is missing, draft outreach to the candidates you have in mind, get new members up to speed with an orientation packet, and plan the deck for your next meeting.

Set up Claude responsibly: security, governance, and context

Claude works best when it has your organization’s context, including your mission, programs, workstreams, communication principles, and policies, and when your staff have clear rules for working with it. Start by asking Claude to:

  • Map your organization. Claude asks where you keep each kind of record (like donor data, grant files, finances, and policies) and, with memory on, saves that map for each person. It then offers to connect the tools it can't reach yet. Every other skill in the plugin reads the map first, so Claude knows where to look and you don't have to point it to the same source for each task.
  • Check what your AI policy allows. Staff can ask "Can I use Claude for this?" and get an answer based on your organization's own AI policy. (No policy yet? See the Claude Academy tutorial below.)
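For technically minded teams, the idea behind the map can be pictured with a minimal sketch. It is an illustration only, not how the plugin actually stores or reads the map: the data structure, the names (`Source`, `ORG_MAP`, `plan_task`), and the sample tool assignments are all hypothetical.

```python
from dataclasses import dataclass


@dataclass(frozen=True)
class Source:
    """Hypothetical record of where one kind of data lives."""
    tool: str
    connected: bool  # True if the tool is already reachable


# Hypothetical map: record type -> location. Sample values are assumptions.
ORG_MAP = {
    "donor data": Source("donor database", connected=True),
    "grant files": Source("shared drive", connected=True),
    "finances": Source("accounting system", connected=False),
    "policies": Source("shared drive", connected=True),
}


def plan_task(org_map, needed):
    """Consult the map before a task and sort the needed record types."""
    plan = {"ready": {}, "offer_to_connect": [], "ask_user": []}
    for record_type in needed:
        source = org_map.get(record_type)
        if source is None:
            # Not on the map yet, so the user has to say where it lives.
            plan["ask_user"].append(record_type)
        elif source.connected:
            # Known and reachable: no need to ask again.
            plan["ready"][record_type] = source.tool
        elif source.tool not in plan["offer_to_connect"]:
            # Known but unreachable: offer the connection once per tool.
            plan["offer_to_connect"].append(source.tool)
    return plan


# A grant report might need these three kinds of records.
report_plan = plan_task(ORG_MAP, ["grant files", "finances", "program data"])
```

In this sketch, the grant files are ready to use, the accounting system is offered as a connection, and only the unmapped program data requires a question to staff.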

Fund your mission

Fundraising is the lifeline for nonprofits, and it matters even more toward the end of the year. It's also time-intensive and process-heavy, which can be challenging for small organizations. The plugin supports the full fundraising lifecycle, freeing up your team's time for the irreplaceable human work, like managing relationships and deciding which opportunities to pursue.

  • Find the right funders and grants. Research donors, foundations, and companies, and surface open grants, with sources cited.
  • Decide what to pursue. Forward an RFP and get a breakdown of eligibility, requirements, and what it would take to compete.
  • Write proposals and reports. Turn an RFP into a requirements list and a first draft built from your own material. Grant reports include sources for their figures.
  • Keep relationships warm. Get a brief before a funder call, a write-up and thank-you note after, and donor updates in your voice. Ask how to re-engage donors and receive a stewardship plan.

Safety and security for your mission

Nonprofits hold sensitive information about the people they serve. Admins manage who has access and which connectors your organization can use, and we don’t train our models on your data by default. IT teams can find our security and compliance documentation in the Anthropic Trust Center, and our new Claude Academy tutorial, Claude for Nonprofits: Data handling and your AI use policy, walks admins through how Claude handles their data and how to draft and roll out a simple AI use policy.

Help us shape what’s next

This plugin is the first of several releases we will build with nonprofit organizations. Thank you to every organization that has given its time so far. Tell us what would help your team most, and let us know if you want to work more closely with us to shape upcoming releases.

The Claude for Nonprofits plugin is installed automatically for nonprofits on Team and Enterprise plans, at no additional cost. To begin, ask Claude to map where your organization keeps its information, since the other skills build on that map. To see the skills at work, visit Claude Academy.

Nonprofits not yet using Claude can see plans and pricing.

Discover more ways our Beneficial Deployments team partners with nonprofits.
