Find and build on artifacts your coworkers share

A new Explore page helps your team find what coworkers share, and a public page offers ideas to anyone

  • Product: Claude apps
  • Date: December 9, 2026
  • Reading time: 5 min

Starting today, when a coworker makes something useful with Claude and shares it on the Explore page, you can use it or make your own version instead of starting from scratch. Companies on Team and Enterprise plans get their own Explore page, and anyone can browse a public one. Explore is in beta on web and desktop. It’s off by default on Enterprise, and the public page isn’t available in the EU or UK.

An artifact is something you make by describing it to Claude, like a dashboard or a pricing calculator. Artifacts can use live data, you can ask Claude questions inside them, and you can install them as apps on Mac or Windows. The Anthropic team that builds artifacts runs its weekly meeting in one.

See what your coworkers have shared

When someone at work makes something with Claude, it tends to stay with them and whoever they shared it with directly. Someone on another team may end up making the same thing. Now that person can check Explore first and build on the original.

For example, if someone makes a task tracker, their team can use it as is, but another team may need different stages or approvals. Someone on that team can choose “Make your own” to get a private copy, then tell Claude what’s different. If you like what someone made, you can also see what else they’ve shared.

As your team makes more artifacts, the most useful ones can get harder to find. Ask an admin to feature them at the top of the page, such as the ones new hires should see first.

Klaviyo’s teams have made more than 7,000 artifacts this year, including dashboards for tracking Black Friday and Cyber Monday metrics, internal calculators, and playbooks for handling customer escalations.

[Image: The Explore page in Claude, with Klaviyo’s BFCM 2026 Interface Usage Tracking featured under “Picked for you”]

“Explore has meaningfully helped us search and manage artifacts across the enterprise. Klaviyos can now easily find useful dashboards and custom tools created by other teams and build their own versions instead of starting from scratch.”
Kyle Jiang, Lead AI Architect, AI Apps & Platform, Klaviyo

Your company’s Explore page only shows you artifacts you can already open. If a coworker makes their own version of your artifact, their copy may include your original’s files and any saved data they can see, so check what’s there before you share.

Get ideas from people at Anthropic and other creators

At Anthropic, we share what we’re working on, including artifacts, all the time. Someone posts something in Slack, often before it’s done, and says why they made it. People try it and ask how it works, and some of them go off and make their own. A lot of our projects get started this way. Claude Code began as a short demo that an engineer posted to get feedback. Seeing what someone in a similar job has made can give you an idea for something of your own.

We wanted the public Explore page to feel like a small exhibition, so we chose each featured artifact ourselves. We’re starting with work from people at Anthropic and a few creators we invited.

[Image: The public Explore page on a laptop, with the heading “I'm in the mood for anything”]

You can browse the public Explore page without logging in. When something gives you an idea, choose “Make your own” and describe what you’d change. You’ll need a Claude account for that step, but you don’t need to code.

The original still belongs to the person who made it, and copies from the public page don’t include saved data. We haven’t verified everything these artifacts do, so check what an artifact can access before you connect your accounts.

Share your own work

When you’re ready to share an artifact with your company, make sure “Show on Explore” is on. On Ultra, you can claim a username and make your profile public. Pick a username you like, because you can’t change it later. Team and Enterprise profiles can’t be made public. In the EU and UK, the public page and public profiles aren’t available, but you can still claim a username with an Ultra plan.

[Image: A public profile page for June with three artifacts: a pricing calculator, a shift schedule, and a stock tracker]
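Because these options depend on both plan and region, it may help to see them written out as a rough sketch for the Ultra plan. The function, its parameter, and the region strings are hypothetical and aren’t part of any Claude API.

```python
# Illustrative sketch only: every name here is hypothetical, not a Claude API.
RESTRICTED_REGIONS = {"EU", "UK"}  # no public page or public profiles


def ultra_profile_options(region: str) -> dict:
    """Return which sharing options apply on Ultra for a region."""
    restricted = region in RESTRICTED_REGIONS
    return {
        "browse_public_page": not restricted,
        # Usernames are available on Ultra even in the EU and UK.
        "claim_username": True,
        # Public profiles aren't available in the EU and UK.
        "public_profile": not restricted,
    }


print(ultra_profile_options("UK"))
```

Someone on Ultra in the UK can claim a username but can’t make a profile public.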

Getting started

Go to claude.ai/explore and try an artifact. On Team and Enterprise, select Explore in the sidebar to find your company’s page. If you don’t see it, ask an owner to turn it on in organization settings.

For admins: Explore is on by default for Team. On Enterprise, it’s off until an owner turns it on. It isn’t available to HIPAA-ready organizations yet. Owners, admins, and people they choose can feature an artifact even if its creator didn’t add it to Explore, unless the creator turned off “Show on Explore.” Anyone can take their own work off the page, and owners can remove anything.
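The admin rules above can be summarized in a minimal sketch. All function names, parameters, and role strings are hypothetical and aren’t part of any Claude API.

```python
from typing import Optional

# Illustrative sketch only: every name here is hypothetical, not a Claude API.
# "delegate" stands for a person chosen by an owner or admin.
CURATOR_ROLES = {"owner", "admin", "delegate"}


def explore_enabled(plan: str, hipaa_ready: bool,
                    owner_setting: Optional[bool] = None) -> bool:
    """Is the company Explore page on? owner_setting=None means untouched."""
    if hipaa_ready or plan not in {"team", "enterprise"}:
        return False
    if owner_setting is not None:
        # An owner turns Explore on in organization settings.
        return owner_setting
    return plan == "team"  # on by default for Team, off for Enterprise


def can_feature(role: str, show_on_explore: Optional[bool]) -> bool:
    """show_on_explore: True = on, False = turned off, None = never added."""
    # Featuring is blocked when the creator turned off "Show on Explore".
    return role in CURATOR_ROLES and show_on_explore is not False


print(explore_enabled("enterprise", hipaa_ready=False))  # False
print(can_feature("admin", show_on_explore=None))        # True
```

The sketch treats “never added” and “turned off” as different states, because work can be featured in the first case but not the second.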
