Extending Claude’s capabilities with skills and MCP servers

Learn how skills and MCP work together to build agents that follow your workflows and use external systems and platforms effectively.

  • Product: Claude apps, Claude Platform
  • Date: December 19, 2025
  • Reading time: 11 min

Update: We've published Agent Skills as an open standard for cross-platform portability. (December 18, 2025)

Since launching Skills, two of the biggest questions we’ve heard from customers are: "How do skills and MCP work together? When should I use one versus the other?"

Model Context Protocol (MCP) connects Claude to third-party tools, and skills teach Claude how to use them well. When you combine both, you can build agents that follow your team’s workflows, not generic processes that require constant correction.

For example, an MCP connection to Notion lets Claude search your workspace. Add a skill for meeting prep, and Claude knows which pages to pull from, how to format the prep document, and what your team’s standards are for delivering meeting notes. The connection becomes useful instead of just available.

In this article, we break down the relationship between skills and MCP, explain how to combine them into agents that follow your workflows and produce consistent outputs, and walk through real-world examples of the two working together.

Understanding skills and MCP

You walk into a hardware store looking to fix a broken cabinet. The store has everything you need (wood glue, clamps, replacement hinges), but knowing which items to buy and how to use them is a different problem.

MCP is like having access to the aisles. All the inventory in the world won't help if you don't know which items you need or how to use them. A skill is like the helpful employee who walks you through the repair, points you to the right supplies, and shows you proper technique.

Put more concretely, an MCP server gives Claude access to your external systems, services, and platforms, while skills provide the context that tells Claude what to do with that access.

Without the context that skills provide, Claude has to guess at what you want. With a skill, Claude can follow your playbook instead.
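To make "playbook" concrete, here is a minimal sketch of what a meeting prep skill might contain. A skill is defined in a SKILL.md file whose frontmatter carries a name and a description, followed by instructions. The instruction text and the `parse_skill` helper are hypothetical, and the parser assumes flat `key: value` frontmatter rather than full YAML.

```python
# Hypothetical skill text: the steps and standards are illustrative only.
SKILL_MD = """\
---
name: meeting-prep
description: Prepare a pre-read from workspace pages before a meeting.
---
1. Search the project page, then previous meeting notes.
2. Summarize open decisions in five bullets or fewer.
3. End the document with a list of owners and due dates.
"""


def parse_skill(text: str) -> tuple[dict[str, str], str]:
    """Split a SKILL.md string into frontmatter fields and the instruction body."""
    # The first two "---" lines delimit the frontmatter.
    _, frontmatter, body = text.split("---\n", 2)
    # Assumption: one flat "key: value" pair per line, no nested YAML.
    fields = dict(line.split(": ", 1) for line in frontmatter.splitlines())
    return fields, body.strip()


meta, playbook = parse_skill(SKILL_MD)
print(meta["name"])
print(playbook)
```

Nothing in the file describes how to reach the workspace. That part belongs to the MCP connection.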

Why skills and MCP work well together

MCP handles connectivity: secure, standardized access to external systems. Whether you're connecting to GitHub, Salesforce, Notion, or your own internal APIs, MCP servers give Claude the ability to reach your tools and data.

Skills handle expertise: the domain knowledge and workflow logic that turn raw tool access into reliable outcomes. A skill knows when to query your CRM, what to look for in the results, how to format the output, and which edge cases require different handling.

This separation keeps the architecture composable. A single skill can orchestrate multiple MCP servers, while a single MCP server can support dozens of different skills. Add a new connection, and existing skills can incorporate it. Refine a skill, and it works across all your connected tools.
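One way to picture this many-to-many relationship is as a mapping from skills to the servers they rely on. The sketch below is only a mental model: the skill names, the requirements table, and both helpers are hypothetical, not a declaration format that skills actually use.

```python
# Hypothetical mapping from each skill to the MCP servers it relies on.
SKILL_REQUIREMENTS: dict[str, set[str]] = {
    "meeting-prep": {"notion"},
    "knowledge-capture": {"notion"},
    "pipeline-review": {"salesforce", "slack"},
}


def runnable_skills(connected: set[str]) -> list[str]:
    """Return the skills whose required servers are all connected."""
    return sorted(s for s, needs in SKILL_REQUIREMENTS.items() if needs <= connected)


def skills_using(server: str) -> list[str]:
    """Return the skills that share a single server."""
    return sorted(s for s, needs in SKILL_REQUIREMENTS.items() if server in needs)


print(skills_using("notion"))                              # one server, several skills
print(runnable_skills({"notion"}))                         # before adding connections
print(runnable_skills({"notion", "salesforce", "slack"}))  # after adding connections
```

In this model, connecting Salesforce and Slack makes `pipeline-review` usable without changing the two Notion skills.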

When you combine skills and MCP, you get:

Clear discovery: Claude stops guessing where to look. A meeting prep skill might specify: check the project page first, then previous meeting notes, then stakeholder profiles. A research skill might say: start with the shared drive, cross-reference against the CRM, then fill gaps with web search. The skill encodes institutional knowledge about which sources matter for which tasks.

Reliable orchestration: Multi-step workflows become predictable. Without a skill, Claude might pull data and format it before checking whether it has everything. Skills define the sequence explicitly, so Claude executes the workflow the same way every time.

Consistent performance: Outputs meet your standards instead of arriving as generic results that need editing. Skills define what "done" looks like for your team: the right structure, the right level of detail, the right tone for your audience.
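All three properties can be sketched in code using the research skill's order of shared drive, then CRM, then web search. A real skill would usually state this logic as written instructions. Here, the required fields, the conflict note, and the stub sources standing in for MCP calls are all assumptions.

```python
from typing import Callable

# A source stands in for an MCP call: topic in, facts out (hypothetical shape).
Source = Callable[[str], dict[str, str]]

# Hypothetical definition of "done": these fields, in this order.
REQUIRED = ("owner", "industry", "headcount")


def research(topic: str, drive: Source, crm: Source, web: Source) -> str:
    # Discovery: start with the shared drive.
    facts = dict(drive(topic))
    # Cross-reference against the CRM and annotate any disagreement.
    for key, value in crm(topic).items():
        if key in facts and facts[key] != value:
            facts[key] = f"{facts[key]} (CRM says: {value})"
        else:
            facts[key] = value
    # Search the web only if gaps remain, and never overwrite internal data.
    if any(key not in facts for key in REQUIRED):
        for key, value in web(topic).items():
            facts.setdefault(key, value)
    # Orchestration: check completeness before formatting anything.
    missing = [key for key in REQUIRED if key not in facts]
    if missing:
        raise ValueError(f"missing fields: {missing}")
    # Performance: always emit the same structure.
    return "\n".join(f"{key.title()}: {facts[key]}" for key in REQUIRED)


# Placeholder data for illustration.
brief = research(
    "Example Co",
    drive=lambda t: {"owner": "Team A", "industry": "Retail"},
    crm=lambda t: {"owner": "Team B"},
    web=lambda t: {"headcount": "500", "industry": "Logistics"},
)
print(brief)
```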

Over time, teams build up collections of interrelated skills and connections that give Claude expertise in their specific domain.

Further reading: Tim O'Reilly on what MCP and skills mean for open source AI

How skills and MCP work together: MCP provides tool access, skills provide workflow logic.

Where skills and MCP may overlap

MCP servers may contain instructions in the form of tool usage hints and prompts for common tasks. This keeps tool-specific knowledge close to the tool. However, these instructions should be kept generic by design.

The rule of thumb: MCP instructions cover how to use the server and its tools correctly. Skill instructions cover how to use those tools for a given process or in a multi-server workflow.

For example, a Salesforce MCP server might specify query syntax and API formats. A skill would specify which records to check first, how to cross-reference them against Slack conversations for recent context, and how to structure the output for your team's pipeline review.
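A rough sketch of that split: the server's tool definition carries only generic usage hints, while the skill decides which calls happen and in what order. The `name`/`description`/`inputSchema` fields and the `tools/call` message shape follow the MCP specification. The tool names (`run_query`, `search_messages`), the hint text, and the query strings are hypothetical, not the actual Salesforce or Slack server APIs.

```python
import json

# Server layer: a generic hint that holds for any team (hypothetical tool).
QUERY_TOOL = {
    "name": "run_query",
    "description": "Run a read-only query. Dates must use YYYY-MM-DD.",
    "inputSchema": {
        "type": "object",
        "properties": {"query": {"type": "string"}},
        "required": ["query"],
    },
}


def tool_call(request_id: int, name: str, arguments: dict) -> dict:
    """Build a JSON-RPC 2.0 tools/call request."""
    return {
        "jsonrpc": "2.0",
        "id": request_id,
        "method": "tools/call",
        "params": {"name": name, "arguments": arguments},
    }


def pipeline_review_plan(account: str) -> list[tuple[str, dict]]:
    """Skill layer: CRM records first, then Slack for recent context."""
    return [
        ("salesforce", tool_call(1, QUERY_TOOL["name"],
                                 {"query": f"open opportunities for {account}"})),
        # "search_messages" is a hypothetical Slack tool name.
        ("slack", tool_call(2, "search_messages", {"query": account})),
    ]


for server, request in pipeline_review_plan("Example Co"):
    print(server, json.dumps(request))
```

The tool definition never mentions pipeline reviews, so other skills can reuse it unchanged.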

When combining MCP servers and skills, watch for conflicting instructions. If your MCP server says to return JSON and your skill says to format as markdown tables, Claude has to guess which one is right. Let MCP handle connectivity, and let skills handle presentation, sequencing, and workflow logic.
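One way to avoid that conflict is to treat JSON as the data format and markdown as a presentation step the skill owns. In this minimal sketch, the payload, the column names, and the `to_markdown_table` helper are hypothetical.

```python
import json

# Placeholder for what a server might return: data only, no presentation rules.
payload = '[{"deal": "Renewal", "stage": "Negotiation", "id": 7}]'


def to_markdown_table(raw: str, columns: list[str]) -> str:
    """Skill-side step: select columns from JSON rows and render a markdown table."""
    rows = json.loads(raw)
    lines = [
        "| " + " | ".join(columns) + " |",
        "|" + " --- |" * len(columns),
    ]
    for row in rows:
        # Escape pipes so cell text cannot break the table layout.
        cells = (str(row.get(c, "")).replace("|", "\\|") for c in columns)
        lines.append("| " + " | ".join(cells) + " |")
    return "\n".join(lines)


table = to_markdown_table(payload, ["deal", "stage"])
print(table)
```

The two instructions now apply to different stages, so both can be followed.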

Further reading: Learn how skills use progressive disclosure to load context on demand and programmatic tool calling to orchestrate MCP tools efficiently.

Real-world examples of using skills and MCP together

Now let's look at how skills and MCP combine in real workflows. We'll walk through two examples: financial analysts pulling live market data for company valuations, and project managers using Notion's Meeting Intelligence skill for meeting prep.

In both cases, MCP servers provide access to the tools, and skills define what to do with them.

Financial analysis: A skill for automating company valuations

Anthropic released a set of pre-built skills for common financial workflows, including comparable company analysis, a standard valuation method. Analysts doing this work spend hours pulling financial metrics from multiple sources, applying the same valuation methodology, and formatting outputs to meet compliance standards. It's repetitive, error-prone, and exactly the kind of workflow that benefits from skills and MCP working together.

Skill: Comparable company analysis automates this valuation workflow, pulling data from multiple sources, applying consistent methodology, and formatting outputs to specific standards.

MCP servers: Connections to S&P Capital IQ, Daloopa, and Morningstar for live market data

Workflow:

  1. Skill identifies which data sources to query (Discovery)
  2. MCP connections pull live financial data
  3. Skill applies methodology and formats output (Orchestration)
  4. Skill validates against compliance requirements (Performance)
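The four steps above can be sketched as follows. This is not Anthropic's skill: the median EV/EBITDA method, the three-peer minimum, the provider names, and every figure are assumptions chosen for illustration, and a dictionary stands in for the MCP connections.

```python
from dataclasses import dataclass
from statistics import median


@dataclass(frozen=True)
class Peer:
    name: str
    ev: float      # enterprise value
    ebitda: float
    source: str    # where the figures came from


# Placeholder data standing in for live MCP responses (not real figures).
STUB_DATA = {
    "provider_a": [Peer("A", 1000, 100, "provider_a"), Peer("B", 1800, 150, "provider_a")],
    "provider_b": [Peer("C", 700, 50, "provider_b"), Peer("D", 400, -20, "provider_b")],
}
MIN_PEERS = 3  # hypothetical compliance rule


def value_company(target_ebitda: float) -> dict:
    # 1. Discovery: the skill names the sources to query.
    sources = ("provider_a", "provider_b")
    # 2. Data pull: MCP calls in practice, a dictionary lookup here.
    peers = [peer for source in sources for peer in STUB_DATA[source]]
    # 3. Methodology: drop non-positive EBITDA, then take the median multiple.
    usable = [peer for peer in peers if peer.ebitda > 0]
    if not usable:
        raise ValueError("no peers with positive EBITDA")
    multiple = median(peer.ev / peer.ebitda for peer in usable)
    summary = f"{multiple:.1f}x EV/EBITDA implies EV of {multiple * target_ebitda:,.0f}"
    # 4. Validation: enough peers, and every peer cites a source.
    compliant = len(usable) >= MIN_PEERS and all(peer.source for peer in usable)
    return {"summary": summary, "compliant": compliant}


result = value_company(80)
print(result)
```

With the placeholder figures, the usable multiples are 10x, 12x, and 14x, so the median is 12x and the implied enterprise value is 12 × 80 = 960.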

Meeting preparation: Notion's Meeting Intelligence skill

Meeting prep is tedious. You need to pull context from multiple places, such as project docs, previous meeting notes, and stakeholder info, then synthesize it into a pre-read and an agenda. It's the kind of multi-step process you end up re-explaining every time.

Skill: Meeting Intelligence defines which pages to search, how to structure outputs, and which sections to include.

MCP server: Notion connection that searches, reads, and creates pages

Workflow:

  1. Skill identifies relevant pages to search, including projects, previous meetings, stakeholder info (Discovery)
  2. MCP connection searches and retrieves content from Notion
  3. Skill structures two documents: internal pre-read and external agenda (Orchestration)
  4. MCP connection saves both documents to Notion, organized and linked
  5. Skill ensures outputs match formatting standards (Performance)
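These five steps can be modeled with an in-memory stand-in for the Notion connection. This is a sketch of the pattern, not Notion's skill or API: `FakeWorkspace`, its methods, the page titles, and the formatting check are all hypothetical.

```python
class FakeWorkspace:
    """Hypothetical stand-in for an MCP connection that searches, reads, and creates pages."""

    def __init__(self, pages: dict[str, str]) -> None:
        self.pages = dict(pages)

    def search(self, term: str) -> list[str]:
        return [title for title in self.pages if term.lower() in title.lower()]

    def read(self, title: str) -> str:
        return self.pages[title]

    def create(self, title: str, body: str) -> None:
        self.pages[title] = body


def prepare_meeting(ws: FakeWorkspace, topic: str) -> bool:
    # 1. Discovery: the skill decides what to search for.
    terms = [f"{topic} project", f"{topic} notes", f"{topic} stakeholders"]
    # 2. Retrieval through the connection.
    found = {title: ws.read(title) for term in terms for title in ws.search(term)}
    # 3. Orchestration: internal pre-read gets content, external agenda gets titles only.
    pre_title, agenda_title = f"{topic} pre-read", f"{topic} agenda"
    pre_read = "Background\n" + "\n".join(found.values()) + f"\nSee also: {agenda_title}"
    agenda = "Agenda\n" + "\n".join(f"- Review {title}" for title in found)
    # 4. Save both documents; the pre-read links to the agenda.
    ws.create(pre_title, pre_read)
    ws.create(agenda_title, agenda)
    # 5. Performance: read the saved pages back and check the required headings.
    return (ws.read(pre_title).startswith("Background")
            and ws.read(agenda_title).startswith("Agenda"))


# Placeholder pages for illustration.
workspace = FakeWorkspace({
    "Launch project": "Ship date under review.",
    "Launch notes": "Pricing still open.",
})
passed = prepare_meeting(workspace, "Launch")
print(passed)
```

The link runs only from the pre-read to the agenda, so the external document doesn't expose internal notes.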

When to use skills vs. MCP

Skills and MCP solve different problems, but deciding which to use for a specific workflow isn't always obvious.

What to use skills for

Skills capture the knowledge that would otherwise live in your head, or that gets re-explained every time someone new joins the team. They work best for:

  • Multi-step workflows involving tools: Meeting prep that pulls from multiple sources, then creates structured documents
  • Processes where consistency matters: Quarterly financial analyses that must follow the same methodology every time, compliance reviews with mandatory checkpoints
  • Domain expertise you want to capture and share: Research methodologies, code review standards, writing guidelines
  • Workflows that should survive when team members leave: Institutional knowledge encoded in reusable instructions

What to use MCP servers for

MCP extends what Claude can access and use. Use an MCP server when you need:

  • Real-time data access: Searching Notion pages, reading Slack messages, querying databases
  • Actions in external systems: Creating GitHub issues, updating project management tools, sending notifications
  • File operations: Reading from and writing to Google Drive, accessing local filesystems
  • API integrations: Connecting to services that don't have native Claude support

If you're explaining how to do something, that's a skill. If you need Claude to access something, that's MCP.

Quick reference table: How skills and MCP differ

                 Skills                                     MCP
What it is       Procedural knowledge                       Tool connectivity
What it does     Teaches Claude how to do something         Gives Claude access to something
When it loads    On demand, when relevant                   Always available once connected
Contains         Instructions, scripts, templates, assets   Tools, resources, prompts
Token behavior   Loads on demand, preserving context        Definitions loaded upfront
Best for         Workflows, standards, methodology          Data access, API calls, external actions
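
The loading and token rows can be illustrated with a toy context builder. It assumes that a skill's short name and description stay visible while its full instructions load only when relevant. The keyword match is a crude stand-in for Claude's own relevance judgment, and all names and strings are hypothetical.

```python
# Hypothetical tool definitions: present in context as soon as the server is connected.
TOOL_DEFINITIONS = [
    "search_pages(query): find pages",
    "create_page(title, body): add a page",
]

# Hypothetical skills: a short description plus a longer instruction body.
SKILLS = {
    "meeting-prep": {
        "keyword": "meeting",
        "description": "Prepare a pre-read and agenda.",
        "body": "Search projects, notes, and stakeholders, then draft two documents.",
    },
    "valuation": {
        "keyword": "valuation",
        "description": "Run a comparable company analysis.",
        "body": "Pull peer metrics, apply the methodology, then validate the output.",
    },
}


def build_context(task: str) -> list[str]:
    context = list(TOOL_DEFINITIONS)  # loaded upfront for every task
    context += [f"{name}: {s['description']}" for name, s in SKILLS.items()]
    # Full instructions are added only for skills that match the task.
    context += [s["body"] for s in SKILLS.values() if s["keyword"] in task.lower()]
    return context


print(build_context("Prep my Monday meeting"))
```

In this model, adding a skill costs one short line on unrelated tasks, while adding a tool costs its full definition on every task.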

Common questions

Do skills replace MCP?

No. Skills and MCP solve different problems. MCP provides connectivity to external tools and data. Skills provide procedural knowledge for how to use that connectivity effectively. Most powerful workflows use both.

Can one skill use multiple MCP servers?

Yes. A single skill can coordinate multiple MCP servers at once. A technical competitive analysis skill might search Google Drive for internal research, pull competitor repos from GitHub, and gather market data via web search.
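Because those three lookups don't depend on one another, they could run concurrently and be merged afterward. A minimal sketch, assuming hypothetical stub coroutines in place of the Google Drive, GitHub, and web search connections:

```python
import asyncio


# Hypothetical stubs standing in for three separate connections.
async def search_drive(name: str) -> str:
    return f"internal research on {name}"


async def fetch_repos(name: str) -> str:
    return f"public repos for {name}"


async def web_search(name: str) -> str:
    return f"market data on {name}"


async def competitive_analysis(name: str) -> dict[str, str]:
    # gather() schedules the lookups concurrently and returns results in argument order.
    drive, repos, market = await asyncio.gather(
        search_drive(name), fetch_repos(name), web_search(name)
    )
    # The skill decides how results map onto report sections.
    return {"Internal view": drive, "Technical footprint": repos, "Market": market}


report = asyncio.run(competitive_analysis("Example Co"))
print(report)
```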

Can I build multiple skills for one MCP server?

Yes. Each additional skill gets more value out of the same MCP connection. Notion demonstrates this pattern with separate skills for meeting prep, research, knowledge capture, and spec-to-implementation.
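One way to see why this works: each skill arranges the same small set of tools into a different sequence. The tool names and step lists below are hypothetical and do not describe Notion's actual skills.

```python
# Hypothetical tools exposed by a single server.
SERVER_TOOLS = {"search", "read", "create"}

# Hypothetical skills, each a different sequence over those tools.
SKILL_STEPS = {
    "meeting-prep": ["search", "read", "create", "create"],
    "research": ["search", "read", "search", "read"],
    "knowledge-capture": ["search", "create"],
}


def unsupported_steps(steps: list[str], tools: set[str]) -> list[str]:
    """Return the steps that call a tool the server does not expose."""
    return [step for step in steps if step not in tools]


for skill, steps in SKILL_STEPS.items():
    print(skill, unsupported_steps(steps, SERVER_TOOLS) or "ok")
```

A check like this could help catch a skill that refers to a tool the connected server doesn't offer.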

Getting started

Ready to build with skills and MCP? Here's how to start:

With skills:

With MCP:

Combine both:

  • Connect an MCP server, then add a skill that uses it

Extending Claude's capabilities with skills and MCP | Claude by Anthropic