Fine-tune Claude 3 Haiku in Amazon Bedrock

Claude 3 Haiku can now be fine-tuned in Amazon Bedrock with custom training data, enabling faster, more accurate performance at lower cost.

  • Product: Claude Platform
  • Date: July 10, 2024
  • Reading time: 6 min

[Figure: graph showing fine-tuning with Claude 3 Haiku]

Update: Fine-tuning Claude 3 Haiku in Amazon Bedrock is generally available. (November 1, 2024)

Customers can now fine-tune Claude 3 Haiku, our fastest and most cost-effective model, in Amazon Bedrock. Fine-tuning customizes the model's knowledge and capabilities for their business, making it more effective for specialized tasks.

Overview of fine-tuning

Fine-tuning is a popular technique for improving model performance. By training the model further on your own examples, you create a customized version that excels at highly tailored workflows.

To fine-tune Claude 3 Haiku, you first prepare a set of high-quality prompt-completion pairs, where each completion is the ideal output you want Claude to provide for that prompt. The fine-tuning API, now available in preview, uses your data to create your own custom Claude 3 Haiku. Using the Amazon Bedrock console or API, you can test and refine the custom model until it meets your performance goals and is ready for deployment.
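
As a rough picture of the data-preparation step, here is a minimal sketch that serializes prompt-completion pairs as JSON Lines, one training example per line. The record layout (a `system` string plus `user` and `assistant` messages) is an assumption to confirm against the Amazon Bedrock documentation, and the system prompt, labels, example comments, and helper names are hypothetical.

```python
import json

# Hypothetical system prompt and labels, for illustration only.
SYSTEM_PROMPT = "Classify the comment as one of: insult, threat, explicit, ok."

# Each pair is (prompt, ideal completion). These examples are made up.
pairs = [
    ("Thanks for the detailed write-up, this helped a lot.", "ok"),
    ("Only a complete idiot would post this.", "insult"),
]


def to_record(prompt: str, completion: str) -> dict:
    """Wrap one pair in a chat-style record (assumed schema)."""
    return {
        "system": SYSTEM_PROMPT,
        "messages": [
            {"role": "user", "content": prompt},
            {"role": "assistant", "content": completion},
        ],
    }


def to_jsonl(examples: list) -> str:
    """Serialize pairs as JSON Lines: one JSON object per line."""
    lines = (json.dumps(to_record(p, c), ensure_ascii=False) for p, c in examples)
    return "\n".join(lines) + "\n"


jsonl = to_jsonl(pairs)
print(jsonl, end="")
```

Holding some pairs out of the training file gives you a fixed set for checking whether each new version of the custom model actually improves.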

Benefits

Fine-tuning allows you to customize Claude 3 Haiku so it can acquire specialized business knowledge, leading to improved accuracy and consistency. Benefits include:

  • Better results on specialized tasks: Enhance performance on domain-specific tasks such as classification, interactions with custom APIs, or industry-specific data interpretation. By encoding company and domain knowledge, fine-tuning allows Claude 3 Haiku to outperform more general models in the areas crucial to your business.
  • Faster speeds at lower cost: Reduce costs and return results faster in production deployments where Claude 3 Haiku can be used in place of Sonnet or Opus.
  • Consistent, brand-aligned formatting: Generate consistently structured outputs tailored to your exact specifications, such as standardized reports or custom schemas, ensuring compliance with regulatory requirements and internal protocols.
  • Easy-to-use API: Companies of all sizes can fine-tune models and innovate efficiently without extensive in-house AI expertise or resources.
  • Safe and secure: Proprietary training data remains within customers’ AWS environment. Anthropic’s fine-tuning technique preserves the Claude 3 model family’s low risk of harmful outputs.
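
The formatting benefit above is one you can measure directly. The sketch below assumes a hypothetical JSON report schema and made-up model outputs, and computes the share of outputs that match the schema. The field names and helper functions are illustrative and not part of any Bedrock API.

```python
import json

# Hypothetical report schema: field name -> expected type.
REQUIRED_FIELDS = {"topic": str, "action_items": list, "summary": str}


def matches_schema(output: str) -> bool:
    """True if output is a JSON object with exactly the expected fields and types."""
    try:
        data = json.loads(output)
    except json.JSONDecodeError:
        return False
    if not isinstance(data, dict) or data.keys() != REQUIRED_FIELDS.keys():
        return False
    return all(isinstance(data[name], kind) for name, kind in REQUIRED_FIELDS.items())


def conformance_rate(outputs: list) -> float:
    """Fraction of outputs that match the schema."""
    return sum(matches_schema(o) for o in outputs) / len(outputs)


# Made-up outputs standing in for real model responses.
samples = [
    '{"topic": "billing", "action_items": ["refund"], "summary": "Overcharged."}',
    '{"topic": "roaming", "action_items": [], "summary": "Asked about rates."}',
    '{"topic": "billing", "summary": "Missing a field."}',
    "Sure! Here is your report: ...",
]
print(f"{conformance_rate(samples):.0%}")  # prints 50%
```

Running the same check on the base model and the custom model shows how much of the formatting gain comes from fine-tuning.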

We fine-tuned Haiku to moderate online comments on internet forums [1], including identifying insults, threats, and explicit content. Fine-tuning improved classification accuracy from 81.5% to 99.6% while reducing tokens per query by 85%.

[Figure: graph illustrating fine-tuning on Claude 3 Haiku]
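
The moderation numbers can also be read as error rates. This small worked example uses the reported accuracies and the 85% token reduction; the volume of 10,000 comments and the baseline of 1,000 tokens per query are hypothetical values chosen only to make the arithmetic concrete.

```python
from fractions import Fraction

# Reported figures, as exact fractions to avoid floating-point drift.
accuracy_before = Fraction("0.815")
accuracy_after = Fraction("0.996")
token_reduction = Fraction("0.85")

# Hypothetical workload, not from the experiment.
comments = 10_000
tokens_before = 1_000

# Misclassified comments = volume * (1 - accuracy).
errors_before = comments * (1 - accuracy_before)
errors_after = comments * (1 - accuracy_after)
error_ratio = errors_before / errors_after

# An 85% reduction leaves 15% of the original tokens per query.
tokens_after = tokens_before * (1 - token_reduction)

print(errors_before, errors_after)  # prints 1850 40
print(float(error_ratio))           # prints 46.25
print(tokens_after)                 # prints 150
```

In other words, the error rate drops from 18.5% to 0.4%, a reduction by a factor of roughly 46 on this task.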

Customer spotlight

SK Telecom, one of the largest telecommunications operators in South Korea, drew on its industry-specific expertise to train a custom Claude model that improves support workflows and enables better customer experiences.

"Embedding a fine-tuned Claude in our customer support operations has measurably improved our internal processes and overall customer satisfaction. By customizing Claude, we've seen a 73% increase in positive feedback for our agents' responses and a 37% improvement in key performance indicators for telecommunications-related tasks. The fine-tuned model now efficiently generates topics, action items, and summaries from customer call logs, and breaks down complex customer issues into manageable steps for better problem-solving," said Eric Davis, Vice President, AI Tech Collaboration Group.

Thomson Reuters, a global content and technology company, has seen positive results with Claude 3 Haiku. The company, which serves professionals in legal, tax, accounting, compliance, government, and media, anticipates even faster and more relevant AI results from fine-tuning Claude with its industry expertise.

“We are excited to fine-tune Anthropic’s Claude 3 Haiku model in Amazon Bedrock to further enhance our Claude-powered solutions. Thomson Reuters aims to provide accurate, fast, and consistent user experiences. By optimizing Claude around our industry expertise and specific requirements, we anticipate measurable improvements that deliver high-quality results at even faster speeds. We’ve already seen positive results with Claude 3 Haiku, and fine-tuning will enable us to tailor AI assistance more precisely,” said Joel Hron, Head of AI and Labs, Thomson Reuters.

How to get started

Fine-tuning for Claude 3 Haiku in Amazon Bedrock is now available in preview in the US West (Oregon) AWS Region. At launch, we're supporting text-based fine-tuning with context lengths up to 32K tokens, and we plan to introduce vision capabilities in the future. Additional details are available in the AWS launch blog and documentation.
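
Given the 32K-token limit, it can help to screen training examples for length before uploading them. This sketch rests on three assumptions: 32K is read as 32,000 tokens, the limit covers the prompt and completion together, and four characters per token is a crude stand-in for Claude's real tokenizer. The helper names are hypothetical.

```python
import math

MAX_TOKENS = 32_000   # Assumption: "32K" read as 32,000 tokens.
CHARS_PER_TOKEN = 4   # Assumption: rough heuristic, not Claude's tokenizer.


def estimate_tokens(text: str) -> int:
    """Approximate the token count from the character count."""
    return math.ceil(len(text) / CHARS_PER_TOKEN)


def fits_context(prompt: str, completion: str) -> bool:
    """Assumes the limit applies to prompt and completion combined."""
    return estimate_tokens(prompt) + estimate_tokens(completion) <= MAX_TOKENS


# Made-up examples: one short, one far too long.
examples = [
    ("Summarize this call log: customer asks about roaming.", "Roaming question."),
    ("x" * 200_000, "Summary."),
]
kept = [pair for pair in examples if fits_context(*pair)]
print(f"kept {len(kept)} of {len(examples)}")  # prints kept 1 of 2
```

Because the estimate is approximate, especially for non-English text, leave some margin below the limit.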

To request access, contact your AWS account team or submit a support ticket in the AWS Management Console.
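
Once access is granted, starting a job through the API might look like the sketch below, which assumes the boto3 SDK and its `create_model_customization_job` call in `us-west-2` (US West, Oregon). The job name, model name, bucket, IAM role, and base model identifier are placeholders, and the `epochCount` hyperparameter is an assumption; check the Amazon Bedrock documentation for the values that apply to Claude 3 Haiku.

```python
def build_job_request(name: str, role_arn: str, base_model_id: str, bucket: str) -> dict:
    """Hypothetical helper that assembles the request parameters."""
    return {
        "jobName": f"{name}-job",
        "customModelName": name,
        "roleArn": role_arn,  # IAM role Bedrock assumes to read and write S3
        "baseModelIdentifier": base_model_id,
        "customizationType": "FINE_TUNING",
        "trainingDataConfig": {"s3Uri": f"s3://{bucket}/train.jsonl"},
        "outputDataConfig": {"s3Uri": f"s3://{bucket}/output/"},
        # Assumption: hyperparameter name and value; values are passed as strings.
        "hyperParameters": {"epochCount": "2"},
    }


def submit_job(request: dict) -> str:
    """Start the job and return its ARN. Requires boto3 and AWS credentials."""
    import boto3  # imported here so the request can be built without the SDK

    bedrock = boto3.client("bedrock", region_name="us-west-2")
    return bedrock.create_model_customization_job(**request)["jobArn"]


# All arguments below are placeholders.
request = build_job_request(
    name="my-custom-haiku",
    role_arn="YOUR_ROLE_ARN",
    base_model_id="YOUR_BASE_MODEL_ID",
    bucket="your-bucket",
)
print(request["trainingDataConfig"]["s3Uri"])  # prints s3://your-bucket/train.jsonl
```

Building the request separately from submitting it lets you review the parameters first; call `submit_job(request)` once the placeholders hold real values.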
