Fix software bugs faster with Claude

Turn debugging from detective work into systematic problem-solving. Analyze errors, trace root causes, and implement fixes faster.

  • Product: Claude Code
  • Date: October 28, 2025
  • Reading time: 10 min

Debugging code is time-consuming and tedious. The hardest part usually isn't fixing the bug itself; it's understanding why your code broke in the first place.

Your test suite fails, but the error message points to a symptom, not the cause. A user reports unexpected behavior that traces back to code from three sprints ago. The real issue might be hiding in some dependency you forgot existed. Each bug pulls you out of flow state into detective mode, hunting through logs and stack traces when you'd rather be building.

Most teams debug the same way: dig through logs, reproduce locally, add more logging, then manually trace through recent changes. These methods work, but they're slow. Each step demands deep context about your system and manual correlation work, which can stretch a 20-minute fix into a 3-hour investigation.

Here's how to turn debugging from detective work into systematic problem-solving.

How most debugging actually happens

Parse the logs, trace the error

Debugging typically begins with application logs or stack traces. Using tools like Splunk or ELK, you correlate error messages across services, follow request flows, and piece together what happened during the failure window.

This works when error messages clearly point to the problematic code and your logs carry enough business context. But production systems generate massive log volumes that take domain expertise to parse, and stack traces show where code failed, not why validation rules triggered or what external services returned.
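
To make the correlation step concrete, here is a minimal sketch that rebuilds per-request timelines from merged logs. It assumes JSON log lines that share a request ID across services; the field names (ts, request_id, service, level, msg), the function name, and the sample entries are all hypothetical.

```python
import json
from collections import defaultdict
from datetime import datetime


def failed_request_timelines(lines, start, end):
    """Map request_id -> time-ordered events for requests with an ERROR in [start, end]."""
    by_request = defaultdict(list)
    for line in lines:
        event = json.loads(line)  # assumption: one JSON object per log line
        event["ts"] = datetime.fromisoformat(event["ts"])
        by_request[event["request_id"]].append(event)
    # Keep every event of a failing request, including those logged before the error.
    return {
        request_id: sorted(events, key=lambda e: e["ts"])
        for request_id, events in by_request.items()
        if any(e["level"] == "ERROR" and start <= e["ts"] <= end for e in events)
    }


def entry(ts, request_id, service, level, msg):
    """Hypothetical helper that builds one illustrative log line."""
    return json.dumps({"ts": ts, "request_id": request_id,
                       "service": service, "level": level, "msg": msg})


# Illustrative, out-of-order entries, as if merged from several services.
logs = [
    entry("2025-01-01T12:00:02", "r1", "checkout", "ERROR", "payment failed"),
    entry("2025-01-01T12:00:00", "r1", "gateway", "INFO", "request received"),
    entry("2025-01-01T12:00:01", "r1", "auth", "WARN", "slow token check"),
    entry("2025-01-01T12:00:01", "r2", "gateway", "INFO", "request received"),
]
timelines = failed_request_timelines(
    logs, datetime(2025, 1, 1, 12, 0), datetime(2025, 1, 1, 12, 5)
)
print([e["service"] for e in timelines["r1"]])  # ['gateway', 'auth', 'checkout']
```

The grouping is mechanical; deciding whether the earlier auth warning actually caused the checkout error is the part that still needs domain knowledge.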

Reproduce the issue locally

Next, you create controlled test scenarios to recreate the production problem locally, where you can use breakpoints and step-through debugging. This means building reproduction setups with specific data and simulated user interactions.

Local reproduction gives you visibility into code execution, but many production issues only happen under specific conditions: combinations of system load, third-party behavior, and real user data that staging environments can't replicate. Performance problems and race conditions can behave completely differently under artificial test conditions.
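
One way to narrow that gap is to replay a third-party response captured in production against a stubbed client. The sketch below assumes a hypothetical payment gateway with a get_quote method; the function names, field names, and both payloads are invented for illustration.

```python
from unittest.mock import Mock


def order_total_cents(gateway, order_id):
    """Hypothetical application code that trusts the gateway's response shape."""
    quote = gateway.get_quote(order_id)
    return quote["subtotal_cents"] + quote["tax_cents"]


def replay(response):
    """Run the code under test against a canned response; return the result or the error."""
    gateway = Mock()
    gateway.get_quote.return_value = response
    try:
        return order_total_cents(gateway, "order-1")
    except TypeError as exc:
        return exc


# Assumed payloads: staging always sends tax, production sometimes sends null.
staging_response = {"subtotal_cents": 1000, "tax_cents": 80}
captured_response = {"subtotal_cents": 1000, "tax_cents": None}

print(replay(staging_response))                  # 1080
print(type(replay(captured_response)).__name__)  # TypeError
```

Replay covers data-dependent failures like this one, but it does nothing to recreate load or timing.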

Add instrumentation, deploy, wait

When logs aren't enough, you add logging statements around suspected problem areas, deploy the observability improvements, and capture more granular system behavior during failures.

The extra detail is valuable, but getting it requires production deployments that introduce risk and extend timelines. Debug logging also hurts performance in high-traffic environments. The cycle of adding instrumentation, deploying, and waiting for the bug to recur often stretches debugging from hours to days.
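
A common way to limit that overhead is to log every failure but only a sample of successful calls. This is a minimal sketch using Python's standard logging module; the traced decorator, the logger name, the 1% rate, and parse_quantity are hypothetical choices.

```python
import functools
import logging
import random
import time

logger = logging.getLogger("checkout.debug")  # hypothetical logger name


def traced(sample_rate=0.01, rng=random.random):
    """Log all failures, plus a random sample of successes when DEBUG is enabled."""
    def decorator(func):
        @functools.wraps(func)
        def wrapper(*args, **kwargs):
            start = time.perf_counter()
            try:
                result = func(*args, **kwargs)
            except Exception:
                elapsed_ms = (time.perf_counter() - start) * 1000
                # logger.exception logs at ERROR level and attaches the traceback.
                logger.exception("%s failed after %.1f ms", func.__name__, elapsed_ms)
                raise
            # Skip success logging unless DEBUG is on and this call is sampled.
            if logger.isEnabledFor(logging.DEBUG) and rng() < sample_rate:
                elapsed_ms = (time.perf_counter() - start) * 1000
                logger.debug("%s ok in %.1f ms", func.__name__, elapsed_ms)
            return result
        return wrapper
    return decorator


@traced(sample_rate=0.01)
def parse_quantity(raw):
    """Hypothetical suspect function."""
    return int(raw)
```

Sampling lowers the cost per request, but you still have to deploy the change and wait for the failure to happen again.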

Review recent code changes

You review recent commits, dependency updates, and configuration changes that landed around the time the issue appeared. This means digging through Git history, pull request discussions, and deployment logs to find the change that caused it.

Thorough analysis can identify root causes, but with modern deployment practices, dozens of changes can reach production daily across multiple services. Complex issues span repositories and require understanding how seemingly unrelated changes interact.
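
Within a single repository, you can search the history by bisection, the idea behind git bisect. The sketch below assumes a linear history, a reliable pass/fail check, and a bug that stays present once introduced; the function names and commit labels are hypothetical.

```python
def first_bad_commit(commits, is_bad):
    """Binary search an oldest-to-newest list whose first item is good and last is bad."""
    good, bad = 0, len(commits) - 1
    while bad - good > 1:
        mid = (good + bad) // 2
        if is_bad(commits[mid]):
            bad = mid   # the bug was introduced at or before mid
        else:
            good = mid  # the bug was introduced after mid
    return commits[bad]


history = [f"c{i}" for i in range(64)]  # hypothetical commit labels
checked = []


def test_fails(commit):
    """Stand-in for checking out a commit and running the failing test."""
    checked.append(commit)
    return int(commit[1:]) >= 41  # assumption: the bug arrived in c41


culprit = first_bad_commit(history, test_fails)
print(culprit, len(checked))  # c41 6
```

Six checks cover 64 commits here. The approach breaks down when the test is flaky or when the bug comes from an interaction between changes in different repositories.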

Collaborate on bug analysis with Claude

Developers of all skill levels can integrate AI coding assistants like Claude into their debugging workflows for immediate error analysis. You can debug with Claude in two ways:

  • Claude.ai: Free web interface. Paste stack traces, describe bugs, and get quick analysis with specific hypotheses and investigation paths. Works in any browser, on desktop or mobile.
  • Claude Code: Command line tool for agentic coding. Unlike traditional assistants that wait for your next instruction, Claude Code autonomously works through multi-step debugging workflows: reading error traces, analyzing code across files, running diagnostic tests, and implementing fixes while you focus on other tasks.

Start with Claude.ai

Before diving deep into your codebase, use Claude.ai to quickly analyze error patterns and generate investigation hypotheses. The web interface lets you paste stack traces, describe symptoms, and get immediate feedback. This first-pass analysis helps you understand what to look for before committing to time-intensive debugging approaches. Common debugging questions developers ask Claude:

  • "Here's a test failure from CI. What could be causing it?"
  • "Why might this Redux selector return undefined sometimes?"
  • "Compare our debounce and throttle helpers—which is safer?"

These questions help you quickly validate theories, identify blind spots in your investigation, and prioritize which debugging approaches to try first.
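
The debounce-versus-throttle question is a good example of a theory you can check in a few lines. This sketch simulates both on event timestamps instead of real timers, assuming a trailing-edge debounce and a leading-edge throttle; your own helpers may use different edges, and the function names and timings are hypothetical.

```python
def debounce(times, wait):
    """Trailing-edge debounce: fire `wait` ms after an event with no follow-up in that window."""
    fired = []
    for current, following in zip(times, times[1:] + [None]):
        if following is None or following - current >= wait:
            fired.append(current + wait)
    return fired


def throttle(times, interval):
    """Leading-edge throttle: fire immediately, then ignore events for `interval` ms."""
    fired = []
    for t in times:
        if not fired or t - fired[-1] >= interval:
            fired.append(t)
    return fired


events = [0, 100, 200, 300, 400, 1000]  # hypothetical event times in ms
print(debounce(events, 250))  # [650, 1250]
print(throttle(events, 250))  # [0, 300, 1000]
```

Each has its own failure mode: this throttle drops the last event of the burst (at 400 ms), while this debounce stays silent for as long as events keep arriving faster than the wait period.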

Identify failure modes early

Before you open the code, Claude can help you think through potential issues systematically. Ask it to identify scenarios that trigger specific errors, such as timeouts, rate limiting, or missing fields.

Example: "What could cause pagination to silently drop results in this API call?"

Claude outlines common culprits like cursor mishandling, connection limits, and race conditions. You get a focused set of issues to investigate instead of hunting blindly.
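
As one illustration of the race-condition case, offset-based pagination skips a row if an earlier row is deleted between requests, while a cursor keyed on the last seen ID does not. This is a minimal sketch with an in-memory list standing in for a table sorted by ID; the function names and data are hypothetical.

```python
def offset_page(rows, offset, limit):
    """Position-based paging: results shift when earlier rows are removed."""
    return rows[offset:offset + limit]


def cursor_page(rows, after_id, limit):
    """Keyset paging: resume strictly after the last ID the client saw."""
    return [row_id for row_id in rows if row_id > after_id][:limit]


rows = [1, 2, 3, 4, 5, 6]  # assumption: unique IDs in ascending order
first_page = offset_page(rows, 0, 3)

rows.remove(2)  # another client deletes a row between the two requests

second_by_offset = offset_page(rows, 3, 3)
second_by_cursor = cursor_page(rows, first_page[-1], 3)

print(first_page)        # [1, 2, 3]
print(second_by_offset)  # [5, 6]  (row 4 is silently dropped)
print(second_by_cursor)  # [4, 5, 6]
```

Keyset paging relies on a unique, stable sort key; a cursor built on a non-unique column such as a timestamp can drop tied rows in much the same way.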

Transform logs into action items

Paste cryptic error logs into Claude. Ask for "probable root causes ranked by likelihood."

Claude identifies patterns in the error data and highlights the service, configuration change, or code path most likely responsible. Instead of "investigate API failures," your team gets "check rate limiting in auth service."
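
Large logs are often easier to paste once repeated lines are collapsed into templates with counts. The sketch below does that with simple regular expressions; the masking rules, function name, and sample lines are assumptions, and the masking is not a complete redaction of sensitive data.

```python
import re
from collections import Counter

# Assumed masking rules. Only numbers with 4+ digits are masked,
# so three-digit HTTP status codes such as 429 are preserved.
MASKS = [
    (re.compile(r"[\w.+-]+@[\w-]+\.[\w.]+"), "<email>"),
    (re.compile(r"\b\d{4,}\b"), "<n>"),
]


def summarize(lines):
    """Return (template, count) pairs, most frequent first."""
    counts = Counter()
    for line in lines:
        for pattern, placeholder in MASKS:
            line = pattern.sub(placeholder, line)
        counts[line] += 1
    return counts.most_common()


# Hypothetical log lines.
errors = [
    "auth: HTTP 429 for user 10482",
    "payments: timeout after 5003 ms",
    "auth: HTTP 429 for user 20931",
    "mailer: bounce for someone@example.com",
    "auth: HTTP 429 for user 77310",
    "payments: timeout after 5011 ms",
]
summary = summarize(errors)
prompt = "List probable root causes ranked by likelihood:\n" + "\n".join(
    f"{count}x {template}" for template, count in summary
)
print(summary[0])  # ('auth: HTTP 429 for user <n>', 3)
```

Frequency is a hint, not proof: the most common error may be a downstream symptom of a rarer one.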

Scale up with Claude Code for complex investigations

When bugs span your entire codebase, Claude Code acts as an autonomous debugging partner. It can independently explore your project, follow debugging trails across files, and run the investigative workflow a seasoned developer would, all while you focus on other tasks.

Install:

npm install -g @anthropic-ai/claude-code

Launch in your project:

claude

Then start investigating by describing the bug in plain language, for example a failing checkout flow.

Claude Code analyzes your codebase, examines dependencies, and gives specific reasons why checkout is failing. Typical debugging time drops from hours to minutes.

Reason through architectural problems

Some bugs require structured reasoning rather than direct debugging.

Try:

  • "Think through concurrency issues if two users trigger checkout simultaneously"
  • "What breaks if we shorten token expiry from 24 hours to 15 minutes?"
  • "Help me reason through a safe refactor for our session handler"

Claude breaks down problems systematically, identifies race conditions, and suggests mitigation strategies.
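
The simultaneous-checkout prompt usually comes down to a check-then-act race. A minimal sketch, assuming a single process and an in-memory stock counter: a barrier forces the bad interleaving so the bug shows up on every run. The Inventory class and its methods are hypothetical.

```python
import threading


class Inventory:
    """Hypothetical in-memory stock counter."""

    def __init__(self, stock):
        self.stock = stock
        self._lock = threading.Lock()

    def checkout_unsafe(self, pause):
        if self.stock > 0:   # check
            pause()          # window in which another thread can pass the same check
            self.stock -= 1  # act
            return True
        return False

    def checkout_safe(self):
        with self._lock:     # check and act happen as one critical section
            if self.stock > 0:
                self.stock -= 1
                return True
            return False


def count_sales(checkout):
    """Run two concurrent checkouts and count how many succeeded."""
    results = []
    threads = [threading.Thread(target=lambda: results.append(checkout())) for _ in range(2)]
    for thread in threads:
        thread.start()
    for thread in threads:
        thread.join()
    return sum(results)


barrier = threading.Barrier(2)  # both threads wait here after passing the check
unsafe, safe = Inventory(1), Inventory(1)
unsafe_sales = count_sales(lambda: unsafe.checkout_unsafe(barrier.wait))
safe_sales = count_sales(safe.checkout_safe)
print(unsafe_sales, safe_sales)  # 2 1  (the unsafe version sells one item twice)
```

An in-process lock only protects one process. With several servers, the same guarantee has to come from shared state, such as a conditional database update or a row lock.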

Apply fixes with confidence

Once Claude Code identifies an issue, it proposes targeted fixes that match your coding style, project conventions, and architectural decisions. To review its work, ask:

> Explain the changes you just made

Every edit is local, permissioned, and reversible. By default, Claude Code asks for permission before modifying files, so you stay in control of your codebase.

Validate fixes with tests

Claude Code generates and runs tests that verify the bug is resolved and surrounding behavior remains stable. Try:

  • "Write a test that reproduces this bug"
  • "Generate integration tests for this fix"
  • "Run the test suite and show me what changed"
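
A reproduction test is only meaningful if it fails on the old code and passes on the new code. This sketch checks both directions with the standard unittest module; the coupon bug and every function name are hypothetical.

```python
import unittest


def apply_coupon_before(total_cents, coupon_cents):
    """Hypothetical buggy version: the total can go negative."""
    return total_cents - coupon_cents


def apply_coupon_after(total_cents, coupon_cents):
    """Hypothetical fix: clamp the total at zero."""
    return max(total_cents - coupon_cents, 0)


def failing_tests(apply_coupon):
    """Run the same tests against one implementation; return names of failed tests."""
    class CouponTest(unittest.TestCase):
        def test_reproduces_bug(self):
            # Regression case: coupon worth more than the order.
            self.assertEqual(apply_coupon(500, 800), 0)

        def test_normal_discount_unchanged(self):
            # Surrounding behavior that the fix must not alter.
            self.assertEqual(apply_coupon(1000, 300), 700)

    suite = unittest.defaultTestLoader.loadTestsFromTestCase(CouponTest)
    result = unittest.TestResult()
    suite.run(result)
    return [test.id().split(".")[-1] for test, _ in result.failures + result.errors]


print(failing_tests(apply_coupon_before))  # ['test_reproduces_bug']
print(failing_tests(apply_coupon_after))   # []
```

In a real repository you would keep only the fixed function and confirm the failure by running the new test before applying the fix.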

Ship with automated workflows

After tests pass, Claude Code can handle the commit and pull request:

> Commit these changes and open a PR

It writes a descriptive commit message and a clear PR description that links the changes to their tests.

Choose your debugging approach

Claude.ai: Ideal for quick error analysis, hypothesis generation, and understanding stack traces. Free web interface accessible from any browser, desktop, or mobile device. No setup required.

Claude Code: Built for autonomous debugging across large codebases. Handles multi-file investigations and implements fixes. Requires installation via npm and either Claude API access or a Claude subscription.

Real results: Ramp's faster incident resolution

Ramp uses Claude Code to accelerate delivery across hundreds of services.

Results:

  • 1M+ lines of AI-suggested code in 30 days
  • 80% reduction in incident triage time
  • 50% weekly active usage across engineering teams

"When we discovered Claude Code, our teams immediately recognized its potential and integrated it into our workflows," says Austin Ray, Senior Software Engineer.

Get started

Immediate debugging: Visit Claude.ai and paste your error message to get instant analysis from Claude Sonnet 4.5, our most intelligent model yet. Just describe your bug and get actionable insights in seconds.

Deep codebase investigation: When you're ready for autonomous debugging across your entire codebase, install Claude Code with a single command:

npm install -g @anthropic-ai/claude-code

Once it's installed, describe the issue you're facing and work with Claude to analyze your codebase, trace problems across multiple files, and implement targeted fixes. Claude Code handles the investigation while you stay focused on building.
