Four role-based certifications for the people who put Claude to work for customers

  • Category: Enterprise
  • Product: Claude apps, Claude Platform
  • Date: July 23, 2026
  • Reading time: 8 min

We're expanding the Claude Certification Program with three new role-based certifications that span the full team a customer needs to deploy AI. Anthropic's goal is to be the leader in AI enablement. In support of this goal, we launched the Claude Partner Network in March alongside a $100 million investment, then added a Services Track in June to help enterprise buyers find the right firms to put Claude to work inside their businesses.

Part of helping buyers find the right firm is ensuring that the firm's people are properly certified. We want Claude certifications to be a benchmark for quality that customers, partners, and the industry recognize as verified expertise, not just a badge. To achieve this, Claude certifications are granted through supervised, identity-verified exams that test the specific skills a role calls for.

This approach is quickly gaining traction. Since the March launch, more than 36,000 consultants across more than 1,300 organizations have been certified. More than 400,000 people have completed Claude training this year through Anthropic Partner Academy, our free training platform for partners.

Here’s what you need to know about our expanded certification program.

The four credentials

Putting Claude to use at a large enterprise involves different roles and specialties, and the certifications map to the four largest:

  • (New) Claude Certified Associate: Foundations validates practical, everyday use of Claude for anyone working on Claude-related projects. It applies to a wide range of roles, including consultants, project leads, and both business and technical experts.
  • (New) Claude Certified Developer: Foundations is for engineers building applications with Claude, and includes training on the Claude API, tool use, and agent development.
  • (New) Claude Certified Architect: Professional is the advanced credential, covering integration architecture, governance, and evaluation, built for the scale of large enterprises.
  • Claude Certified Architect: Foundations is for solution architects who design and build agent systems with Claude.

Every credential path starts with a foundation-level certification and advances to the professional level. Offerings range from non-technical roles to those that build and architect Claude-based solutions, and each certification was designed by subject matter experts so the content reflects the real work that newly certified professionals will do. Completed certifications are recognized with partner badges, which show demonstrated expertise in a specific product area.

“The companies that pull ahead over the next twelve months will be the ones with enough skilled people to put Claude to work on their hardest problems. Every major technology shift has been carried by a trained, trusted workforce, and AI is no different. That's what we're building with our partners, and it's why the world's largest firms are certifying their people by the tens of thousands.”

– Steve Corfield, head of global business development and partnerships

Firms across the network are committing to certify their people at scale and are prioritizing certification in hiring, with the Global Premier partners certifying the largest cohorts. Accenture has committed to 50,000 certified professionals across foundational, technical, and specialized tracks. Capgemini will certify 20,000 professionals. Cognizant will certify 10,000 developers and engineers. Deloitte will certify 15,000 professionals. DXC has committed to 20,000 certifications. Infosys has committed to 10,000. KPMG will certify 15,000 professionals. PwC will certify 30,000 professionals. TCS has committed to 10,000. And UST plans to certify 20,000 individuals worldwide, across roles from architects and engineers to consultants and industry specialists.

It isn't only the largest firms: specialist AI-native and boutique consultancies are certifying entire delivery teams. Ascendion plans to certify its entire 8,000-person engineering team before 2027. EPAM will have more than 10,000 Claude-certified architects, including 250 specialized forward-deployed engineers. Fractal is targeting 2,000 certified practitioners. Globant is growing a practice toward 5,000 certified architects. Persistent expects more than 3,000 Claude certifications by the end of 2026. And Wipro will certify 10,000 front-line delivery experts within 18 months.
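
For a rough sense of scale, the commitments above can be tallied with a small sketch. It assumes each stated figure can be taken at face value: "more than" figures are counted at their floor, certifications and certified people are treated as interchangeable, and differing timelines are ignored. The variable names are hypothetical.

```python
# Figures copied from the two paragraphs above; variable names are hypothetical.
# Assumption: "more than N" is counted as N, and timelines are ignored.
largest_cohorts = {
    "Accenture": 50_000, "Capgemini": 20_000, "Cognizant": 10_000,
    "Deloitte": 15_000, "DXC": 20_000, "Infosys": 10_000,
    "KPMG": 15_000, "PwC": 30_000, "TCS": 10_000, "UST": 20_000,
}
other_firms = {
    "Ascendion": 8_000, "EPAM": 10_000, "Fractal": 2_000,
    "Globant": 5_000, "Persistent": 3_000, "Wipro": 10_000,
}

# Sum each group, then combine them.
largest_total = sum(largest_cohorts.values())
other_total = sum(other_firms.values())
combined_total = largest_total + other_total

print(largest_total, other_total, combined_total)  # prints: 200000 38000 238000
```

Under those assumptions the named firms add up to roughly 238,000, a sum of targets rather than of credentials already earned.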

What certification means for customers

Our Claude Certification Program is designed to give enterprises confidence in the partner they are selecting.

  • Certification represents validated capability rather than course attendance. Every exam is proctored and identity-verified, and each was designed by subject matter experts, including Anthropic’s own Applied AI team, to reflect real work done in the field. A certification establishes that the holder has demonstrated the skills their role demands.
  • Credentials are matched to role-specific skills. Each credential maps to one of the four roles that put Claude into production, from everyday practical use, to building with the Claude API, to architecting large-scale enterprise deployments, so the buyer knows what a certified person was tested on.
  • Claude Partner Network standing reflects a firm’s demonstrated capacity. Tier standing combines certified practitioners with deployed customers and public customer references.

How the exams work

We work with Pearson to deliver our program, drawing on its global assessment and credentialing infrastructure. Every exam is proctored, meaning it is taken under supervision, and securely administered through Pearson Professional Assessments. Test takers must verify their identity before beginning an exam, and those who pass receive a digital badge through Credly by Pearson.

“AI is moving faster than most people's ability to build the skills to use it confidently, and that gap is exactly what verified assessment is built to close. Anthropic has built the first proctored certification among AI labs that uses the same trusted infrastructure for skills, credentials, and verified outcomes that Pearson uses across professional licensure. This is another example that shows why Anthropic is a trusted AI partner for businesses globally.”

– Vishaal Gupta, President, Enterprise Learning and Skills, Pearson

Proctoring and identity verification matter because these credentials are used to make decisions. Certified practitioner counts determine a firm's standing in the Claude Partner Network and are relevant when companies vet who will work on their systems. A credential can only support those decisions if the assessment is rigorous and validates a person’s applied skills.

Our certifications are gaining momentum inside the consulting and engineering firms implementing Claude for their clients, and they help determine how those firms advance in the network. The top tier, Global Premier, requires 1,000 certified practitioners, 100 customers across three regions, and 15 public customer endorsements. The next tier review, when these criteria will be evaluated across the network, is on October 1.
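
The Global Premier thresholds can be read as a simple checklist. The following is a minimal sketch, not the actual review process. `FirmRecord`, `global_premier_gaps`, and the sample firm's data are hypothetical.

```python
from dataclasses import dataclass


@dataclass(frozen=True)
class FirmRecord:
    """Hypothetical summary of a partner firm."""
    certified_practitioners: int
    customers: int
    regions: int
    public_endorsements: int


def global_premier_gaps(firm: FirmRecord) -> dict:
    """Hypothetical helper: return the shortfall for each unmet threshold."""
    # (actual, required) pairs.
    checks = {
        "certified_practitioners": (firm.certified_practitioners, 1_000),
        "customers": (firm.customers, 100),
        "regions": (firm.regions, 3),
        "public_endorsements": (firm.public_endorsements, 15),
    }
    return {
        name: required - actual
        for name, (actual, required) in checks.items()
        if actual < required
    }


# Made-up firm: enough practitioners and customers, but only two regions.
sample = FirmRecord(1_200, 105, 2, 12)
print(global_premier_gaps(sample))  # prints: {'regions': 1, 'public_endorsements': 3}
```

In this reading, certified headcount alone is not enough: an empty result requires meeting every threshold at once.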

How to find an exam or learn more about the Claude Partner Network

Certification preparation courses for each credential are available in the Anthropic Partner Academy. Exams are available to members of the Claude Partner Network.

Firms can join the Claude Partner Network and register practitioners at http://claude.com/partners. Membership is free.
