Loop engineering: Getting started with loops

Learn how the Claude Code team defines agentic loops, with practical guidance on progressing from turn-based to goal-based, time-based, and proactive loops, and on when to use each.

  • Product: Claude Code
  • Authors: Delba de Oliveira, Michael Segner
  • Date: June 30, 2026
  • Reading time: 2 min

Getting started with loops

There’s a lot of talk right now about loop engineering, or "designing loops" instead of prompting your coding agent. Spend some time on X trying to pin down what a loop actually is, and you'll come across several different answers.

On the Claude Code team, we define loops as agents repeating cycles of work until a stop condition is met. We group loops into a few types based on:

  • How they are triggered
  • How they are stopped
  • Which Claude Code primitive they use
  • Which type of task suits them best
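That definition is small enough to write down. The Python here is a minimal sketch, not how Claude Code implements loops: `run_loop`, `do_work`, `should_stop`, and `max_cycles` are hypothetical names, and a counter of failing tests stands in for real agent work.

```python
from typing import Callable, TypeVar

State = TypeVar("State")


def run_loop(
    state: State,
    do_work: Callable[[State], State],
    should_stop: Callable[[State], bool],
    max_cycles: int,
) -> tuple[State, int]:
    """Hypothetical helper: repeat work until the stop condition or a cap is hit."""
    cycles = 0
    while not should_stop(state) and cycles < max_cycles:
        state = do_work(state)  # one cycle of work
        cycles += 1
    return state, cycles


# Toy example: 3 tests are failing, and each cycle is assumed to fix one.
print(run_loop(3, lambda failing: failing - 1, lambda failing: failing == 0, 10))
# (0, 3)
```

In these terms, loop types differ mostly in what calls `run_loop` (the trigger) and who supplies `should_stop` (the stop condition).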

We’ll cover the main loop types, when to use each, and how to maintain code quality while managing token usage. Not all tasks require complex loops; start with the simplest solution and use these patterns selectively.

Turn-based loops

  • Triggered by: A user prompt.
  • Stop criteria: Claude judges it has completed the task or needs additional context.
  • Best used for: Shorter tasks that are not part of a regular process or schedule.
  • Manage usage by: Writing specific prompts and using skills to improve verification, which reduces the number of turns.

Every prompt you send starts a manual loop with you directing each turn. Claude gathers context, takes action, checks its work, repeats if needed, and responds. We call this the agentic loop.

For example, ask Claude to create a like button. It reads your code, makes the edit, runs the tests, and hands back something it believes works. You then check the work manually and write the next prompt.
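One way to picture a single turn is a loop that ends when the agent decides it is done or needs more context. This is a rough sketch: `Step`, `agent_turn`, and `max_steps` are hypothetical, and a scripted list replaces the model.

```python
from dataclasses import dataclass
from typing import Callable


@dataclass
class Step:
    """Hypothetical outcome of one gather, act, and check cycle."""
    note: str
    done: bool = False         # the agent believes the task is complete
    needs_input: bool = False  # the agent needs more context from you


def agent_turn(prompt: str, step: Callable[[list[str]], Step], max_steps: int = 20) -> str:
    context = [prompt]
    for _ in range(max_steps):  # assumed safety cap
        result = step(context)
        context.append(result.note)  # later cycles see earlier results
        if result.done or result.needs_input:
            return result.note  # control goes back to the user
    return "step limit reached"


# Scripted stand-in for the model's decisions.
script = iter([
    Step("read the component"),
    Step("added the button; tests fail"),
    Step("fixed the handler; tests pass", done=True),
])
print(agent_turn("create a like button", lambda context: next(script)))
# fixed the handler; tests pass
```

Note that `done` is the agent's own judgment, which is why the final check still falls to you.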

You can improve the verification step by encoding your manual checks in a SKILL.md file so Claude can verify more of its own work end-to-end. (For help choosing between skills, hooks, and subagents for this kind of automation, see our guide to steering Claude Code.)

The skill should include tools or connectors that let Claude see, measure, or interact with the result. The more quantitative the checks, the easier it is for Claude to self-verify.

For example, in your SKILL.md file you may specify:

---
name: verify-frontend-change
description: Verify any UI change end-to-end before declaring it done.
---

# Verifying frontend changes 
Never report a UI change as complete based on a successful edit alone. Verify it the way a human reviewer would: 

1. Start the dev server and open the edited page in the browser. 

2. Interact with the change directly. For a new control (button, input, toggle): click it, confirm the expected state change, and screenshot before/after. 

3. Check the browser console: zero new errors or warnings. 

4. Use the Chrome Devtools MCP, run a performance trace and audit Core Web Vitals.

If any step fails, fix the issue and rerun from step 1. Do not hand back partially verified work.
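Steps 3 and 4 of that skill produce numbers, so they can be reduced to a pass/fail check. The sketch here assumes the measurements have already been collected into a dictionary. The metric names and `failed_checks` are hypothetical, and the LCP and CLS limits are assumed budgets you would set for your own project.

```python
# Assumed budgets: metric name -> maximum allowed value.
LIMITS = {
    "new_console_errors": 0,
    "new_console_warnings": 0,
    "lcp_seconds": 2.5,  # Largest Contentful Paint
    "cls": 0.1,          # Cumulative Layout Shift
}


def failed_checks(measured: dict[str, float]) -> list[str]:
    """Hypothetical check: return one message per failure; empty means pass."""
    failures = []
    for name, limit in LIMITS.items():
        if name not in measured:
            # A skipped measurement counts as a failure, not a pass.
            failures.append(f"{name}: not measured")
        elif measured[name] > limit:
            failures.append(f"{name}: {measured[name]} > {limit}")
    return failures


# Made-up measurements for illustration.
print(failed_checks({
    "new_console_errors": 0,
    "new_console_warnings": 0,
    "lcp_seconds": 3.1,
    "cls": 0.05,
}))
# ['lcp_seconds: 3.1 > 2.5']
```

Returning messages rather than a single boolean tells the agent what to fix on the next pass.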

Goal-based loops (/goal)

  • Triggered by: A manual prompt in real time.
  • Stop criteria: The goal is achieved, or the maximum number of turns is reached.
  • Best used for: Tasks that have verifiable exit criteria.
  • Manage usage by: Setting specific completion criteria and explicit turn caps, such as “stop after 5 tries.”

Sometimes, a single turn is not enough, especially for more complex tasks. Agents do better when they can iterate. You can extend how long Claude keeps iterating by defining what done looks like with /goal.

When you define the success criteria, Claude doesn’t have to make a determination on what is “good enough” and end the loop early. Each time Claude tries to stop, an evaluator model checks your condition and sends it back to work until the goal is met or a number of turns you define is reached.

This is why deterministic criteria, such as number of tests passed or clearing a certain score threshold, are so effective.

For example:

/goal get the homepage Lighthouse score to 90 or above, stop after 5 tries.
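The control flow behind a prompt like this can be sketched in a few lines. This is an illustration rather than the `/goal` implementation: a plain numeric comparison is swapped in for the evaluator model, `pursue_goal`, `work`, and `measure` are hypothetical names, and the scores are made up.

```python
from typing import Callable


def pursue_goal(
    work: Callable[[str], None],
    measure: Callable[[], int],
    target: int,
    max_tries: int,
) -> tuple[bool, int]:
    """Hypothetical goal loop: returns (goal met?, tries used)."""
    feedback = f"Raise the score to {target} or above."
    for attempt in range(1, max_tries + 1):
        work(feedback)     # the agent works until it tries to stop
        score = measure()  # stand-in for the evaluator's check
        if score >= target:
            return True, attempt
        # Not done: send the agent back with the current gap.
        feedback = f"Score is {score}; target is {target}. Keep going."
    return False, max_tries  # turn cap reached


scores = iter([72, 84, 91])  # made-up Lighthouse scores
print(pursue_goal(lambda feedback: None, lambda: next(scores), target=90, max_tries=5))
# (True, 3)
```

The worker never decides when the loop ends; only the check and the cap do.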

Time-based loops (/loop and /schedule)

  • Triggered by: A specified time interval.
  • Stop criteria: You cancel it, or the work completes (the PR merges, the queue is empty).
  • Best used for: Recurring work, or interfacing with external environments and systems.
  • Manage usage by: Setting longer intervals, or reacting to events rather than time.

Some agentic work is recurring: the task stays the same and only the inputs change, as when summarizing Slack messages every morning. Other work depends on external systems, such as a PR that may receive code reviews or fail CI. A simple way to interface with such a system is to check it on an interval and react to what changed.

For both kinds of work, you can control when Claude runs with `/loop`, which re-runs a prompt on an interval. For example:

/loop 5m check my PR, address review comments, and fix failing CI

`/loop` runs on your computer, so it stops if you turn the machine off. You can move the loop to the cloud by creating a routine with `/schedule`.
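The check-and-react pattern might look like the sketch here. It does not describe how `/loop` works internally: `poll`, `fetch`, `react`, and the status strings are hypothetical, and skipping unchanged statuses is an assumption added to show one way of saving tokens.

```python
import time
from typing import Callable, Optional


def poll(
    fetch: Callable[[], str],
    react: Callable[[str], None],
    interval_s: float,
    max_checks: int,
    sleep: Callable[[float], None] = time.sleep,
) -> bool:
    """Hypothetical interval loop: returns True once the PR is merged."""
    last: Optional[str] = None
    for _ in range(max_checks):
        status = fetch()        # cheap check of the external system
        if status == "merged":  # assumed "work is complete" status
            return True
        if status != last:      # run the expensive agent only on a change
            react(status)
            last = status
        sleep(interval_s)
    return False


statuses = iter(["ci_failed", "ci_failed", "changes_requested", "merged"])
handled: list[str] = []
# A no-op sleep keeps the demo instant; 300 seconds matches the 5m interval.
poll(lambda: next(statuses), handled.append, 300, 10, sleep=lambda s: None)
print(handled)
# ['ci_failed', 'changes_requested']
```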

Proactive loops

  • Triggered by: An event or schedule, with no human involved in real time.
  • Stop criteria: Each task exits when its goal is met. The routine itself runs until you turn it off.
  • Best used for: Recurring streams of well-defined work: bug reports, issue triage, migrations, dependency upgrades, etc.
  • Manage usage by: Running routines on smaller, faster models and reserving the most capable model for judgment calls.

The primitives above, along with other Claude Code features like auto mode and dynamic workflows (research preview), can be composed into a loop for long-running work.

For example, to handle incoming feedback, you can use:

  1. `/schedule` (research preview) to run a routine that checks for new reports
  2. `/goal` to define what done looks like, and skills to document how to verify it
  3. Dynamic workflows to orchestrate agents that triage each report, fix it, and review the fix
  4. Auto mode so the routine runs without stopping to ask for permission

Putting it together, a prompt could look like this:

/schedule every hour: check #project-feedback for bug reports. /goal: don't stop until every report found this run is triaged, actioned, and responded to. When fixing a bug, use a workflow to explore three solutions in parallel worktrees and have a judge adversarially review them.
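One run of that routine has roughly the shape sketched here. This is not the dynamic workflows API: threads stand in for parallel worktrees, a plain function stands in for the judge, and `best_fix`, `run_routine`, `propose`, and `find_problems` are hypothetical names. Escalating when no candidate survives review is also an assumption.

```python
from concurrent.futures import ThreadPoolExecutor
from typing import Callable, Optional

Propose = Callable[[str, int], str]  # (report, attempt index) -> candidate fix
Judge = Callable[[str], list[str]]   # candidate fix -> problems found


def best_fix(report: str, propose: Propose, find_problems: Judge, n: int = 3) -> Optional[str]:
    """Hypothetical: explore n fixes in parallel, keep the first that survives review."""
    with ThreadPoolExecutor(max_workers=n) as pool:
        candidates = list(pool.map(lambda i: propose(report, i), range(n)))
    # Adversarial review: a candidate passes only if the judge finds no problems.
    survivors = [fix for fix in candidates if not find_problems(fix)]
    return survivors[0] if survivors else None


def run_routine(reports: list[str], propose: Propose, find_problems: Judge) -> dict[str, str]:
    """Every report found this run gets an outcome before the run ends."""
    return {r: best_fix(r, propose, find_problems) or "escalated" for r in reports}


print(run_routine(
    ["bug-1", "bug-2"],
    propose=lambda report, i: f"{report}/fix-{i}",
    find_problems=lambda fix: [] if fix == "bug-1/fix-2" else ["tests fail"],
))
# {'bug-1': 'bug-1/fix-2', 'bug-2': 'escalated'}
```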

Maintaining code quality

The quality of a loop’s output depends on the system around it. When designing the system:

  • Keep the codebase itself clean: Claude follows the patterns and conventions that already exist in your codebase.
  • Give Claude a way to verify its own work: Use skills to encode what good looks like for you and your team.
  • Make docs easy to reach: Framework and library docs have up-to-date best practices.
  • Use a second agent for code reviews: A reviewer with fresh context is less biased because it isn’t influenced by the main agent’s reasoning. You can use the built-in `/code-review` skill or Code Review for GitHub. Loops that write code need loops that check it; see how Anthropic secures an AI-native SDLC.
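The "fresh context" idea comes down to what the reviewer is allowed to see. Here is a minimal sketch, assuming hypothetical `author` and `reviewer` callables in place of real agents; it is not how `/code-review` is built.

```python
from typing import Callable, Optional


def write_and_review(
    task: str,
    author: Callable[[list[str]], tuple[str, str]],  # history -> (reasoning, diff)
    reviewer: Callable[[str, str], list[str]],       # (task, diff) -> comments
    max_rounds: int = 3,                             # assumed cap
) -> Optional[str]:
    """Hypothetical write/review loop: returns the approved diff, or None."""
    history = [task]
    for _ in range(max_rounds):
        reasoning, diff = author(history)
        history.append(reasoning)        # only the author keeps its reasoning
        comments = reviewer(task, diff)  # the reviewer sees just the task and diff
        if not comments:
            return diff
        history.extend(comments)         # feed review comments back to the author
    return None


def toy_author(history: list[str]) -> tuple[str, str]:
    if "handle None" in history:
        return "added a check", "diff v2"
    return "looks fine to me", "diff v1"


def toy_reviewer(task: str, diff: str) -> list[str]:
    return [] if diff == "diff v2" else ["handle None"]


print(write_and_review("add a like button", toy_author, toy_reviewer))
# diff v2
```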

When a result doesn’t meet the standard, don’t stop at fixing that one issue. Encode the lesson in the system so that all future iterations improve.
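For instance, suppose a loop once made CI pass by skipping a test. One way to encode that lesson is to add a rule that every later diff is checked against. The rule names, patterns, and `violations` helper in this sketch are hypothetical.

```python
import re

# Hypothetical rule set: rule name -> pattern banned from newly added lines.
RULES = {"no-debug-logging": re.compile(r"console\.log\(")}


def violations(diff: str) -> list[str]:
    """Return the names of rules broken by added lines in a unified diff."""
    added = [
        line[1:] for line in diff.splitlines()
        if line.startswith("+") and not line.startswith("+++")  # skip file headers
    ]
    return [name for name, pattern in RULES.items()
            if any(pattern.search(line) for line in added)]


bad_diff = "+it.skip('likes a post', () => {})"
print(violations(bad_diff))  # []

# Encode the lesson once; later runs catch it automatically.
RULES["no-skipped-tests"] = re.compile(r"\b(it|test)\.skip\(")
print(violations(bad_diff))  # ['no-skipped-tests']
```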

Managing token usage

To manage token usage, give loops clear boundaries:

  • Choose the right primitive and model for the job: Smaller tasks don’t need multiple agents or loops. Some tasks can use cheaper and faster models.
  • Define clear success and stop criteria: Be specific about what done looks like so Claude can arrive at the solution sooner (but not too soon).
  • Pilot before a large run: Dynamic workflows can spawn hundreds of agents. Gauge usage on a smaller slice of the work first.
  • Use scripts for deterministic work: Running a script is cheaper than reasoning through the steps. For example, a PDF skill can ship a form-filling script that Claude runs each time, instead of re-deriving the code.
  • Don’t run routines more often than you need to: Match the interval to how often the thing you’re watching changes.
  • Review usage: `/usage` breaks down recent usage by skills, subagents, and MCPs. `/goal` with no arguments shows the number of turns and token usage so far. `/workflows` shows each agent’s token usage and lets you stop an agent at any time.
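Piloting and picking an interval both come down to simple arithmetic. The sketch here extrapolates linearly from a pilot, which assumes the pilot items are representative of the rest. The function names, token counts, and 25% margin are all illustrative assumptions.

```python
from statistics import mean


def estimate_tokens(pilot_tokens: list[int], total_items: int, margin: float = 0.25) -> int:
    """Hypothetical estimate: mean tokens per item, scaled up with a safety margin."""
    return round(mean(pilot_tokens) * total_items * (1 + margin))


def runs_per_day(interval_minutes: int) -> int:
    """Number of times a loop fires in 24 hours."""
    return 24 * 60 // interval_minutes


pilot = [40_000, 55_000, 25_000]    # made-up tokens used by three pilot items
print(estimate_tokens(pilot, 200))  # 10000000
print(runs_per_day(5), runs_per_day(60))  # 288 24
```

Moving a loop from every 5 minutes to every hour cuts the number of runs by a factor of 12.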

Your model and effort level choices are among the biggest levers on what a loop costs.
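To see why, compare running every step on the most capable model with reserving it for judgment calls. The 5x price ratio, step names, and token counts in this sketch are made-up assumptions, not real pricing.

```python
from typing import Callable

RELATIVE_COST = {"small": 1, "large": 5}  # assumed cost per unit of tokens
JUDGMENT_STEPS = {"review"}               # assumed steps that need the best model


def route(step: str) -> str:
    """Hypothetical router: large model for judgment calls, small otherwise."""
    return "large" if step in JUDGMENT_STEPS else "small"


def run_cost(steps: list[tuple[str, int]], choose: Callable[[str], str]) -> int:
    """Sum tokens times the relative cost of the model chosen for each step."""
    return sum(tokens * RELATIVE_COST[choose(step)] for step, tokens in steps)


# (step, thousands of tokens), made up for illustration.
steps = [("triage", 10), ("fix", 60), ("review", 20), ("reply", 10)]
print(run_cost(steps, lambda step: "large"))  # 500
print(run_cost(steps, route))                 # 180
```

Because a loop repeats, a per-run difference like this is multiplied by every run.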

Getting started

To summarize:

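| Loop       | You hand off       | Use it when                                         | Reach for                               |
|------------|--------------------|-----------------------------------------------------|-----------------------------------------|
| Turn-based | The check          | You're exploring or deciding                        | Custom verification skills              |
| Goal-based | The stop condition | You know what done looks like                       | `/goal`                                 |
| Time-based | The trigger        | The work happens outside your project on a schedule | `/loop`, `/schedule`                    |
| Proactive  | The prompt         | The work is recurring and well-defined              | All of the above, and dynamic workflows |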

To get started with loops, look at the work you already do. Pick one task where you’re the bottleneck and ask which piece you could hand off: can you write the verification check? Is the goal clear enough? Does the work arrive on a schedule?
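Those three questions can be read as a rough decision rule. The mapping in this sketch is one possible interpretation rather than a fixed policy, and `suggest_loop` and its parameters are hypothetical names.

```python
def suggest_loop(can_verify: bool, clear_goal: bool, on_schedule: bool) -> str:
    """Hypothetical heuristic mapping the three questions to a loop type."""
    if can_verify and clear_goal and on_schedule:
        return "proactive"   # recurring and well-defined
    if on_schedule:
        return "time-based"  # hand off the trigger
    if can_verify and clear_goal:
        return "goal-based"  # hand off the stop condition
    return "turn-based"      # keep directing each turn yourself


print(suggest_loop(can_verify=True, clear_goal=True, on_schedule=False))
# goal-based
```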

Once you have an idea, run the loop, watch where it stalls or overreaches, and don’t be afraid to iterate on it.

For more information, read the Claude Code docs on running agents in parallel, as well as the loop, schedule, goal, and dynamic workflows pages. To make your checks repeatable across sessions, see building verification loops in Claude Code with skills.

This article was written by Delba de Oliveira and Michael Segner.
