Giving admins more visibility and control over Claude spend

New analytics and cost controls are available for Claude Enterprise.

  • Product: Claude Enterprise
  • Date: July 2, 2026
  • Reading time: 5 min

We're introducing richer admin analytics, model-level entitlements, and spend alerts for Claude Enterprise. As Claude takes on increasingly complex agentic work across the organization, its usage and cost patterns look different from those of a standard chat tool. These controls give admins the visibility to understand how Claude is being used and the tools to manage what it costs.

Today's additions build on controls Anthropic already provides: spend caps at every level, access and model routing, effort controls, and a usage analytics dashboard with exports and an Analytics API. Richer analytics and more granular cost controls are the newest pieces of a control surface we've been building out for months.

Track adoption and cost

The analytics dashboard for admins now shows usage and cost by group and by user, with outputs such as artifacts created, files edited, and skills and connectors used displayed directly next to their cost. Admins can filter by the SCIM groups their IT team already manages, so the breakdown follows their existing org chart.
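
To make the idea of output next to cost concrete, here is a minimal sketch of that kind of rollup. The field names, the sample numbers, and the `rollup` helper are all hypothetical rather than the dashboard's export schema, and the sketch assumes each user belongs to exactly one group.

```python
from collections import defaultdict

# Hypothetical rows: field names and values are illustrative, not a real schema.
# Assumption: each user belongs to exactly one SCIM group.
rows = [
    {"user": "ana", "group": "engineering", "cost": 40.0, "files_edited": 80, "artifacts": 5},
    {"user": "ben", "group": "engineering", "cost": 20.0, "files_edited": 40, "artifacts": 3},
    {"user": "cho", "group": "finance", "cost": 12.0, "files_edited": 0, "artifacts": 6},
]


def rollup(rows, key):
    """Sum cost and output counts for each distinct value of `key` (hypothetical helper)."""
    totals = defaultdict(lambda: {"cost": 0.0, "files_edited": 0, "artifacts": 0})
    for row in rows:
        bucket = totals[row[key]]
        for field in bucket:
            bucket[field] += row[field]
    return dict(totals)


by_group = rollup(rows, "group")
by_user = rollup(rows, "user")
for group, totals in by_group.items():
    print(group, totals)
```

If a user could appear in several groups, their cost would be counted once per group, so group totals would no longer sum to the org total.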

Claude Code gets richer insights with two new tabs in the admin console, one for usage and one for value. The usage tab shows active developers, session counts, and top commands across the org, and is updated daily. The value tab summarizes usage and cost data so admins can see the value of Claude Code at a glance, with estimates of productivity lift, cost per commit, and annual value. Every formula is visible in the tab, and the inputs are adjustable.

Analytics chat can now answer a much broader set of questions and produce richer artifacts to explore in depth. Admins can ask questions in plain language, such as "Which teams doubled their Claude usage this month?" or "Where are we getting the most value per seat?", and Claude returns charts that can be exported and shared with stakeholders.

Usage and cost data is available programmatically through the Analytics API, so finance and IT can bring it into the tools they already run, like Datadog Cloud Cost Management and CloudZero, and see it alongside the rest of their cloud and AI spend. Results can be filtered by date range, team, product, or model. Skills report their own usage and cost, and new endpoints track plugin adoption and artifact creation.
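
As a rough picture of that hand-off, the sketch below applies those four filters to local sample records and writes the result as CSV. It does not call the Analytics API: the record fields, team, product, and model labels, and both helpers are hypothetical, and a real integration would follow the API's own schema and the target tool's import format.

```python
import csv
import io
from datetime import date

# Hypothetical records standing in for an API response; labels are placeholders.
records = [
    {"day": date(2026, 6, 2), "team": "platform", "product": "claude_code", "model": "model-a", "cost": 18.5},
    {"day": date(2026, 6, 9), "team": "platform", "product": "chat", "model": "model-b", "cost": 4.0},
    {"day": date(2026, 6, 9), "team": "finance", "product": "chat", "model": "model-b", "cost": 2.5},
    {"day": date(2026, 7, 1), "team": "platform", "product": "claude_code", "model": "model-a", "cost": 9.0},
]


def select(records, start, end, **filters):
    """Keep records in the inclusive date range that match every keyword filter."""
    return [
        r for r in records
        if start <= r["day"] <= end and all(r[k] == v for k, v in filters.items())
    ]


def to_csv(records):
    """Serialize records as CSV text; dates are written in ISO format."""
    buf = io.StringIO()
    writer = csv.DictWriter(buf, fieldnames=["day", "team", "product", "model", "cost"],
                            lineterminator="\n")
    writer.writeheader()
    writer.writerows(records)
    return buf.getvalue()


june_platform = select(records, date(2026, 6, 1), date(2026, 6, 30), team="platform")
print(to_csv(june_platform))
```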

Admins can extend usage visibility to individual users, showing them their cost, product and model breakdowns, and progress against spend limits, so no one hits a surprise cutoff. Users can also see their own usage trends over time, including which products, models, and skills they rely on most, and how that activity adds up in spend.
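
The arithmetic behind such a per-user view can be sketched in a few lines. The event shape, labels, amounts, and `user_summary` helper are assumptions for illustration, not how the product computes it.

```python
from collections import Counter

# Hypothetical events for one user: (product, model, cost).
events = [
    ("chat", "model-a", 10.0),
    ("claude_code", "model-b", 45.0),
    ("claude_code", "model-a", 5.0),
]


def user_summary(events, limit):
    """Break spend down two ways and report progress against an assumed limit."""
    by_product, by_model = Counter(), Counter()
    for product, model, cost in events:
        by_product[product] += cost
        by_model[model] += cost
    spent = sum(by_product.values())
    return {
        "top_product": by_product.most_common(1)[0][0],
        "top_model": by_model.most_common(1)[0][0],
        "progress": spent / limit,            # fraction of the limit used
        "remaining": max(limit - spent, 0.0),  # never reported as negative
    }


summary = user_summary(events, limit=100.0)
print(summary)
```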

Controls for managing spend

Model defaults and entitlements let admins set which Claude model new conversations start with across chat, Cowork, and Claude Code, so routine work doesn't have to default to the most expensive option. Admins also control which models are available to specific roles or across the entire organization.
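
One way to picture the difference between the two controls: a default decides where a conversation starts, while an entitlement decides what a user may select. This sketch uses placeholder model and role names.

```python
# Placeholder names throughout; this is not a real configuration format.
ROLE_MODELS = {"research": {"model-small", "model-medium", "model-large"}}
DEFAULT_MODEL = "model-small"


def available_models(role):
    """Entitlements: the models available to the role."""
    return ROLE_MODELS.get(role, set())


def choose_model(role, requested=None):
    """Use the default unless the user asks for a model they are entitled to."""
    if requested is None:
        return DEFAULT_MODEL
    if requested not in available_models(role):
        raise PermissionError(f"{requested} is not available to role {role}")
    return requested


print(choose_model("research"))                 # model-small
print(choose_model("research", "model-large"))  # model-large
```

In this model, even a role entitled to the largest option starts on the default and has to opt in to anything else.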

Spend-threshold alerts notify admins at 75% and 90% of an org-level spend limit, giving them time to raise the cap before anyone gets blocked mid-task. Users receive in-app notifications at 75% and 95% thresholds and can request a limit increase directly from their admin without leaving Claude.
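
The threshold logic can be sketched as a crossing check between two spend readings. Only the percentages come from the text; the `crossed` helper and the amounts are illustrative.

```python
ADMIN_THRESHOLDS = (75, 90)  # percent of the org-level limit
USER_THRESHOLDS = (75, 95)   # thresholds for users' in-app notifications


def crossed(before, after, limit, thresholds):
    """Return the thresholds reached as spend moves from `before` to `after`.

    Amounts are integer cents, so the comparison avoids floating-point rounding.
    """
    return [t for t in thresholds if before * 100 < t * limit <= after * 100]


# Hypothetical jump from 70% to 92% of a $1,000 limit.
print(crossed(70_000, 92_000, 100_000, ADMIN_THRESHOLDS))  # [75, 90]
print(crossed(70_000, 92_000, 100_000, USER_THRESHOLDS))   # [75]
```

Comparing two readings, rather than testing only the latest one, catches a single large task that jumps past more than one threshold and returns only the thresholds reached between those two readings.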

For organizations managing limits across many groups, the Admin API moves cost-control workflows into scripts so they scale with the org. Admins can automate increase-request reviews, identify members close to their spend limit, and flag rapidly changing usage.
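
The decision logic in such a script might look like the sketch below. It makes no Admin API calls: the `Member` fields, the sample data, and the cutoffs (90% of limit, a 2x weekly change, auto-approval up to a 25% raise) are hypothetical policy choices an organization would set for itself.

```python
from dataclasses import dataclass
from typing import Optional


@dataclass
class Member:
    # Hypothetical fields, not the Admin API's schema.
    name: str
    limit: float
    spent: float
    last_week: float
    this_week: float
    requested_limit: Optional[float] = None


def near_limit(members, ratio=0.9):
    """Members who have used at least `ratio` of their limit (assumed cutoff)."""
    return [m.name for m in members if m.spent >= ratio * m.limit]


def rapid_change(members, factor=2.0):
    """Members whose weekly spend rose or fell by at least `factor` (assumed cutoff)."""
    flagged = []
    for m in members:
        low, high = sorted((m.last_week, m.this_week))
        if high > 0 and high >= factor * low:
            flagged.append(m.name)
    return flagged


def review_requests(members, max_raise=1.25):
    """Approve small increases and escalate larger ones to a person (assumed policy)."""
    return {
        m.name: "approve" if m.requested_limit <= max_raise * m.limit else "escalate"
        for m in members
        if m.requested_limit is not None
    }


members = [
    Member("ana", limit=200, spent=190, last_week=40, this_week=45, requested_limit=240),
    Member("ben", limit=200, spent=90, last_week=10, this_week=35, requested_limit=500),
    Member("cho", limit=100, spent=20, last_week=12, this_week=10),
]
print(near_limit(members))       # ['ana']
print(rapid_change(members))     # ['ben']
print(review_requests(members))  # {'ana': 'approve', 'ben': 'escalate'}
```

Keeping the policy in pure functions, separate from the calls that fetch data and apply decisions, makes it easy to test before it touches real limits.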

Getting started

For admins managing Claude across their organization: explore usage and cost breakdowns in the admin console, set model defaults and spend limits by group, and configure spend-threshold alerts to stay ahead of overages. Usage data is available in the admin dashboard, and the Analytics API lets finance and IT pull the same metrics into existing reporting systems.
