Giving companies more control over their AI agents, with NVIDIA

  • Product: Claude Platform
  • Date: September 28, 2026
  • Reading time: 5 min

NVIDIA today announced the Open Agent Safety Platform, an open software platform and reference system design for strengthening AI security. Anthropic has collaborated with NVIDIA to bring additional layers of security and control to the agent stack.

Claude Managed Agents, a suite of composable APIs for building and deploying production-grade agents at scale, holds the credentials an agent needs in a vault so the agent never sees them. NVIDIA OpenShell, which is open source, is designed to control what the agent can execute and reach while it works. Customers using Managed Agents with OpenShell can limit what an agent can do, review what it did and confirm that the limits are in place.

Companies are moving from using AI to answer questions to deploying agents that handle complex work across business units, use proprietary data and take actions on behalf of users. As models improve, agents take on more uses and are given more access. The more access an agent has, the more the company deploying it needs to control and check what it does.

Protection in layers

Protection starts with safeguards inside the model. Managed Agents and NVIDIA OpenShell add limits that sit outside the model and apply to what the agent does. Each layer is designed to enforce its limits independently, so protection doesn't depend on any single layer. The layers are modular, so companies can adopt the ones that fit their setup.
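To make the layering concrete, here is a minimal sketch, assuming each layer can be modeled as an independent yes-or-no check and that an action runs only if every adopted layer allows it. The `Action` type, the three layer functions, and their rules are hypothetical stand-ins, not the API of Managed Agents or OpenShell.

```python
from dataclasses import dataclass
from typing import Callable, Sequence


@dataclass(frozen=True)
class Action:
    """Hypothetical description of one thing the agent wants to do."""
    tool: str
    target: str


# Assumption: a layer is a function returning True (allow) or False (block).
Layer = Callable[[Action], bool]


def model_safeguard(action: Action) -> bool:
    # Hypothetical stand-in for a safeguard inside the model.
    return action.tool != "delete_database"


def credential_layer(action: Action) -> bool:
    # Hypothetical rule: the agent may never read the vault directly.
    return not action.target.startswith("vault://")


def runtime_policy(action: Action) -> bool:
    # Hypothetical allowlist: anything not listed is blocked.
    return (action.tool, action.target) in {("read_file", "/workspace/report.md")}


def permitted(action: Action, layers: Sequence[Layer]) -> bool:
    """Allow only if at least one layer is present and every layer agrees."""
    return bool(layers) and all(layer(action) for layer in layers)


all_layers = [model_safeguard, credential_layer, runtime_policy]
read_report = Action("read_file", "/workspace/report.md")
read_secret = Action("read_file", "vault://api-key")

print(permitted(read_report, all_layers))  # True
print(permitted(read_secret, all_layers))  # False
# Drop the credential layer: the runtime policy still blocks the read.
print(permitted(read_secret, [model_safeguard, runtime_policy]))  # False
```

Because no layer consults another, any one of them can block an action on its own, and the list of layers can be changed without rewriting the rest.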

Claude Managed Agents does the work and holds the credentials

With Managed Agents, the agent loop runs on a server separate from the sandbox, the isolated environment where the work happens. Credentials, meaning passwords and access keys, are held in their own vault, so the agent never sees them.
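One common way to use a credential without exposing it is to let the agent refer to it by name while a trusted broker attaches the real value. The sketch below assumes that pattern; `AgentRequest`, `Broker`, the host binding, the redaction step, and the example URLs are all hypothetical and may differ from how Managed Agents works. It runs in a single process for brevity, so it shows the data flow rather than real isolation.

```python
from dataclasses import dataclass
from typing import Callable
from urllib.parse import urlsplit


@dataclass(frozen=True)
class AgentRequest:
    """What the agent produces: a URL and a credential name, never its value."""
    url: str
    credential_name: str


class Broker:
    """Hypothetical trusted component that can read the vault."""

    def __init__(self, vault: dict[str, tuple[str, str]],
                 send: Callable[[str, dict[str, str]], str]) -> None:
        self._vault = vault  # Assumed layout: name -> (allowed host, secret)
        self._send = send

    def execute(self, request: AgentRequest) -> str:
        allowed_host, secret = self._vault[request.credential_name]
        # Refuse to send the secret anywhere except the host it is bound to.
        if urlsplit(request.url).hostname != allowed_host:
            raise PermissionError("credential not valid for this host")
        body = self._send(request.url, {"Authorization": f"Bearer {secret}"})
        # Remove verbatim copies of the secret in case the service echoes it.
        return body.replace(secret, "[redacted]")


def fake_send(url: str, headers: dict[str, str]) -> str:
    # Stand-in for an HTTP call; it echoes the header so redaction is visible.
    return f"called {url} with {headers['Authorization']}"


broker = Broker({"crm": ("api.example.com", "s3cret-token")}, fake_send)
reply = broker.execute(AgentRequest("https://api.example.com/items", "crm"))
print(reply)  # called https://api.example.com/items with Bearer [redacted]
```

Binding each secret to a host matters in this design: without it, an agent could ask the broker to send a credential to a server it controls.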

Managed Agents also provides audit trails that record what each agent did, and it integrates with a company's existing access controls. Companies can bring their own sandbox setup and choose where and how it runs.
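As a rough sketch of how these two pieces can fit together, the example below defers each decision to a company's existing authorization check and records the outcome per agent. The `AuditedGate` class, the entry fields, and the permission table are assumptions for illustration, not the Managed Agents audit format.

```python
from datetime import datetime, timezone
from typing import Callable


class AuditedGate:
    """Hypothetical gate that reuses existing access controls and logs each decision."""

    def __init__(self, is_authorized: Callable[[str, str], bool]) -> None:
        self._is_authorized = is_authorized
        self._trail: list[dict] = []

    def request(self, agent: str, on_behalf_of: str, action: str) -> bool:
        allowed = self._is_authorized(on_behalf_of, action)
        # Assumed entry fields; denied attempts are recorded as well.
        self._trail.append({
            "time": datetime.now(timezone.utc).isoformat(),
            "agent": agent,
            "on_behalf_of": on_behalf_of,
            "action": action,
            "allowed": allowed,
        })
        return allowed

    def history(self, agent: str) -> list[dict]:
        """Return copies of the entries for one agent, oldest first."""
        return [dict(entry) for entry in self._trail if entry["agent"] == agent]


# Stand-in for a company's existing permission system.
permissions = {"dana": {"read:invoices"}}
gate = AuditedGate(lambda user, action: action in permissions.get(user, set()))

gate.request("finance-agent", "dana", "read:invoices")
gate.request("finance-agent", "dana", "write:payments")
print([(e["action"], e["allowed"]) for e in gate.history("finance-agent")])
# [('read:invoices', True), ('write:payments', False)]
```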

NVIDIA OpenShell sets what an agent can reach

OpenShell is a secure, open source runtime from NVIDIA. It governs and monitors all AI agent behavior and enforces policies for every action. OpenShell blocks everything unless a rule allows it. It checks each tool an agent tries to use and applies rules to the files, network connections and data the agent accesses. The rules are enforced outside the agent, and OpenShell logs every action it allows or blocks.
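The deny-by-default behavior can be sketched in a few lines, assuming rules are (kind, pattern) pairs matched with shell-style wildcards. The rule format, the `check` function, and the example paths and hosts are hypothetical and are not OpenShell's policy language.

```python
import posixpath
from fnmatch import fnmatchcase

# Assumed rule format: (resource kind, wildcard pattern). Rules only allow.
rules = [
    ("tool", "read_file"),
    ("file", "/workspace/*"),
    ("network", "api.example.com"),
]
decisions: list[tuple[str, str, str]] = []


def check(kind: str, target: str) -> bool:
    """Block unless a rule matches, and log the decision either way."""
    if kind == "file":
        # Collapse ".." segments so a path cannot climb out of an allowed folder.
        # This is textual only; it does not resolve symlinks.
        target = posixpath.normpath(target)
    allowed = any(k == kind and fnmatchcase(target, pattern) for k, pattern in rules)
    decisions.append((kind, target, "allow" if allowed else "block"))
    return allowed


print(check("file", "/workspace/report.md"))      # True
print(check("file", "/workspace/../etc/passwd"))  # False
print(check("network", "other.example.org"))      # False
print(decisions[1])                               # ('file', '/etc/passwd', 'block')
```

With allow-only rules, a missing rule results in a blocked action and a log entry rather than unintended access.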

Teams can start with narrow permissions, review the log, and use Claude to tighten the rules toward the least access a task needs. OpenShell's policy prover then uses mathematical proof to confirm what the agent can reach under the rules the team wrote.
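The review-and-tighten loop might look like the sketch below. It assumes a log of (kind, target, decision) entries, narrows wildcard rules to the exact targets the task used, and then lists what remains reachable. The reachability step here is brute-force enumeration over a finite, known inventory, a much simpler substitute for OpenShell's policy prover; `tighten`, `reachable`, and the sample data are hypothetical.

```python
from fnmatch import fnmatchcase
from glob import escape

Resource = tuple[str, str]  # (kind, target); rules use the same shape with patterns


def tighten(log: list[tuple[str, str, str]]) -> set[Resource]:
    """Build rules that allow only the targets the log shows were allowed."""
    # escape() keeps characters such as "*" or "[" in a target from acting as wildcards.
    return {(kind, escape(target)) for kind, target, decision in log if decision == "allow"}


def reachable(rules: set[Resource], inventory: set[Resource]) -> set[Resource]:
    """Test every known resource against every rule (enumeration, not a proof system)."""
    return {
        (kind, target)
        for kind, target in inventory
        if any(k == kind and fnmatchcase(target, pattern) for k, pattern in rules)
    }


# Hypothetical starting rules, run log, and resource inventory.
initial_rules = {("file", "/workspace/*")}
run_log = [
    ("file", "/workspace/report.md", "allow"),
    ("network", "other.example.org", "block"),
]
inventory = {
    ("file", "/workspace/report.md"),
    ("file", "/workspace/payroll.csv"),
    ("network", "other.example.org"),
}

before = reachable(initial_rules, inventory)
after = reachable(tighten(run_log), inventory)
print(sorted(before - after))  # [('file', '/workspace/payroll.csv')]
```

Rules derived from a log cover only the runs that were observed, so a person should review them before they replace the originals. Enumeration also says nothing about resources missing from the inventory.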

What Claude Managed Agents includes

  • Production-grade agents with secure sandboxing, authentication, and tool execution handled for you.
  • Long-running sessions that operate autonomously for hours, with progress and outputs that persist even through disconnections.
  • Multi-agent orchestration, where agents can spin up and direct other agents to parallelize complex work.
  • Trusted governance, giving agents access to real systems with scoped permissions, identity management, and execution tracing built in.
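Two of the items above, persistent progress and parallel work, can be sketched together under simple assumptions: threads stand in for sub-agents, and a JSON file stands in for session storage. The `run_session` function and the task names are hypothetical and do not reflect the Managed Agents API.

```python
import json
import tempfile
from concurrent.futures import ThreadPoolExecutor, as_completed
from pathlib import Path
from typing import Callable


def run_session(tasks: list[str], worker: Callable[[str], str], state: Path) -> dict[str, str]:
    """Run unfinished tasks in parallel, saving each result as it completes."""
    done = json.loads(state.read_text()) if state.exists() else {}
    pending = [task for task in tasks if task not in done]
    with ThreadPoolExecutor(max_workers=4) as pool:
        futures = {pool.submit(worker, task): task for task in pending}
        for future in as_completed(futures):
            done[futures[future]] = future.result()
            # Write to a temporary file, then rename, so the state is never half-written.
            scratch = state.with_suffix(".tmp")
            scratch.write_text(json.dumps(done))
            scratch.replace(state)
    return done


calls: list[str] = []


def sub_agent(task: str) -> str:
    # Hypothetical stand-in for a delegated agent.
    calls.append(task)
    return f"{task}: done"


with tempfile.TemporaryDirectory() as folder:
    state_file = Path(folder) / "session.json"
    run_session(["research", "draft"], sub_agent, state_file)
    # A later run resumes from saved state and executes only the new task.
    results = run_session(["research", "draft", "review"], sub_agent, state_file)

print(sorted(calls))  # ['draft', 'research', 'review']
```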

How teams use Managed Agents

  • Notion lets teams hand work to Claude inside their workspace. Engineers use it to ship code, and other employees use it to produce websites and presentations. Dozens of tasks can run in parallel while the team works on the results together.
  • Rakuten runs specialist agents across engineering, product, sales, marketing, and finance, each deployed within a week.
  • Asana built AI Teammates, agents that work alongside people in Asana projects, take on tasks and draft deliverables. Using Managed Agents, the team added advanced features faster than it could have otherwise.

Availability

Managed Agents is available today. It can operate in a sandbox you control, running either on your own infrastructure or with a managed provider. NVIDIA OpenShell is open source under the Apache 2.0 license and available on GitHub and NVIDIA's developer resources page.
