Agent Harness Design: 3 Patterns for Harnessing Claude's Intelligence

Building applications that balance intelligence, latency, and cost.

  • Product: Claude Platform
  • Date: April 2, 2026
  • Reading time: 11 min

One of Anthropic’s co-founders, Chris Olah, says that generative AI systems like Claude are grown more than they are built. Researchers set the conditions to direct growth, but the exact structure or capabilities that emerge aren’t always predictable.

This creates a challenge for building with Claude: agent harnesses encode assumptions about what Claude can’t do on its own, but those assumptions grow stale as Claude gets more capable.

An agent harness is the software scaffolding around a model: the loop, tools, context management, and guardrails that turn raw intelligence into a working agent. Agent harness design is the practice of deciding what belongs in that scaffolding and, as models improve, what you can take out.
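
To make those four parts concrete, here is a minimal sketch of a harness. The message and reply shapes, `run_agent`, and `stub_model` are hypothetical simplifications for illustration, not the Claude API; a real harness would call Claude where the stub is passed in.

```python
from typing import Callable


def run_agent(model: Callable[[list[dict]], dict],
              tools: dict[str, Callable[[str], str]],
              task: str, max_turns: int = 10, max_chars: int = 2_000) -> str:
    """Hypothetical harness: loop, tools, context management, guardrails."""
    messages = [{"role": "user", "content": task}]
    for _ in range(max_turns):  # guardrail: bound the loop
        reply = model(messages)
        if reply["type"] == "text":  # the model is done
            return reply["text"]
        tool = tools.get(reply["name"])  # tools: dispatch by name
        result = tool(reply["input"]) if tool else f"unknown tool: {reply['name']}"
        messages.append({"role": "assistant",
                         "content": f"call {reply['name']}({reply['input']})"})
        # Context management: truncate large results before storing them.
        messages.append({"role": "user", "content": result[:max_chars]})
    raise RuntimeError("turn limit reached")


def stub_model(messages: list[dict]) -> dict:
    """Assumption: stands in for Claude. Calls one tool, then answers."""
    if len(messages) == 1:
        return {"type": "tool_call", "name": "upper", "input": messages[0]["content"]}
    return {"type": "text", "text": messages[-1]["content"]}


answer = run_agent(stub_model, {"upper": str.upper}, "hello")
print(answer)  # HELLO
```

Even here, `max_turns` and `max_chars` are assumptions about what the model can’t be trusted to handle, and both are candidates for re-testing as models improve.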

In this article, we share three patterns for building applications that keep pace with Claude’s evolving intelligence while balancing latency and cost: use what Claude already knows, ask what you can stop doing, and carefully set boundaries with the agent harness.

1. Lean on the model, not the harness: use what Claude knows

We suggest building applications using tools that Claude understands well.

In late 2024, Claude 3.5 Sonnet reached 49% on SWE-bench Verified (then state of the art) with only a bash tool and a text editor tool for viewing, creating, and editing files. Claude Code is grounded in these same tools. Bash wasn’t designed for building agents, but it’s a tool that Claude knows how to use and gets better at using over time.

[Figure: Scores on the SWE-bench Verified benchmark across Claude model versions highlight its evolution.]

We've seen Claude compose these general tools into patterns that solve different problems. For instance, Agent Skills, programmatic tool calling, and the memory tool are all built from the bash and text editor tools.

[Figure: Programmatic tool calling, skills, and memory are compositions of our bash and text editor tools.]
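
As a rough sketch of how small these two primitives can be, here is one way a harness might implement them. The function names, command names, and arguments are hypothetical rather than the official tool schemas, and the sketch assumes `bash` is installed. It has no sandboxing, which a real deployment would need.

```python
import subprocess
import tempfile
from pathlib import Path

WORKDIR = Path(tempfile.mkdtemp())  # assumption: one scratch directory per session


def bash(command: str, timeout: int = 30) -> str:
    """Hypothetical bash tool: run a command, return stdout then stderr."""
    proc = subprocess.run(["bash", "-c", command], cwd=WORKDIR,
                          capture_output=True, text=True, timeout=timeout)
    return proc.stdout + proc.stderr


def editor(command: str, path: str, text: str = "", old: str = "") -> str:
    """Hypothetical text editor tool: view, create, or edit a file."""
    target = WORKDIR / path
    if command == "view":
        return target.read_text()
    if command == "create":
        target.parent.mkdir(parents=True, exist_ok=True)
        target.write_text(text)
        return f"created {path}"
    if command == "replace":
        content = target.read_text()
        if content.count(old) != 1:  # refuse missing or ambiguous matches
            return "error: old text must match exactly once"
        target.write_text(content.replace(old, text))
        return f"edited {path}"
    return f"error: unknown command {command}"


# Composition: write and edit notes with the editor, then search them with bash.
editor("create", "notes/todo.txt", "fix parser\nadd tests\n")
editor("replace", "notes/todo.txt", text="add docs", old="add tests")
found = bash("grep docs notes/todo.txt")
print(found.strip())  # add docs
```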

2. Strip your agent harness down: ask what you can stop doing

Agent harnesses encode assumptions about what Claude can’t do on its own. As Claude gets more capable, those assumptions should be tested.

Let Claude orchestrate its own actions

A common assumption is that every tool result should flow back through Claude’s context window to inform the next action. But processing a tool result as tokens is slow, costly, and unnecessary when the result only needs to be passed to the next tool, or when Claude only cares about a small slice of it.

[Figure: Claude calls tools, which are executed in an environment.]

Consider reading a large table to reason about a single column: the whole table lands in context and Claude pays the token cost for every row it doesn't need. It’s possible to tackle this in tool design, using hard-coded filters. But this does not address the fact that the agent harness is making an orchestration decision that Claude is better positioned to make.

Giving Claude a code execution tool (e.g., a bash tool or a language-specific REPL) addresses this: Claude can write code that expresses tool calls and the logic between them. Rather than the harness deciding that every tool result is processed as tokens, Claude decides which results to pass through, filter, or pipe into the next call without touching the context window. Only the output of the code execution reaches Claude’s context window.

[Figure: Claude can write code that expresses tool calls and the logic between them.]
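
The large-table case can be sketched as follows. `read_table`, its columns, and `execute` are hypothetical, and the snippet in `model_code` stands in for code Claude might write. Plain `exec` is used only to keep the sketch short; model-written code belongs in a sandbox.

```python
import contextlib
import io


def read_table() -> list[dict]:
    """Hypothetical tool that returns a large table."""
    return [{"id": i, "region": "eu" if i % 2 else "us", "latency_ms": i % 100}
            for i in range(10_000)]


def execute(code: str, tools: dict) -> str:
    """Run code with tools in scope and return only what it prints."""
    buffer = io.StringIO()
    with contextlib.redirect_stdout(buffer):
        exec(code, dict(tools))  # assumption: sandboxed in a real harness
    return buffer.getvalue()


# Harness-orchestrated: the whole table is serialized into context.
direct = str(read_table())

# Model-orchestrated: the rows stay in the interpreter.
model_code = """
latencies = [row["latency_ms"] for row in read_table()]
print(max(latencies), sum(latencies) / len(latencies))
"""
filtered = execute(model_code, {"read_table": read_table})
print(filtered.strip())  # 99 49.5
```

The harness has no hard-coded filter for `latency_ms`; the choice of column and aggregation lives entirely in the code the model wrote.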

The orchestration decision moves from the harness to the model. Since code is a general way for Claude to orchestrate actions, a strong coding model is also a strong general agent. Claude shows strong performance on non-coding evals using this pattern: on BrowseComp, a benchmark that tests the ability of agents to browse the web, giving Opus 4.6 the ability to filter its own tool outputs brought accuracy from 45.3% to 61.6%.

Let Claude manage its own context

Task-specific context steers Claude’s use of general tools like bash and the text editor tool. A common assumption is that system prompts should be hand-crafted with task-specific instructions. The problem is that this does not scale across many tasks: every added token depletes Claude’s attention budget, and pre-loading rarely used instructions wastes it.

Giving Claude access to skills addresses this: each skill’s YAML frontmatter holds a short description of its contents, and only that overview is pre-loaded into the context window. If a task calls for the skill, Claude loads the full content by calling a read file tool, so the detail is disclosed progressively.

[Figure: Claude can use skills to progressively disclose task-relevant context.]
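
Here is a minimal sketch of progressive disclosure, assuming each skill lives in its own folder as a `SKILL.md` file with flat `name` and `description` frontmatter fields. The helper functions and the `pdf-forms` skill are hypothetical, and the line-based parser stands in for a real YAML library.

```python
import tempfile
from pathlib import Path


def read_frontmatter(path: Path) -> dict[str, str]:
    """Parse flat `key: value` lines between the two `---` markers."""
    lines = path.read_text().splitlines()
    end = lines.index("---", 1)  # closing marker
    pairs = (line.split(":", 1) for line in lines[1:end])
    return {key.strip(): value.strip() for key, value in pairs}


def skill_index(root: Path) -> str:
    """One line per skill; only this index is pre-loaded into context."""
    entries = []
    for path in sorted(root.glob("*/SKILL.md")):  # assumption: folder layout
        meta = read_frontmatter(path)
        entries.append(f"- {meta['name']}: {meta['description']} ({path})")
    return "\n".join(entries)


def read_file(path: str) -> str:
    """Hypothetical tool Claude calls when a task needs the full skill."""
    return Path(path).read_text()


root = Path(tempfile.mkdtemp())
skill = root / "pdf-forms" / "SKILL.md"  # hypothetical skill
skill.parent.mkdir()
skill.write_text("---\nname: pdf-forms\ndescription: Fill in PDF forms\n---\n"
                 "Step 1: list the form fields.\n")

index = skill_index(root)          # pre-loaded overview
full_text = read_file(str(skill))  # loaded only on demand
```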

While skills give Claude the freedom to assemble its own context window, context editing is the inverse, providing a way to selectively remove context that’s become stale or irrelevant, such as old tool results or thinking blocks.
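
The idea can be sketched client-side as a pass that blanks out all but the most recent tool results. The `kind` field, the placeholder text, and the keep-the-last-N policy are assumptions for illustration, not how the context editing feature is configured.

```python
def clear_old_tool_results(messages: list[dict], keep: int = 2) -> list[dict]:
    """Return a copy with all but the last `keep` tool results replaced."""
    results = [i for i, m in enumerate(messages) if m["kind"] == "tool_result"]
    stale = set(results[:-keep] if keep else results)
    # Leave a placeholder so the model can still see that a call happened.
    return [{**m, "content": "[cleared]"} if i in stale else m
            for i, m in enumerate(messages)]


history = [{"kind": "text", "content": "find the bug"}]  # hypothetical shape
history += [{"kind": "tool_result", "content": f"log {n}"} for n in range(4)]

edited = clear_old_tool_results(history)
print([m["content"] for m in edited])
# ['find the bug', '[cleared]', '[cleared]', 'log 2', 'log 3']
```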

With subagents, Claude is getting better at knowing when to fork into a fresh context window to isolate work on a specific task. With Opus 4.6, the ability to spawn subagents improved results on BrowseComp by 2.8% over the best single-agent runs.
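
A minimal sketch of that isolation, with hypothetical helpers: `stub_run` stands in for a full agent loop, and only its final answer is returned to the parent.

```python
from typing import Callable


def spawn_subagent(parent: list[dict], task: str,
                   run: Callable[[list[dict]], str]) -> str:
    """Run `task` in a fresh context and append only the result to the parent."""
    child = [{"role": "user", "content": task}]  # no parent history is copied
    result = run(child)
    parent.append({"role": "user", "content": f"subagent result: {result}"})
    return result


def stub_run(context: list[dict]) -> str:
    """Assumption: simulates an agent that fills its context with page reads."""
    for page in range(50):
        context.append({"role": "user", "content": f"page {page}: " + "x" * 1_000})
    return f"read {len(context) - 1} pages"


parent = [{"role": "user", "content": "research this topic"}]
spawn_subagent(parent, "read the sources", stub_run)
print(parent[-1]["content"])  # subagent result: read 50 pages
```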

Let Claude persist its own context

Long-running agents can exceed the limit of a single context window. A common assumption is that memory systems should rely on retrieval infrastructure around the model. Much of our work has focused on giving Claude simple ways to choose for itself what content to persist.

For example, compaction lets Claude summarize its past context to maintain continuity on long-horizon tasks. Over several releases, Claude has gotten better at choosing what to remember. On BrowseComp, an agentic search task, Sonnet 4.5 stayed flat at 43% regardless of the compaction budget we gave it, while Opus 4.5 scaled to 68% and Opus 4.6 reached 84% with the same setup.
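
One simple client-side form of compaction might look like the sketch below. The four-characters-per-token estimate, the budget trigger, and keeping recent messages verbatim are all assumptions; `summarize` is a hypothetical hook where Claude would decide what to remember.

```python
from typing import Callable


def estimate_tokens(messages: list[dict]) -> int:
    """Assumption: roughly four characters per token."""
    return sum(len(m["content"]) for m in messages) // 4


def compact(messages: list[dict], summarize: Callable[[list[dict]], str],
            budget: int, keep_recent: int = 2) -> list[dict]:
    """Replace older messages with a summary once the budget is exceeded."""
    split = len(messages) - keep_recent
    if estimate_tokens(messages) <= budget or split <= 0:
        return messages
    summary = summarize(messages[:split])
    return [{"role": "user", "content": f"Summary so far: {summary}"}] + messages[split:]


history = [{"role": "user", "content": f"step {n}: " + "x" * 400} for n in range(10)]
# Stub summarizer; a real harness would ask Claude to write this.
compacted = compact(history, lambda old: f"{len(old)} steps done", budget=500)
print(compacted[0]["content"])  # Summary so far: 8 steps done
```

The harness only decides when to compact; what survives depends on the model writing the summary.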

A memory folder is another approach, allowing Claude to write context to files and later read them as needed. We’ve seen Claude use this for agentic search. On BrowseComp-Plus, giving Sonnet 4.5 a memory folder lifted accuracy from 60.4% to 67.2%.

[Figure: Claude can persist context to a memory folder.]
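
A memory folder needs very little from the harness. In this sketch, `MemoryFolder` and its method names are hypothetical rather than the memory tool’s actual interface, and the path check is an added assumption that keeps reads and writes inside the folder.

```python
import tempfile
from pathlib import Path


class MemoryFolder:
    """Hypothetical file-backed memory that outlives a context window."""

    def __init__(self, root: str):
        self.root = Path(root).resolve()

    def _path(self, name: str) -> Path:
        path = (self.root / name).resolve()
        if not path.is_relative_to(self.root):  # block paths like "../x"
            raise ValueError(f"outside memory folder: {name}")
        return path

    def write(self, name: str, text: str) -> None:
        path = self._path(name)
        path.parent.mkdir(parents=True, exist_ok=True)
        path.write_text(text)

    def read(self, name: str) -> str:
        return self._path(name).read_text()

    def files(self) -> list[str]:
        return sorted(p.relative_to(self.root).as_posix()
                      for p in self.root.rglob("*") if p.is_file())


folder = tempfile.mkdtemp()
MemoryFolder(folder).write("search/leads.md", "- source A ruled out\n")

memory = MemoryFolder(folder)  # a later context window reopens the same folder
print(memory.files())  # ['search/leads.md']
```

There is no retrieval infrastructure here: what to write, and how to organize it, is left to the model.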

Long-horizon games, such as Pokémon, show Claude’s improved ability to use a memory folder. Sonnet 3.5 treated memory as a transcript, writing down what non-player characters (NPCs) said rather than what mattered. After 14,000 steps it had 31 files (including two near-duplicates about caterpillar Pokémon) and was still in the second town:

caterpie_weedle_info:
- Caterpie and Weedle are both caterpillar Pokémon.
- Caterpie is a caterpillar Pokémon that does not have poison.
- Weedle is a caterpillar Pokémon that does have poison.
- This information is crucial for future encounters and battles.
- If our Pokémon get poisoned, we should seek healing at a Pokémon
  Center as soon as possible.

Later models wrote tactical notes. Opus 4.6, at the same step count, had 10 files organized into directories, three gym badges, and a learnings file distilled from its own failures:

/gameplay/learnings.md:
- Bellsprout Sleep+Wrap combo: KO FAST with BITE before Sleep
  Powder lands. Don't let it set up!
- Gen 1 Bag Limit: 20 items max. Toss unneeded TMs before dungeons.
- Spin tile mazes: Different entry y-positions lead to DIFFERENT
  destinations. Try ALL entries and chain through multiple pockets.
- B1F y=16 wall CONFIRMED SOLID at ALL x=9-28 (step 14557)

3. Set boundaries carefully in your harness design

Agent harnesses provide structure around Claude to enforce UX, cost, or security constraints.

Design context to maximize cache hits

The Messages API is stateless: Claude sees only what is in the current request, not the history of prior turns. This means that at each turn the agent harness needs to package new context alongside all past actions, tool descriptions, and instructions.
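
A small sketch of what that packaging looks like. The top-level fields follow the Messages API request body, but nothing is sent; the model ID, system prompt, tool, and `build_request` helper are placeholders.

```python
SYSTEM = "You are a coding agent."  # placeholder instructions
TOOLS = [{                          # hypothetical tool definition
    "name": "read_file",
    "description": "Read a file from disk.",
    "input_schema": {"type": "object",
                     "properties": {"path": {"type": "string"}},
                     "required": ["path"]},
}]


def build_request(history: list[dict], user_text: str) -> dict:
    """Bundle instructions, tools, past turns, and the new message."""
    return {
        "model": "MODEL_ID",  # placeholder
        "max_tokens": 1024,
        "system": SYSTEM,
        "tools": TOOLS,
        "messages": history + [{"role": "user", "content": user_text}],
    }


first = build_request([], "What does main.py do?")
# Stubbed reply; the harness must store it and resend it on the next turn.
history = first["messages"] + [{"role": "assistant", "content": "It starts the server."}]
second = build_request(history, "On which port?")
print(len(first["messages"]), len(second["messages"]))  # 1 3
```

The second request repeats everything in the first, and that repeated prefix is what caching can reuse.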

Prompts can be cached at breakpoints that you set. The Claude API writes the prompt prefix up to a breakpoint to the cache and, on each request, checks whether the prefix matches a prior cache entry.
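
A toy model of that behavior helps explain why order matters. This is a mental-model sketch, not the API’s implementation: hashing whole blocks, scanning every shorter prefix, and the `ToyPrefixCache` class are assumptions, and expiry and minimum lengths are ignored.

```python
import hashlib
import json


class ToyPrefixCache:
    """Hypothetical exact-prefix cache."""

    def __init__(self):
        self.entries: set[str] = set()

    @staticmethod
    def _key(blocks: list[str]) -> str:
        return hashlib.sha256(json.dumps(blocks).encode()).hexdigest()

    def request(self, blocks: list[str], cache_point: int) -> int:
        """Return how many leading blocks hit, then cache up to `cache_point`."""
        hit = next((n for n in range(cache_point, 0, -1)  # longest prefix first
                    if self._key(blocks[:n]) in self.entries), 0)
        self.entries.add(self._key(blocks[:cache_point]))
        return hit


cache = ToyPrefixCache()
cold = cache.request(["tools", "system", "user1"], 3)
appended = cache.request(["tools", "system", "user1", "reply1", "user2"], 5)
edited = cache.request(["tools", "system v2", "user1", "reply1", "user2"], 5)
print(cold, appended, edited)  # 0 3 0
```

Appending reuses the earlier prefix, while editing an early block invalidates every entry that contains it.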

Tokens read from the cache cost 10% of the base input token price, so it pays to design the agent harness for cache hits. A few principles help:

| Principle | Description |
| --- | --- |
| Static first, dynamic last | Order requests so that stable content (system prompt, tools) comes first. |
| Messages for updates | Append a `<system-reminder>` in messages instead of editing the prompt. |
| Don't change models | Avoid switching models during a session. Caches are model-specific; switching breaks them. If you need a cheaper model, use a subagent. |
| Carefully manage tools | Tools sit in the cached prefix, so adding or removing one invalidates it. For dynamic discovery, use tool search, which appends tools without breaking the cache. |
| Update breakpoints | For multi-turn applications (e.g., agents), move the breakpoint to the latest message to keep the cache up to date. Use auto-caching for this. |
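
Several of these principles can be combined in one request builder. The sketch sets breakpoints by hand with `cache_control` blocks instead of using auto-caching, so the movement is visible. The helper, model ID, and prompt text are placeholders, nothing is sent, and a prompt this short would fall below the minimum cacheable length.

```python
import copy

MODEL = "MODEL_ID"                  # placeholder; fixed for the whole session
SYSTEM = "You are a coding agent."  # placeholder; never edited mid-session
TOOLS: list[dict] = []              # assumption: fixed tool list, empty for brevity


def next_request(history: list[dict], user_text: str, reminder: str = "") -> dict:
    """Hypothetical helper: append a user turn and build a cache-friendly request."""
    content = []
    if reminder:  # updates go in messages, not in the system prompt
        content.append({"type": "text",
                        "text": f"<system-reminder>{reminder}</system-reminder>"})
    content.append({"type": "text", "text": user_text})
    history.append({"role": "user", "content": content})

    # Mark a copy so old breakpoints do not accumulate in the stored history.
    messages = copy.deepcopy(history)
    messages[-1]["content"][-1]["cache_control"] = {"type": "ephemeral"}
    return {
        "model": MODEL,
        "max_tokens": 1024,
        "tools": TOOLS,
        "system": [{"type": "text", "text": SYSTEM,
                    "cache_control": {"type": "ephemeral"}}],
        "messages": messages,
    }


history: list[dict] = []
first = next_request(history, "Run the tests.")
history.append({"role": "assistant", "content": [{"type": "text", "text": "All pass."}]})
second = next_request(history, "Now lint.", reminder="The branch changed.")
```

As a hypothetical worked example, a request with 90,000 cached tokens and 10,000 new ones is billed like 90,000 × 0.1 + 10,000 = 19,000 base input tokens instead of 100,000, ignoring the cost of cache writes.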

Use declarative tools for UX, observability, or security boundaries

Claude doesn't necessarily know an application's security boundary or UX surface. Claude emits tool calls, and the harness handles them. A bash tool gives Claude broad programmatic leverage to perform actions, but it gives the harness only a command string, the same shape for every action. Promoting an action to a dedicated tool gives the harness an action-specific hook with typed arguments it can intercept, gate, render, or audit.
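
The difference shows up in what policy the harness can write. In this sketch, the `send_email` tool, the `example.com` domain, and the allow-or-ask rule are all hypothetical.

```python
# The same intent, as the harness sees it in each design (hypothetical calls).
bash_call = {"name": "bash",
             "input": {"command": "mail -s 'Report' ada@example.com < report.txt"}}
typed_call = {"name": "send_email",
              "input": {"to": "ada@example.com", "subject": "Report"}}


def policy(call: dict, internal_domain: str = "example.com") -> str:
    """Return 'allow' or 'ask' for a tool call (assumed policy)."""
    if call["name"] == "send_email":
        # Typed argument: the recipient is a field the harness can inspect.
        domain = call["input"]["to"].rsplit("@", 1)[-1].lower()
        return "allow" if domain == internal_domain else "ask"
    # Opaque string: this policy does not parse shell, so it defers to the user.
    return "ask"


print(policy(bash_call), policy(typed_call))  # ask allow
```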

Actions that require a security boundary are natural candidates for dedicated tools. Reversibility is often a good criterion, and hard-to-reverse actions such as external API calls can be gated by user confirmation. Write tools like edit can include a staleness check so Claude doesn't overwrite a file that changed since it was last read.

[Figure: Actions can be promoted to dedicated tools based on security, UX, or observability considerations.]
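
Both boundaries, the confirmation gate and the staleness check, fit in a few lines. All names here are hypothetical, and comparing content hashes is one possible way to detect a change (modification times are another).

```python
import hashlib
import tempfile
from pathlib import Path
from typing import Callable


def gated(description: str, action: Callable[[], str],
          confirm: Callable[[str], bool]) -> str:
    """Run a hard-to-reverse action only if the user confirms it."""
    return action() if confirm(description) else "cancelled by user"


class FileTools:
    """Hypothetical read/edit pair that tracks what Claude last saw."""

    def __init__(self):
        self.seen: dict[Path, str] = {}

    @staticmethod
    def _digest(path: Path) -> str:
        return hashlib.sha256(path.read_bytes()).hexdigest()

    def read(self, path: Path) -> str:
        self.seen[path] = self._digest(path)
        return path.read_text()

    def edit(self, path: Path, text: str) -> str:
        if self.seen.get(path) != self._digest(path):  # unread or changed
            return "error: file changed since last read; read it again"
        path.write_text(text)
        self.seen[path] = self._digest(path)
        return "ok"


config = Path(tempfile.mkdtemp()) / "config.txt"
config.write_text("v1")
files = FileTools()
files.read(config)
config.write_text("v2")            # someone else edits the file
stale = files.edit(config, "v3")   # rejected
files.read(config)
fresh = files.edit(config, "v3")   # accepted after re-reading
declined = gated("call external API", lambda: "sent", confirm=lambda _: False)
```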

Tools are also useful when an action needs to be presented to a user. For example, a tool call can be rendered as a modal that displays a question clearly, offers multiple options, or blocks the agent loop until the user provides feedback.
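
As a sketch, a hypothetical `ask_user` tool handler could look like this, with a terminal prompt standing in for the modal. The question and options are made up, and the replies are scripted so the example runs unattended.

```python
from typing import Callable


def ask_user(question: str, options: list[str],
             prompt: Callable[[str], str] = input) -> str:
    """Hypothetical tool handler: blocks until the user picks a valid option."""
    print(question)
    for number, option in enumerate(options, start=1):
        print(f"  {number}. {option}")
    while True:  # the agent loop cannot continue until this returns
        reply = prompt("> ").strip()
        if reply.isdecimal() and 1 <= int(reply) <= len(options):
            return options[int(reply) - 1]  # sent back as the tool result


replies = iter(["7", "2"])  # scripted input: one invalid choice, then a valid one
choice = ask_user("Where should I deploy?", ["staging", "production"],
                  prompt=lambda _: next(replies))
print(choice)  # production
```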

Finally, tools are useful for observability. When the action is a typed tool, the harness gets structured arguments it can log, trace, and replay.
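
A minimal sketch of logging and replay, assuming JSON-serializable arguments and tools that are safe to re-run. The helpers, the JSON-lines format, and the `convert` tool are hypothetical.

```python
import json
from typing import Any, Callable

Tools = dict[str, Callable[..., Any]]


def dispatch(tools: Tools, log: list[str], name: str, args: dict) -> Any:
    """Run a typed tool call and record it as one JSON line."""
    result = tools[name](**args)
    log.append(json.dumps({"tool": name, "args": args, "result": result}))
    return result


def replay(tools: Tools, log: list[str]) -> list[dict]:
    """Re-run logged calls and return those whose result has changed."""
    records = [json.loads(line) for line in log]
    return [r for r in records if tools[r["tool"]](**r["args"]) != r["result"]]


tools: Tools = {"convert": lambda km: km * 1_000}  # hypothetical tool: km to m
log: list[str] = []
dispatch(tools, log, "convert", {"km": 3})
print(log[0])  # {"tool": "convert", "args": {"km": 3}, "result": 3000}
print(replay(tools, log))  # []
```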

The decision to promote actions to tools should be continually re-evaluated. For example, Claude Code's auto-mode (in research mode at the time of publication) provides a security boundary around the bash tool: it has a second Claude read the command string and judge whether it's safe. This pattern can reduce the need for dedicated tools, but it should only be used for tasks where users trust the general direction of the work. Dedicated tools can still earn their place for certain high-stakes actions.
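
The general shape of that pattern, not Claude Code’s implementation, might look like the sketch below. The verdict format, the fail-closed rule, and every name are assumptions, and the keyword-matching `stub_judge` only stands in for a second model call; it is not a safety check.

```python
from typing import Callable


def guarded_bash(command: str, judge: Callable[[str], str],
                 run: Callable[[str], str]) -> str:
    """Ask a second model about the command string before running it."""
    question = f"Answer SAFE or UNSAFE. Is this command safe to run?\n{command}"
    try:
        verdict = judge(question).strip().upper()
    except Exception:
        verdict = "UNSAFE"  # fail closed if the judge is unavailable
    if verdict != "SAFE":   # anything but an exact SAFE is blocked
        return f"blocked: {command}"
    return run(command)


def stub_judge(question: str) -> str:
    """Assumption: stands in for a call to a second Claude."""
    return "UNSAFE" if "rm -rf" in question else "SAFE"


def fake_run(command: str) -> str:
    """Stub executor, so nothing actually runs."""
    return f"ran: {command}"


print(guarded_bash("ls", stub_judge, fake_run))            # ran: ls
print(guarded_bash("rm -rf build", stub_judge, fake_run))  # blocked: rm -rf build
```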

The future of agent harness design

The frontier of Claude’s intelligence is always changing. Assumptions about what Claude can’t do need to be re-tested with each step change in its capability.

We see this pattern repeat itself. In an agent we built for long-horizon tasks, Sonnet 4.5 would wrap up prematurely as it sensed the context limit approaching. We added resets to clear the context window in order to address this "context anxiety." With Opus 4.5, the behavior was gone. The context resets we built to compensate had become dead weight in the agent harness.

Removing this dead weight is important because it can bottleneck Claude’s performance. Over time, the structure or boundaries in our applications should be pruned based on the question: what can I stop doing?

To use all tools and patterns discussed here, check out our claude-api skill.

Acknowledgements

Written by Lance Martin, member of technical staff on the Claude Platform team. Special thanks to Thariq Shihipar, Barry Zhang, Mike Lambert, David Hershey, and Daliang Li for helpful discussion on the topics covered. Thanks to Lydia Hallie, Lexi Ross, Katelyn Lesse, Andy Schumeister, Rebecca Hiscott, Jake Eaton, Pedram Navid, and Molly Vorwerck for their editorial review and feedback.
