HCLTech joins the Claude Partner Network as a Global Premier Partner

HCLTech will bring Claude into the solutions it provides for banks, hospitals, telecom companies, and manufacturers.

  • Category: Enterprise
  • Date: October 21, 2026
  • Reading time: 4 min

Anthropic is partnering with HCLTech, a global technology company with more than 230,000 people in 60 countries. HCLTech will build agentic solutions on Claude for its clients through a dedicated Anthropic Business Unit and Center of Excellence, embed Claude in HCLSoftware products, and integrate Claude and Claude Code into AI Force, the platform it uses to run IT services for clients. HCLTech becomes a Global Premier Partner in the Claude Partner Network. That is the network's top tier, and it requires 1,000 certified practitioners.

HCLTech provides solutions for financial services, manufacturing, life sciences and healthcare, technology, semiconductor, telecom and media, retail and consumer packaged goods (CPG), and mobility and public services. In these environments, a mistake is expensive and every change needs to be reviewed, logged, and approved. The partnership is built to put Claude into that work with controls designed for those requirements.

How HCLTech is putting Claude to work

HCLTech is bringing Claude into its business in three places and is designing each with guardrails and human review.

  • A dedicated Anthropic Business Unit and Center of Excellence. HCLTech’s forward-deployed engineers will set up secure sandbox environments where clients can test Claude against their own systems and data before deploying. The Center will train client workforces, help engineering teams adopt AI-native practices, and build the organizational controls for running agents safely at scale.
  • Claude inside HCLSoftware products. HCLSoftware becomes an Anthropic independent software vendor (ISV) partner and will embed Claude in select products across cybersecurity, automation, business process applications, and application development. The first are HCL BigFix for endpoint management, HCL AppScan for application security testing, and the Actian AI analyst for data and analytics.
  • Claude and Claude Code in AI Force. AI Force is how HCLTech delivers IT support, code remediation, and digital employee services for the enterprises it serves. Claude and Claude Code go into that platform with policy guardrails and exception handling. Agents handle the routine work, and HCLTech engineers oversee high-impact changes.
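
The split described for AI Force, with agents handling routine work and engineers overseeing high-impact changes, follows a general pattern that can be sketched in a few lines. This is a minimal illustration only, not HCLTech's or Anthropic's implementation: the class and function names, the allowed actions, and the ten-host threshold are all hypothetical, and a real policy would likely weigh many more signals.

```python
from dataclasses import dataclass
from enum import Enum
from typing import Callable


class Outcome(Enum):
    APPLIED = "applied"
    NEEDS_REVIEW = "needs_review"
    BLOCKED = "blocked"


@dataclass(frozen=True)
class Change:
    """A change proposed by an agent (hypothetical fields)."""
    action: str
    hosts_affected: int
    production: bool


# Hypothetical policy values, chosen only for illustration.
ALLOWED_ACTIONS = {"restart_service", "apply_patch", "reset_password"}
MAX_ROUTINE_HOSTS = 10


def route(
    change: Change,
    apply: Callable[[Change], None],
    audit_log: list,
) -> Outcome:
    """Hypothetical router: block, escalate, or apply a proposed change."""
    if change.action not in ALLOWED_ACTIONS:
        # Policy guardrail: unlisted actions never run.
        outcome = Outcome.BLOCKED
    elif change.production and change.hosts_affected > MAX_ROUTINE_HOSTS:
        # High-impact change: held for an engineer, not executed.
        outcome = Outcome.NEEDS_REVIEW
    else:
        try:
            apply(change)  # Routine work runs without waiting for approval.
            outcome = Outcome.APPLIED
        except Exception:
            # Exception handling: a failed routine change goes to an engineer.
            outcome = Outcome.NEEDS_REVIEW
    # Every decision is recorded, whichever branch was taken.
    audit_log.append((change.action, outcome.value))
    return outcome
```

In this sketch the policy check sits outside the agent, so the agent can propose any change but only the policy decides what runs unattended.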

“Few technology companies combine the scale of a global systems integrator with the product depth of an ISV,” says C Vijayakumar, CEO and Managing Director at HCLTech. “That gives us a rare advantage to securely engineer and deploy Agentic AI at scale and deliver the business outcomes that matter most to our clients. Our partnership with Anthropic further strengthens our capabilities to achieve the same.”

“AI can only be as useful as it is trustworthy, and we build Claude to give companies the confidence to bring it into their most sensitive and valuable work,” says Daniela Amodei, Co-founder and President at Anthropic. “HCLTech manages those kinds of systems for banks, hospitals, telecom companies and manufacturers, and we’re excited to partner with them as they integrate Claude and Claude Code. This partnership, and our broader commitment to advancing capability and safety together, is how AI will change the way entire industries run for the better.”

To learn more about working with Anthropic partners, visit the Claude Partner Network.
