How a non-technical project manager built and shipped a stress management app with Claude Code in six weeks

Kostiantyn Vlasenko had never written a line of code when he set out to build Respiro. Just over a month later, his product was live on the App Store.

  • Product: Claude Code
  • Date: May 1, 2026
  • Reading time: 8 min

In our series, Day zero: founder stories, we profile the builders behind some of the world’s most interesting and inspiring startups. In this article, we highlight Kostiantyn Vlasenko, a winner of the Claude Opus 4.6 Hackathon and creator of Respiro.

Founder: Kostiantyn Vlasenko
Country: Ukraine
Startup: Respiro

Fifteen minutes before joining the video call for this interview, Kostiantyn Vlasenko was nervous. He was so preoccupied with what he wanted to say, though, that he didn't notice his own anxiety. His phone did.

"The app detected this and alerted me, 'Mate, you can just go and do a short box breathing session. Box breathing has previously helped you de-stress,'" he says.

That app, Respiro, is Vlasenko's creation. Although a project manager with a decade of experience, he’d never shipped a line of code until February 2026 when he decided to build a project for the Built With Opus 4.6 Claude Code Hackathon. A month later, Respiro (an iOS app for science-backed stress management) is live on the Apple App Store, has hundreds of users, and runs on an architecture involving 15+ specialized subagents that Vlasenko built and orchestrates himself.

He did it all with Claude Code, in 72 hours, with no team and no programming experience.

The problem no app could solve

A Kyiv-based project manager at Mythical Games, Vlasenko has spent ten years managing stakeholder pressure, team dynamics, and the relentless pace of product releases. He found that breathing techniques and mindfulness helped keep his stress under control; what he couldn't find was a stress management tool that kicked in during moments of actual stress.

"The existing apps could notify me to do some deep breathing at 10:00 PM or whatever. But they didn't understand that I'm stressed right now," he explains. He was on vacation in the mountains of western Ukraine when the idea crystallized: build an app that detects stress signals from your personal devices in real time, then steps in with a guided mindful breathing exercise when you need it most. The only problem was that he didn't know how to build apps.

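To make the idea concrete, here is a minimal sketch of a "detect, then intervene" loop. Respiro's actual signals and logic aren't described here, so everything in the sketch is an assumption: heart rate as the input, a z-score against a rolling personal baseline as the technique, and the StressDetector name, its parameters, and its thresholds are all hypothetical.

```python
from collections import deque
from statistics import mean, stdev


class StressDetector:
    """Hypothetical sketch: flags heart rate that stays above a personal baseline."""

    def __init__(self, window=30, min_samples=10, z_threshold=2.0, streak_needed=3):
        # Assumption: all defaults are illustrative, not clinically validated.
        self.baseline = deque(maxlen=window)  # most recent calm readings
        self.min_samples = min_samples
        self.z_threshold = z_threshold
        self.streak_needed = streak_needed
        self.streak = 0  # consecutive elevated readings so far

    def update(self, bpm, is_moving=False):
        """Return True when a breathing exercise should be suggested."""
        if is_moving:
            # Movement also raises heart rate, so skip these readings.
            self.streak = 0
            return False
        if len(self.baseline) < self.min_samples:
            # Still learning what is normal for this person.
            self.baseline.append(bpm)
            return False

        # Floor the spread at 1 bpm to avoid dividing by zero on flat data.
        spread = max(stdev(self.baseline), 1.0)
        z_score = (bpm - mean(self.baseline)) / spread
        if z_score < self.z_threshold:
            # Only calm readings feed the baseline.
            self.baseline.append(bpm)
            self.streak = 0
            return False

        self.streak += 1
        if self.streak >= self.streak_needed:
            self.streak = 0  # start counting again after an alert
            return True
        return False


# Made-up readings: ten calm samples, then three elevated ones.
detector = StressDetector()
alerts = [detector.update(bpm) for bpm in [64, 66] * 5 + [90, 91, 92]]
print(alerts[-3:])  # [False, False, True]
```

The design choice that matters is the trigger: it comes from the user's own data rather than from a clock, and requiring several elevated readings in a row keeps a single noisy sample from firing an alert.
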
Managing agents like people

At the time, Vlasenko was using Claude to automate work tasks like updating Jira and posting meeting notes in Slack, and he had only recently started using the Claude Code CLI. "And then I thought, okay, I'm familiar with how my team members write code using Claude. Why can't I do it too?" he says.

He quickly realized that his project management background mattered more than coding skills. "I have a lot of experience managing real people," he says. "I realized this was the same thing, only managing agents inside my IDE, and I was really surprised how easy it was."

Vlasenko jokes that his first prompt was essentially "Hey Claude, just give me an application that will make me less stressed." Even so, he says, the initial result amazed him: "Wow, this is impressive. It's not just in my head, it's inside my phone right now, and it works!"

But Vlasenko didn't stop there. He used Claude to research how agent systems work and which Apple APIs could feed his stress-detection logic, then had Claude help build out a multi-agent architecture: a TCA (The Composable Architecture) architect agent, a Swift developer agent, a specialist in Metal (Apple's GPU framework), a code reviewer, and more, all running in parallel across different modules.
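
In Claude Code, a project-level subagent can be defined as a Markdown file with YAML frontmatter in the .claude/agents directory. The sketch below generates one such file for each of the four roles named above. It is not Vlasenko's configuration: the agent names, descriptions, tool lists, prompts, and helper functions are all assumptions made for illustration.

```python
from pathlib import Path

# Assumption: hypothetical roles as name -> (description, tools, system prompt).
AGENTS = {
    "tca-architect": (
        "Designs feature state, actions, and reducers before coding starts",
        "Read, Grep, Glob",
        "You plan features using The Composable Architecture. Do not edit files.",
    ),
    "swift-developer": (
        "Implements Swift features from an approved plan",
        "Read, Edit, Write, Bash",
        "You implement the plan you are given, one module at a time.",
    ),
    "metal-specialist": (
        "Writes and tunes Metal shaders and rendering code",
        "Read, Edit, Write, Bash",
        "You work only on Metal shaders and the code that drives them.",
    ),
    "code-reviewer": (
        "Reviews changes for bugs and style problems",
        "Read, Grep, Glob",
        "You review code and report problems. Do not edit files.",
    ),
}


def render_agent(name, description, tools, prompt):
    """Return a subagent definition: YAML frontmatter, then the system prompt."""
    return (
        f"---\nname: {name}\ndescription: {description}\n"
        f"tools: {tools}\n---\n\n{prompt}\n"
    )


def write_agents(project_root):
    """Write one Markdown file per agent and return the paths written."""
    agents_dir = Path(project_root) / ".claude" / "agents"
    agents_dir.mkdir(parents=True, exist_ok=True)
    paths = []
    for name, (description, tools, prompt) in AGENTS.items():
        path = agents_dir / f"{name}.md"
        path.write_text(render_agent(name, description, tools, prompt), encoding="utf-8")
        paths.append(path)
    return paths


# Preview one definition without touching the file system.
print(render_agent("code-reviewer", *AGENTS["code-reviewer"]))
```

Calling write_agents(".") from a project root would create the four files. Giving the architect and reviewer read-only tools mirrors how a manager scopes responsibilities on a human team.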

Claude also made pivoting painless. When the initial React Native MVP of Respiro became a problem because Vlasenko lacked an Android phone to test on, he used Claude Code to rewrite the app from scratch in Swift in a few hours.

All told, he says, going from the initial idea to a full-featured, App Store-ready version of Respiro took just under six weeks.

From Claude Code to the App Store

Building the app was one thing. Shipping it was another, and Vlasenko had never navigated the Apple Developer Program before. He had Claude guide him through the sometimes confusing process step by step.

"When I got stuck, I could just take a screenshot and ask Claude, 'Hey, what should I press here?'" he says. He used the same approach to set up third-party services like Sentry for logging and Amplitude for analytics. "I'd tell Claude, 'I completed the sign-in, here's the API key,' and 99 percent of the time Claude got it on the first try," Vlasenko says. The other one percent of the time, he continues, "I just needed to refine and give more clarity to what I was asking for in the first prompt, and within a few more tries Claude gives me the results I want."

In fact, Vlasenko considers Claude's vision capabilities its most underappreciated feature. "You send Claude a screenshot to analyze and it tells you what it sees. Then you use this to have Claude guide you through even the most complex UX," he explains. "Like, I had to create an API token on Meta and I was just getting lost in their interface, but Claude really understands and guides you everywhere you need to go."
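
No code is needed to share a screenshot with Claude, but developers who want to script the same pattern can pair an image block with a text block in a single message to the Anthropic Messages API. This is a minimal sketch, not Vlasenko's workflow: it assumes a PNG screenshot, builds only the message (no network call), and the helper name build_screenshot_message is hypothetical.

```python
import base64


def build_screenshot_message(png_bytes, question):
    """Hypothetical helper: pair a PNG screenshot with a question in one user message."""
    # The image travels as base64 text inside the JSON request body.
    encoded = base64.b64encode(png_bytes).decode("ascii")
    return {
        "role": "user",
        "content": [
            {
                "type": "image",
                # Assumption: the screenshot is a PNG file.
                "source": {
                    "type": "base64",
                    "media_type": "image/png",
                    "data": encoded,
                },
            },
            {"type": "text", "text": question},
        ],
    }


# Placeholder bytes stand in for the contents of a real screenshot file.
message = build_screenshot_message(b"abc", "Hey, what should I press here?")
print([block["type"] for block in message["content"]])  # ['image', 'text']
```

The returned dictionary would go in the request's messages list. Crop or mask anything sensitive, such as visible tokens, before sending a screenshot.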

Marketing Respiro is also a Claude-assisted endeavor. When Vlasenko needed analytics, Claude went beyond integrating Amplitude's basic SDK and set up full user funnels, retention metrics, and tracking of daily and monthly active users. When he needed content, Claude started writing his blog posts and helping him create TikToks. Claude also suggested a growth strategy Vlasenko says he never would have thought of: reaching out to psychologists and mindfulness practitioners who could recommend Respiro to their clients. He tried it. It worked. Practitioners started recommending the app.
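
For readers new to those analytics terms, here is a minimal sketch of what active users, a funnel, and day-N retention measure, computed over a raw event log. It does not use Amplitude's SDK, whose definitions may differ, and the event names, sample data, and function names are all hypothetical.

```python
from datetime import date, timedelta

# Assumption: made-up (user, event, day) records, not Respiro data.
EVENTS = [
    ("a", "app_open", date(2026, 3, 1)),
    ("a", "session_start", date(2026, 3, 1)),
    ("a", "session_complete", date(2026, 3, 1)),
    ("b", "app_open", date(2026, 3, 1)),
    ("b", "session_start", date(2026, 3, 1)),
    ("a", "app_open", date(2026, 3, 8)),
    ("c", "app_open", date(2026, 3, 8)),
]


def active_users(events, end, days):
    """Users with any event in the `days`-day window ending on `end`."""
    start = end - timedelta(days=days - 1)
    return {user for user, _, day in events if start <= day <= end}


def funnel(events, steps):
    """Count users who did each step and all earlier ones (event order is ignored)."""
    counts, remaining = [], None
    for step in steps:
        did_step = {user for user, name, _ in events if name == step}
        remaining = did_step if remaining is None else remaining & did_step
        counts.append(len(remaining))
    return counts


def day_n_retention(events, cohort_day, n):
    """Share of users first seen on `cohort_day` who were active exactly n days later."""
    first_seen = {}
    for user, _, day in events:
        first_seen[user] = min(day, first_seen.get(user, day))
    cohort = {user for user, day in first_seen.items() if day == cohort_day}
    if not cohort:
        return 0.0
    returned = active_users(events, cohort_day + timedelta(days=n), 1)
    return len(cohort & returned) / len(cohort)


today = date(2026, 3, 8)
print(len(active_users(EVENTS, today, 1)))   # daily active users: 2
print(len(active_users(EVENTS, today, 30)))  # monthly active users: 3
print(funnel(EVENTS, ["app_open", "session_start", "session_complete"]))  # [3, 2, 1]
print(day_n_retention(EVENTS, date(2026, 3, 1), 7))  # 0.5
```

Each metric answers a different question: active users show reach, the funnel shows where people drop off, and retention shows whether they come back.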

Founder mode at work

The skills Vlasenko gained building Respiro haven't stayed confined to his side project. He's now committing code and shipping features directly as part of his day job at Mythical Games. He has also become an internal advocate for the development process he created along the way, sharing his Claude folder and workflows with the engineering team.

"Most of them came back saying, 'Hey, this workflow is much better than what I have right now!'" he notes. As a result, Mythical now has a small internal team delivering work entirely through Claude. The transition wasn't frictionless for everyone, though. "It's hard for some engineers to switch the mindset of not completely controlling every line of code," he says. "For me, it was easy because I don't have a deep programming background and it just felt like a natural way of working."

For Vlasenko, building Respiro has erased the boundary between what's possible and what isn't. He's adding voice-guided practices and motion exercises to the app's next release, working from a roadmap Claude helped him write and logging seven or eight hours of coding after finishing his regular workday.

"I would say that Claude Code is my new addiction," he says.

The Claude Code Day Zero Questionnaire™
In which we ask founders the same silly questions to learn more about the person behind the keyboard.
Who or what inspires you?LeBron James. His discipline, consistency, and long-term mindset are incredibly inspiring. He didn't just rely on talent; he built one of the all-time greatest careers through relentless focus and execution. Also, Warren Buffett — very different field, but the same core traits: patience, consistency, and clarity of thinking over decades. I really admire people who achieve greatness not by luck, but by staying consistent for a very long time.
If you could go back in time, what would you have done differently and why?I wish I had realized earlier that building a product is actually the easy part. Communicating its value is much harder! Today, it's surprisingly easy to build something high-quality, especially with tools like Claude. But getting people to understand why it matters, why they should care — that's the real challenge.
If someone wrote a book about your startup journey, what would it be titled?"Autonomous by Design"
What does your workspace look like?About 70% of the time, I work on my MacBook connected to an external monitor, keyboard, and mouse. Around 20% just on my laptop when I'm not at home. And about 10% — from my phone, usually when I get an idea and don't want to wait. Also, my cat is often on the desk keeping me company (and making sure I don't work non-stop for too many hours).
How many browser tabs do you have open right now?Right now — around 5. I try to keep it minimal. Usually, I have a YouTube video playing in the background — I like listening to true crime or founder podcasts. I also actively run a Threads account where I share what I'm building, experiments, Claude workflows, and help others set up their own systems.
