How ABC Legal turned every employee into a builder with Claude Managed Agents

With Claude, ABC Legal turned its AI adoption from scattered experiments into a governed fleet of specialized agents.

  • Product: Claude Enterprise
  • Date: August 17, 2026
  • Reading time: 16 min

When Brandon Fuller, CTO of ABC Legal, a U.S.-based legal document delivery company, rolled out Claude Enterprise to the company's 1,100 employees earlier this year, something clicked immediately. Teams across the company (service of process, eFiling, and appearance counsel operations, plus marketing, compliance, finance, and more) started building automations on their own, without being asked.

"Our users really flocked to it," Fuller recalls. "They saw the ease of use of connectors and tools, and suddenly we had people all over the organization automating the tasks that had always eaten up their day."

It was exactly the kind of adoption any CTO hopes for. But Fuller saw an opportunity to go further: what if ABC Legal could also run a fleet of AI agents that were versioned, observable, and always on?

That ambition came down to infrastructure. Early agents lived wherever their builder happened to put them, as scheduled tasks on individual desktops. Moving them off personal machines would let them run unattended and give Fuller a single view of what had been built, what it cost, and whether it ran last night.

So he deployed Claude Managed Agents: one common deployment structure, shared workspaces, a single audit and billing surface, and always-on agents in the cloud instead of on a person’s laptop.

As of July 2026, Fuller and his team at ABC Legal have tracked:

  • 50+ agents built with Managed Agents in production
  • Up to ~50% reduction in the cost of the human tasks some agents cover, before heavy optimization
  • ~310 employees across every department using Claude for daily work

Here’s how they got there and what they learned in the process.

From enthusiasm to engineering: treating every agent like software

When ABC Legal first deployed Claude Managed Agents, Fuller had the team define every agent as code. He believes this is the natural form for an agent to take. As he explains, “an agent is really just structured text, a prompt plus configuration, and anything that is text can live in a repository where the whole company can see it, review it, and improve it.” An agent's prompt, tool list, schedule, credentials, and memory all go into configuration files kept in a git repository alongside the company's software. Nothing about an agent changes except through a pull request someone approves, which gives every agent version history, code review, rollback, and an audit trail.

He spent a week building a starter kit with two templates, stored in dedicated git repositories. One is for event-driven agents, which start the moment something happens, like a new job arriving or a document coming back from a court. The other is for scheduled agents, which run on a timer: hourly, daily, or weekly. Each agent lives in its own folder with a standard structure: a JSON config file, a system prompt in Markdown, deployment scripts, and operational documentation. Merging a change into the main branch deploys the agent automatically. A builder never has to write software. They clone the repo, copy a starter template, tell Claude Code what the agent should do, and get back everything the agent needs: config, prompt, credential store, and memory.

Bridging the technical divide

Fuller gathered the company’s 15-person steering committee, drawn from finance, marketing, operations, and development (none of them software developers), and had them clone the repository and build Managed Agents using Claude Code.

The goal was to prove that non-developers could build production agents themselves. If every agent had to route through the dev team, that bottleneck would cap how fast the whole company could move. What made it safe was that they were not writing software. Instead, they were filling in configuration and a prompt, and Managed Agents supplied the runtime.

"I had to explain what a PR was to them. A lot of [the non-software engineers] thought it meant running, like a PR, the fastest you can," he said. "Now they're doing pull requests and sending them to each other."

Within a week, all 15 employees had working agents. Those builders went back to their teams and trained others. Within a month, roughly 50+ agents were running across ABC Legal. Each agent has a name, an owner, and a single job.

ABC Legal now has an agent at most stages of the legal filing process and the operations around it.

The AI Code Reviewer reviews every pull request across four codebases, running multi-model analysis to catch security bugs, performance regressions, and committed credentials. Engineers now wait for its review before merging.

The EvidenceChain™ Delivery Agent took over a weekly chore an account manager used to do by hand. ABC Legal runs a proprietary site, EvidenceChain.com, where courts, plaintiffs, and defendants look up the record of a service completed in the field, including who the process server was, when they attempted service, and photos of the document delivery. One customer wanted specific records pulled from it on an ongoing basis. The agent now pulls a database report for matching jobs, retrieves each PDF with a browser built into the Managed Agent, and delivers it to the customer's FTP server daily. The account manager who set it up had never automated anything before and built it in about an hour by describing it to Claude Code.
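
The daily report, fetch, and deliver flow can be sketched as a small pipeline. This is a rough illustration, not the agent's actual logic: the function names, the file naming, the PDF check, and the skip-if-already-delivered rule are assumptions, and the browser step is replaced by a stub.

```python
import io
from ftplib import FTP
from typing import Callable


def ftp_uploader(ftp: FTP) -> Callable[[str, bytes], None]:
    """Wrap an already logged-in FTP connection as an upload function."""
    def upload(name: str, data: bytes) -> None:
        ftp.storbinary(f"STOR {name}", io.BytesIO(data))
    return upload


def deliver(job_ids, fetch_pdf, upload, delivered: set) -> list:
    """Upload one PDF per new job and return the file names sent."""
    sent = []
    for job_id in job_ids:  # job_ids stands in for the database report
        if job_id in delivered:
            continue  # assumption: a job is delivered only once
        pdf = fetch_pdf(job_id)
        if not pdf.startswith(b"%PDF-"):
            continue  # not a PDF (e.g. an error page); retry on the next run
        name = f"{job_id}.pdf"  # hypothetical naming scheme
        upload(name, pdf)
        delivered.add(job_id)
        sent.append(name)
    return sent


# Dry run with stubs in place of the browser and the FTP server.
pages = {"J1": b"%PDF-1.7 a", "J2": b"<html>error</html>", "J3": b"%PDF-1.7 c"}
outbox = {}
delivered = {"J3"}
sent = deliver(["J1", "J2", "J3"], pages.__getitem__, outbox.__setitem__, delivered)
```

Recording a job as delivered only after its upload succeeds means a failed run can simply be repeated the next day.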

The eFiling Rejection Diagnoser fires automatically when a court rejects a filing, reads the job details, checks the court's rules, and posts a diagnosis to Slack in about a minute, work that used to consume hours of an employee’s day.

A job-verification agent checks every incoming job against the courts. It navigates a court website in a browser, confirms that the hearing or case is properly filed and is actually taking place on the stated date, then adjusts the job based on what it found, flagging jurisdictions, courts, and statute-of-limitations timeframes.

The Attorney Coverage Agent works the network of attorneys to get hearings covered. It checks who is available, emails those attorneys, and reads their replies on availability and pricing so a coordinator can confirm coverage.

In finance, an AR-remittance agent parses a remittance email, builds the NetSuite payment-application file, posts it to Slack for one-click approval, and then imports it. A separate daily agent renders a capitalize-or-expense verdict on each engineering ticket. Marketing runs a Google Ads analyst that posts a weekly recommendation for the channel lead. In operations, a review agent called Charvis checks completed service jobs and now agrees with the compliance team about 98% of the time.

The Service-Overdue-Nudger works the tier-1 layer of ABC Legal's operational backlogs, the repetitive first pass a person would otherwise do, and drafts tiered daily outreach messages for human approval.

Making the agents smarter: harvest, tune, repeat

ABC Legal's agents work under human supervision, posting what they did or what they recommend to Slack, where people reply in threads and react with emoji.

Hank, an internal code review agent, posts every review to a shared Slack channel. Each entry names the pull request and the counts that came out of the review, so the trail of what the agent decided is public and searchable.

Fuller saw all that reaction data as a training signal going to waste. Not every agent needs the signal, though. Most of the fleet are single-task runners whose output no one grades, and they work alone. For the agents that do collect graded feedback, ABC Legal uses a three-role architecture: separate agents that share one workspace, environment, and credential vault but run on different schedules. The pattern turns messages in Slack into versioned, human-approved changes to the agent:

  1. The Initial Agent does the work, usually in real time as a job comes in or a document comes back, and records an audit trail of each action.
  2. The Harvester runs hourly or daily and gathers human feedback from Slack, where it arrives as thread replies and emoji reactions. Each one becomes a labeled data point.
  3. The Tuner runs weekly, looks across everything at once, and proposes a change to the prompt or config rather than the model's weights. It drafts only. A human reviews and merges the pull request.

In ABC Legal’s self-improving agent loop, an initial agent does the work in real time, a harvester sweeps up human feedback from Slack on an hourly cadence, and a weekly tuner proposes prompt and config changes as a pull request. Agents improve through the same workflows developers already use.
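
The harvest and tune steps can be sketched as two small functions over the audit trail. Everything named here is an assumption: the emoji-to-label mapping, the topics, the thresholds, and the draft format. The sketch covers emoji reactions only, and a simple counting rule stands in for the model-driven analysis a real Tuner agent would do.

```python
from collections import Counter

# Hypothetical mapping from Slack emoji names to labels.
LABELS = {"+1": "good", "white_check_mark": "good", "-1": "bad", "x": "bad"}


def harvest(audit: dict, reactions: list) -> list:
    """Join reactions to the audit trail, one (topic, label) point each."""
    return [
        (audit[message_id], LABELS[emoji])
        for message_id, emoji in reactions
        if message_id in audit and emoji in LABELS  # skip ungraded reactions
    ]


def tune(points: list, min_samples: int = 3, bad_rate: float = 0.5) -> list:
    """Draft one proposal per topic that is rated bad often enough."""
    total = Counter(topic for topic, _ in points)
    bad = Counter(topic for topic, label in points if label == "bad")
    return [
        # Drafts only: nothing here merges or deploys a change.
        {"title": f"Tune prompt for {t} ({bad[t]}/{n} rated bad)", "draft": True}
        for t, n in total.items()
        if n >= min_samples and bad[t] / n >= bad_rate
    ]


# Made-up audit trail: Slack message ID -> topic of the agent's action.
audit = {"m1": "missing-fee", "m2": "missing-fee",
         "m3": "missing-fee", "m4": "wrong-court"}
reactions = [("m1", "-1"), ("m2", "x"), ("m3", "+1"), ("m4", "+1"), ("m4", "eyes")]

points = harvest(audit, reactions)
drafts = tune(points)
```

The minimum sample count keeps a single thumbs-down from triggering a proposal.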

One example is "deliveries-as-code," Fuller's agentic system for tuning how work gets routed, which started at Docketly, ABC Legal's 50-person sister company. Docketly organizes its work around deliveries, each with its own ruleset for routing and handling. Each of the 145 or so rulesets is a single YAML file in git rather than a record in an admin screen, so tuning a delivery means editing a file and opening a pull request.

Four agents make up the loop: one posts a weekly verdict to Slack, the Harvester turns human reactions into labels, the Tuner opens a pull request on the YAML, and a fourth agent pushes the merged config to the production database. That fourth agent executes only what a human has already reviewed and approved. In practice, an emoji reaction flagging a misrouted delivery can become a merged change to that delivery's routing rules within the week. The review is the only manual step in the loop.
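
A minimal sketch of the guard that fourth agent might apply before touching production is shown next. The PullRequest shape, the table, and the rule fields are hypothetical, SQLite stands in for the production database, and the YAML is assumed to be already parsed into dictionaries.

```python
import json
import sqlite3
from dataclasses import dataclass


@dataclass(frozen=True)
class PullRequest:  # hypothetical shape, not a Bitbucket API object
    merged: bool
    human_approvers: tuple
    rulesets: dict  # delivery name -> parsed YAML ruleset


def apply_merged(db: sqlite3.Connection, pr: PullRequest) -> int:
    """Write rulesets only if a human approved and the PR merged."""
    if not (pr.merged and pr.human_approvers):
        return 0
    rows = [(name, json.dumps(rules)) for name, rules in pr.rulesets.items()]
    with db:  # commits all rows together, or rolls back on error
        db.executemany("INSERT OR REPLACE INTO rulesets VALUES (?, ?)", rows)
    return len(rows)


db = sqlite3.connect(":memory:")
db.execute("CREATE TABLE rulesets (delivery TEXT PRIMARY KEY, rules TEXT)")

change = {"example-delivery": {"route_to": "team-b"}}  # made-up ruleset
skipped = apply_merged(db, PullRequest(True, (), change))        # no approver
applied = apply_merged(db, PullRequest(True, ("ops-lead",), change))
```

Because the write is keyed by delivery name, applying the same merged change twice leaves the table in the same state.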

Why Claude Managed Agents

Fuller evaluated multiple frameworks before settling on Claude Managed Agents as his organization’s agentic harness. His criteria were specific: the platform had to have versioning, observable sessions, workspace billing, model selection, memory primitives, MCP wiring, and, most critically, no infrastructure to babysit.

The platform's division of responsibility maps cleanly to how Fuller wants to run things. Anthropic’s managed infrastructure owns everything that makes an agent run: the execution loop, sessions, memory, the console, and the models themselves. ABC Legal owns the prompt, the tool list, the trigger logic, the audit trail, and the feedback loop on outcomes.

A few capabilities proved especially important at scale:

  • Versioning: every push creates a new agent version with optimistic locking. Rollback is trivial.
  • Model flexibility: the default is Claude Sonnet for most agents, Claude Haiku for high-volume, fast tasks, and Claude Opus when deeper reasoning justifies the cost. Swapping models is a one-line change.
  • MCP wiring and credential vaults: agents connect to ABC Legal's own platform (with over 100 tools available), Metabase for reporting, Slack for human-in-the-loop interaction, and Atlassian for project management.
  • Scheduled deployments: recurring agents run on cron schedules through Bitbucket Pipelines, which already handles repo access, secrets, and billing.
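
Optimistic locking means a write names the version it was based on and is rejected if someone else has pushed in the meantime. The in-memory store below is a generic sketch of that idea, not the Managed Agents API; the class, its methods, the rollback-as-new-version behavior, and the model strings are assumptions.

```python
import threading


class VersionConflict(Exception):
    """Raised when a push was based on a stale version."""


class AgentStore:  # hypothetical store, for illustration only
    def __init__(self, config: dict):
        self._versions = [dict(config)]  # append-only; version 1 is index 0
        self._lock = threading.Lock()

    @property
    def latest(self) -> int:
        return len(self._versions)

    def get(self, version: int) -> dict:
        return dict(self._versions[version - 1])

    def push(self, config: dict, expected: int) -> int:
        # The version check and the append happen as one atomic step.
        with self._lock:
            if expected != self.latest:
                raise VersionConflict(f"expected {expected}, at {self.latest}")
            self._versions.append(dict(config))
            return self.latest

    def rollback(self, to_version: int) -> int:
        # Re-push an old config as a new version, so history is preserved.
        return self.push(self.get(to_version), self.latest)


store = AgentStore({"model": "sonnet"})          # placeholder model names
v2 = store.push({"model": "haiku"}, expected=1)  # the one-line model swap
try:
    store.push({"model": "opus"}, expected=1)    # stale: based on version 1
    conflict = False
except VersionConflict:
    conflict = True
v3 = store.rollback(1)
```

The stale writer has to re-read the latest version and retry, so two builders cannot silently overwrite each other's changes.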

ABC Legal tracks every dollar of AI spend, broken out by vendor, tool, team, and use case. Spend climbed as the fleet went live through the spring, then started falling in July while usage kept growing, a result of the efficiency work described below. The company has seen a ~50% reduction in cost for the tasks many agents cover, with ~310 employees across every department using Claude.

The company's approach to cost is deliberate: push spend toward vertical, operational tools and agents where return is measurable, while keeping horizontal chat and ideation usage broad and its costs in check.

Most agents start with a human in the loop: the agent looks at the job or ticket and makes a recommendation for a person to review before anything is acted on. The recommendation is either stored in the job and surfaced in a banner, so the person can accept or reject it in the flow of their work, or posted to a Slack channel where people can reply in the thread. Those responses build a labeled dataset of good and bad calls, which feeds the harvester and tuner loop and lets the team write evals and benchmark agents across frontier models. Once an agent proves it is as good as or better than the humans on that specific task, it shifts into automation mode and acts on its own. It stays inside the same measurement framework afterward so the team can watch for changes in performance.
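
One way to express that promotion rule is a gate over the agent's most recent graded calls. This is a sketch under stated assumptions: the mode names, the window size, the margin, the human baseline, and the automatic demotion on a drop in performance are illustrative choices, not ABC Legal's published criteria.

```python
def next_mode(mode: str, graded: list, human_accuracy: float,
              window: int = 50, margin: float = 0.02) -> str:
    """Return "recommend" or "automate" from recent good/bad labels.

    graded holds one bool per call (True = humans judged the call good).
    window and margin are hypothetical defaults.
    """
    recent = graded[-window:]
    if len(recent) < window:
        return mode  # not enough evidence to change anything
    accuracy = sum(recent) / window
    if mode == "recommend" and accuracy >= human_accuracy:
        return "automate"  # as good as or better than the humans
    if mode == "automate" and accuracy < human_accuracy - margin:
        return "recommend"  # assumption: regressions go back to review
    return mode


baseline = 0.95  # made-up human accuracy on the task
too_new = next_mode("recommend", [True] * 10, baseline)
promoted = next_mode("recommend", [True] * 49 + [False], baseline)
demoted = next_mode("automate", [True] * 44 + [False] * 6, baseline)
```

The margin keeps an agent that hovers near the baseline from flipping between modes on every new label.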

The metric ABC Legal tracks is an efficiency ratio: the value an agent delivers measured against what it costs to run. Every Managed Agent reports its own value back to a data warehouse on each run, in hours and dollars. Agents follow a J-curve, often starting underwater while they are new and running larger models, then flipping positive as the team writes evals, moves to cheaper and faster models, and trims tokens.
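
A small worked example shows how the ratio and the J-curve relate. It assumes value is hours saved times an hourly rate and that the ratio is value divided by cost; the rate and every per-run figure are invented for illustration and are not ABC Legal's data.

```python
from itertools import accumulate

HOURLY_RATE = 40.0  # hypothetical dollar value of one hour saved

# Made-up run reports: (hours saved, dollars spent on the run).
# Cost falls over time as the agent moves to cheaper models and fewer tokens.
runs = [(0.25, 16.0), (0.25, 12.0), (0.25, 8.0), (0.25, 2.0), (0.25, 2.0)]


def efficiency_ratio(reports: list) -> float:
    """Value delivered divided by cost; below 1.0 the agent is underwater."""
    value = sum(hours * HOURLY_RATE for hours, _ in reports)
    cost = sum(dollars for _, dollars in reports)
    return value / cost


early = efficiency_ratio(runs[:2])   # 20 / 28, below 1.0
late = efficiency_ratio(runs[-2:])   # 20 / 4 = 5.0
# Running total of value minus cost: dips first, then climbs past zero.
cumulative = list(accumulate(h * HOURLY_RATE - c for h, c in runs))
print(cumulative)  # [-6.0, -8.0, -6.0, 2.0, 10.0]
```

In this example the per-run ratio crosses 1.0 on the third run, but the running total only turns positive on the fourth, once the early losses are paid back.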

Best practices for deploying a fleet of agents

Fuller’s experience deploying AI, and Claude Managed Agents in particular, led him to a few working principles:

  • Think of everything as code. "Code is just structured text. LLMs are text engines," he said. "The more of your business you can turn into text in a repo, the more leverage agents give you." This applies to traditional software and equally to prompts, schemas, dispatch rules, notification templates, and business configurations.
  • Start with humans in the loop. Every agent begins by posting recommendations for human review. Only after demonstrating consistent agreement with human decisions does it earn the right to act independently. "Every agent earns trust before it acts alone. It doesn't start there."
  • Use the PR as your control surface. "If you want an agent involved in a decision, make the decision look like a pull request." Line-by-line comments, approval workflows, and immutable audit trails come free with version control, and compose naturally with both AI and human review.
  • Invest in the feedback loop. The harvester-tuner pattern means agents improve without retraining. Slack replies and emoji reactions become structured signals that feed back into prompt and config changes, all through the same pull request workflow humans already use.
  • Skip the scheduled-tasks detour. ABC Legal spent real time building scheduled tasks and local routines before moving to Managed Agents, largely because the product had only just launched in beta. Fuller's advice today is to go straight to Managed Agents.
  • Expect the git hurdle, not the AI hurdle. The hard part was not the AI itself but getting business users comfortable with cloning a repo and working with git and pull requests. It worked, and fast, but it was a real hurdle, and Fuller would like to see the tooling make it easier.
  • Not every task deserves an agent. The cost is real, so every team has to think in terms of value over cost. The work is picking tractable problems that genuinely save time or create automation, and being willing to say a given task is not worth an agent.

What's next

ABC Legal's agent fleet continues to grow. In-flight projects include a service photo reviewer, a PagerDuty triage agent, a daily KPI digest, and expanded Tuner loops on existing agents.

The team is also identifying more "X-as-code" candidates: notification templates, event routing rules, and dispatch logic that can be moved into repositories where agents can read them, reason about them, and propose improvements.

As Fuller puts it: "We want AI to support a business that can run itself, with employees free to steer it."
