COBOL Modernization with AI: Breaking the Cost Barrier

Legacy code modernization stalled for years because understanding legacy code cost more than rewriting it. AI flips that equation.

COBOL is everywhere. It handles an estimated 95% of ATM transactions in the US. Hundreds of billions of lines of COBOL run in production every day, powering critical systems in finance, airlines, and government.

Despite that, the number of people who understand it shrinks every year.

The developers who built these systems retired years ago, and the institutional knowledge they carried left with them. Production code has been modified repeatedly over decades, but the documentation hasn't kept up. Meanwhile, we aren't exactly minting replacements—COBOL is taught at only a handful of universities, and finding engineers who can read it gets harder every quarter.

Given these roadblocks, how can organizations modernize their systems without losing the reliability, availability, and data they’ve accumulated over decades? And without breaking anything?

What is COBOL modernization?

COBOL modernization is the process of updating legacy COBOL applications while preserving the decades of business logic embedded in them. That can mean rehosting them on new infrastructure, refactoring the code, rewriting it in a modern language like Java, or replacing the system entirely. Cost has historically been the barrier: understanding what the code does is the most expensive step.

Why COBOL modernization is different

COBOL modernization differs fundamentally from typical legacy code refactoring. You aren’t just updating familiar code to use better patterns; you’re reverse engineering business logic from systems built when Nixon was president. You’re untangling dependencies that evolved over decades and translating institutional knowledge that now exists only in the code itself.

Modernizing a COBOL system once required armies of consultants spending years mapping workflows. The result was long timelines and high costs that few organizations were willing to take on.

AI changes this.

Claude Code, Anthropic's agentic coding tool, can automate the exploration and analysis phases that consume most of the effort in COBOL modernization. Tools like it can:

  1. Map dependencies across thousands of lines of code
  2. Document workflows that nobody remembers
  3. Identify risks that would take human analysts months to surface
  4. Provide teams with the deep insights they need to make informed decisions

With AI, teams can modernize their COBOL codebase in quarters instead of years.

Four approaches to COBOL modernization: rehost, refactor, rewrite, replace

Most modernization efforts pick from four approaches.

Rehosting moves COBOL unchanged onto cheaper infrastructure. It's fast, but the maintainability problem remains.

Refactoring restructures the code without changing its behavior.

Rewriting converts the code to a modern language like Java or Python. It offers the highest payoff and, historically, the highest cost and risk.

Replacing swaps the system for a commercial product, when one fits.

AI changes the economics of the rewrite path most, so that path is the focus of the rest of this post.

How AI changes COBOL modernization

AI excels at streamlining the tasks that once made COBOL modernization cost-prohibitive. With it, your team can focus on strategy, risk assessment, and business logic while AI automates the code analysis and implementation.

Automated exploration and discovery

AI starts by reading your entire COBOL codebase and mapping the structure.

It identifies program entry points, traces execution paths through called subroutines, maps data flows between modules, and documents dependencies that span hundreds of files.
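To make the mapping step concrete, here is a minimal sketch of a call-graph pass. It is an illustration, not how Claude Code works internally. The program names and source snippets are hypothetical, and it assumes comments have already been stripped so that regular expressions can stand in for a real COBOL parser.

```python
import re

# Hypothetical programs, trimmed to the statements that matter here.
SOURCES = {
    "NIGHTLY": "CALL 'POSTTXN' USING WS-REC.\nCALL 'RPTGEN'.",
    "POSTTXN": "CALL 'VALIDATE' USING LK-REC.\nCALL WS-HANDLER.",
    "RPTGEN": "DISPLAY 'DONE'.",
    "VALIDATE": "GOBACK.",
}

# Assumption: comments are already removed. The lookbehind skips END-CALL.
LITERAL_CALL = re.compile(r"(?<![A-Z0-9-])CALL\s+['\"]([A-Z0-9-]+)['\"]", re.I)
IDENTIFIER_CALL = re.compile(r"(?<![A-Z0-9-])CALL\s+([A-Z][A-Z0-9-]*)", re.I)


def build_call_graph(sources):
    """Return (program -> callees, program -> variables used as call targets)."""
    graph, unresolved = {}, {}
    for name, text in sources.items():
        graph[name] = {t.upper() for t in LITERAL_CALL.findall(text)}
        variables = {t.upper() for t in IDENTIFIER_CALL.findall(text)}
        if variables:
            unresolved[name] = variables
    return graph, unresolved


def entry_points(graph):
    """Programs that no other program calls by literal name."""
    called = set().union(*graph.values())
    return sorted(set(graph) - called)


def reachable(graph, start):
    """Every program an execution path from `start` can call."""
    seen, stack = set(), [start]
    while stack:
        for callee in graph.get(stack.pop(), ()):
            if callee not in seen:
                seen.add(callee)
                stack.append(callee)
    return sorted(seen)


graph, unresolved = build_call_graph(SOURCES)
print(entry_points(graph))          # ['NIGHTLY']
print(reachable(graph, "NIGHTLY"))  # ['POSTTXN', 'RPTGEN', 'VALIDATE']
print(unresolved)                   # {'POSTTXN': {'WS-HANDLER'}}
```

The sketch reports CALL WS-HANDLER separately instead of guessing, because the target is whatever value that variable holds at run time.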

This kind of mapping goes beyond simple call graphs. Shared data structures, file operations that create coupling between modules, initialization sequences that affect runtime behavior—these implicit dependencies don't show up in static analysis because they involve data shared through files, databases, or global state. They're also exactly what makes COBOL modernization risky, which is why automated discovery matters: it finds these hidden relationships before they cause problems during migration.
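Some of this coupling leaves textual traces. The sketch below pairs up programs that never call each other but name the same file or copybook. The programs and names are hypothetical, and it assumes that a matching ASSIGN TO name means the same underlying file.

```python
import re
from collections import defaultdict
from itertools import combinations

# Hypothetical programs: none of them calls another.
SOURCES = {
    "POSTTXN": "SELECT ACCT-OUT ASSIGN TO ACCTMSTR.\nCOPY ACCTREC.",
    "STMTGEN": "SELECT ACCT-IN ASSIGN TO ACCTMSTR.\nCOPY ACCTREC.",
    "FXRATES": "SELECT RATE-IN ASSIGN TO RATEFILE.",
}

# Assumption: the same ASSIGN TO name refers to the same file everywhere.
PATTERNS = {
    "file": re.compile(r"\bASSIGN\s+TO\s+([A-Z0-9-]+)", re.I),
    "copybook": re.compile(r"(?<![A-Z0-9-])COPY\s+([A-Z0-9-]+)", re.I),
}


def hidden_coupling(sources):
    """Map each pair of programs to the files and copybooks they share."""
    users = defaultdict(set)
    for program, text in sources.items():
        for kind, pattern in PATTERNS.items():
            for name in pattern.findall(text):
                users[f"{kind}:{name.upper()}"].add(program)

    # Any two programs that use the same resource are coupled through it.
    pairs = defaultdict(set)
    for resource, programs in users.items():
        for pair in combinations(sorted(programs), 2):
            pairs[pair].add(resource)
    return {pair: sorted(shared) for pair, shared in pairs.items()}


print(hidden_coupling(SOURCES))
# {('POSTTXN', 'STMTGEN'): ['copybook:ACCTREC', 'file:ACCTMSTR']}
```

On z/OS batch systems, the ASSIGN TO name typically corresponds to a DD name that JCL binds to an actual data set, so a fuller analysis would read the JCL as well.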

Workflow documentation also emerges from this analysis.

By tracing how data moves through a system from input to output, AI can produce diagrams and written descriptions of processing pipelines that nobody remembers building but everyone depends on.
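As a rough sketch of that tracing, suppose analysis has already recorded which files each batch step reads and writes. Linking writers to readers then yields both a processing order and a Graphviz DOT diagram. The step and file names are hypothetical, and the code assumes Python 3.9 or later and a pipeline with no cycles.

```python
from graphlib import TopologicalSorter

# Hypothetical batch steps, deliberately listed out of order.
STEPS = {
    "STMTGEN": {"reads": {"ACCTMSTR"}, "writes": {"STMTS"}},
    "POSTTXN": {"reads": {"SORTED"}, "writes": {"ACCTMSTR"}},
    "SORTTXN": {"reads": {"RAWTXN"}, "writes": {"SORTED"}},
}


def data_flow_edges(steps):
    """(writer, reader, file) for each file one step writes and another reads."""
    return sorted(
        (writer, reader, name)
        for writer, w in steps.items()
        for reader, r in steps.items()
        if writer != reader
        for name in w["writes"] & r["reads"]
    )


def run_order(steps):
    """Order steps so each writer precedes its readers (assumes no cycles)."""
    sorter = TopologicalSorter({name: set() for name in steps})
    for writer, reader, _ in data_flow_edges(steps):
        sorter.add(reader, writer)  # reader depends on writer
    return list(sorter.static_order())


def to_dot(steps):
    """Render the pipeline as Graphviz DOT text, labeling edges with files."""
    edges = [
        f'  "{writer}" -> "{reader}" [label="{name}"];'
        for writer, reader, name in data_flow_edges(steps)
    ]
    return "\n".join(["digraph pipeline {", *edges, "}"])


print(run_order(STEPS))  # ['SORTTXN', 'POSTTXN', 'STMTGEN']
print(to_dot(STEPS))
```

If two steps feed each other, graphlib raises CycleError, which is itself worth bringing to an engineer who knows the schedule.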

Risk analysis and opportunity mapping

With the codebase mapped, AI can assess which components are safe to move and which need careful handling. Highly coupled modules tend to be riskier to modernize, because a change can ripple into everything that depends on them. Isolated components surface as candidates for early, independent modernization. Duplicated logic points to refactoring opportunities. Areas with accumulated technical debt get documented before they become migration surprises.
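One simple way to turn coupling into a triage list is to count each program's connections. In this sketch, the programs, the double weight on shared data, and the threshold of 3 are all illustrative assumptions that a team would tune for its own system.

```python
# Hypothetical analysis results: who calls whom, and which files each one uses.
CALLS = {
    "NIGHTLY": {"POSTTXN", "STMTGEN"},
    "ONLINE": {"POSTTXN"},
    "POSTTXN": set(),
    "STMTGEN": set(),
    "FXRATES": set(),
}
FILES = {"POSTTXN": {"ACCTMSTR"}, "STMTGEN": {"ACCTMSTR"}, "FXRATES": {"RATEFILE"}}

SHARED_DATA_WEIGHT = 2  # assumption: implicit coupling counts double
HIGH_RISK = 3           # assumption: illustrative cutoff


def coupling_score(program, calls, files):
    """Fan-out plus fan-in plus a weighted count of programs sharing a file."""
    fan_out = len(calls[program])
    fan_in = sum(program in callees for callees in calls.values())
    mine = files.get(program, set())
    sharers = sum(1 for other, used in files.items() if other != program and mine & used)
    return fan_out + fan_in + SHARED_DATA_WEIGHT * sharers


def triage(calls, files):
    """Return (program, score, label) tuples, least coupled first."""
    rows = []
    for program in calls:
        score = coupling_score(program, calls, files)
        if score == 0:
            label = "early candidate"
        elif score >= HIGH_RISK:
            label = "handle carefully"
        else:
            label = "standard"
        rows.append((program, score, label))
    return sorted(rows, key=lambda row: (row[1], row[0]))


for row in triage(CALLS, FILES):
    print(row)
```

Here the isolated FXRATES lands at the top as an early candidate, while POSTTXN, with two callers and a shared master file, lands at the bottom.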

Strategic planning with expert oversight

This is where human judgment becomes essential. Your COBOL engineers bring an understanding of regulatory requirements, business priorities, operational constraints, and risk tolerance that AI cannot supply.

The planning phase develops a detailed roadmap that sequences modernization work strategically:

  • AI suggests prioritization based on the risks, dependencies, and complexity it identified during analysis.
  • Your team reviews these recommendations and decides which components to modernize first based on business value, technical risk, and organizational priorities.
  • This is also when your team defines the target architecture, code standards, and integration requirements for modernized components.
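The split between suggested order and team decision can be sketched as a topological sort with a priority queue. It assumes one possible policy: migrate a component's dependencies first, honor the team's priorities among whatever is ready, and otherwise take the lowest-risk option. The component names and scores are hypothetical, and the code needs Python 3.9 or later.

```python
import heapq
from graphlib import TopologicalSorter

# Hypothetical analysis output: dependencies and a risk score per component.
DEPENDS_ON = {
    "NIGHTLY": {"POSTTXN", "STMTGEN"},
    "POSTTXN": {"VALIDATE"},
    "STMTGEN": set(),
    "VALIDATE": set(),
}
RISK = {"NIGHTLY": 2, "POSTTXN": 4, "STMTGEN": 3, "VALIDATE": 1}


def plan_roadmap(depends_on, risk, team_priority=None):
    """Assumed policy: dependencies first, then team priority, then low risk."""
    team_priority = team_priority or {}
    sorter = TopologicalSorter(depends_on)
    sorter.prepare()
    ready, roadmap = [], []
    while sorter.is_active():
        # Queue every component whose dependencies are already scheduled.
        for name in sorter.get_ready():
            heapq.heappush(ready, (-team_priority.get(name, 0), risk[name], name))
        chosen = heapq.heappop(ready)[-1]
        roadmap.append(chosen)
        sorter.done(chosen)
    return roadmap


print(plan_roadmap(DEPENDS_ON, RISK))
# ['VALIDATE', 'STMTGEN', 'POSTTXN', 'NIGHTLY']
print(plan_roadmap(DEPENDS_ON, RISK, team_priority={"POSTTXN": 1}))
# ['VALIDATE', 'POSTTXN', 'STMTGEN', 'NIGHTLY']
```

The team's choice moves POSTTXN ahead of a lower-risk component, but it still can't jump ahead of VALIDATE, which it depends on.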

Testing and validation criteria are also defined before any code changes:

  • AI designs preliminary functional tests that verify the migrated code produces the same outputs as the legacy COBOL.
  • Your team decides whether those tests are sufficient, which business scenarios need manual validation by subject-matter experts, and what performance benchmarks the modernized components need to meet.
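A common form for such tests is a golden-master comparison: capture real input and output records from the legacy program, then require the migrated code to reproduce them exactly. In this minimal sketch, the record layout, the 1.5% fee rule, and the sample records are all made up for illustration.

```python
from decimal import Decimal, ROUND_DOWN, ROUND_HALF_UP

# Hypothetical layout: 8-character account, then a 9-digit amount with two
# implied decimal places (like PIC 9(7)V99). The records are made up.
GOLDEN_CASES = [
    ("ACCT0001000100000", "ACCT0001000001500"),
    ("ACCT0002000003300", "ACCT0002000000050"),
    ("ACCT0003000000000", "ACCT0003000000000"),
]


def migrated_fee(record, rounding=ROUND_HALF_UP):
    """Hypothetical rule: the fee is 1.5% of the amount, in whole cents."""
    account, cents = record[:8], Decimal(record[8:17])
    fee = (cents * Decimal("0.015")).quantize(Decimal(1), rounding=rounding)
    return f"{account}{int(fee):09d}"


def mismatches(program, cases):
    """Return (input, expected, actual) for every record that differs."""
    failures = []
    for record, expected in cases:
        actual = program(record)
        if actual != expected:
            failures.append((record, expected, actual))
    return failures


print(mismatches(migrated_fee, GOLDEN_CASES))  # []

# A translation that truncates instead of rounding is off by one cent.
print(mismatches(lambda r: migrated_fee(r, ROUND_DOWN), GOLDEN_CASES))
# [('ACCT0002000003300', 'ACCT0002000000050', 'ACCT0002000000049')]
```

Only one of the three records exposes the rounding bug, which is why deciding whether the cases are sufficient stays with your team.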

Incremental implementation with continuous validation

Execution happens one component at a time, with validation at each step. AI translates COBOL logic into modern languages, creates API wrappers around legacy components that stay in place, and builds the scaffolding to run old and new code side by side during transition.
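One way to build side-by-side scaffolding is a shadow run: every request goes to both implementations, the legacy answer is returned, and differences are logged. In this sketch, ShadowRunner and both functions are hypothetical, the legacy function stands in for a call to a wrapped COBOL program, and the new code is assumed to have no side effects on production data.

```python
class ShadowRunner:
    """Hypothetical wrapper: serve the legacy result, record disagreements."""

    def __init__(self, legacy, modern):
        self.legacy = legacy
        self.modern = modern  # assumption: safe to run, no production writes
        self.differences = []

    def __call__(self, request):
        expected = self.legacy(request)
        try:
            actual = self.modern(request)
        except Exception as exc:  # a bug in new code must not reach callers
            actual = f"error: {exc!r}"
        if actual != expected:
            self.differences.append((request, expected, actual))
        return expected


def legacy_days_field(days):
    """Stand-in for COBOL: a MOVE into PIC 9(3) drops high-order digits."""
    return f"{days % 1000:03d}"


def modern_days_field(days):
    """A naive translation that pads the value but never truncates it."""
    return f"{days:03d}"


runner = ShadowRunner(legacy_days_field, modern_days_field)
results = [runner(days) for days in (7, 365, 1234)]
print(results)             # ['007', '365', '234']
print(runner.differences)  # [(1234, '234', '1234')]
```

Callers see only legacy behavior throughout. Whether the truncation is a rule to preserve or a latent bug to fix is a question for your engineers.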

Each step either succeeds and gets validated, or fails and gets corrected while the scope is small.

You never have massive changes in flight, so a failure doesn't mean rolling back weeks of work. As modernized components pass their tests, your team gains the confidence to tackle progressively more complex parts of the system.
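That loop can be sketched as a gate: a component switches to the new code only after it validates, and work pauses at the first one that can't be fixed. The validate and fix hooks, the limit of two fix attempts, and the defect counts are hypothetical stand-ins for your test suite and review process.

```python
def migrate(components, validate, fix, max_fixes=2):
    """Cut over one component at a time; stop at the first that keeps failing."""
    routes = {name: "legacy" for name in components}
    for name in components:
        passed = validate(name)
        for _ in range(max_fixes):  # assumption: two attempts, then escalate
            if passed:
                break
            fix(name)
            passed = validate(name)
        if not passed:
            break  # this component and all later ones stay on legacy code
        routes[name] = "modern"
    return routes


# Hypothetical defect counts that simulate validation results.
defects = {"VALIDATE": 0, "STMTGEN": 1, "POSTTXN": 5, "NIGHTLY": 0}


def validate(name):
    return defects[name] == 0


def fix(name):
    defects[name] -= 1  # each simulated attempt clears one defect


routes = migrate(list(defects), validate, fix)
print(routes)
# {'VALIDATE': 'modern', 'STMTGEN': 'modern', 'POSTTXN': 'legacy', 'NIGHTLY': 'legacy'}
```

When POSTTXN stalls, the components already validated stay migrated, and the only work at risk is the one change in progress.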

Start your COBOL modernization

The approach outlined above works for COBOL systems of any size.

Tools like Claude Code can automate much of the exploration and analysis described above, giving your team the understanding it needs to plan and execute migrations confidently.

Start with a single component or workflow that has clear boundaries and moderate complexity. Use AI to analyze and document it thoroughly, plan the modernization with your engineers, implement incrementally with testing at each step, and validate carefully. This first project builds organizational confidence and surfaces the adjustments your systems need.

The economics of COBOL modernization have shifted. AI automates what used to require armies of consultants, freeing your engineers to make the migration decisions that depend on their domain expertise.

For a step-by-step guide, see Anthropic's Code Modernization Playbook.

For the process behind migrations like these, see how Anthropic runs large-scale code migrations with Claude Code.

Thanks to Dan Mason, technical member of Anthropic staff, for their contributions.
