How an Anthropic field marketer uses Claude Code to send weekly personalized updates to every sales rep

Adam Ward, on Anthropic’s marketing team, shares how he uses Claude to turn one weekly sales report into a personalized Monday briefing for every account executive he supports.

  • Product: Claude Code
  • Author: Adam Ward
  • Date: August 24, 2026
  • Reading time: 10 min

One of the biggest challenges I’ve faced as a marketer is keeping the sales team up to date with everything that’s going on in the field. Most marketers know the hallway conversation where a sales rep says, “Oh, I never heard about that event” (or that new whitepaper, or that webinar), and you realize you’ve missed a chance to share the latest work with your reps and, in turn, your customers.

My initial solution was one many marketers will recognize: the 15-minute Monday morning stand-up with the sales team. I spent Sunday evenings collating updates from across the business and turning them into presentable slides, then delivered the info live in the meeting and shared the deck in Slack. Job done, right? Not quite. Once I had access to Claude, this all felt overly manual, and as our team grew and I started supporting multiple sales teams, my slide routine couldn’t keep up. The updates were also becoming less useful, because I no longer had time to pick out the opportunities that were right for each team.

I wanted Claude to do the work and create a better “product” for each sales rep: a weekly digest tailored to their accounts and matched to everything we had going on in marketing.

Thankfully, we had organized a marketing hackathon: dedicated time to rebuild repeatable processes and workflows with Claude Code. I huddled with my team and we spent an hour on this problem, which made all the difference. Casual, often peer-led learning opportunities like hackathons make room for experimentation you wouldn’t otherwise carve out time for in your day-to-day work, and that was certainly true for our team.

You don't need to code, you need to explain

One of the most common questions I get from fellow marketers is, “How do I get started with AI?” My approach, especially with Claude Code, is to open with a prompt explaining that I’m not technical but have a specific challenge, and asking Claude to treat me as a product manager who deeply understands the business problem and to work with me step by step. I think out loud, so I'll often record myself explaining the problem and give Claude the transcript; that way, Claude has all the business context.

For our team’s weekly account executive (AE) digest, I started by outlining the goal to Claude: a weekly Slack message to each rep on what’s happening in marketing and how it would help their customers. I then wrote a mock weekly update to give Claude a template to work towards. Sales reps are action-oriented, so I led with a “top three things for the week” list of items they can share with their customers, such as upcoming events or recent content. I also wrote a separate template for manager roll-ups, since managers typically want a view of their whole team rather than individual accounts.
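
To make the difference between the two templates concrete, here is a minimal Python sketch. It is an illustration rather than the template used in the digest: the Action fields, the function names, the message wording, and all sample data are hypothetical, and it assumes the actions arrive already ranked by priority.

```python
from collections import Counter
from dataclasses import dataclass


@dataclass
class Action:
    # Hypothetical fields, chosen for illustration only.
    title: str    # e.g. an upcoming event or a recent piece of content
    account: str  # the customer the rep should share it with


def render_rep_digest(rep: str, actions: list[Action]) -> str:
    """Rep view: at most three actions, each tied to one account."""
    lines = [f"{rep}: top things for the week"]
    # Assumption: actions are already sorted by priority.
    for number, action in enumerate(actions[:3], start=1):
        lines.append(f"{number}. {action.title} ({action.account})")
    return "\n".join(lines)


def render_manager_rollup(manager: str, team: dict[str, list[Action]]) -> str:
    """Manager view: how many reps were pointed at each item."""
    counts = Counter()
    for actions in team.values():
        # dict.fromkeys removes duplicates, so each rep counts once per item.
        counts.update(list(dict.fromkeys(a.title for a in actions[:3])))
    lines = [f"{manager}: team roll-up"]
    lines += [f"- {title}: {n} rep(s)" for title, n in counts.most_common()]
    return "\n".join(lines)


# Synthetic sample data.
team = {
    "Rep A": [Action("Finance dinner", "Account 1"), Action("New ebook", "Account 2")],
    "Rep B": [Action("Finance dinner", "Account 3")],
}
print(render_rep_digest("Rep A", team["Rep A"]))
print(render_manager_rollup("Manager", team))
```

Both views draw on the same list of actions; only the grouping changes, by account for reps and by item for managers.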

Next, I connected Claude to BigQuery via MCP; BigQuery is our marketing team’s source of truth, offering granular insights into data from HubSpot, Clay, and Salesforce. I wanted to start simple, so I began with our single source of truth for events and webinars. To personalize each update, I had Claude pull the rep’s territory from our CRM and any relevant account updates communicated in Slack. That way, Claude can parse the two together to create a personalized weekly update.
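
Claude handles this matching from plain-language instructions, but the underlying logic can be sketched as a simple filter. In this rough version, small in-memory lists stand in for the BigQuery, CRM, and Slack data; the field names (region, territory, accounts) are placeholders.

```python
from datetime import date


def personalize(rep, events, account_notes, today):
    """Collect the events and Slack notes relevant to one rep."""
    upcoming = sorted(
        (
            event for event in events
            if event["region"] in rep["territory"]
            and today <= event["date"]
        ),
        key=lambda event: event["date"],  # soonest event first
    )
    # Keep only the notes about accounts this rep owns.
    notes = [n for n in account_notes if n["account"] in rep["accounts"]]
    return {"rep": rep["name"], "events": upcoming, "notes": notes}


# Synthetic stand-ins with hypothetical field names.
rep = {"name": "Rep A", "territory": {"EMEA"}, "accounts": {"Account 1"}}
events = [
    {"name": "Dinner", "region": "EMEA", "date": date(2026, 9, 10)},
    {"name": "Webinar", "region": "EMEA", "date": date(2026, 9, 1)},
    {"name": "Workshop", "region": "AMER", "date": date(2026, 9, 2)},
]
notes = [
    {"account": "Account 1", "text": "Asked about upcoming events"},
    {"account": "Account 9", "text": "Owned by another rep"},
]
print(personalize(rep, events, notes, today=date(2026, 8, 24)))
```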

Over time, I’ve worked with other teams across marketing to enrich the data, so the briefing now includes new content like blog articles, ebooks, customer stories, webinars, and even events from our partner ecosystem.

User feedback is the real prompt engineering

To roll this out to the field, I started with one sales team that agreed to be the test group. Sending to 10 people kept the stakes low if errors came up, and the group was committed to providing feedback. After the initial send, I made a few tweaks.

Some issues were just errors. For example, when an event had no URL in the source sheet, Claude composed a plausible-looking one that led nowhere. We immediately added a hard rule to the prompt: never invent a URL. A link now renders only if the address comes character for character from the source sheet. A later version dropped linkless events from the briefing entirely, because we realized that an event our sellers can't register anyone for is just noise.
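
These rules live in the prompt, but they are precise enough to double-check mechanically. One possible sketch, assuming each sheet row has a url field (the field name, helper names, and example.com addresses are hypothetical), drops linkless events and flags any link in a draft that doesn’t appear verbatim in the sheet.

```python
import re

# Stops at whitespace and at <, >, | so Slack-style <url|label> links parse too.
URL_PATTERN = re.compile(r"https?://[^\s<>|]+")


def keep_linked_events(rows):
    """Drop events whose (assumed) 'url' field is missing or blank."""
    return [row for row in rows if (row.get("url") or "").strip()]


def find_invented_urls(draft, rows):
    """Return links in the draft that are not in the source sheet."""
    allowed = {row["url"].strip() for row in keep_linked_events(rows)}
    invented = []
    for url in URL_PATTERN.findall(draft):
        # Tolerate sentence punctuation after a link; otherwise match exactly.
        trimmed = url.rstrip(".,;:!?)")
        if url not in allowed and trimmed not in allowed:
            invented.append(trimmed)
    return invented


# Synthetic sheet: the workshop has no link.
sheet = [
    {"name": "Dinner", "url": "https://example.com/dinner"},
    {"name": "Workshop", "url": ""},
]
draft = "Join https://example.com/dinner. Also see https://example.com/workshop."
print(find_invented_urls(draft, sheet))
```

Exact matching is deliberately strict: a link that differs by a single character is treated as invented rather than “close enough.”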

By the end of the first week, the prompt held nine content rules, each traced to a piece of feedback from a seller or a manager. One seller flagged that an engineering VP had been recommended for a workshop aimed at knowledge workers, so contact titles are now checked against an event's intended audience, and mismatches are dropped without comment. An industry gate keeps retail accounts off finance dinner invitations, and brand-new sellers who don’t have accounts yet get a short welcome note instead of a blank message.
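
Written out as code, those three rules might look roughly like the sketch below. Keyword matching on job titles is a crude stand-in for the judgment Claude applies when it reads the prompt, and the field names, keywords, and welcome text are all assumptions.

```python
WELCOME = "Welcome to the team! Your digest will fill in once you have accounts."


def is_eligible(contact, event):
    """Apply the audience check and the industry gate to one pairing."""
    title = contact["title"].lower()
    # Assumption: an event lists title keywords for its intended audience.
    if not any(keyword in title for keyword in event["audience_keywords"]):
        return False
    # An empty industry set means the event is open to every industry.
    if event["industries"] and contact["industry"] not in event["industries"]:
        return False
    return True


def build_recommendations(rep, events):
    """Return the lines for one rep; mismatches are dropped silently."""
    if not rep["accounts"]:
        return [WELCOME]  # brand-new seller: a note instead of a blank message
    return [
        f"Invite {contact['name']} to {event['name']}"
        for event in events
        for contact in rep["contacts"]
        if is_eligible(contact, event)
    ]


# Synthetic data with hypothetical field names.
events = [
    {"name": "Workshop", "audience_keywords": ["analyst"], "industries": set()},
    {"name": "Finance dinner", "audience_keywords": ["vp"], "industries": {"finance"}},
]
rep = {
    "accounts": ["Account 1", "Account 2"],
    "contacts": [
        {"name": "Contact 1", "title": "VP Engineering", "industry": "retail"},
        {"name": "Contact 2", "title": "Business Analyst", "industry": "retail"},
        {"name": "Contact 3", "title": "VP Operations", "industry": "finance"},
    ],
}
print(build_recommendations(rep, events))
```

In this sample, Contact 1 is filtered out twice: by the audience check for the workshop and by the industry gate for the dinner.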

Other issues were data problems. Anyone in marketing knows how hard it is to maintain a single source of truth. The field events sheet, for example, has had its columns rearranged three times in six weeks. To plan for that, we changed the prompt to open every run by reading the sheet's header row and verifying the column map before composing anything. Instead of hard-coding “look at Column C,” the instruction is now something like, “Look at the column with the event URL.”
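
The same idea is easy to see in code. This minimal sketch assumes the sheet is exported as CSV, and the field names and header aliases are hypothetical. It resolves each field by header name and stops the run if a column is missing or ambiguous, rather than composing messages from the wrong data.

```python
import csv
import io

# Hypothetical header names that could identify each required field.
REQUIRED_FIELDS = {
    "name": ("event", "event name"),
    "date": ("date", "event date"),
    "url": ("url", "event url", "registration link"),
}


def build_column_map(header):
    """Map each required field to its column index, or fail loudly."""
    normalized = [cell.strip().lower() for cell in header]
    column_map = {}
    for field, aliases in REQUIRED_FIELDS.items():
        matches = [i for i, cell in enumerate(normalized) if cell in aliases]
        if len(matches) != 1:
            raise ValueError(f"expected one '{field}' column, found {len(matches)}")
        column_map[field] = matches[0]
    return column_map


def read_events(csv_text):
    """Verify the header row first, then read rows by name, not position."""
    header, *rows = csv.reader(io.StringIO(csv_text))
    column_map = build_column_map(header)
    return [
        # Short rows yield an empty string for the missing cell.
        {f: row[i].strip() if i < len(row) else "" for f, i in column_map.items()}
        for row in rows
        if row  # skip blank lines
    ]


# The same synthetic event, before and after the columns are rearranged.
week_1 = "Event,Date,Event URL\nDinner,2026-09-10,https://example.com/dinner\n"
week_2 = "Event URL,Owner,Event,Date\nhttps://example.com/dinner,Kim,Dinner,2026-09-10\n"
print(read_events(week_1) == read_events(week_2))  # True
```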

Rolling the digest out across the business

After these initial runs, I expanded the digest to every team I support, and field marketing now runs it for all of sales. Every Monday morning, account executives across several Anthropic sales segments open Slack to a direct message that lists three priority actions for the week, field events for their accounts, contacts who have already registered for upcoming webinars, relevant marketing content to share, and other follow-up suggestions.

Each message is composed from the recipient's own account list, so no two messages are alike. The digest is working; we recently doubled registrations for an executive dinner in a week, purely because the right reps had the right event in front of them on Monday morning.

When Anthropic's business development representatives (BDRs) wanted their own version of the digest, we duplicated the prompt and changed a single field, since BDRs map to accounts through a different relationship in our CRM than account executives do. The prompt structure and content rules carried over unchanged, and the BDRs were live within two days. I’ve since done the same for the customer success and alliance teams, and I also provide an overview of all marketing activities for cross-functional partners outside sales.
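
One way to picture why so little had to change is to treat the account relationship as the only variable and share everything else. In this sketch, the config class and the CRM field names (account_owner, assigned_bdr) are hypothetical placeholders.

```python
from dataclasses import dataclass, replace


@dataclass(frozen=True)
class DigestConfig:
    owner_field: str          # CRM field linking a person to an account
    max_actions: int = 3      # shared rule: three priority actions
    require_url: bool = True  # shared rule: drop linkless events


# Hypothetical CRM field names.
AE_DIGEST = DigestConfig(owner_field="account_owner")
# Copy the config and change one field; the content rules carry over.
BDR_DIGEST = replace(AE_DIGEST, owner_field="assigned_bdr")


def accounts_for(person, accounts, config):
    """List the accounts mapped to a person under the given config."""
    return [a["name"] for a in accounts if a.get(config.owner_field) == person]


# Synthetic CRM records.
crm = [
    {"name": "Account 1", "account_owner": "AE 1", "assigned_bdr": "BDR 1"},
    {"name": "Account 2", "account_owner": "AE 2", "assigned_bdr": "BDR 1"},
]
print(accounts_for("AE 1", crm, AE_DIGEST))    # ['Account 1']
print(accounts_for("BDR 1", crm, BDR_DIGEST))  # ['Account 1', 'Account 2']
```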

No matter how fast the business moves, my team and I, with Claude’s help, make sure that sales reps start their Monday knowing exactly what’s happening that week and which accounts and events to prioritize. Each Monday's send is archived in full, so I can pull up exactly what any seller received on any date, and managers see their whole team's recommendations in a single roll-up. I still read what goes out, though the system no longer waits for my approval. When I went on holiday a few weeks ago, the Monday send went out on its own, without a hitch.
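
An archive like this doesn’t need to be elaborate. As a minimal sketch, assuming one JSON file per send date (the storage format, file naming, and helper names are illustrative choices), it could look like this:

```python
import json
import tempfile
from datetime import date
from pathlib import Path


def archive_send(root: Path, send_date: date, messages: dict[str, str]) -> Path:
    """Save every message from one send, keyed by seller."""
    root.mkdir(parents=True, exist_ok=True)
    # Assumption: one file per send, named by ISO date.
    path = root / f"{send_date.isoformat()}.json"
    # Mode "x" refuses to overwrite, so past sends can't be silently replaced.
    with path.open("x", encoding="utf-8") as handle:
        json.dump(messages, handle, indent=2, ensure_ascii=False)
    return path


def lookup(root: Path, send_date: date, seller: str) -> str:
    """Return exactly what one seller received on one date."""
    path = root / f"{send_date.isoformat()}.json"
    return json.loads(path.read_text(encoding="utf-8"))[seller]


# Demo in a throwaway folder with synthetic messages.
with tempfile.TemporaryDirectory() as folder:
    root = Path(folder)
    archive_send(root, date(2026, 8, 24), {"Rep A": "1. Finance dinner"})
    print(lookup(root, date(2026, 8, 24), "Rep A"))  # 1. Finance dinner
```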

An example of a Monday brief, shown as a UI mockup with synthetic data that does not represent real companies or individuals.

Best practices for getting started with Claude

Below, I share tips and tricks inspired by my own experience working with Claude Code:

  1. Start small, with something you already do manually. It can be hard to get started when there’s so much noise about what people are doing with AI. My advice: pick the repetitive task you spend the most hands-on time on and ask Claude to rebuild it. That way, you’ll be able to judge the output because you already know what good looks like. If the problem still feels too big, use Claude as a thought partner to break it into steps. And if it’s something you share with other people, route the early runs to yourself first so you catch the errors before anyone else does.
  2. Write instructions in plain language and version each document. Brief Claude the way you’d brief a new colleague and Claude will do the rest. Instruct Claude to save each update as a numbered version with a one-line note of what’s changed, so you have a record of the prompts that produced each past run. Ours is a markdown file my colleagues run for their own segments; we started from a shared Google Doc and moved to GitHub once more people needed to edit it.
  3. Pilot with a small, committed group. We ran our first tests with a handful of account executives who we knew would spend time giving feedback and improving the report, whether by catching errors or by suggesting how to expand or personalize coverage.
  4. Use feedback to improve your prompt, folding in each correction as an explicit rule. The marketing briefing became useful once recipients started sharing feedback and each correction turned into an instruction Claude follows on every run.
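
Tips 2 and 4 work together: each correction becomes a rule, and each rule becomes a new numbered version with a one-line note. You can simply ask Claude to do this for you; the sketch below only shows the bookkeeping involved, and the file names (prompt-v001.md, CHANGELOG.md) and helper names are assumptions.

```python
import tempfile
from pathlib import Path


def add_rule(prompt: str, rule: str) -> str:
    """Append one piece of feedback as an explicit rule."""
    # Assumption: the prompt ends with a bulleted list of rules.
    return prompt.rstrip("\n") + f"\n- {rule}\n"


def save_version(folder: Path, prompt: str, note: str) -> int:
    """Write the next numbered prompt file and log what changed."""
    folder.mkdir(parents=True, exist_ok=True)
    # Hypothetical naming scheme: prompt-v001.md, prompt-v002.md, and so on.
    existing = [int(p.stem.split("-v")[1]) for p in folder.glob("prompt-v*.md")]
    version = max(existing, default=0) + 1
    (folder / f"prompt-v{version:03d}.md").write_text(prompt, encoding="utf-8")
    with (folder / "CHANGELOG.md").open("a", encoding="utf-8") as log:
        log.write(f"v{version}: {note}\n")
    return version


# Demo in a throwaway folder.
with tempfile.TemporaryDirectory() as tmp:
    folder = Path(tmp)
    prompt = "Rules:\n"
    save_version(folder, prompt, "First draft")
    prompt = add_rule(prompt, "Never invent a URL.")
    print(save_version(folder, prompt, "Add URL rule from seller feedback"))  # 2
```

Because earlier versions are never edited, you can always trace a past run back to the prompt that produced it.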

Claude automated a manual process that used to take me hours each Sunday, but with this project, my team and I have gained something much better than time: our output is now more personal, more useful, and more measurable. What marketing process can you improve with Claude?

Get started with Claude Code today.
