How an Anthropic BDR in Japan runs his day with Claude Managed Agents

How one business development representative clears his inbound queue and drafts bilingual customer emails with Claude Managed Agents and Claude Tag.

  • Product: Claude Managed Agents
  • Author: Shahboz Ibragimov
  • Date: October 16, 2026
  • Reading time: 14 min

I'm a business development representative (BDR) on Anthropic's Japan team, and my job is to show Japanese companies how Claude can simplify and automate their workflows. Until earlier this year, though, most of my own workflows were still manual. I was spending a couple of hours each morning routing and qualifying leads, then writing emails in Japanese or English. In the time I had left, I was updating our CRM, often a day or more behind. Now my agents prepare most of that before my day starts, and I review it.

The first Claude-run workflow I built was pretty scrappy, but it did the job. I'd hand Claude one piece of my work at a time, correct what it got wrong, and save those corrections. Over time, that grew into a handful of agents, each covering a different routine.

Word got around quickly, and teammates started asking for my prompts and skills so they could build their own. All I could send them was a zip file with my skills and a few Markdown files from the knowledge base. They had to upload it to Claude and answer a round of setup questions before anything worked. My own setup was getting harder to keep track of, too. Each agent was a skill, a scheduled task, and a shared folder, and I changed them by asking Claude in whatever chat I had open, so the same skill was being edited from lots of different conversations.

I wanted to define each agent once, in one place, and be able to see every change I'd made to it. So I decided to try Claude Managed Agents (beta), our managed agent infrastructure on the Claude Platform.

I was hesitant to try it at first. The docs talk about schedules, tools, and credential vaults, and I'm a sales rep, so I assumed Managed Agents was for developers who can build and maintain the necessary infrastructure. I tried it anyway because my agents already existed, and I only had to move them over.

It turned out I didn't need to be a developer. I described each agent's job in plain language, Claude wrote a few short setup scripts, and I ran them from the terminal on my laptop. (If you're starting from scratch, the Console also has a quickstart with ready-made agent templates.) Since then, there has been no infrastructure for me to look after.

In this post, I'll walk through how I designed and prototyped the fleet, why I moved it to Managed Agents, how Claude Tag picks up anything that falls outside the routine, how it all changed my week, and what I'd tell sellers who want to build their own agents to automate manual, repetitive workflows.

Designing my fleet of agents

I divided my workflow across several agents and gave each one a single clear job. A single responsibility keeps an agent easy to reason about and easy to track, especially when something is off. I also gave every agent a Japanese name, because they mostly work in Japanese. Together they're called the Nakama, "the crew," or more literally, the companions you work with:

  • Furiwake ("sorting") kicks off first: it reads the daily inbound queue and routes each lead to the right rep on the team. It balances lead counts and priorities across reps and checks who's in that day, so every lead has an owner before any of us starts work. At the end of each run it posts a report to a dedicated Slack channel (every lead in, every lead assigned) so I can track the handoff.
  • Sabaki ("handling") triages the leads that are assigned to me: it qualifies each lead, categorizes it against pre-set criteria, takes the defined next step for that category (drafting a reply that points the lead to self-serve, or crafting a customized first email), updates the lead record in Salesforce, and drafts the first-touch email. It sources the draft's contents from the Nakama's shared knowledge base, a memory store every agent reads and writes (more on this below).
  • Henji ("reply") scans my inbox hourly for customer emails that need a response and prepares a draft reply in Japanese or English, depending on the thread, drawing on the same knowledge base as Sabaki. I can review, edit, and send the draft.
  • Shoudan ("opportunity") reads recent customer interactions and pushes updates into Salesforce, so opportunity records stay current without manual data entry.
  • Nokori ("what remains") runs at the end of the day: it scans my calendar, reads the attached meeting transcripts, summarizes each meeting, and drafts the follow-ups, again from the same knowledge base.
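
To make Furiwake's balancing act concrete, here is a minimal sketch of one way to weigh lead count and priority while skipping reps who are out. It uses a simple greedy rule, which is a stand-in: the real agent follows written instructions rather than this code. The priority weights, rep names, and functions are all hypothetical.

```python
from dataclasses import dataclass

# Assumption: made-up weights so a high-priority lead counts as more load.
WEIGHT = {"high": 3, "medium": 2, "low": 1}


@dataclass(frozen=True)
class Lead:
    company: str
    priority: str  # "high", "medium", or "low"


def route_leads(leads, reps, out_today):
    """Hypothetical router: give each lead to the least-loaded available rep."""
    available = [rep for rep in reps if rep not in out_today]
    if not available:
        raise ValueError("no reps are in today")
    load = {rep: 0 for rep in available}
    assignments = {}
    # Place the heaviest leads first so they spread across reps.
    for lead in sorted(leads, key=lambda item: -WEIGHT[item.priority]):
        rep = min(available, key=load.get)  # ties go to the first rep listed
        assignments[lead.company] = rep
        load[rep] += WEIGHT[lead.priority]
    return assignments


queue = [Lead("A", "high"), Lead("B", "low"), Lead("C", "medium"), Lead("D", "low")]
assigned = route_leads(queue, ["rep_1", "rep_2", "rep_3"], out_today={"rep_2"})

# The end-of-run report: every lead in, every lead assigned.
report = f"{len(queue)} in, {len(assigned)} assigned"
print(report)  # 4 in, 4 assigned
```

Comparing the two counts in the report is a cheap way to notice a lead that fell through without an owner.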

Each agent runs on a schedule. A sixth agent, the Nakama's coordinator, is the fleet’s operations manager. It updates the agents’ instructions and the shared knowledge base between runs. When I want to change how an agent works, I write what I want in plain language in the Nakama’s Slack channel. Only I can post requests for changes to agents’ instructions and system prompts. The coordinator checks that channel every 15 minutes or so, picks up the request, and makes the update.
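
A single polling pass like the coordinator's could be sketched as follows, assuming each message carries an author and a timestamp. The Message type, the cursor, and the owner check are illustrative assumptions, not Slack's API or the coordinator's actual logic.

```python
from dataclasses import dataclass


@dataclass(frozen=True)
class Message:
    """Hypothetical stand-in for a channel message."""
    ts: int  # increasing timestamp
    author: str
    text: str


def pending_requests(messages, last_seen, owner):
    """Return the owner's new messages in order, plus the updated cursor."""
    new = [m for m in messages if m.ts > last_seen]
    # Only the owner may request changes to instructions.
    accepted = sorted((m for m in new if m.author == owner), key=lambda m: m.ts)
    # Advance past everything seen so nothing is handled twice.
    cursor = max((m.ts for m in new), default=last_seen)
    return accepted, cursor


channel = [
    Message(1, "owner", "Keep subject lines short."),
    Message(2, "teammate", "Change Henji's sign-off."),
    Message(3, "owner", "Skip leads that already have an owner."),
]

requests, cursor = pending_requests(channel, last_seen=1, owner="owner")
print([m.text for m in requests], cursor)
```

Saving the cursor between passes means a request posted once is applied once, however often the channel is checked.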

[Image: the agents and their roles]

Prototyping the fleet in Claude

You don't need Managed Agents to start. I prototyped the whole fleet in Claude first, using the following pieces:

  • A skill per agent: the instructions for one job.
  • A scheduled task for each skill, so I don’t need to run it manually.
  • A shared folder on my laptop as the knowledge base every skill writes its learnings back into: the difference between what it drafted and what I sent, plus anything new it dug up along the way.
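
The shared folder can be very simple. As a rough sketch, assume one Markdown file per skill, where each skill appends to its own file and reads all of them; that layout, the function names, and the sample notes are assumptions for illustration.

```python
import tempfile
from pathlib import Path


def save_learning(folder: Path, skill: str, note: str) -> None:
    """Append one note to this skill's file (assumed layout: <skill>.md)."""
    with (folder / f"{skill}.md").open("a", encoding="utf-8") as f:
        f.write(f"- {note}\n")


def load_knowledge(folder: Path) -> str:
    """Join every skill's notes so any skill can use all of them as context."""
    files = sorted(folder.glob("*.md"))
    return "".join(path.read_text(encoding="utf-8") for path in files)


# A temporary directory stands in for the folder on the laptop.
with tempfile.TemporaryDirectory() as tmp:
    kb = Path(tmp)
    save_learning(kb, "henji", "Open by thanking them for the inquiry.")
    save_learning(kb, "sabaki", "Point small teams to self-serve.")
    knowledge = load_knowledge(kb)

print(knowledge)
```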

On Managed Agents, the skill became the agent's system prompt, the scheduled task became a schedule on the agent's deployment, and the shared folder became a memory store. I still ask for changes in plain language, but now I do it all in one Slack channel. Each change to an agent's instructions is saved as a new version, so every agent keeps a numbered history. I'd suggest starting in Claude and moving your agents to Managed Agents once you have more than you can comfortably keep track of.
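
A numbered history is useful because any two versions can be compared. The toy model below illustrates the idea; the Agent class and its methods are hypothetical and are not the Managed Agents API.

```python
import difflib
from dataclasses import dataclass, field


@dataclass
class Agent:
    """Hypothetical agent whose instructions are append-only versions."""
    name: str
    versions: list = field(default_factory=list)

    def update(self, prompt: str) -> int:
        """Save the prompt as a new version and return its number (from 1)."""
        self.versions.append(prompt)
        return len(self.versions)

    def diff(self, old: int, new: int) -> list:
        """Return a unified diff between two version numbers."""
        before = self.versions[old - 1].splitlines()
        after = self.versions[new - 1].splitlines()
        return list(
            difflib.unified_diff(before, after, f"v{old}", f"v{new}", lineterm="")
        )


furiwake = Agent("furiwake")
furiwake.update("Route each lead to a rep.")
latest = furiwake.update("Route each lead to a rep.\nSkip reps who are out.")
changes = furiwake.diff(1, latest)
print("\n".join(changes))
```

Because nothing is overwritten, an earlier version is still there to read or go back to.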

[Image: how the agents were deployed on Claude Managed Agents]

Running the fleet on Claude Managed Agents

Three things about Managed Agents mattered most for my workflow:

The agents can run in the background

The agents run on their schedule whether my laptop is open or not, even when it's offline. The schedule is part of each agent's deployment. I could schedule skills in Claude too, but each of those schedules was a task set up in my own app. On Managed Agents, I set the cadence and timezone in the Console, next to the deployed agent's instructions and tools, and I have no cron jobs to maintain on the side. If a run goes wrong, I can open it in the Console and see each step the agent took. And while I'm trying out a change to an agent, the scheduled runs keep using the version that’s deployed, so a half-finished edit doesn't end up in tomorrow's run.
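
Two details here are easy to picture in code: the schedule is evaluated in the deployment's timezone, and the deployment points at a fixed version. This is a conceptual sketch only; the Deployment fields, the 7:00 run time, and the sample instructions are assumptions, not the platform's schema.

```python
from dataclasses import dataclass
from datetime import datetime, time, timedelta, timezone

JST = timezone(timedelta(hours=9))  # Japan Standard Time, no daylight saving


@dataclass(frozen=True)
class Deployment:
    """Hypothetical deployment: a pinned version plus a daily schedule."""
    agent: str
    version: int
    run_at: time
    tz: timezone


def next_run(dep: Deployment, now: datetime) -> datetime:
    """Return the next daily run, computed in the deployment's timezone."""
    local = now.astimezone(dep.tz)
    candidate = datetime.combine(local.date(), dep.run_at, tzinfo=dep.tz)
    return candidate if candidate > local else candidate + timedelta(days=1)


versions = {1: "Route leads by load.", 2: "Half-finished edit"}
dep = Deployment("furiwake", version=1, run_at=time(7, 0), tz=JST)  # assumed time

now = datetime(2026, 10, 15, 23, 30, tzinfo=timezone.utc)  # 08:30 on Oct 16 in JST
upcoming = next_run(dep, now)
print(upcoming.isoformat())   # 2026-10-17T07:00:00+09:00
print(versions[dep.version])  # Route leads by load.
```

Version 2 exists, but the scheduled run ignores it until the deployment is pointed at it.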

The Nakama shares one memory and learns from my edits

Every agent reads and writes the same memory store, so any agent can use the others’ learnings. The agents compare the drafts they wrote with the emails I sent, and they save each difference as a note on how I'd phrase it. They also keep whatever new information they dig up while researching an answer, from our internal docs and our official websites. I fix a phrasing once in Henji's drafts, and Sabaki and Nokori stop making the same mistake.
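
A minimal sketch of that draft-versus-sent comparison, using a word-level diff from Python's difflib as a swapped-in technique. The agents themselves read and write notes as a model would, so the literal find-and-replace, the list standing in for the memory store, and the sample sentences are all assumptions.

```python
import difflib


def edit_notes(draft: str, sent: str) -> list:
    """Return (drafted, sent) phrase pairs wherever the wording differs."""
    a, b = draft.split(), sent.split()
    matcher = difflib.SequenceMatcher(a=a, b=b, autojunk=False)
    return [
        (" ".join(a[i1:i2]), " ".join(b[j1:j2]))
        for op, i1, i2, j1, j2 in matcher.get_opcodes()
        if op != "equal"
    ]


def apply_notes(text: str, notes: list) -> str:
    """Crude stand-in for another agent reusing the saved corrections."""
    for drafted, preferred in notes:
        if drafted:  # skip pure insertions, which have nothing to replace
            text = text.replace(drafted, preferred)
    return text


memory = []  # assumption: a plain list stands in for the shared memory store
memory += edit_notes("Kindly revert with your team size.",
                     "Please reply with your team size.")
print(memory)  # [('Kindly revert', 'Please reply')]

# A different agent's draft picks up the same fix.
fixed = apply_notes("Kindly revert by Friday.", memory)
print(fixed)  # Please reply by Friday.
```

Splitting on whitespace only suits English; Japanese text has no spaces between words, so it would need a character-level diff or a tokenizer.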

Credentials live in a managed vault with scoped permissions

My agents have access to my email and our Salesforce records. Since these are customer conversations and company records, I wanted that access under control. The credentials live in managed vaults, which protect the secrets agents use to log in to outside services, such as OAuth access and refresh tokens, API keys, and personal access tokens. Each agent’s deployment uses only the vaults its job needs, the agent never sees the credentials, and I can revoke access in one step.
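
One common pattern that gives those three properties is a gateway that holds the secrets and makes calls on the agent's behalf. The sketch below shows that pattern, not how managed vaults are built; the Gateway class, the grants, and the token strings are hypothetical.

```python
def fake_service(token: str, request: str) -> str:
    """Stand-in for an outside service that requires a token."""
    return f"ok: {request}" if token else "unauthorized"


class Gateway:
    """Hypothetical broker: agents send requests and never receive tokens."""

    def __init__(self, secrets: dict, grants: dict):
        self._secrets = secrets  # service name -> token
        self._grants = grants    # agent name -> services it may use

    def call(self, agent: str, service: str, request: str) -> str:
        if service not in self._grants.get(agent, set()):
            return "denied: out of scope"
        if service not in self._secrets:
            return "denied: revoked"
        return fake_service(self._secrets[service], request)

    def revoke(self, service: str) -> None:
        """One step cuts off every agent that used this credential."""
        self._secrets.pop(service, None)


# Assumption: placeholder tokens and an example scoping of agents to services.
gateway = Gateway(
    secrets={"email": "placeholder-1", "salesforce": "placeholder-2"},
    grants={"henji": {"email"}, "shoudan": {"salesforce"}},
)

allowed = gateway.call("henji", "email", "list unread")
blocked = gateway.call("henji", "salesforce", "update record")
gateway.revoke("email")
revoked = gateway.call("henji", "email", "list unread")
print(allowed, blocked, revoked, sep="\n")
```

For the secret to stay hidden in practice, the gateway would have to run outside the agent's own process; a Python underscore is only a naming convention.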

Handing the next steps to Claude Tag

For most of what the Nakama produces, I only need to read a draft in my inbox and send it, or glance at an updated Salesforce record. But some items need a follow-up step, such as figuring out an upgrade path or a purchasing route, or escalating an issue to another team.

For those, the agents don't stop and wait for me. They hand the item to Claude Tag. Claude Tag is Claude set up as a member of our Slack workspace: anyone in a channel it has joined, whether a person or one of my agents, can tag @Claude with a request, and Claude picks it up and works on it in the thread. Once it's configured in your workspace, there is nothing new to learn. You tag Claude the way you would a colleague.

In my setup it works like this. An agent posts the action item to the Nakama's Slack channel and tags Claude. Claude reads the thread, checks our rules and the terms that apply, lays out the options, and drafts what's needed. It tags me when a step needs my review or sign-off. When a customer or another team needs to reply first, Claude sets a reminder for itself to check back on a set day. In the thread below, it set a reminder for Tuesday to check whether the customer had replied and whether the deal desk had answered the ticket. When the reminder comes due, Claude checks both and posts where things stand in the same thread. If someone needs a nudge, it drafts the message and tags me to send it.

[Image: mock screenshot of a conversation between a human, Claude, and an agent]
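
The check-back step boils down to a small rule: wait until the reminder is due, post the status, and draft a nudge for anyone who hasn't answered. A rough sketch follows; the dates, message wording, and function names are assumptions and not Claude Tag's internals.

```python
from datetime import date, timedelta

TUESDAY = 1  # date.weekday() counts Monday as 0


def next_weekday(today: date, weekday: int) -> date:
    """Return the next date strictly after today that falls on the weekday."""
    return today + timedelta(days=(weekday - today.weekday() - 1) % 7 + 1)


def check_back(today: date, due: date, replied: dict) -> list:
    """Hypothetical follow-up: status lines, then nudges for a human to send."""
    if today < due:
        return []  # the reminder hasn't come due yet
    posts = [f"{who}: {'replied' if ok else 'no reply'}" for who, ok in replied.items()]
    posts += [f"@me nudge drafted for {who}" for who, ok in replied.items() if not ok]
    return posts


due = next_weekday(date(2026, 10, 16), TUESDAY)  # assumed start date, a Friday
status = {"customer": False, "deal desk": True}  # assumed state on the due date
thread = check_back(due, due, status)
print(due.isoformat())  # 2026-10-20
print("\n".join(thread))
```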

Claude also posts a morning brief of product and pricing updates. The Nakama coordinator picks up that brief and writes the necessary changes into the shared knowledge base.

What changed in my week

Now that Claude prepares inbound replies and keeps CRM records current (mostly) without my manual input, my role is to review anything that requires human judgment. A written rulebook defines each agent's lane, and items like pricing questions, sensitive accounts, or ambiguous asks route to me. Every email draft from Henji, Sabaki, or Nokori arrives with a short summary at the top, so I don't have to trace the whole thread to understand the context: I read the summary, confirm, make revisions, and send.

[Image: screenshot of an email drafted by Claude, for review by the human]
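
The rulebook's shape can be sketched as escalation checks that run before lane assignment. The item fields, the lane keys, and the sensitive-account list below are hypothetical.

```python
# Item kinds mapped to the agent whose job covers them.
LANES = {
    "assigned_lead": "sabaki",
    "customer_email": "henji",
    "crm_update": "shoudan",
    "meeting_followup": "nokori",
}
SENSITIVE_ACCOUNTS = {"Example Corp"}  # placeholder name


def route(item: dict) -> str:
    """Send judgment calls to the human; otherwise use the agent's lane."""
    if item.get("topic") == "pricing":
        return "human"
    if item.get("account") in SENSITIVE_ACCOUNTS:
        return "human"
    if item.get("ambiguous"):
        return "human"
    # Anything outside the routine goes to Claude Tag.
    return LANES.get(item.get("kind"), "claude_tag")


items = [
    {"kind": "customer_email", "topic": "setup"},
    {"kind": "customer_email", "topic": "pricing"},
    {"kind": "crm_update", "account": "Example Corp"},
    {"kind": "something_new"},
]
owners = [route(item) for item in items]
print(owners)  # ['henji', 'human', 'human', 'claude_tag']
```

Items that fall outside the routine go to Claude Tag, which tags the human when a step needs review or sign-off.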

When I go through the weekly log of what the Nakama gets through and count each task as the time it would have taken me manually, it comes to around 60 hours of work saved. I spend the freed-up time on work that agents can't do effectively (yet): conversations with customers, outbound strategy, cross-functional projects, and helping teammates build their own fleets.
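
For anyone who wants to run the same estimate on their own log, the arithmetic is the task count times the manual minutes per task, summed and divided by 60. The counts and minutes in this sketch are invented placeholders, not figures from the Nakama's log.

```python
def hours_saved(task_counts: dict, manual_minutes: dict) -> float:
    """Sum count * manual minutes over all task types and convert to hours."""
    total = sum(n * manual_minutes[task] for task, n in task_counts.items())
    return total / 60


# Placeholder numbers only; replace them with your own log and estimates.
counts = {"lead routed": 10, "reply drafted": 6}
minutes = {"lead routed": 3, "reply drafted": 10}

hours = hours_saved(counts, minutes)
print(hours)  # 1.5
```

This counts manual time avoided; subtracting the time spent reviewing drafts would give a net figure.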

Designing agents to be more efficient

Scheduled agents run every day whether I'm watching or not, so waste adds up, in both cost and reliability. Common mistakes include adding to existing instructions rather than updating them, giving agents more context than they need for their tasks, and running every job on the biggest model at the highest effort level.

Most of what keeps the agents efficient is how I designed the fleet: each agent has one job, so its instructions stay focused on that job; each working agent runs on a schedule, so it wakes up, does its pass, and stops; and the agents share memory, so a correction made once is reused everywhere.

The other big factor is which model each agent runs on. Once an agent's job is well defined, it may not need our most capable model. Furiwake and Shoudan follow a written rulebook, so they run on Sonnet, our smaller model. Sabaki, Nokori, and the coordinator run on Opus, our larger model, because their work needs more judgment. The coordinator needs it most, since it edits the other agents' instructions and one bad edit would reach every agent.

Henji needs as much judgment as Sabaki, because every customer's email is different, but it also runs more often than any other agent, all through the working day. Running it on Opus every time would be the most expensive option, so I use the advisor strategy in Managed Agents: Henji runs on Sonnet, and when it reaches a decision it can't make on its own, it asks Opus for advice. The advisor reads what Henji has done so far and sends back a plan, a correction, or a stop signal, and Henji then finishes the draft for my review.

I also set each agent's effort level (how long the model thinks before it answers) separately from its model, and I raise it only where the reasoning is hard, as with Henji's replies.
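
The control flow of the advisor strategy might look roughly like this. Both models are replaced by stub functions, and the message format is a placeholder; this is not the Managed Agents API.

```python
def draft_reply(email, executor, advisor):
    """Run the small model, consulting the large one only when it asks."""
    transcript = [("email", email)]
    consults = 0
    while True:
        kind, text = executor(transcript)
        if kind == "draft":
            return text, consults
        transcript.append(("question", text))
        advice = advisor(transcript)  # the advisor sees the work so far
        consults += 1
        transcript.append(advice)  # a plan, a correction, or a stop signal


def small_model(transcript):
    """Stub executor: asks for help on upgrade questions, drafts otherwise."""
    advice = [text for kind, text in transcript if kind in ("plan", "correction", "stop")]
    if advice:
        return "draft", f"Draft per advice: {advice[-1]}"
    if "upgrade" in transcript[0][1]:
        return "question", "Which upgrade path applies?"
    return "draft", "Thanks, received."


def large_model(transcript):
    """Stub advisor: always answers with the same plan."""
    return "plan", "ask for seat count first"


easy = draft_reply("Thanks for the call", small_model, large_model)
hard = draft_reply("Can we upgrade?", small_model, large_model)
print(easy)  # ('Thanks, received.', 0)
print(hard)  # ('Draft per advice: ask for seat count first', 1)
```

The routine email never reaches the larger model, and even on the hard one the smaller model still writes the draft.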

[Image: which models the different agents use for their jobs]
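
Whether the advisor setup is cheaper comes down to how often the small model asks for help. A back-of-the-envelope sketch: the model assignments match the ones described above and the cost units follow the current 1:2 ratio of Sonnet to Opus per-token prices, while the consult cost, run count, and consult rate are invented placeholders.

```python
# Model assignments as described in the post.
FLEET = {
    "furiwake": {"model": "sonnet"},
    "shoudan": {"model": "sonnet"},
    "sabaki": {"model": "opus"},
    "nokori": {"model": "opus"},
    "coordinator": {"model": "opus"},
    "henji": {"model": "sonnet", "advisor": "opus"},
}

# Relative cost units: Opus costs twice as much per token as Sonnet.
RUN_COST = {"sonnet": 1.0, "opus": 2.0}
CONSULT_COST = 2.0  # placeholder cost of one piece of advice


def daily_cost(config: dict, runs: int, consults_per_run: float = 0.0) -> float:
    """Base model cost per run, plus advisor calls if an advisor is set."""
    per_run = RUN_COST[config["model"]]
    if "advisor" in config:
        per_run += consults_per_run * CONSULT_COST
    return runs * per_run


with_advisor = daily_cost(FLEET["henji"], runs=8, consults_per_run=0.25)
all_opus = daily_cost({"model": "opus"}, runs=8)
# Consults per run at which the two options cost the same.
break_even = (RUN_COST["opus"] - RUN_COST["sonnet"]) / CONSULT_COST
print(with_advisor, all_opus, break_even)  # 12.0 16.0 0.5
```

The gap scales with the number of runs, which is why the choice matters most for the agent that runs most often.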

What I learned

Here are three things I'd pass on to anyone building their own fleet:

  1. You don't need a detailed prompt every time. Describe the job once, let Claude draft, fix the draft, and let it keep the fix.
  2. The knowledge base matters more than the prompt. Every correction and past interaction is saved where all the agents can read it and write to it, so Claude takes its context from there instead of from a longer prompt. It took a few hundred cheap rounds of drafting, fixing, and saving to get the drafts to sound like me.
  3. Give Claude more room, sooner. At first I kept doing the tasks I assumed needed me: updating the knowledge base and editing each agent's instructions by hand. Both worked fine once I let go of them. The agents now write what they learn into the knowledge base themselves, and the coordinator updates the other agents' instructions when I ask in plain language. I had been too cautious with work I could trust the agents to do.
