How an Anthropic sales leader uses Claude Cowork to run a 4,000-account book

Travis Bryant, Head of US Mid-Market GTM at Anthropic, shares how he uses Claude Cowork to prepare customer briefs and weekly forecasts, and to finish overnight a territory-scoring project that used to take cross-functional teams hundreds of hours.

In sales leadership, the job is to make judgment calls: where to invest the team's hours, and what to tell leadership about how the quarter is shaping up. The work surrounding those decisions, like assembling data from four systems and re-baselining every time the numbers refresh, used to eat most of my week. Claude Cowork has shifted that balance: it handles the data assembly and reformatting, so I can dedicate more time to customer conversations and strategic decisions.

I run US mid-market go-to-market at Anthropic, which means I'm responsible for 4,000 accounts split between two segments: mid-market tech and industries. Mid-market tech includes tech companies that aren't startups anymore but aren't large enterprises yet either. Industries covers everything else, from financial services and healthcare to retail and manufacturing.

My work spans three cadences: daily customer call prep, the weekly forecast rollup to Anthropic's sales leadership, and quarterly territory and prospect-list work across the full 4,000-account book. Each is a lot of work on its own, and doing all three well used to be impossible.

I tried Claude Code but never got comfortable working in the terminal. Claude Cowork wraps the same engine in an interface I can work in, and that's when it clicked: I finally had a way to hand off the work and trust it would get done.

What I run in Claude Cowork every day, week, and quarter

Most of the time I save with Claude Cowork comes from about 90 minutes' worth of small daily wins, or micro-optimizations, that it runs for me.

Each morning, a scheduled task runs a skill that scans my Google Calendar and books a conference room for any external meeting that's missing one. A second skill runs customer call prep before each meeting, pulling spend from BigQuery and pipeline status from Salesforce into a brief that's waiting for me when I open my laptop. The scheduler was a bigger unlock than the skills themselves. Once prep stopped being a slash command I had to remember and started running on its own, I stopped forgetting it.
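
For readers who want to see the rule behind the room-booking skill, here is a minimal sketch of the check it might apply. This is not the skill's actual code. It assumes that "external" means at least one attendee outside the company's email domain, and the Meeting class, function names, domain, and sample meetings are all hypothetical. Reading the calendar and booking the room are left out.

```python
from dataclasses import dataclass
from typing import Optional

# Assumption: placeholder for the company's own email domain.
INTERNAL_DOMAIN = "example.com"


@dataclass
class Meeting:
    """Hypothetical stand-in for a calendar event."""
    title: str
    attendees: list[str]
    room: Optional[str] = None  # None means no room is booked yet


def is_external(meeting: Meeting) -> bool:
    # Assumption: one attendee from another domain makes a meeting external.
    return any(
        email.rsplit("@", 1)[-1].lower() != INTERNAL_DOMAIN
        for email in meeting.attendees
    )


def meetings_needing_rooms(meetings: list[Meeting]) -> list[Meeting]:
    # Keep only external meetings that have no room.
    return [m for m in meetings if is_external(m) and m.room is None]


# Hypothetical demo data.
today = [
    Meeting("Team sync", ["a@example.com", "b@example.com"]),
    Meeting("Customer intro", ["a@example.com", "c@customer.test"]),
    Meeting("Renewal call", ["a@example.com", "d@client.test"], room="Room 1"),
]

print([m.title for m in meetings_needing_rooms(today)])  # ['Customer intro']
```

Because meetings that already have a room are skipped, a check like this can run every morning without double-booking.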

The Friday forecast is the next tier up, and it saves me about three hours per week. A scheduled skill pulls opportunity records and submitted commits from Salesforce's Forecast tab, token spend from BigQuery, and notes from a handful of internal documents. It assembles a single-page web report in the exact format Anthropic's sales leadership wants to read: top-line metrics, top deals, movers and decliners, and the forecast snapshot rolled up from each first-line manager. The skill deploys the page to an internally shared link before Monday's forecast call. My Monday job is to add commentary: Claude builds the what; I do the why.
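
The report's sections can be sketched as a small rollup over opportunity records. This is an illustration under stated assumptions, not the skill itself: it assumes movers and decliners are ranked by the change in commit since the prior snapshot, and the Opportunity fields, the top_n parameter, and the figures are hypothetical.

```python
from collections import defaultdict
from dataclasses import dataclass


@dataclass
class Opportunity:
    """Hypothetical record; real Salesforce fields will differ."""
    account: str
    manager: str       # first-line manager who submitted the commit
    commit: int        # current commit
    prior_commit: int  # commit at the previous snapshot


def forecast_report(opps: list[Opportunity], top_n: int = 2) -> dict:
    # Forecast snapshot rolled up per first-line manager.
    by_manager = defaultdict(int)
    for opp in opps:
        by_manager[opp.manager] += opp.commit

    by_size = sorted(opps, key=lambda o: o.commit, reverse=True)
    # Assumption: movement is the change in commit, largest increase first.
    by_change = sorted(opps, key=lambda o: o.commit - o.prior_commit, reverse=True)

    return {
        "total_commit": sum(by_manager.values()),
        "top_deals": [o.account for o in by_size[:top_n]],
        "movers": [o.account for o in by_change if o.commit > o.prior_commit][:top_n],
        # Walk the list backwards so the largest decrease comes first.
        "decliners": [
            o.account for o in reversed(by_change) if o.commit < o.prior_commit
        ][:top_n],
        "by_manager": dict(by_manager),
    }


# Hypothetical demo data.
opps = [
    Opportunity("Account A", "Manager 1", 120, 100),
    Opportunity("Account B", "Manager 1", 80, 95),
    Opportunity("Account C", "Manager 2", 200, 150),
    Opportunity("Account D", "Manager 2", 60, 60),
]

report = forecast_report(opps)
print(report["total_commit"])  # 460
print(report["movers"])        # ['Account C', 'Account A']
print(report["decliners"])     # ['Account B']
```

The output says which accounts moved but not why, which is the part left for commentary.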

The biggest project I've run through Claude Cowork was account propensity scoring for the whole mid-market segment. Every fiscal year, each account in the book needs a score that helps the assigned account executive (AE) prioritize the territory. At previous companies and in previous roles, work like this took hundreds of hours across RevOps, FP&A, and marketing. I did it in one night.

I started by defining two five-dimension scoring rubrics with Claude: one for tech accounts and one for industries. The dimensions for tech were agent opportunity, internal transformation, AI commitment, white space against existing spend, and industry fit. The industries rubric used different dimensions, like knowledge-worker density (which can be very high at law firms, for example, and lower in manufacturing because so many employees are on the shop floor) and public AI commitment, measured by mentions on the company's open jobs page.
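
One common way to turn a rubric like this into a single number is a weighted average, sketched here with the five tech dimensions. The dimension names come from the rubric above; the weighted average itself, the 1 to 5 scale, the equal starting weights, and the sample ratings are assumptions for illustration.

```python
# The five tech dimensions. Assumption: equal starting weights.
TECH_WEIGHTS = {
    "agent_opportunity": 1.0,
    "internal_transformation": 1.0,
    "ai_commitment": 1.0,
    "white_space": 1.0,
    "industry_fit": 1.0,
}


def propensity_score(ratings: dict[str, int], weights: dict[str, float]) -> float:
    """Hypothetical helper: weighted average of per-dimension ratings."""
    # Reject an account that was rated against a different rubric.
    if ratings.keys() != weights.keys():
        raise ValueError("ratings must cover exactly the rubric's dimensions")
    weighted_sum = sum(ratings[dim] * weight for dim, weight in weights.items())
    # Dividing by the total weight keeps the result on the rating scale.
    return weighted_sum / sum(weights.values())


# Hypothetical ratings on an assumed 1 to 5 scale.
ratings = {
    "agent_opportunity": 4,
    "internal_transformation": 3,
    "ai_commitment": 5,
    "white_space": 2,
    "industry_fit": 4,
}

print(propensity_score(ratings, TECH_WEIGHTS))  # 3.6
```

Keeping the rubric as data means a second set of dimensions and weights, such as one for industries, could reuse the same scoring function.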

Once the rubrics were set, I pointed Claude Cowork at the 4,000-account list. It ran overnight, scoring the accounts one by one using deep web research, Salesforce data, and BigQuery data, and producing a numerical score and a written rationale for every dimension. Then I asked Claude Cowork to build an interactive dashboard from the results. Each AE clicks into their territory's pie slice and sees their accounts ranked by score, with the rationale generated for each dimension. Hovering over an account surfaces potential use cases and comparable case studies for prospecting. The dashboard turned the scores from a data exercise into a working sales tool.

Territory scoring dashboard, shown here with demo data.
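
Underneath a view like this is a simple grouping step: bucket the scored accounts by territory, rank them, and keep each rationale attached. The sketch below is one plausible shape for that step, not the dashboard's actual code; the field names, territories, scores, and rationale text are hypothetical.

```python
from collections import defaultdict

# Hypothetical scoring output: one overall score plus per-dimension rationale.
scored = [
    {"account": "Account A", "territory": "West", "score": 3.2,
     "rationale": {"industry_fit": "sample rationale A"}},
    {"account": "Account B", "territory": "East", "score": 4.1,
     "rationale": {"industry_fit": "sample rationale B"}},
    {"account": "Account C", "territory": "West", "score": 4.6,
     "rationale": {"industry_fit": "sample rationale C"}},
]


def rank_by_territory(rows: list[dict]) -> dict[str, list[dict]]:
    """Hypothetical helper: group rows by territory, highest score first."""
    territories = defaultdict(list)
    # Sorting once up front keeps every territory's list in ranked order.
    for row in sorted(rows, key=lambda r: r["score"], reverse=True):
        territories[row["territory"]].append(row)
    return dict(territories)


ranked = rank_by_territory(scored)
print([row["account"] for row in ranked["West"]])  # ['Account C', 'Account A']
```

Carrying the whole row through, rather than just the score, is what lets an AE see why an account ranked where it did.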

None of the prompts were technical. The pattern was: tell Claude what dimensions to score on, run a test territory, check the output, adjust the weights ("I think D4 is probably weighted a little heavy; bring it down a bit"), run the next territory.
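
A small sketch shows why checking a test territory matters: lowering one weight can reorder the ranking. It assumes scores are weighted averages over dimensions labeled D1 to D5, and the accounts, ratings, and size of the adjustment are hypothetical.

```python
def rank(accounts: dict[str, dict[str, int]], weights: dict[str, float]) -> list[str]:
    """Hypothetical helper: account names ordered by weighted average, best first."""
    total_weight = sum(weights.values())

    def score(name: str) -> float:
        # Assumption: the overall score is a weighted average of the ratings.
        ratings = accounts[name]
        return sum(ratings[dim] * w for dim, w in weights.items()) / total_weight

    return sorted(accounts, key=score, reverse=True)


# Hypothetical test territory: Account A leans on a high D4 rating.
test_territory = {
    "Account A": {"D1": 3, "D2": 3, "D3": 3, "D4": 5, "D5": 3},
    "Account B": {"D1": 4, "D2": 4, "D3": 4, "D4": 1, "D5": 3},
}

weights = {"D1": 1.0, "D2": 1.0, "D3": 1.0, "D4": 1.0, "D5": 1.0}
before = rank(test_territory, weights)

# "Bring it down a bit": halving D4 is an arbitrary choice for illustration.
after = rank(test_territory, {**weights, "D4": 0.5})

print(before)  # ['Account A', 'Account B']
print(after)   # ['Account B', 'Account A']
```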

Why Claude Cowork works for me

What made Claude Cowork stick for me is the interface. Prompts read like English sentences, outputs land in formats I already work in (docs, web pages, and Salesforce updates), and the human-in-the-loop pattern is built in: Claude proposes, and I approve before anything ships.

Sales is full of people who got into the job for the customer conversations. Claude Cowork can give them back the hours to have those conversations.

Where sales teams should start

Two patterns from my own week are worth taking back to a sales team.

The first is to put prep on a schedule. Scheduled tasks run themselves, so I don't have to remember the small daily jobs that collectively take a fair bit of time. Encoding the team's required format into the skill matters too: my forecast lands in the exact layout my leadership reads, so my Monday time goes to commentary instead of formatting. If you want a starting point for your setup, Anthropic's Sales plugin ships with baseline skills, including one for call prep. They're meant to be customized to match how your team actually works.

The second is to run big strategic projects as overnight Claude Cowork routines. The 4,000-account scoring run is the showcase example, but the same shape works for TAM sizing, account research, comp benchmarking, or anything else that has historically been deferred because no team had the hours for it. If the output needs work, you can refine the prompt the next morning.

Before Claude Cowork, data assembly, report formatting, and re-baselining whenever a number changed filled my week. Now I have those hours back for the strategic and customer-relationship work that moves the needle.

Learn more about how sales teams use Claude Cowork and get started today.
