How Anthropic employees use Claude Tag

Producing customer-ready collateral, compiling weekly issue reports, and running legal review, all where the work already happens.

  • Product: Claude Tag
  • Author: Aleksandra Todorova
  • Date: August 28, 2026
  • Reading time: 11 min

Claude Tag brings Claude into chat tools like Slack. You tag @Claude in a thread the way you would a colleague, and it picks up the context of the conversation, completes the task, and posts the answer or results back in the thread. It can also follow conversations and decide when to participate, drawing on available context, its memory, and the standing instructions it’s been given. Over the past several months, teams at Anthropic have been using Claude Tag to self-serve data analysis in shared channels, work through support tickets, and help find the root cause of tricky bugs.

We’ve assembled more than a dozen example use cases for Claude Tag inspired by our work at Anthropic, along with specific prompts and setup instructions. In this post, we highlight three ways Anthropic employees are using Claude Tag to make their workflows more efficient, and we include the prompts they used so you can borrow or adapt the ones that best fit your work.

Turning a Slack thread into a polished document

During a recent feature launch, a sales rep asked for non-technical collateral to explain to customers and prospects how the feature works. Hema Thanki, on the product marketing team, turned the Slack thread that followed into a review-ready document in 45 minutes.

That Slack thread ran to more than 15 messages, with multiple people adding suggestions or further asks, and a touch of tension over what was actually needed and whether the existing technical material was enough. Rather than trying to resolve the ambiguity herself, Hema tagged Claude in the thread:

@Claude, go through this Slack thread and come up with a one pager that [the requester] is asking for.

Asking Claude to generate marketing collateral based on a Slack thread. This image has been generated to illustrate a use case and does not contain real information.

Claude generated a two-page draft in about two minutes, covering what the feature does in plain terms, the business case for it, what implementation involves, and an appendix with more detailed information.

Next, Hema asked Claude to verify its own draft:

@Claude, is everything in this doc factual and correct?

Claude sorted the document's claims into two groups: those it had verified against public documentation, and those that were its own framing, which it flagged for product-lead sign-off. Hema supplied two official resources with relevant information, and Claude rewrote one section to match their approved wording.

Follow-up instructions for Claude also happen in Slack. This image has been generated to illustrate a use case and does not contain real information.
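
The claim-sorting step is easy to picture as a small triage rule. Here is a minimal sketch, assuming each claim comes paired with an optional supporting quote and counts as verified only when that quote appears in a source document. The names (Claim, triage) and the sample text are hypothetical, and exact-quote matching is a simplified stand-in, not how Claude Tag checks facts.

```python
from dataclasses import dataclass
from typing import Optional


@dataclass
class Claim:  # hypothetical structure, for illustration only
    text: str
    quote: Optional[str] = None  # supporting passage, if one was found


def normalize(s):
    # Ignore case and spacing differences when comparing text.
    return " ".join(s.lower().split())


def triage(claims, sources):
    """Split claims into (verified, needs_signoff)."""
    corpus = [normalize(doc) for doc in sources]
    verified, needs_signoff = [], []
    for claim in claims:
        # Assumption: "verified" means the quote appears in some source.
        if claim.quote and any(normalize(claim.quote) in d for d in corpus):
            verified.append(claim)
        else:
            needs_signoff.append(claim)
    return verified, needs_signoff


# Made-up sample data.
docs = ["Admins can enable the feature from the settings page."]
claims = [
    Claim("Admins turn it on in settings.", "enable the feature from the settings page"),
    Claim("It will transform your sales process."),
]
verified, needs_signoff = triage(claims, docs)
```

Anything without evidence defaults to human review, which is the safer failure mode for customer-facing material.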

At that point, Hema noticed that a truncated version of the thread had skewed the framing, so she pasted in the fuller context. She went back and forth with Claude for a total of four versions. About 45 minutes after the first ask, she shared the document with the feature's product lead for review. Rather than spending hours researching and drafting, Hema put her time into challenging accuracy, supplying sources, and deciding what information to include: tasks that required human judgment and made the customer asset stronger.

Beyond generating briefs from Slack threads, Hema uses Claude Tag across her day-to-day work. She keeps a private Slack channel with Claude where she makes requests in separate threads, @-mentioning Claude the way she'd tag a colleague. In that channel, Claude reads whatever she pastes or attaches, searches the Slack workspace and public documentation, and works in the background, posting a progress checklist that it updates as it goes. Claude’s access is deliberately scoped: it works only from the channels and documents it has been granted access to, and it lets her know when a resource is out of reach.
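
Scoped access of this kind behaves like an allowlist that reports what it blocks. A minimal sketch, assuming resources are identified by simple names; plan_reads, the channel names, and the notice wording are hypothetical and do not describe Claude Tag's actual permission system.

```python
def plan_reads(requested, granted):
    """Hypothetical helper: return (readable resources, notice or None)."""
    readable = [r for r in requested if r in granted]
    blocked = [r for r in requested if r not in granted]
    # Report blocked resources instead of silently skipping them.
    notice = "No access to: " + ", ".join(blocked) if blocked else None
    return readable, notice


# Made-up resource names.
granted = {"#launch-planning", "public-docs"}
readable, notice = plan_reads(["#launch-planning", "#finance", "public-docs"], granted)
print(readable)  # ['#launch-planning', 'public-docs']
print(notice)    # No access to: #finance
```

The notice matters as much as the filter, because it tells the requester that the answer may be missing a source.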

Consolidating and following up on requests scattered throughout Slack channels

When a new feature launches, sales reps typically keep track and communicate it to customers they support who have requested that feature. Those requests are communicated via Slack or in a product feedback hub, and can be scattered across months’ worth of history. Steph Soderborg, on the product strategy and operations team, was able to consolidate all asks related to an upcoming feature and directly notify each rep who had asked for it on behalf of a customer, in about 26 minutes.

To start, Steph messaged Claude with the search targets, a one-sentence definition of a match, and a pasted example of the output she wanted, a seven-entry list from a previous launch:

@Claude We are about to GA [a new feature]. Can you search Slack ... find me anyone who has asked for this functionality for their customer ... include their Slack handle and team, the account that asked for this, and link the ask from Slack.

Claude ran about 20 search variants across several channels and the wider workspace. The product feedback hub blocked direct access, so Claude surfaced hub items through Slack cross-references instead. It also folded in a first-pass list that another internal assistant had posted, deduplicating it against its own results. The consolidated list came back in about 26 minutes and covered roughly 24 accounts, with one line per requester containing their Slack handle, team, account, and a link to the original ask.

Asking Claude to generate a list of everyone who has asked for a specific feature in Slack. This image has been generated to illustrate a use case and does not contain real information.
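
The merge-and-deduplicate step can be sketched in a few lines. This sketch assumes that two hits are duplicates when they share a handle and an account, and that the first hit seen wins; the Ask type, the function names, and all sample handles, accounts, and links are hypothetical.

```python
from dataclasses import dataclass


@dataclass(frozen=True)
class Ask:  # hypothetical record mirroring the requested output columns
    handle: str
    team: str
    account: str
    link: str


def consolidate(*batches):
    """Merge result lists, keeping the first ask per (handle, account)."""
    seen = {}
    for batch in batches:
        for ask in batch:
            # Assumption: normalized handle + account identifies a duplicate.
            key = (ask.handle.lstrip("@").lower(), " ".join(ask.account.lower().split()))
            seen.setdefault(key, ask)
    return list(seen.values())  # dicts preserve insertion order


def format_line(ask):
    return f"{ask.handle} ({ask.team}) | {ask.account} | {ask.link}"


# Made-up sample data.
search_hits = [
    Ask("@ana", "Sales East", "Acme Corp", "https://example.com/1"),
    Ask("@ben", "Sales West", "Globex", "https://example.com/2"),
]
first_pass_list = [
    Ask("Ana", "Sales East", "acme  corp", "https://example.com/3"),  # duplicate
    Ask("@ana", "Sales East", "Initech", "https://example.com/4"),
]
merged = consolidate(search_hits, first_pass_list)
for ask in merged:
    print(format_line(ask))
```

Keying on the account as well as the handle keeps a rep who asked on behalf of two customers from collapsing into a single entry.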

Steph then put Claude on a bigger consolidation job, one she wouldn’t have had the bandwidth to do on her own. She wanted a picture of every product problem enterprise customers had reported in the previous week: what was broken, what was already fixed, and which reports, if any, pointed at the same underlying issue. She told Claude to read all Slack channels covering incidents, escalations, support, and product feedback. Roughly 50 minutes later, Claude posted a write-up organized by product area, condensing about 120 raw findings into 23 open issues and 14 resolved ones. Each issue included a summary and a link to the source thread. Steph then asked Claude to check its work, and it surfaced 15 more issues.
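
To show how many raw findings condense into fewer issues, here is a minimal sketch of the grouping. It assumes each finding has already been labeled with an issue key (deciding which reports share a root cause is the hard part, and it is not modeled here) and that the most recent report sets an issue's status. Finding, weekly_report, and the sample data are hypothetical.

```python
from collections import defaultdict
from dataclasses import dataclass
from datetime import date


@dataclass
class Finding:  # hypothetical record for one raw report
    area: str
    issue_key: str  # assumption: reports of the same problem share this key
    summary: str
    link: str
    posted: date
    resolved: bool


def weekly_report(findings):
    """Return {area: {"open": [...], "resolved": [...]}}."""
    issues = defaultdict(list)
    for f in findings:
        issues[(f.area, f.issue_key)].append(f)

    report = defaultdict(lambda: {"open": [], "resolved": []})
    for (area, _key), group in issues.items():
        # Assumption: the latest report reflects the current status.
        latest = max(group, key=lambda f: f.posted)
        status = "resolved" if latest.resolved else "open"
        report[area][status].append(
            {"summary": latest.summary, "links": [f.link for f in group]}
        )
    return dict(report)


# Made-up sample data: three findings, two underlying issues.
findings = [
    Finding("Login", "sso-loop", "SSO redirect loop", "t1", date(2026, 8, 17), False),
    Finding("Login", "sso-loop", "SSO loop fixed", "t2", date(2026, 8, 19), True),
    Finding("Billing", "dup-invoice", "Duplicate invoices", "t3", date(2026, 8, 18), False),
]
report = weekly_report(findings)
```

Keeping every source link on the merged issue lets a reader check whether the reports really belong together.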

Steph estimates that combing through, analyzing, and synthesizing this much information would have taken her at least a week of full-time work, or would never have gotten done. With Claude Tag, she spent a few minutes shaping her ask, and Claude did the rest in the background.

Steph also works with Claude in a private channel, sending full instructions up front: where to search, what counts as a match, and usually an example of the output format. Claude searches the workspace, reads the channels it has been invited to, and posts progress updates as it works. When the feedback hub blocks access, Claude looks for related information in the docs and channels it can reach, or asks for the access it needs.
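
If you send this kind of request often, the three-part structure can be captured in a reusable template. A minimal sketch, assuming you paste the resulting text into Slack yourself; build_request, the field labels, and the sample values are hypothetical and are not a format Claude Tag requires.

```python
def build_request(task, where, match, example=None):
    """Hypothetical helper: assemble an up-front request as plain text."""
    lines = [
        f"@Claude {task}",
        "Where to search: " + ", ".join(where),
        f"What counts as a match: {match}",
    ]
    if example:  # the output example is usual but optional
        lines.append("Format the output like this example:")
        lines.append(example)
    return "\n".join(lines)


# Made-up channel names and values.
message = build_request(
    task="Find everyone who asked for this feature for a customer.",
    where=["#product-feedback", "#sales-asks"],
    match="a rep requests the feature on behalf of a named account",
    example="@handle (team) | account | link",
)
print(message)
```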

Running legal review on marketing collateral

Anthropic’s legal team reviews every blog post, landing page, email, and other piece of collateral before it’s publicly released. In the days leading up to a product launch, the marketing team can queue up dozens of assets for review on a tight deadline. That’s on top of all the other marketing collateral flowing through the review queue, from one-paragraph social copy to 2,500-word blog drafts, planning documents with a dozen-plus tabs, and email series with multiple variants across multiple touchpoints. Molly Villagra, a product counsel on the legal team, created a dedicated Slack channel where Claude Tag examines every marketing asset first, cutting legal review turnaround from a day (or longer) to 30 minutes per asset.

To request legal review, marketers post a document link in the Slack channel, where Molly, who has no engineering background, has set up specific rules and instructions for Claude. Claude spots issues for legal (like unsubstantiated marketing claims), and because it has access to the company Slack, an internal knowledge index, and the public web, it can also help check factual statements in the content. If it finds issues, Claude lists them with specific instructions for addressing each one and works directly with the requester to resolve them. For any remaining issues that need legal sign-off, Claude tags the appropriate product counsel, who can quickly review the flagged statements.

Marketers request legal review by posting a link to the document in a dedicated Slack channel. This image has been generated to illustrate a use case and does not contain real information.
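
The review flow amounts to a routing decision for each flag. A minimal sketch, assuming each flag records whether it needs legal sign-off and which product it concerns; Flag, route_flags, and the counsel mapping are all hypothetical. In practice, Molly's rules are instructions set up in the channel rather than code like this.

```python
from dataclasses import dataclass


@dataclass
class Flag:  # hypothetical record for one flagged statement
    statement: str
    fix: str            # specific instruction for addressing the issue
    product: str
    needs_signoff: bool


def route_flags(flags, counsel_by_product):
    """Return (items for the requester, {counsel handle: statements})."""
    for_requester, for_counsel = [], {}
    for flag in flags:
        if flag.needs_signoff:
            counsel = counsel_by_product[flag.product]
            for_counsel.setdefault(counsel, []).append(flag.statement)
        else:
            for_requester.append(f"{flag.statement} -> {flag.fix}")
    return for_requester, for_counsel


# Made-up sample data.
flags = [
    Flag("Fastest on the market", "cite a benchmark or remove", "widgets", False),
    Flag("Fully compliant", "confirm wording with counsel", "widgets", True),
]
for_requester, for_counsel = route_flags(flags, {"widgets": "@counsel-a"})
```

For the issues that need legal sign-off, the tagged counsel can quickly review the flagged statements.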

In a recent newsletter review, for example, Claude flagged three key items. Minutes later, unprompted, it resolved one of them after finding the information it needed in internal documents. Molly tagged @Claude in the marketing legal review channel and asked it to make this the default:

Your three bullets are good callouts, but they can all be verified by you. Will you try to verify these things in real time when you flag them in the future?

At Molly’s request, Claude Tag added this rule to the instructions it follows in all future reviews, so it improves from channel feedback in real time.

This feedback loop inspired Molly to create a new routine, instructing Claude to review the week’s counsel feedback each Friday and propose an update to the shared instructions for her approval.
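
The Friday routine separates proposing a change from applying it. A minimal sketch, assuming each piece of feedback has already been phrased as a candidate rule and that "the week" means the seven days ending on Friday; both function names and the sample rules are hypothetical, not Claude Tag's routine mechanism.

```python
from datetime import date, timedelta

FRIDAY = 4  # date.weekday() counts from Monday = 0


def propose_update(instructions, feedback, today):
    """Hypothetical helper: list new rules from this week's (day, rule) feedback."""
    if today.weekday() != FRIDAY:
        return []
    week_start = today - timedelta(days=6)  # assumption: 7-day window
    known = {rule.lower() for rule in instructions}
    proposals = []
    for day, rule in feedback:
        if week_start <= day <= today and rule.lower() not in known:
            proposals.append(rule)
            known.add(rule.lower())  # avoid proposing the same rule twice
    return proposals


def apply_approved(instructions, proposals, approved):
    # Only proposals a human approved reach the shared instructions.
    return instructions + [p for p in proposals if p in approved]


# Made-up sample data.
instructions = ["Flag unsubstantiated claims"]
feedback = [
    (date(2026, 8, 25), "Verify facts before flagging"),
    (date(2026, 8, 26), "Check trademark usage"),
    (date(2026, 8, 10), "Feedback from an earlier week"),
]
proposals = propose_update(instructions, feedback, date(2026, 8, 28))
updated = apply_approved(instructions, proposals, {"Verify facts before flagging"})
```

Keeping approval as a separate step means the instructions can evolve weekly while counsel still controls what they say.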

Each of the workflows we’ve shared above saves Anthropic employees hours or days of work and enables projects that simply wouldn’t have happened before. What workflows or projects would your team hand over to Claude first?

Claude Tag, currently in public beta, is available on Team and Enterprise plans, on Anthropic’s first-party service. Set it up for your workspace at claude.ai/admin-settings/claude-tag or learn more at claude.com/docs/claude-tag.

Turnaround times in this post reflect individual employees' experiences with specific tasks; results vary with the task, the tools connected, and how Claude Tag is set up.

All images have been generated to illustrate use cases and do not contain real names or information.
