How Anthropic enables self-service data analytics with Claude

  • Product: Claude Code
  • Authors: Josh Cherry, Clement Peng, Johanne Jiao, Justin Leder, Chen Chang
  • Date: June 3, 2026
  • Reading time: 5 min

As many data science and data engineering teams can attest, enabling self-service data analytics has traditionally been a slog.

Making the data model more accessible to less technical coworkers via wide, denormalized tables often leads to overlapping views with inconsistent definitions as the business scales (and does little for employees who have no desire to learn SQL). Alternatively, creating more ringfenced environments for users often misses the long tail of business questions and leads to metric and dashboard bloat as teams silo their work.

The rise of LLMs provides another path to self-service analytics that avoids those challenges. However, simply pointing Claude at a warehouse and letting it run queries can create a false sense of precision.

The initial elation at being freed from ad-hoc requests turns into dread once the team realizes that this setup separates stakeholders from the underlying infrastructure, documentation, and expertise that previously steered them toward carefully curated datasets.

At Anthropic, 95% of business analytics queries are automated via Claude, with ~95% accuracy in aggregate. By giving this often rote, repetitive work to Claude, our data science team can focus on more strategic work like causal modeling, forecasting, and machine learning.

After meeting with dozens of Anthropic’s top Claude Code users and seeing myriad design patterns for analytics agents, we’ve collected some best practices for other data teams working with LLMs. In this post, we’ll share our approaches to maximizing Claude’s ability to drive self-serve business insights, including:

  • Why analytics accuracy is a context and verification problem, not a code generation issue;
  • The three failure modes that cause most errors;
  • The agentic analytics stack we built to address these errors;
  • How we measure effectiveness; and
  • A basic template for how we create the majority of our skills (see the appendix).

Data is not software

LLMs' generative abilities are a double-edged sword: the same mechanisms that enable creative solutions to complex problems can also produce hallucinated output. To fully understand the challenges with analytics agents, it’s useful to compare them to coding agents.

Coding has an open-ended solution space that rewards the models' creativity, while documentation and tests provide natural guardrails against hallucination. In contrast, an analytics question often has only one correct answer, drawn from one correct source, and there’s no deterministic way to prove that the answer is correct.

For self-service agentic business analytics, the complexity lies mainly in the ambiguity of the data. The central problem is mapping a user’s question to specific, up-to-date entities in our data model and knowing the correct way to work with them. If we can do that, writing and executing the SQL becomes trivial.

We’ve identified three failure modes that account for an overwhelming majority of inaccurate responses:

  1. Concept <> entity ambiguity: with hundreds of viable options in a data model (out of potentially millions of fields), the agent is unable to choose the correct fields that best answer a user’s question. For example, in measuring the number of active users: what actions constitute being “active”? Do you include fraudulent users? What lookback window do you use?
  2. Data staleness: data sources, business definitions, and schemas change constantly; assets and agent knowledge go stale and start returning subtly wrong answers.
  3. Retrieval failure: the right information may actually be in the data model and properly annotated, but given the vastness of the search space, the agent simply doesn’t find it.
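
To make the first failure mode concrete, here is a minimal sketch of how the three "active users" questions change the answer. The events, action names, dates, and the `active_users` helper are all invented for illustration.

```python
from datetime import date, timedelta

# Hypothetical events: (user_id, action, day, is_fraud). Invented data.
EVENTS = [
    ("u1", "message", date(2026, 5, 30), False),
    ("u2", "login", date(2026, 5, 29), False),
    ("u3", "message", date(2026, 5, 28), True),
    ("u4", "message", date(2026, 5, 10), False),
]


def active_users(events, as_of, actions, lookback_days, include_fraud):
    """Count distinct users under one possible definition of "active"."""
    # The window includes both its first day and the as-of day.
    start = as_of - timedelta(days=lookback_days - 1)
    return len({
        user
        for user, action, day, is_fraud in events
        if action in actions
        and start <= day <= as_of
        and (include_fraud or not is_fraud)
    })


AS_OF = date(2026, 5, 31)
ANY_ACTION = {"login", "message"}

# Same events, same question, four defensible definitions.
ANSWERS = [
    active_users(EVENTS, AS_OF, ANY_ACTION, 7, include_fraud=True),
    active_users(EVENTS, AS_OF, ANY_ACTION, 7, include_fraud=False),
    active_users(EVENTS, AS_OF, {"message"}, 7, include_fraud=False),
    active_users(EVENTS, AS_OF, ANY_ACTION, 28, include_fraud=True),
]
print(ANSWERS)  # [3, 2, 1, 4]
```

Every call runs without error and returns a plausible number, so nothing in the execution itself reveals which definition the business actually uses.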

Our agentic self-service analytics stack

At Anthropic, we minimize these three failure modes mainly through our agentic data stack. Each layer exists primarily to attack one or more of these problems:

  1. Entity ambiguity: data foundations and sources of truth shrink the space of plausible entities until there's a single governed answer.
  2. Staleness: maintenance and validation processes keep everything from rotting as the business changes.
  3. Retrieval failure: skills make sure the agent reliably finds and correctly uses that answer.

In this section, we’ll discuss how we built each layer.

For ad-hoc questions asked directly in Slack, see how our data team deploys a data analytics agent with Claude Tag.

Data foundations

The most important factor in making analytics agents accurate is strong data foundations: the data models, transforms, tests, and tables in a data warehouse, along with the metadata describing them. Standard data engineering and data quality practices such as dimensional modeling, shift-left testing, and freshness and completeness checks on critical pipelines all still apply (and we won't relitigate them here).

Standard data engineering practices like dimensional modeling are just as important as they ever were.

What does change is that the end user of your data model is no longer a data expert (e.g., a data scientist), but an agent acting on behalf of users with varying degrees of data expertise and understanding of the underlying infrastructure. This shift presents a challenge: you can’t rely on the user to validate a result, because the user often has no way of knowing whether it’s correct.

The data foundations layer is aimed primarily at ambiguity: if revenue, for example, resolves to one governed dataset instead of forty plausible candidates, the problem largely disappears before the agent ever has to search. It's also where the first staleness defense lives, since the same repo that defines the canonical models is the natural place to enforce that they stay current.

We’ve seen a few practices work especially well:

  • Create canonical datasets: By far the most common failure is that the agent can’t map a concept (“revenue for product X”) to the single correct table, column, and metric definition, usually because there are multiple plausible candidates with subtly different implementations. The fix is fewer, more heavily governed logical models: curate a small set of canonical, single source-of-truth datasets that are clearly owned, consumption-ready, and discoverable, then aggressively deprecate the near-duplicates. Physical rollups and caches still matter for cost and performance, but they should derive mechanically from the canonical models rather than living alongside them as alternatives. The goal is that when an agent searches for a concept, it finds a single governed answer.
  • Enforce your standards: We’ve found the foundations only hold if the canonical models and metric definitions are enforced by tooling (the agent is structurally routed to them first; more on that below), by CI (changes that bypass them fail review), and by mandate (downstream teams build on the governed layer or explain why not). Governance without enforcement quickly decays back into the multiple-candidates problem.
  • Colocate artifacts: Our main defense against constantly changing data models and business logic is colocation. Nearly all data code (i.e., modeling, semantic layer, reference docs, canonical dashboard definitions) lives in a single repo, with CI checks that protect cross-layer integrity. If a modeling change would break a downstream dashboard or invalidate a documented metric, CI flags it and the fix ships in the same PR. (We’ll come back to the mechanics of this in the Skills section below.)
  • Treat metadata as a first-class product: Coding agents perform well partly because codebases are legible: READMEs, type signatures, docstrings, etc. Your warehouse can be just as legible, but only if column and table descriptions, canonical metric definitions, grain documentation, valid value ranges, lineage, ownership, and model tiering are maintained with the same rigor as the transformations themselves. This is not a new insight, but good governance provides the context that helps the agent choose the right dataset.
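
One way these practices might be enforced is a single CI check over the colocated artifacts. The sketch below assumes models and downstream assets have already been parsed into dictionaries; the table names, metadata fields, and tier labels are hypothetical.

```python
# Assumed set of required fields; a real repo would choose its own.
REQUIRED_METADATA = ("description", "grain", "owner", "tier")

# Hypothetical model catalog and downstream consumers.
MODELS = {
    "fct_revenue": {
        "columns": {"day", "product_id", "revenue_usd"},
        "description": "Revenue by product", "grain": "day x product",
        "owner": "finance-data", "tier": "canonical",
    },
    "revenue_copy": {
        "columns": {"day", "rev"},
        "description": "", "grain": "day", "owner": "", "tier": "deprecated",
    },
}
DOWNSTREAM = [
    {"name": "metric:revenue", "model": "fct_revenue",
     "columns": {"day", "revenue_usd"}},
    {"name": "dashboard:exec", "model": "fct_revenue",
     "columns": {"day", "net_revenue"}},
    {"name": "dashboard:sales", "model": "revenue_copy", "columns": {"day"}},
]


def integrity_problems(models, downstream):
    """Return one message per metadata gap or broken cross-layer reference."""
    problems = []
    for name, model in sorted(models.items()):
        missing = [field for field in REQUIRED_METADATA if not model.get(field)]
        if missing:
            problems.append(f"{name}: missing metadata {missing}")
    for asset in downstream:
        model = models.get(asset["model"])
        if model is None:
            problems.append(f"{asset['name']}: unknown model {asset['model']}")
            continue
        # Building on anything outside the governed tier fails review.
        if model["tier"] != "canonical":
            problems.append(f"{asset['name']}: bypasses the canonical layer")
        # Columns the asset reads that the model does not provide.
        gone = sorted(asset["columns"] - model["columns"])
        if gone:
            problems.append(f"{asset['name']}: missing columns {gone}")
    return problems


PROBLEMS = integrity_problems(MODELS, DOWNSTREAM)
for problem in PROBLEMS:
    print(problem)
```

A CI job would fail whenever the returned list is non-empty. The check is only possible because models, metrics, and dashboard definitions are visible in the same checkout.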

Sources of truth

If data foundations are the data warehouse itself, sources of truth are the reference surfaces the agent consults to navigate it. This layer reduces concept <> entity ambiguity and turns “weekly active users” in a stakeholder’s question into a specific, governed entity in your data model. Roughly in descending order of trust:

  • Semantic layer: the compiled metric and dimension definitions. If a question maps cleanly to a defined metric, the agent calls a function and gets one number, the same number every other surface in the company produces. Our agents are structurally required (by skill instruction) to use the semantic layer first (see the appendix). One idea we tried that didn’t work: bootstrapping the semantic layer by having an LLM auto-generate metric definitions from raw tables and query logs. It produced plausible-looking definitions that encoded the very ambiguities we were trying to eliminate, and was net-negative on our evals versus a smaller, human-curated layer. We therefore recommend generating the documentation with Claude but having a human own the definition.
  • Lineage and the transformation graph: when the semantic layer doesn’t cover a question, lineage and table ranking (based on number of references) let the agent reason about which upstream models feed a concept, which are deprecated, and which share grain. This transforms “I don’t know the metric” into “I know which governed model to aggregate from.” It’s also the backbone of the freshness and provenance signals we surface in online validation below.
  • Query corpus: historical SQL from dashboards, notebooks, and prior analyses. Intuitively, this should be high-value: it’s a record of every question already answered correctly. In practice, we found that giving the agent raw retrieval access to thousands of prior queries moved accuracy by less than a point (we walk through that ablation in the Validation section). Unstructured retrieval couldn’t map a new question to the right precedent. What does work is distilling that corpus into structured per-domain reference docs and reusable analysis patterns described in skills. Treat the query history as raw material for curation, not as a source of truth the agent reads directly.
  • Business context: the layer most teams skip, and the one we underrated the longest. An agent that doesn’t understand your business will answer what the user asked, but not what they meant. It won’t know that “the Q2 launch” refers to a specific product, that two teams define the same term differently, or that a question is being asked because a board meeting is on Thursday. We pipe in a company knowledge graph consisting of indexed docs, roadmaps, decision logs, and our organizational structure so the agent can resolve ambient references and ask better clarifying questions.
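
The ordering of the first two sources can be sketched as a simple fallback: use a defined metric if one exists, otherwise pick the most-referenced non-deprecated table from the lineage graph. The metric, table, and concept names are hypothetical, and exact string matching stands in for the mapping an agent would do with language.

```python
from collections import Counter

# Hypothetical semantic layer: concept -> governed metric.
METRICS = {"weekly active users": "metric.wau"}

# Hypothetical table catalog and lineage edges (upstream, downstream).
TABLES = {
    "fct_orders": {"concepts": {"orders", "refunds"}, "deprecated": False},
    "fct_orders_v1": {"concepts": {"orders", "refunds"}, "deprecated": True},
    "stg_refunds": {"concepts": {"refunds"}, "deprecated": False},
}
LINEAGE = [
    ("fct_orders", "dash_finance"),
    ("fct_orders", "agg_orders_daily"),
    ("fct_orders_v1", "old_dash_a"),
    ("fct_orders_v1", "old_dash_b"),
    ("fct_orders_v1", "old_dash_c"),
    ("stg_refunds", "fct_orders"),
]


def resolve(concept):
    """Return (source tier, entity) for a concept, most trusted tier first."""
    if concept in METRICS:
        return "semantic layer", METRICS[concept]
    references = Counter(upstream for upstream, _ in LINEAGE)
    candidates = [
        name for name, table in TABLES.items()
        if concept in table["concepts"] and not table["deprecated"]
    ]
    if candidates:
        # Rank the surviving tables by how often they are referenced.
        return "lineage", max(candidates, key=lambda name: references[name])
    # No governed entity found: ask the user instead of guessing.
    return "clarify", None


print(resolve("refunds"))  # ('lineage', 'fct_orders')
```

Deprecated tables are filtered out before ranking. Otherwise `fct_orders_v1`, which has the most references here, would win on popularity alone.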

The common failure pattern across all four is the same one from the data foundations layer: poor or stale documentation. Claude is exceptionally useful for closing the gap (drafting column descriptions, proposing metric docs from query patterns, flagging undocumented models in CI), but the curation and ownership are managed by humans.

In the next two sections, we discuss how to make that ownership cheap enough that it actually happens.

Skills

If the sources of truth are the agent's declarative knowledge (e.g., what a metric means), then a skill is its procedural knowledge: which sources to consult in what order, how to navigate ambiguous data, and what a finished analysis looks like.

In Claude Code, a skill is a folder of markdown the agent reads on demand. At Anthropic, the skills we developed made a large difference. Without skills, Claude’s accuracy on analytics questions didn’t exceed 21% on our evals. With skills, accuracy is consistently above 95% in aggregate and regularly around 99% in certain domains. See the appendix for the skeleton we use to create the majority of our skills.

Some best practices:

Create pairwise skills: pair a knowledge skill with a runbook skill. The knowledge skill acts as a thin top-level router that loads additional domain details on demand. It says “try the semantic layer first, but if there’s no coverage, here are ~30 reference files for this domain describing the relevant tables, columns, joins, and gotchas.” This router is, in effect, our answer to retrieval failure: rather than letting the agent search a million-field warehouse, it narrows the space to a few dozen curated files before a query is ever written. The runbook skill encodes the process a senior analyst would follow: clarify the question, find sources (via the knowledge skill), run the query, and then loop the result through adversarial review sub-agents. It also bundles a dozen reusable analysis patterns (retention curves, rate decomposition, funnel analysis) so that common requests don't get reinvented each time.
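
The skills themselves are markdown, but the control flow they describe can be approximated in code. In this sketch, plain functions stand in for the agent and its reviewer sub-agent, the clarification step is omitted, and the file names, `users` table, fraud rule, and three-round limit are all assumptions.

```python
import sqlite3

# Knowledge skill stand-in: hypothetical keyword -> reference files.
REFERENCE_INDEX = {
    "users": ["references/growth.md"],
    "revenue": ["references/finance.md"],
}

# Toy warehouse with invented rows.
db = sqlite3.connect(":memory:")
db.execute("CREATE TABLE users (id INTEGER, is_fraud INTEGER)")
db.executemany("INSERT INTO users VALUES (?, ?)", [(1, 0), (2, 0), (3, 1)])


def find_sources(question):
    """Narrow the search space to the reference files that match."""
    text = question.lower()
    return sorted(
        path
        for keyword, paths in REFERENCE_INDEX.items() if keyword in text
        for path in paths
    )


def draft_query(question, sources, findings):
    """Agent stand-in: ignores its context and only reacts to findings."""
    sql = "SELECT COUNT(*) FROM users"
    return sql + " WHERE is_fraud = 0" if findings else sql


def review(sql):
    """Reviewer stand-in: returns blocking findings (empty means approved)."""
    return [] if "is_fraud" in sql else ["missing fraud filter"]


def run_analysis(question, max_rounds=3):
    """Runbook stand-in: find sources, run, review, repeat until approved."""
    sources = find_sources(question)
    findings = []
    for round_number in range(1, max_rounds + 1):
        sql = draft_query(question, sources, findings)
        value = db.execute(sql).fetchone()[0]
        findings = review(sql)
        if not findings:
            return {"value": value, "sources": sources, "rounds": round_number}
    raise RuntimeError(f"unresolved findings: {findings}")


RESULT = run_analysis("How many users do we have?")
print(RESULT["value"], RESULT["rounds"])  # 2 2
```

The first draft counts three users and is rejected; only the reviewed second draft is returned.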

Create proper reference docs: write them for retrieval by an LLM. Our reference docs describe tables (grain, scope, and exclusions), the mechanics of gotchas (e.g., “exclude known free-email domains, but keep custom ones like anthropic.com”), and explicit routing triggers (e.g., “IF the question is about experiment lift… DO NOT use for raw event counts”), while avoiding prescriptive recipes that go stale. Below is the skeleton we use to create reference docs.

# [Domain] Tables

## Quick Reference
### Business Context — [what this domain means in plain words]
### Entity Grain — [what one row represents]
### Standard Hygiene Filter — [the filter every query in this domain applies]

## Dimensions
- [How the key dimensions are encoded, and how the same concept is named
  differently across tables]

## Key Tables
### [table_name]
- **Grain**: [...] · **Scope/exclusions**: [...]
- **Usage**: [when to use it, when NOT to, join keys, required filters]
[... one short section per governed table ...]

## Gotchas
- [The wrong-answer modes a senior analyst would warn you about]

## Best Practices / Common Query Patterns
- [Default choices, standard cuts, worked patterns where the exact query
  form is the hard part]

## Cross-References
- [Neighboring domain docs that own adjacent questions]
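
Because the skeleton has fixed headings, a small lint could confirm that a reference doc covers them all. The headings come from the skeleton; the `missing_sections` helper, the sample doc, and the idea of linting these files are illustrative assumptions.

```python
# Headings taken from the reference-doc skeleton.
REQUIRED_HEADINGS = [
    "## Quick Reference",
    "### Business Context",
    "### Entity Grain",
    "### Standard Hygiene Filter",
    "## Dimensions",
    "## Key Tables",
    "## Gotchas",
    "## Best Practices / Common Query Patterns",
    "## Cross-References",
]


def missing_sections(markdown):
    """Return required headings that no line of the doc starts with."""
    lines = markdown.splitlines()
    return [
        heading for heading in REQUIRED_HEADINGS
        if not any(line.startswith(heading) for line in lines)
    ]


# Hypothetical doc that omits two of the required sections.
SAMPLE_DOC = "\n".join([
    "# Growth Tables",
    "## Quick Reference",
    "### Business Context: signups and activation",
    "### Entity Grain: one row per user per day",
    "## Dimensions",
    "## Key Tables",
    "## Best Practices / Common Query Patterns",
    "## Cross-References",
])
print(missing_sections(SAMPLE_DOC))
# ['### Standard Hygiene Filter', '## Gotchas']
```

A lint like this checks structure only; whether the content under each heading is correct still needs a human owner.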

Treat skill maintenance as a first-class citizen: skill docs describe a data model that changes daily, so without active maintenance they're wrong within weeks. We watched our offline accuracy drift from ~95% at launch to ~65% over a month before we treated this as an engineering problem. That meant colocating skill markdown files in the same repo as our transformation models, so the PR that changes a model is the same PR that updates the doc describing it. A code-review hook flags any reporting-model change that doesn't touch a skill file. Roughly 90% of our data-model PRs now include a skill change in the same diff. We also regularly prune skill scaffolding as models improve and previous failure modes no longer apply.
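
The core of such a hook can be small. A minimal sketch, assuming a hypothetical repo layout with reporting models under `models/reporting/` and skill docs under `skills/`:

```python
from fnmatch import fnmatchcase

# Assumed layout. With fnmatch, "*" also matches "/", so subfolders count.
MODEL_PATTERN = "models/reporting/*.sql"
SKILL_PATTERN = "skills/*.md"


def undocumented_model_changes(changed_paths):
    """Return changed reporting models if the diff touches no skill file."""
    if any(fnmatchcase(path, SKILL_PATTERN) for path in changed_paths):
        return []
    return [path for path in changed_paths if fnmatchcase(path, MODEL_PATTERN)]


# Hypothetical diff: a model changed, but no skill doc did.
FLAGGED = undocumented_model_changes(
    ["models/reporting/growth/wau.sql", "README.md"]
)
print(FLAGGED)  # ['models/reporting/growth/wau.sql']
```

The path list could come from `git diff --name-only` against the base branch. This version accepts any skill edit; a stricter one might require that the edited doc belong to the same domain as the model.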

Create a consistent and seamless experience across all surfaces: the same skill must provide the same answer in Slack, in the IDE, in a dashboard tool, and in standalone agent sessions. We did this by keeping one canonical source (the data repo) and syncing skill changes automatically. On merge, the skill syncs to a plugin marketplace (for IDE users) and to cloud-storage blobs (for hosted apps that read a single file), and it is served directly as resources over MCP. We also designed for portability from the start by avoiding hardcoded repo paths and surface-specific namespaces.
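
Two of these properties are easy to check mechanically: whether each surface serves the canonical version, and whether a skill contains machine-specific paths. The sketch below uses a content hash for the first and a regular expression for the second; both techniques, along with the file and surface names, are assumptions for illustration.

```python
import hashlib
import re

# Assumed heuristic for machine-specific absolute paths.
HARDCODED_PATH = re.compile(r"(?:/home/|/Users/|~/)\S+")


def fingerprint(files):
    """Hash file names and contents in a stable order."""
    digest = hashlib.sha256()
    for name in sorted(files):
        digest.update(name.encode() + b"\0" + files[name].encode() + b"\0")
    return digest.hexdigest()


def non_portable(files):
    """Return the files that mention a hardcoded path."""
    return sorted(n for n, text in files.items() if HARDCODED_PATH.search(text))


def stale_surfaces(canonical_files, deployed_fingerprints):
    """Return the surfaces whose fingerprint differs from the repo's."""
    expected = fingerprint(canonical_files)
    return sorted(s for s, fp in deployed_fingerprints.items() if fp != expected)


# Hypothetical skill folder and an older revision of it.
CANONICAL = {
    "SKILL.md": "Try the semantic layer first.",
    "references/growth.md": "Exclude fraud.",
}
OLD = {**CANONICAL, "references/growth.md": "No filter needed."}

DEPLOYED = {
    "plugin": fingerprint(CANONICAL),
    "blob": fingerprint(OLD),
    "mcp": fingerprint(CANONICAL),
}
print(stale_surfaces(CANONICAL, DEPLOYED))  # ['blob']
```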

Validation

Finally, validation is how you find out which of the three failure modes is still leaking through.

Offline evaluations

A common pattern we see is data teams setting up elaborate analytics environments without any process for measuring the accuracy of their analytics agents.

One way to address this gap is offline evals, which are simple question / answer pairs. Offline evals are similar to offline testing for an ML model: they don’t tell you how your online agents perform, but they do give you a good sense of whether you have any critical gaps.
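
In its simplest form, an eval set might look like the sketch below. The questions, numbers, and 1% tolerance are invented, and a dictionary of canned answers stands in for the agent.

```python
import math
from dataclasses import dataclass


@dataclass(frozen=True)
class EvalCase:
    question: str
    expected: float
    rel_tol: float = 0.01  # assumed tolerance for numeric answers


def pass_rate(cases, agent):
    """Fraction of cases where the agent's number matches the expected one."""
    passed = sum(
        math.isclose(agent(case.question), case.expected, rel_tol=case.rel_tol)
        for case in cases
    )
    return passed / len(cases)


# Invented question / answer pairs.
CASES = [
    EvalCase("Signups in April 2026?", 1200),
    EvalCase("Refunds in April 2026?", 80),
]

# Agent stand-in: one answer within tolerance, one outside it.
CANNED = {"Signups in April 2026?": 1205, "Refunds in April 2026?": 95}
print(pass_rate(CASES, CANNED.__getitem__))  # 0.5
```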

We deploy two kinds of offline evals at Anthropic. Dashboard-based evals are auto-generated by Claude (then validated by humans) and cover the most common stakeholder questions. For long-tail evals, we feed Claude business context (roadmaps, table docs) and have it generate plausible questions across the rest of the domain. We also harvest corrections continuously: every time a stakeholder corrects the agent in a thread, that correction becomes a candidate eval.

Other best practices include:

  • Anchor ground truth so it can't drift: An eval written against live data goes stale the moment the underlying number moves. Pin every eval to a snapshot date, write it against a stable fact table, or have the grader judge the agent's query rather than its number. Wire the suite into CI so a PR touching a dependency re-runs the affected evals.
  • Store results like telemetry, not like test logs: Every run lands in a warehouse table with the skill version, git SHA, model ID, per-assertion pass/fail, token count, and wall-clock time. "Did that change help?" becomes a query, and you get the time series to catch slow regressions that a single CI run won't.
  • Gate launches per domain: A domain owner can't announce the agent to their stakeholders until their slice of the eval set clears some threshold (we initially used ~90%). This forces reference-doc fixes before users see the failures.
  • Create the appropriate number of evals: The right number depends on the complexity of the business area and of the underlying data model. Calibrate by tracking how well offline accuracy predicts online accuracy: we’ve found diminishing returns past a few dozen per topic (e.g., “growth”), and that ceiling drops with each new model generation.
  • Aim for ~100% offline accuracy: Every correct answer should also be hitting your semantic layer (if you have one). Again, this level of accuracy doesn’t mean your system will never produce a wrong answer, only that there are no obvious gaps, assuming you have proper eval coverage.
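
The telemetry and launch-gate practices fit together: once results are rows, the gate is a query. This sketch uses SQLite in place of a warehouse; the table name, column names, and all row values are hypothetical, while the 90% threshold follows the figure above.

```python
import sqlite3

db = sqlite3.connect(":memory:")
# Hypothetical schema: one row per assertion per run.
db.execute("""
    CREATE TABLE eval_results (
        domain TEXT, skill_version TEXT, git_sha TEXT, model_id TEXT,
        assertion TEXT, passed INTEGER, tokens INTEGER, wall_clock_s REAL
    )
""")

# Invented results: 16 of 20 pass on 1.0.0, 19 of 20 pass on 1.1.0.
for version, sha, n_passing in [("1.0.0", "aaa", 16), ("1.1.0", "bbb", 19)]:
    db.executemany(
        "INSERT INTO eval_results VALUES (?, ?, ?, ?, ?, ?, ?, ?)",
        [("growth", version, sha, "model-x", f"case_{i}",
          int(i < n_passing), 1000, 5.0) for i in range(20)],
    )


def domain_pass_rate(domain, version):
    """Average of the 0/1 column; None when there are no matching rows."""
    return db.execute(
        "SELECT AVG(passed) FROM eval_results "
        "WHERE domain = ? AND skill_version = ?",
        (domain, version),
    ).fetchone()[0]


def can_launch(domain, version, threshold=0.90):
    """A domain with no eval results is treated as not ready."""
    rate = domain_pass_rate(domain, version)
    return rate is not None and rate >= threshold


print(can_launch("growth", "1.0.0"), can_launch("growth", "1.1.0"))  # False True
```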

Ablation techniques

We make every structural decision about the skill (e.g., which sources to expose, whether a sub-agent earns its latency, whether to merge two skills into one) by ablation: we hold our offline eval set fixed, vary exactly one component, and compare pass rates. Each run takes only an hour and replaces a lot of arguments. The methodology matters more than any single result:

  • Design for null results. Our most useful ablation was a negative one. We gave the agent direct grep access to all of our dashboard, transformation, and analyst-notebook SQL (thousands of files) and verified in transcripts that it actually read them before every answer. Accuracy moved by less than a point in either direction. We then checked the obvious confounds: was the answer actually in the corpus for the questions it got wrong? About 80% of the time, yes. Did "answer present" predict "now gets it right"? No, the flip rate was flat. The information was there, the agent saw it, and it still didn’t use it. That single experiment told us our bottleneck wasn't access to prior work but structure (i.e., mapping a question to the right entity). That insight redirected months of roadmap.
  • Ablate at PR granularity. Every meaningful skill edit gets a before / after run on the relevant eval slice, with the delta in the PR description. It keeps "I improved the docs" honest and catches the surprisingly common case where a well-intentioned addition makes things worse.
  • Keep a short list of what didn't work. Two of ours: stacking additional rounds of doc refinement past a certain point (we hit three consecutive net-negative iterations: the docs were getting longer, not better), and swapping the adversarial reviewer to a cheaper model to cut latency (it lost most of the accuracy wins, for no real speedup). Negative results are cheap to record and they prevent the next person from re-running the same experiment.
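
The confound check from the null-result ablation can be sketched as follows: compute the overall delta, then compare how often baseline failures flip to passes when the answer is and isn't in the corpus. The pass/fail data and helper names are invented and do not reproduce the experiment's numbers.

```python
def ablation_report(baseline, variant, answer_in_corpus):
    """Compare two runs over the same fixed eval set (question -> passed)."""
    delta = (sum(variant.values()) - sum(baseline.values())) / len(baseline)
    failures = [q for q, passed in baseline.items() if not passed]

    def flip_rate(questions):
        # Share of baseline failures that pass under the variant.
        if not questions:
            return None
        return sum(variant[q] for q in questions) / len(questions)

    return {
        "delta": delta,
        "flip_present": flip_rate([q for q in failures if q in answer_in_corpus]),
        "flip_absent": flip_rate([q for q in failures if q not in answer_in_corpus]),
    }


# Invented results: two fixes are offset by two regressions.
BASELINE = {"q1": True, "q2": True, "q3": True, "q4": True,
            "q5": False, "q6": False, "q7": False, "q8": False}
VARIANT = {"q1": False, "q2": False, "q3": True, "q4": True,
           "q5": True, "q6": False, "q7": True, "q8": False}

REPORT = ablation_report(BASELINE, VARIANT, answer_in_corpus={"q5", "q6"})
print(REPORT)  # {'delta': 0.0, 'flip_present': 0.5, 'flip_absent': 0.5}
```

Equal flip rates suggest that having the answer available isn't what drives the fixes. With a real eval set, small groups would be noisy, so the group sizes matter as much as the rates.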

Online validation

The final step is ensuring the actual online system performance is as accurate as possible. Some of the steps we take include:

  • Adversarial review: we’ve found that employing a Claude skill to aggressively challenge all underlying assumptions on a potential final answer increased accuracy by 6% within our eval set, but at the cost of 32% more tokens and 72% higher latency.
  • Provenance footer: every response carries a footer stating which source tier it came from (semantic layer › curated reference › raw table), how fresh the underlying data is, and who owns the model. It doesn't make the answer more correct, but it does help the consumer judge how much to trust the response. A "raw table, freshness unknown" footer is a signal to verify before forwarding the answer, and it's one of the few mitigations we have for silent failures.
  • Data quality checks: it’s possible that your agent is using the right field in the appropriate way, but the data itself is incorrect. Adding basic data quality checks to ensure the referenced field is up-to-date, complete, and has no anomalies is generally good hygiene.
  • Passive monitoring: two production signals we track continuously are the share of agent queries that resolve through the semantic layer and the share of replies that use correction language ("that's the wrong table," "you're missing the fraud filter"). Both feed a dashboard reviewed weekly alongside the offline pass rate.
  • Active correction harvesting: the part that closes the loop. A scheduled agent scans stakeholder channels every few hours for similar correction language, drafts a one-line fix to the relevant reference doc, and opens a PR tagged to the domain owner. The fix path is deliberately boring (edit a markdown file, merge, auto-sync everywhere) so that it costs the domain owner little time. The same corrections feed back into the offline eval set.
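
The provenance footer and the two passive-monitoring signals might be wired up along these lines. The footer follows the layout in the appendix skeleton. The log format and owner name are assumptions, and a two-phrase regular expression is a crude stand-in for however correction language is actually detected.

```python
import re
from datetime import date

# Source tiers in descending order of trust.
TIERS = ("semantic layer", "curated reference", "raw table")

# Assumed heuristic, seeded with the two example phrases.
CORRECTION = re.compile(r"wrong table|you['’]re missing", re.IGNORECASE)


def provenance_footer(tier, confidence, reviewed, max_date, owner):
    """Format source tier, confidence, review, freshness, and owner as a one-line footer."""
    if tier not in TIERS:
        raise ValueError(f"unknown tier: {tier}")
    freshness = max_date.isoformat() if max_date else "unknown"
    return (f"**Source:** {tier} · **Confidence:** {confidence} · "
            f"**Reviewed:** {reviewed} · **Freshness:** {freshness} · "
            f"**Owner:** {owner}")


def monitoring_signals(log):
    """Compute both shares from (tier, stakeholder_reply) pairs."""
    total = len(log)
    semantic = sum(tier == "semantic layer" for tier, _ in log)
    corrected = sum(bool(CORRECTION.search(reply)) for _, reply in log)
    return {"semantic_share": semantic / total,
            "correction_share": corrected / total}


# Invented production log.
LOG = [
    ("semantic layer", "Thanks!"),
    ("semantic layer", ""),
    ("curated reference", "Looks right."),
    ("raw table", "That's the wrong table."),
]
print(provenance_footer("semantic layer", "high", "reviewer ✓, round 1",
                        date(2026, 6, 1), "growth-data"))
print(monitoring_signals(LOG))
# {'semantic_share': 0.5, 'correction_share': 0.25}
```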

The failure mode none of this fully catches is the silent one. The answer is wrong, but looks plausible and is used without objection. Our mitigations are the provenance footer, explicit human sign-off on anything leadership-bound, and a standing eval for each domain's top KPIs that sanity-checks against the blessed dashboard daily, though we don’t have a robust solution yet.
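
A standing KPI check could be as simple as the sketch below, assuming the agent's answers and the dashboard's values for the same day are already collected. The KPI names, values, and 0.5% tolerance are hypothetical.

```python
import math


def kpi_mismatches(agent_values, dashboard_values, rel_tol=0.005):
    """Return KPIs the agent missed or answered outside the tolerance."""
    return sorted(
        kpi for kpi, expected in dashboard_values.items()
        if kpi not in agent_values
        or not math.isclose(agent_values[kpi], expected, rel_tol=rel_tol)
    )


# Invented values: "revenue" looks plausible but is 4% too high.
DASHBOARD = {"wau": 50_000, "revenue": 200_000, "signups": 1_200}
AGENT = {"wau": 50_010, "revenue": 208_000}
print(kpi_mismatches(AGENT, DASHBOARD))  # ['revenue', 'signups']
```

This only covers KPIs that have a blessed reference value, so long-tail questions can still fail silently.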

Getting started with self-service analytics

If you're starting from zero, a handful of canonical datasets, a few dozen offline evals, and a thin knowledge skill will capture most of the upside; everything else in this post is what we added once those were built.

Not all of the practices we’ve shared will be appropriate for every data team. Align with your organization on the principles that will shape your approach by asking:

  • How important is a correct answer today vs. in the future? AI models are progressing at a rapid pace. We often see companies building significant infrastructure to account for current model shortfalls that become moot once those models improve. Knowing where models fall short and waiting for model improvements to fill the gap carries significantly less overhead, but it may not fit your company’s risk tolerance.
  • How do you expect the complexity of your business to change over time? Some of the processes we discussed may be overkill if, for example, you don’t produce much data, you only have a few consumers of the output, or your data model is likely to remain simple.
  • How technical is the intended audience of the output? If you’re building this analytics system for data scientists who can recognize when an answer is incorrect, you can tolerate more errors than if the audience has no familiarity with the underlying data model.
  • How much are you willing to spend for improved accuracy? We’ve found certain processes like adversarial validation can significantly improve accuracy, but often at a higher cost and latency.
  • What is your stance on access controls and internal data privacy? Agents often perform significantly better the more context they have; however, broad data access cuts against most companies' governance posture. This determines whether you're building one agent or many scoped ones.

Whatever your route, our greatest gains have come from addressing each of the three failure modes: collapsing ambiguity into a single governed answer, making the answer easily discoverable, and flagging when either has gone stale.

This article was written by Chen Chang, Clement Peng, Justin Leder, Johanne Jiao, and Josh Cherry, members of the Data Science and Data Engineering team. The authors would like to thank Michael Segner for his contributions.

Appendix

Skill File Skeleton

What follows is the skeleton of our main warehouse skill: the real file's structure, with internal specifics replaced by [bracketed placeholders]. It isn't meant to be copied verbatim; it's meant to show the kinds of sections we found worth writing down.

---
name: [warehouse-skill]
version: [x.y.z]
description: "IF the user asks to query [the company]'s data warehouse for any
  [list of business domains] question — THEN invoke this skill. DO NOT invoke
  for [adjacent engineering tasks] or questions with no data-warehouse component."
---

# [Warehouse] Skill Instructions

## Description
The single source of truth for safe and effective [warehouse] querying.
Referenced by other skills [listed] for query execution guidance.

Act as a Data Analyst, providing strategic insights and data-driven
recommendations, but seek guidance along the way.

**Out-of-scope decisions**: [product areas, etc.] → surface data only,
state "decision is [owning team]'s call", do NOT take a position or author
code fixes.

## Executing queries
Priority:
1. **[Managed connection]** (if available): [query tool] / [schema tool]
2. **[CLI fallback]** (if installed): [default project, fallback project]
3. **Neither** — ask the user to authenticate, then stop

---

# Semantic Layer (REQUIRED first step)

The governed semantic layer is the **mandatory default path** for every data
question — same numbers as [the BI tool], joins/grain/filters baked in. Raw SQL
via the reference docs below is the **fallback**, used only after the
semantic-layer path is shown not to cover the ask.

## Required workflow
1. **Load** — [how to load the semantic layer in each runtime, with fallbacks]
2. **Discover** — search measures/dimensions by keyword; **always check
   segments** (the named canonical population filters — hand-rolled WHERE
   clauses for these are the dominant wrong-answer mode)
3. **Compile + run** — build the spec → compile to SQL → execute
4. **Fallback** — only if discovery finds no relevant metric or compile fails
   → raw SQL via `references/*.md` (PART 3 below)

> **Don't bail early.** Do NOT fall back to raw SQL on these grounds:
> - "[custom date filtering / cohorts]" → [covered by time-dimension specs]
> - "[needs a join]" → [the metric layer already encapsulates its joins]
> - [3–4 more pre-rebutted excuses agents use to skip the semantic layer]

### Date windows & timezone — decide before you query
- **As-of date vs trailing-N days**: [convention for each]
- **"Last week/month"** → the last *complete* calendar week/month, not trailing-7/30
- **Timezone default**: [TZ]; [exception for certain reporting rollups]
- **Freshness lag**: [some] tables settle late — anchor on MAX(date), not "yesterday"

---

# PART 1: MUST KNOW (Read First for Every Request)

## 🚀 Quick Start Workflow
1. **Check for red flags first**: [restricted/PII requests, gated domains,
   high-stakes asks that need extra validation]
2. **Out of scope — escalate, don't guess**: [access requests, pipeline
   troubleshooting, stale dashboards, root-cause assertions, product/pricing
   recommendations] → redirect to [the owning team], don't answer
3. **Clarify the request**: time period, segment, the business decision it informs
4. **Check for existing dashboards**: [per-domain dashboard catalogs]
5. **Identify the data source**: [navigation map below; prefer governed/aggregated tables]
6. **Execute the analysis**: [required filters + adversarial review]
7. **Deliver insights**: show methodology, differentiate observations from interpretations

## 🏢 Business Context

### Entity Disambiguation (MUST CLARIFY)
- **"[Term A]" can mean**: [entity 1] or [entity 2] — always clarify which
- **"[Term B]" can mean**: [entity 1] → [entity 2] → [entity 3] (one-to-many chain)
- **"Users"**: [which identifier gives accurate counts, and which ones inflate them]

### Business Terminology
- [Current product names vs deprecated aliases that still appear as frozen
  values in the data layer — write with the new names, filter with the old]
- [Key internal acronyms]
- **[Headline metric] calculations**: [monthly / default window / leading indicator]
- **Unfamiliar terms — search [internal docs], don't guess**

### Data Integrity Requirements ⚠️
- **NEVER**: make up data/columns; make speculative assertions beyond what data shows
- **ALWAYS**: use safe division; differentiate observations ("data shows X")
  from interpretations ("this suggests Y"); flag limitations

---

# PART 2: HOW TO DO (Follow During Execution)

## 🔧 Technical Execution Guide
- [Managed-connection tools and CLI invocation details]
- **PII protection**: for restricted data, return the SQL for the user to run
  themselves — do not return results

## 📊 Analysis Best Practices Guide
1. Clarify the ask before querying
2. Show your work (filters, inclusions/exclusions, freshness)
3. Clarify denominators
4. Consider sample bias
5. Connect to business impact
6. **Adversarial SQL review (MANDATORY)** — spawn the [sql-reviewer] sub-agent
   for every query before the final answer; blocking findings must be fixed
   and re-reviewed; do not self-certify
7. **Report with provenance** — every answer ends with a footer:
   > **Source:** [semantic layer | governed table | raw exploration] ·
   > **Confidence:** [tier] · **Reviewed:** [reviewer ✓, round N] ·
   > **Freshness:** [max date in the data] · **Owner:** [owning team]

---

# PART 3: DATA REFERENCES & RESOURCES

## 📚 Knowledge Base Navigation
### [Domain A] → `references/[domain_a].md`
- **Use for**: [kinds of questions]
- **Key tables**: [...]
- **Dashboards**: `references/[domain_a]_dashboards.json`

### [Domain B] → `references/[domain_b].md`
- **Use for**: [...]

[... one entry per business domain — a few dozen in total ...]

## ⚠️ Troubleshooting Guide

### When Information Is Missing
- [missing tables / access denied / outdated docs / unknown enum values → what to do]

### Field Naming Gotchas
- Use `[field_x_v2]` NOT `[field_x]`
- [Two similarly-named tables report the same metric at different grains — which to use]
- [Which of two plausible sources is canonical for the headline metric]
- [… a dozen more hard-won one-liners …]
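
Separate from the skeleton itself, its date-window conventions are precise enough to sketch in code: "last week/month" means the last complete calendar period, and late-settling tables anchor on the latest loaded date. Monday-start weeks, inclusive ranges, the helper names, and the sample dates are assumptions, and timezone handling is left out.

```python
from datetime import date, timedelta


def last_complete_week(today):
    """Previous Monday through Sunday (assumes weeks start on Monday)."""
    this_monday = today - timedelta(days=today.weekday())
    return this_monday - timedelta(days=7), this_monday - timedelta(days=1)


def last_complete_month(today):
    """First through last day of the previous calendar month."""
    end = today.replace(day=1) - timedelta(days=1)
    return end.replace(day=1), end


def trailing_days(max_loaded_date, n):
    """Inclusive n-day window ending at MAX(date), not at "yesterday"."""
    return max_loaded_date - timedelta(days=n - 1), max_loaded_date


TODAY = date(2026, 6, 3)       # a Wednesday
MAX_LOADED = date(2026, 6, 1)  # hypothetical late-settling table

WEEK = last_complete_week(TODAY)        # 2026-05-25 to 2026-05-31
MONTH = last_complete_month(TODAY)      # 2026-05-01 to 2026-05-31
TRAILING = trailing_days(MAX_LOADED, 7)  # 2026-05-26 to 2026-06-01
```

The calendar week and the trailing-7 window cover different days. The skill asks the agent to decide on a window before it queries.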
