How Anthropic teams use Claude Code

Teams across Anthropic use Claude Code for everything from debugging production issues and navigating unfamiliar codebases to building custom automation tools. Here's how.

  • Product: Claude Code
  • Date: July 24, 2025
  • Reading time: 9 min

Agentic coding tools like Claude Code help developers accelerate workflows, automate repetitive tasks, and tackle complex programming projects. As the field evolves, we're learning about new applications every day from users, including our own employees.

To learn more, we sat down with employees across Anthropic and asked how they use Claude Code at work.

While many of their use cases were predictable (debugging, navigating codebases, managing workflows), others surprised us. Lawyers built phone tree systems. Marketers generated hundreds of ad variations in seconds. Data scientists created complex visualizations without knowing JavaScript.

The pattern became clear: agentic coding isn't just accelerating traditional development. It's dissolving the boundary between technical and non-technical work, turning anyone who can describe a problem into someone who can build a solution.

Here’s what we learned.

Codebase navigation and understanding

Teams across the company use Claude Code to help new hires and even long-time employees get up to speed on our codebases.

New data scientists on our Infrastructure team feed Claude Code their entire codebase to get productive quickly. Claude reads the codebase’s CLAUDE.md files, identifies which files are relevant, explains data pipeline dependencies, and shows which upstream sources feed into dashboards, replacing traditional data catalog tools.
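
To make the dashboard question concrete, here is a minimal sketch of what "which upstream sources feed this dashboard?" amounts to: a depth-first walk over a dependency graph. The table names, the dictionary format, and the `upstream_sources` helper are all hypothetical, and this illustrates the question rather than how Claude Code answers it.

```python
# Hypothetical pipeline: each node maps to the nodes it reads from.
READS_FROM = {
    "revenue_dashboard": ["daily_revenue"],
    "daily_revenue": ["clean_orders", "fx_rates"],
    "clean_orders": ["raw_orders"],
}


def upstream_sources(node, reads_from):
    """Return the root sources (nodes with no inputs) that feed `node`."""
    seen, stack, sources = {node}, [node], set()
    while stack:
        current = stack.pop()
        parents = reads_from.get(current, [])
        # A node with no inputs is a raw source, unless it is the start node.
        if not parents and current != node:
            sources.add(current)
        for parent in parents:
            if parent not in seen:  # Skip shared inputs and cycles.
                seen.add(parent)
                stack.append(parent)
    return sorted(sources)


print(upstream_sources("revenue_dashboard", READS_FROM))
# ['fx_rates', 'raw_orders']
```

The walk itself is the easy part; the work is recovering the graph from queries and job definitions spread across the codebase.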

Our Product Engineering team refers to Claude Code as their "first stop" for any programming task. They ask it to identify which files to examine for bug fixes, features, or analysis, eliminating the time-consuming process of manually gathering context before building new features.

Testing and code review

Agentic coding tools are particularly popular for their ability to automate two critical but tedious programming tasks: writing unit tests and reviewing code.

The Product Design team uses Claude Code to write comprehensive tests for new features. They've also automated pull request comments through GitHub Actions, with Claude handling formatting issues and test case refactoring.

The Security Engineering team transformed their workflow from "design doc → janky code → refactor → give up on tests" to asking Claude for pseudocode, guiding it through test-driven development, and checking in periodically. This results in more reliable, testable code.
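
As a small illustration of that ordering, the sketch below goes from pseudocode to tests to implementation. The task (redacting bearer tokens from log lines) and every function name are hypothetical, chosen only to show the sequence, not taken from the team's work.

```python
import re

# Step 1, pseudocode to agree on (hypothetical task):
#   for each "Bearer <token>" in a log line, replace the token with a marker


# Step 2, tests written first; they fail until the function exists.
def test_redacts_token():
    line = "Authorization: Bearer abc123"
    assert redact_bearer_tokens(line) == "Authorization: Bearer [REDACTED]"


def test_leaves_other_lines_alone():
    assert redact_bearer_tokens("GET /health 200") == "GET /health 200"


# Step 3, the smallest implementation that makes the tests pass.
def redact_bearer_tokens(line):
    """Replace the non-whitespace run after 'Bearer ' with a fixed marker."""
    return re.sub(r"(Bearer )\S+", r"\1[REDACTED]", line)


test_redacts_token()
test_leaves_other_lines_alone()
```

Agreeing on the tests first gives the periodic check-ins something concrete to review.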

Agentic coding can also translate tests into other programming languages. For instance, when the Inference team needs to test functionality in an unfamiliar language like Rust, they explain what they want to test and Claude writes the test logic in the codebase's language.

Debugging and troubleshooting

Production issues demand quick resolution, but reasoning about unfamiliar code under pressure often leads to delays. For many teams at the company, Claude Code accelerates diagnosis and fixes by analyzing stack traces, documentation, and system behavior in real time.

During incidents, the Security Engineering team feeds Claude Code stack traces and documentation to trace control flow through the codebase. Problems that typically take 10-15 minutes of manual scanning now resolve 3x as quickly.
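
One way to picture that input is a single text bundle that pairs the failing call path with the relevant docs. The sketch below assumes a Python service; the failing functions, the doc snippet, and the `incident_context` helper are hypothetical, not the team's tooling.

```python
import traceback


# Hypothetical failing code path.
def parse_port(text):
    return int(text)


def load_config(raw):
    return {"port": parse_port(raw["port"])}


def incident_context(exc, docs):
    """Hypothetical helper: combine the error, its call path, and docs."""
    frames = traceback.extract_tb(exc.__traceback__)  # Outermost frame first.
    call_path = " -> ".join(frame.name for frame in frames)
    return "\n".join([
        f"Error: {type(exc).__name__}: {exc}",
        f"Call path: {call_path}",
        f"Docs: {docs}",
    ])


try:
    load_config({"port": "http"})
except ValueError as exc:
    print(incident_context(exc, "port must be an integer"))
```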

With Claude Code, the Product Engineering team gained the confidence to tackle bugs in unfamiliar codebases. They ask Claude, "Can you fix this bug? This is the behavior I'm seeing," and review the proposed solution without relying on other engineering teams for help.

In one instance, when Kubernetes clusters stopped scheduling pods, the Data Infrastructure team used Claude Code to diagnose the issue. They fed it dashboard screenshots, and Claude guided them menu by menu through Google Cloud's UI until they found the cause: pod IP address exhaustion. Claude then provided the exact commands to create a new IP pool and add it to the cluster, saving them 20 minutes during a system outage.
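
A rough sketch of why a new pool helps: if each node reserves a fixed block of addresses from the pod range, the range caps how many nodes can join. The /24-per-node block, the CIDR ranges, and the helper names below are assumptions for illustration, not details from this incident.

```python
import ipaddress


def node_capacity(pod_cidr, per_node_prefix=24):
    """Count per-node blocks that fit in a pool (assumes a /24 per node)."""
    pool = ipaddress.ip_network(pod_cidr)
    if per_node_prefix < pool.prefixlen:
        return 0  # The pool is smaller than a single node's block.
    return 2 ** (per_node_prefix - pool.prefixlen)


def total_capacity(pools):
    """Sum capacity across pools, rejecting overlapping ranges."""
    networks = [ipaddress.ip_network(p) for p in pools]
    for i, first in enumerate(networks):
        for second in networks[i + 1:]:
            if first.overlaps(second):
                raise ValueError(f"{first} overlaps {second}")
    return sum(node_capacity(p) for p in pools)


# Hypothetical ranges: the original pool, then with a second pool added.
print(total_capacity(["10.4.0.0/20"]))                 # 16
print(total_capacity(["10.4.0.0/20", "10.8.0.0/18"]))  # 80
```

Under these assumptions, a seventeenth node has nowhere to draw pod addresses from until the second pool is attached.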

Prototyping and feature development

Building new features traditionally requires deep technical knowledge and significant time investment. Claude Code enables rapid prototyping and even full application development, letting teams validate ideas quickly regardless of their programming expertise.

Members of the Product Design team feed Figma design files to Claude Code, then set up autonomous loops in which it writes the code for the new feature, runs tests, and iterates continuously. They give Claude abstract problems, let it work autonomously, and review its solutions before making final refinements. In one case, they had Claude build Vim key bindings for Claude Code itself with minimal human review.
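
The shape of such a loop can be sketched in a few lines. Here `propose` and `run_tests` are hypothetical stand-ins for the model and the test suite, and the round limit is an assumption; this is not Claude Code's internal implementation.

```python
def autonomous_loop(propose, run_tests, max_rounds=5):
    """Write, test, and iterate until tests pass or rounds run out."""
    feedback = ""
    for round_number in range(1, max_rounds + 1):
        candidate = propose(feedback)            # Write code.
        passed, feedback = run_tests(candidate)  # Run tests.
        if passed:
            return candidate, round_number       # Ready for human review.
    return None, max_rounds                      # Hand back to a human.


# Hypothetical stand-in for the model: a buggy first draft, fixed on feedback.
def propose(feedback):
    if feedback:
        return lambda a, b: a + b
    return lambda a, b: a - b


# Hypothetical stand-in for the test suite.
def run_tests(add):
    got = add(2, 3)
    return got == 5, f"expected 5, got {got}"


solution, rounds = autonomous_loop(propose, run_tests)
print(rounds)  # 2
```

Feeding the failure message back in is what lets each round improve on the last, and the round limit keeps a stuck loop from running forever.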

The Product Design team also found an unexpected use for Claude Code: mapping out error states, logic flows, and system statuses to catch edge cases during design rather than in development. This improves the quality of their initial designs and saves them hours of debugging later on.
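
A minimal sketch of the idea, assuming a design can be written as a state machine: list every state and event, then look for combinations the design never addresses. The upload flow and all names below are hypothetical.

```python
from itertools import product

# Hypothetical upload flow.
STATES = ["idle", "uploading", "done", "failed"]
EVENTS = ["submit", "success", "error", "cancel"]
TRANSITIONS = {
    ("idle", "submit"): "uploading",
    ("uploading", "success"): "done",
    ("uploading", "error"): "failed",
    ("failed", "submit"): "uploading",
}


def unhandled(states, events, transitions):
    """Return every (state, event) pair with no designed outcome."""
    return [pair for pair in product(states, events) if pair not in transitions]


gaps = unhandled(STATES, EVENTS, TRANSITIONS)
print([event for state, event in gaps if state == "uploading"])
# ['submit', 'cancel']
```

Many gaps are impossible in practice, but some, like a double submit or a cancel mid-upload, are exactly the screens a design tends to miss.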

Despite not being fluent in TypeScript, data scientists use Claude Code to build entire React applications for visualizing reinforcement learning (RL) model performance. From a single prompt in a sandbox environment, Claude writes complete TypeScript visualizations from scratch, and the data scientists don't need to understand the code themselves. Because the task is simple, if the first prompt isn’t sufficient, they make slight tweaks and try again.

Documentation and knowledge management

Technical documentation often sits scattered across wikis, code comments, and team members' heads. Using the Model Context Protocol (MCP) and CLAUDE.md files, Claude Code consolidates this knowledge into accessible formats, making expertise available to everyone who needs it.

Inference team members without ML backgrounds depend on Claude to explain model-specific functions. What normally requires an hour of Google searching now takes 10-20 minutes—an 80% reduction in research time.

The Security Engineering team has Claude ingest multiple documentation sources to create Markdown runbooks and troubleshooting guides. These condensed documents become context for debugging real production issues, which is often more efficient than searching full knowledge bases.
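
To show the shape of such an output, here is a sketch that groups notes by symptom, merges exact duplicates, and cites where each step came from. The notes, source names, and `build_runbook` helper are hypothetical, and plain deduplication is swapped in for the summarizing Claude would do.

```python
# Hypothetical sources: each holds (symptom, step) notes.
SOURCES = {
    "wiki": [("Login fails", "Check certificate expiry")],
    "postmortem": [
        ("Login fails", "Check certificate expiry"),
        ("Login fails", "Compare server clocks"),
    ],
}


def build_runbook(title, sources):
    """Render notes as Markdown, one section per symptom."""
    sections = {}
    for source, notes in sources.items():
        for symptom, step in notes:
            # Identical steps collapse into one entry listing every source.
            sections.setdefault(symptom, {}).setdefault(step, []).append(source)
    lines = [f"# {title}"]
    for symptom, steps in sections.items():
        lines += ["", f"## {symptom}", ""]
        for number, (step, cited) in enumerate(steps.items(), start=1):
            lines.append(f"{number}. {step} ({', '.join(cited)})")
    return "\n".join(lines)


print(build_runbook("Auth runbook", SOURCES))
```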

Automation and workflow optimization

Agentic coding tools help teams build custom automation that would traditionally require dedicated developer resources or expensive software.

The Growth Marketing team built an agentic workflow that processes CSV files with hundreds of ads, identifies underperformers, and generates new variations within strict character limits. Using two specialized sub-agents, the system generates hundreds of new ads in minutes instead of hours.
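
A minimal sketch of that pipeline might look like the following. The CSV columns, the 1% click-through threshold, the 30- and 90-character limits, and the split into a headline agent and a description agent are all assumptions, and the two agents are stubbed with plain functions.

```python
import csv
import io

HEADLINE_LIMIT, DESCRIPTION_LIMIT = 30, 90  # Assumed character limits.

# Hypothetical export with made-up rows.
SAMPLE = """ad_id,headline,description,impressions,clicks
a1,Fast shipping,Order today,1000,40
a2,Buy stuff,We sell things,1000,5
"""


def underperformers(csv_text, min_ctr=0.01):
    """Return served ads whose click-through rate is below the threshold."""
    return [
        row for row in csv.DictReader(io.StringIO(csv_text))
        if int(row["impressions"]) > 0
        and int(row["clicks"]) / int(row["impressions"]) < min_ctr
    ]


# Hypothetical stubs standing in for the two sub-agents.
def headline_agent(ad):
    base = ad["headline"]
    return [f"{base} for less", f"{base} with free returns on every order"]


def description_agent(ad):
    return [f"{ad['description']}. Shop now."]


def new_variations(csv_text):
    """Generate copy for weak ads, dropping anything over the limits."""
    return {
        ad["ad_id"]: {
            "headlines": [h for h in headline_agent(ad)
                          if len(h) <= HEADLINE_LIMIT],
            "descriptions": [d for d in description_agent(ad)
                             if len(d) <= DESCRIPTION_LIMIT],
        }
        for ad in underperformers(csv_text)
    }


print(new_variations(SAMPLE))
```

Checking lengths in code rather than trusting the generator is one way to keep the limits strict: the over-long headline for the weak ad is simply dropped.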

They also developed a Figma plugin that identifies frames and programmatically generates up to 100 ad variations by swapping headlines and descriptions, reducing hours of copy-pasting to half a second per batch of ads.
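
The swapping step could be as simple as a capped Cartesian product of headlines and descriptions. This sketch assumes that approach, leaves out the Figma side entirely, and uses a hypothetical `ad_variations` helper with placeholder copy.

```python
from itertools import islice, product


def ad_variations(headlines, descriptions, limit=100):
    """Pair each headline with each description, stopping at `limit`."""
    pairs = islice(product(headlines, descriptions), limit)
    return [{"headline": h, "description": d} for h, d in pairs]


# Placeholder copy: 12 x 10 = 120 possible pairs, capped at 100.
headlines = [f"Headline {i}" for i in range(1, 13)]
descriptions = [f"Description {i}" for i in range(1, 11)]
print(len(ad_variations(headlines, descriptions)))  # 100
```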

In one of the more unusual use cases, the Legal team created prototype "phone tree" systems to help team members connect with the right lawyer at Anthropic, showing how departments can build custom tools without traditional development resources.
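
At its core, a phone tree is a decision tree, and a minimal sketch fits in a nested dictionary. The questions, contacts, and fallback below are hypothetical and do not reflect the Legal team's prototype.

```python
# Hypothetical tree: inner nodes ask a question, leaves name a contact.
TREE = {
    "question": "What do you need help with?",
    "options": {
        "contract": {
            "question": "Who is the other party?",
            "options": {
                "vendor": "procurement counsel",
                "customer": "commercial counsel",
            },
        },
        "privacy": "privacy counsel",
    },
}
FALLBACK = "general legal inbox"  # Assumed catch-all contact.


def route(tree, answers):
    """Follow answers down the tree; fall back if no leaf is reached."""
    node = tree
    for answer in answers:
        if isinstance(node, str):
            break  # Already at a contact; ignore extra answers.
        node = node["options"].get(answer, FALLBACK)
    return node if isinstance(node, str) else FALLBACK


print(route(TREE, ["contract", "vendor"]))  # procurement counsel
```

Keeping the tree as data means someone can update the routing without touching the logic.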

Unlocking new possibilities with Claude Code

These stories reveal a pattern: Claude Code works best when you focus on the human workflows that it can augment. The most successful teams treat Claude Code as a thought partner rather than a code generator.

They explore possibilities, prototype rapidly, and share discoveries across technical and non-technical users. This collaborative approach between humans and AI creates opportunities we're only beginning to understand.
