How Anthropic's cybersecurity team built a threat detection platform with Claude Code

Jackie Bow, technical lead for Anthropic's Detection Platform Engineering team, shares how her team uses Claude Code to build tools that automate alert triage, accelerate investigations, and transform how security analysts work.

For her entire career, Jackie Bow imagined tools that could tap into the context that actually matters, without a human having to comb through the data by hand. That meant not just logs and alerts, but the Slack conversations, internal docs, and institutional knowledge that tell you whether something is a real threat or just noise.

When she joined Anthropic, she finally got the chance to build them, with Claude as her collaborator. Bow leads Anthropic's Detection Platform Engineering team, which focuses on defensive cybersecurity: detecting threats and responding to potential breaches rather than probing for vulnerabilities. The work involves monitoring systems for suspicious activity, triaging security alerts, and investigating anomalies before they become incidents.

For a company building increasingly capable AI models, this work is foundational. Anthropic's Responsible Scaling Policy ties product releases directly to security commitments, so Bow's team helps determine what the company can safely ship.

"I feel like it's the golden age of the security engineer," says Bow. "I can finally build the tools I always wished I had."

The problem: Drowning in data and alerts

Security leaders know the pattern all too well.

An alert fires. An analyst opens their terminal and begins the familiar ritual of jumping between five or six different tools, each requiring its own query language and mental model. They have to stay fluent in every platform while constantly switching between them.

Each investigation becomes an exercise in data archaeology, piecing together fragments scattered across disconnected systems. For most teams, simple investigations consume hours, and complex ones can stretch across days.

"There's only so many alerts a human can look at in a day before they start to drop off in how detailed they're going into it," Bow explains.

Her team decided to do something about it. They asked themselves: what's draining our energy? What feels repetitive? What prevents us from doing impactful work?

The answers were clear. Alert triage could eat up hours before analysts knew whether a threat was real. Manual correlation across disconnected systems slowed everything down. And the constant context-switching between query languages and interfaces created cognitive overhead that compounded throughout the day.

As the company grows, so does the attack surface, and so do the demands on the security team.

"We can't scale to meet the needs of Anthropic without augmenting with something like Claude," Bow says.

The solution: Claude Looks Up Evidence (CLUE)

Over several months, Bow's team built CLUE, a detection and response platform that reimagines how security teams investigate threats. Rather than adding another dashboard to the stack, CLUE provides a natural language interface powered by Claude that connects directly to Anthropic's internal systems via tool use.

Building CLUE with Claude Code compressed the usual software development timeline enough that the team could build the system alongside their day-to-day work. They had a proof of concept running in a day. Design documentation, development steps, and implementation were finished within a week.

"So much of what we built was us talking to Claude Code," Bow recalls. "It was both a design partner and collaborator."

The moment that shifted her perception came when she asked Claude Code to add a button to the CLUE interface. She expected the familiar slog of JavaScript frameworks and CSS debugging. Claude Code implemented the feature immediately, and did it better than she would have.

"That was when I realized I'm not bound by my own technical limitations anymore. I can build whatever I can think of," she says.

CLUE Triage

When alerts flow in, CLUE Triage takes the first pass before a human analyst ever sees them. Claude uses tools to enrich each alert with context from across Anthropic's systems, including Slack messages, internal documentation, code repositories, and data warehouses. It then assigns a disposition (false positive, true positive, malicious, or expected behavior) and a confidence score, so analysts know where to focus their attention.
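As a rough sketch of that flow, the snippet below enriches each alert, assigns one of the four dispositions with a confidence score, and builds a review queue. Only the disposition names come from CLUE. The class and function names, the 0.8 threshold, the queue ordering, and the sample data are assumptions, and a keyword rule stands in for Claude's judgment.

```python
from dataclasses import dataclass, field
from enum import Enum


class Disposition(Enum):
    FALSE_POSITIVE = "false positive"
    TRUE_POSITIVE = "true positive"
    MALICIOUS = "malicious"
    EXPECTED = "expected behavior"


@dataclass
class Alert:  # hypothetical shape
    alert_id: str
    user: str
    context: dict = field(default_factory=dict)


@dataclass
class Verdict:  # hypothetical shape
    alert_id: str
    disposition: Disposition
    confidence: float


def triage(alerts, sources, classify):
    """Enrich every alert from every source, then classify it."""
    verdicts = []
    for alert in alerts:
        for name, lookup in sources.items():
            alert.context[name] = lookup(alert.user)
        disposition, confidence = classify(alert)
        verdicts.append(Verdict(alert.alert_id, disposition, confidence))
    return verdicts


def review_queue(verdicts, threshold=0.8):  # threshold is an assumption
    """Keep likely threats plus benign calls made with low confidence."""
    benign = {Disposition.FALSE_POSITIVE, Disposition.EXPECTED}
    flagged = [v for v in verdicts
               if v.disposition not in benign or v.confidence < threshold]
    # Threats first, highest confidence first within each group.
    return sorted(flagged, key=lambda v: (v.disposition in benign, -v.confidence))


def stub_classify(alert):
    """Hypothetical stand-in for the model's judgment."""
    if "maintenance" in alert.context["slack"]:
        return Disposition.EXPECTED, 0.9
    return Disposition.TRUE_POSITIVE, 0.6


SLACK = {"alice": "planned maintenance tonight"}  # made-up sample data
verdicts = triage(
    [Alert("a1", "alice"), Alert("a2", "bob")],
    {"slack": lambda user: SLACK.get(user, "")},
    stub_classify,
)
queue = review_queue(verdicts)
print([v.alert_id for v in queue])  # ['a2']
```

Keeping low-confidence benign verdicts in the queue is a deliberate choice in this sketch: an uncertain "expected behavior" call still deserves a human look.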

This enrichment step solves a problem any security analyst recognizes: alerts arrive as isolated signals. A failed login attempt. An unusual API call. A configuration change. Without context, these events are just noise. With context (who the user is, what they were working on, whether the activity matches their team's patterns), clear signals emerge.
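A toy example shows how much context changes the answer. It swaps in a simple z-score against a team's daily history, which is an assumption for illustration and not how CLUE reasons. The function name, the cutoff of 3, and the counts are all hypothetical.

```python
from statistics import mean, stdev


def assess(count, team_history, planned_work, z_cutoff=3.0):
    """Judge one day's event count against context (hypothetical rule)."""
    if planned_work:  # e.g. a maintenance window discussed ahead of time
        return "expected"
    spread = stdev(team_history) or 1.0  # avoid dividing by zero on flat history
    z = (count - mean(team_history)) / spread
    return "investigate" if z > z_cutoff else "within baseline"


# Made-up daily counts of configuration changes for two teams.
infra_history = [10, 14, 9, 13, 11]
finance_history = [0, 1, 0, 0, 1]

print(assess(12, infra_history, planned_work=False))    # within baseline
print(assess(12, finance_history, planned_work=False))  # investigate
print(assess(12, finance_history, planned_work=True))   # expected
```

The raw event is identical in all three calls: 12 configuration changes. Only the internal context differs.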

"That internal context is the missing piece that really helps alerts be contextualized for your environment," Bow explains.

CLUE Investigate

With CLUE, security analysts can now query all security-critical logs using natural language. Ask "What are all the failed logins for this system over the past day?" and Claude writes and executes the necessary SQL queries.
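To make that concrete, here is one query the failed-logins question could translate to, run against an in-memory SQLite database. The `auth_logs` table, its columns, the `vpn` system, and the rows are assumptions; CLUE's actual schemas and SQL dialect may look quite different.

```python
import sqlite3

conn = sqlite3.connect(":memory:")
# Hypothetical schema and made-up rows.
conn.execute(
    "CREATE TABLE auth_logs (ts TEXT, system TEXT, username TEXT, outcome TEXT)"
)
conn.executemany(
    "INSERT INTO auth_logs VALUES (?, ?, ?, ?)",
    [
        ("2025-01-02 09:00:00", "vpn", "alice", "failure"),
        ("2025-01-02 09:01:00", "vpn", "alice", "failure"),
        ("2025-01-02 09:02:00", "vpn", "alice", "success"),
        ("2025-01-01 20:00:00", "vpn", "bob", "failure"),
        ("2024-12-30 08:00:00", "vpn", "carol", "failure"),  # too old
        ("2025-01-02 10:00:00", "wiki", "dave", "failure"),  # other system
    ],
)
conn.commit()
conn.execute("PRAGMA query_only = ON")  # block writes from generated SQL

# "What are all the failed logins for this system over the past day?"
FAILED_LOGINS = """
    SELECT ts, username
    FROM auth_logs
    WHERE system = :system
      AND outcome = 'failure'
      AND ts BETWEEN datetime(:now, '-1 day') AND :now
    ORDER BY ts
"""
rows = conn.execute(
    FAILED_LOGINS, {"system": "vpn", "now": "2025-01-02 12:00:00"}
).fetchall()
for ts, username in rows:
    print(ts, username)
```

Making the connection read-only is a sensible precaution whenever a model writes the SQL, since an investigation should never modify the evidence.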

"Claude is much better at writing precise queries than humans are," Bow says. The tool runs an agentic loop: an orchestrator issues commands to sub-agents that execute queries in parallel, gather findings, and synthesize results into coherent investigation summaries. Correlation work that would take hours by hand now finishes in three to four minutes.

The numbers bear this out. Across investigations, CLUE averages 25 tool calls and nearly 11 queries per session, far more than an analyst could reasonably execute manually, and with higher precision. Each of those tool calls would otherwise mean opening a separate console or switching to a different interface.
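The orchestrator pattern behind those sessions can be sketched with `asyncio`: plan a round of questions, fan them out to sub-agents concurrently, fold the findings back in, and repeat until nothing is left to ask. The function names, the round limit, and the canned answers are assumptions, and `plan` is a hard-coded stand-in for the model.

```python
import asyncio

# Made-up answers standing in for real log queries.
FAKE_RESULTS = {
    "failed logins": "3 failures from a new IP",
    "config changes": "none",
    "ip history": "IP belongs to the office VPN range",
}


async def sub_agent(question):
    """Hypothetical sub-agent: runs one query and reports back."""
    await asyncio.sleep(0.01)  # simulated query latency
    return FAKE_RESULTS[question]


def plan(findings):
    """Hypothetical planner: picks next questions from findings so far."""
    if not findings:
        return ["failed logins", "config changes"]
    if "new IP" in findings["failed logins"] and "ip history" not in findings:
        return ["ip history"]
    return []


async def investigate(max_rounds=5):  # round limit is an assumption
    findings = {}
    for _ in range(max_rounds):
        questions = plan(findings)
        if not questions:
            break
        # Sub-agents run concurrently; gather preserves input order.
        answers = await asyncio.gather(*(sub_agent(q) for q in questions))
        findings.update(zip(questions, answers))
    return findings


findings = asyncio.run(investigate())
summary = "; ".join(f"{q}: {a}" for q, a in findings.items())
print(summary)
```

The second round is what makes the loop agentic: the IP lookup only happens because the first round surfaced a new address.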

The real differentiator, however, is internal context. CLUE connects directly to Anthropic's systems via tools, giving Claude institutional knowledge that external security platforms could never reach. When an alert fires, Claude can check Slack to see if the team discussed planned maintenance. It can query the data warehouse to establish baseline behavior. It can examine code repositories to understand what a service actually does.
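For a sense of the plumbing, this minimal sketch describes three such tools in the `name` / `description` / `input_schema` shape Claude's tool use expects, then answers a `tool_use` block with a `tool_result`. The tool names, handlers, and responses are hypothetical, and no API call is made.

```python
def make_tool(name, description):
    """Build a tool definition that takes a single string argument."""
    return {
        "name": name,
        "description": description,
        "input_schema": {
            "type": "object",
            "properties": {"query": {"type": "string"}},
            "required": ["query"],
        },
    }


# Hypothetical tool names and descriptions.
TOOLS = [
    make_tool("search_slack", "Find recent discussion of a service or user."),
    make_tool("query_warehouse", "Summarize baseline behavior for a service."),
    make_tool("read_repo", "Describe what a service does from its code."),
]

# Made-up handlers standing in for real integrations.
HANDLERS = {
    "search_slack": lambda q: f"maintenance on {q} planned for tonight",
    "query_warehouse": lambda q: f"{q} usually sees 2 restarts per week",
    "read_repo": lambda q: f"{q} issues internal invoices",
}


def handle(block):
    """Run the tool a tool_use block requests and wrap the output."""
    output = HANDLERS[block["name"]](block["input"]["query"])
    return {"type": "tool_result", "tool_use_id": block["id"], "content": output}


# A request written by hand here; normally the model would produce it.
request = {
    "type": "tool_use",
    "id": "call_1",
    "name": "search_slack",
    "input": {"query": "billing-api"},
}
result = handle(request)
print(result["content"])  # maintenance on billing-api planned for tonight
```

The descriptions carry real weight, because the model relies on them to decide which source to consult.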

Data governance review

The team demonstrated CLUE's capabilities with a common data governance scenario: checking whether three contractors had accessed any documents they shouldn't have over the past two months.

According to Bow, this type of investigation would typically take at least half a day of manual work, including querying access logs, cross-referencing permissions, and reviewing document classifications. With CLUE, Claude reads the request, formulates a plan, and generates the detailed queries itself, sparing the analyst the technical complexity. The investigation is over in minutes and produces a summary and recommendations, with full transparency into every query run.
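One way to picture the core of that review is a single join across access logs, permissions, and classifications, with each query recorded for audit. The tables, usernames, dates, and the rule that public documents need no grant are all assumptions made for this sketch.

```python
import sqlite3

conn = sqlite3.connect(":memory:")
# Hypothetical schema and made-up rows.
conn.executescript("""
    CREATE TABLE documents (doc_id TEXT, classification TEXT);
    CREATE TABLE grants (username TEXT, doc_id TEXT);
    CREATE TABLE access_log (day TEXT, username TEXT, doc_id TEXT);
    INSERT INTO documents VALUES
        ('d1', 'public'), ('d2', 'confidential'), ('d3', 'restricted');
    INSERT INTO grants VALUES ('contractor1', 'd2');
    INSERT INTO access_log VALUES
        ('2025-02-10', 'contractor1', 'd2'),  -- has a grant
        ('2025-02-11', 'contractor2', 'd1'),  -- public document
        ('2025-02-12', 'contractor3', 'd3'),  -- no grant
        ('2024-11-05', 'contractor2', 'd3'),  -- outside the window
        ('2025-02-13', 'employee1', 'd3');    -- not under review
""")

audit_trail = []


def run(sql, params):
    """Execute a query and record it so reviewers can replay it."""
    audit_trail.append((sql, params))
    return conn.execute(sql, params).fetchall()


violations = run(
    """
    SELECT a.username, a.doc_id, d.classification, a.day
    FROM access_log AS a
    JOIN documents AS d ON d.doc_id = a.doc_id
    LEFT JOIN grants AS g
      ON g.username = a.username AND g.doc_id = a.doc_id
    WHERE a.username IN (?, ?, ?)
      AND a.day >= date(?, '-2 months')
      AND d.classification != 'public'  -- assumption: public needs no grant
      AND g.doc_id IS NULL              -- no matching grant found
    """,
    ("contractor1", "contractor2", "contractor3", "2025-03-01"),
)
print(violations)  # [('contractor3', 'd3', 'restricted', '2025-02-12')]
```

This version compares against current grants only. A real review would need the permissions in effect at the time of each access.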

Measuring the impact

When the team set out to build CLUE, they wanted to understand not just whether it felt faster, but whether they could quantify the results.

Fewer false positives: Before CLUE Triage, roughly one in three alerts turned out to be false positives. That rate has dropped to 7%, meaning analysts spend their time on signals that matter.*

Broader coverage: Perhaps more important than speed is what the team can now examine. Before CLUE, lower-confidence signals went unexamined because there simply wasn't time. Now, CLUE Triage processes every incoming alert with enrichment, and batch processing handles thousands of signals that would have previously been noise in a dashboard.

Time savings at scale: Over 30 days of usage, CLUE automated roughly 12,000 queries and 27,000 tool calls, work that would have taken an estimated 1,870 hours (234 person-days) to complete manually. That translates to 5-10x time savings compared to manual triage.*

What they're still learning to measure: Accuracy is harder to quantify than speed. The team reviews CLUE's dispositions and tracks disagreements, but they're still building the feedback loops needed to understand how often Claude catches something analysts would have missed, and vice versa. The transcripts help: every investigation can be audited for exactly what Claude examined and how it reached its conclusions.
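Both sides of the measurement problem can be sketched in a few lines. The first half checks the published figures against each other, assuming an 8-hour workday and that the per-session averages apply to the same 30 days. The second half shows one simple way to track disagreements; the function name and review data are hypothetical.

```python
from collections import Counter

# Cross-checking the published numbers.
person_days = 1870 / 8                # assumes an 8-hour workday
sessions_by_tool_calls = 27_000 / 25  # assumes the averages cover the same period
sessions_by_queries = 12_000 / 11
print(round(person_days))  # 234
print(round(sessions_by_tool_calls), round(sessions_by_queries))  # 1080 1091


def disagreement_report(reviews):
    """Summarize (model, analyst) disposition pairs. Hypothetical helper."""
    mismatches = Counter(pair for pair in reviews if pair[0] != pair[1])
    agreement = 1 - sum(mismatches.values()) / len(reviews)
    return agreement, mismatches


# Made-up review data.
reviews = [
    ("false positive", "false positive"),
    ("true positive", "true positive"),
    ("malicious", "malicious"),
    ("true positive", "false positive"),   # model flagged, analyst did not
    ("expected behavior", "true positive"),  # analyst flagged, model did not
]
agreement, mismatches = disagreement_report(reviews)
print(f"{agreement:.0%}")  # 60%
```

The two session estimates land within about 1% of each other. Agreement, on the other hand, is not accuracy: a mismatch only says the two sides differ, and someone still has to establish who was right.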

Where we're headed: letting Claude investigate like Claude

There's a concept in AI research called "the bitter lesson": the observation that encoding human-specific reasoning into models consistently loses out to giving models general capabilities and letting them find their own approaches. Bow and her team have been thinking about what this means for detection and response.

"Early in CLUE's development, the team debated how much to constrain Claude's investigation paths," says Bow. "The SOAR-era instinct said: build playbooks, define every step, make the process deterministic. But we kept noticing something. When we gave Claude latitude to explore—access to tools and a goal, rather than a rigid sequence—it often took investigation paths we wouldn't have prescribed. Sometimes those paths surfaced context we'd have missed."

The key is giving Claude boundaries (what tools it can use, what data it can access) while leaving the strategy open. This insight shapes where they're taking CLUE next.
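Before turning to those plans, here is a minimal sketch of fixed boundaries with an open strategy. The harness enforces a tool allowlist and a step budget but never dictates the order of steps. All tool names, the budget, and the outputs are assumptions, and `stub_policy` is a scripted stand-in for the model's choices.

```python
# Boundary: only these hypothetical read-only tools can run.
ALLOWED_TOOLS = {
    "search_slack": lambda target: "no mention",
    "query_warehouse": lambda target: "volume is normal",
    "read_repo": lambda target: f"{target} rotates credentials nightly",
}


def investigate(goal, choose_next, max_steps=10):  # budget is an assumption
    """Enforce the boundaries; leave every choice to choose_next."""
    transcript = []
    for _ in range(max_steps):
        action = choose_next(goal, transcript)
        if action is None:  # the policy decided it has enough evidence
            break
        name, target = action
        tool = ALLOWED_TOOLS.get(name)
        result = tool(target) if tool else "denied: tool not allowed"
        transcript.append((name, result))
    return transcript


def stub_policy(goal, transcript):
    """Hypothetical stand-in for the model: reacts to earlier results."""
    tried = {name for name, _ in transcript}
    if not transcript:
        return "search_slack", goal
    if transcript[0][1] == "no mention" and "read_repo" not in tried:
        return "read_repo", goal
    if "disable_account" not in tried:
        return "disable_account", goal  # outside the boundary
    return None


transcript = investigate("token-service", stub_policy)
for name, result in transcript:
    print(name, "->", result)
```

A playbook would hard-code the sequence inside `investigate`. Here the path depends on what earlier steps returned, while the out-of-bounds request is refused and still recorded in the transcript.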

From reactive to proactive: Today, CLUE responds to alerts. An event fires, and Claude investigates. But the architecture supports something more ambitious: continuous exploration. Instead of waiting for detection rules to trigger, Claude agents could actively hunt for suspicious patterns, such as anomalies that don't match any rule the team has written, or behaviors that look normal individually but unusual in aggregate.

Learning from itself: The team stores every investigation transcript. That corpus is becoming a knowledge base Claude can query for patterns in how past investigations unfolded. Over time, CLUE develops organizational memory that no human analyst could maintain.

Embracing non-determinism: Traditional security tooling treats inconsistency as a bug. CLUE treats it as a feature. The same alert might get investigated differently on different days, and that's fine: sometimes the second path finds something the first missed. The team is experimenting with running multiple investigation strategies in parallel and comparing results.
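The parallel-strategy idea might look something like the sketch below: run several investigations of one alert at once, then compare verdicts and pull out evidence only one path found. The strategy names, their canned results, and the rule to escalate on any split verdict are assumptions.

```python
from collections import Counter
from concurrent.futures import ThreadPoolExecutor


# Hypothetical strategies returning (verdict, findings) with made-up values.
def identity_first(alert):
    return "expected behavior", {"user is on call"}


def network_first(alert):
    return "true positive", {"user is on call", "new source IP"}


def history_first(alert):
    return "expected behavior", {"user is on call", "similar past case"}


def compare(alert, strategies):
    """Run every strategy on the same alert and diff the outcomes."""
    with ThreadPoolExecutor() as pool:
        results = list(pool.map(lambda strategy: strategy(alert), strategies))
    verdicts = Counter(verdict for verdict, _ in results)
    seen = Counter(f for _, findings in results for f in findings)
    return {
        "verdicts": dict(verdicts),
        "escalate": len(verdicts) > 1,  # assumption: any split goes to a human
        "found_once": sorted(f for f, n in seen.items() if n == 1),
    }


report = compare("alert-1", [identity_first, network_first, history_first])
print(report["escalate"], report["found_once"])
# True ['new source IP', 'similar past case']
```

A majority vote would have closed this alert. Escalating on the split keeps the minority path's finding in front of an analyst.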

"The bitter lesson for security operations? We spent years building systems that encoded how humans investigate. The next generation of tools should give models the capability to investigate and let them find better approaches than we would have prescribed," Bow adds.

Check out our best practices for preparing your security program for AI-accelerated offense.

Get started with Claude Code today. Stay tuned for more stories in the "How Anthropic uses Claude" series.

*These results were generated using Claude Sonnet and Opus models.
