How Anthropic's legal team cut review times from days to hours with Claude

Mark Pike, Associate General Counsel, shares how our legal team uses Claude to build workflows that automate repetitive tasks like reviewing marketing content and redlining contracts—no coding required.

  • Product: Claude Enterprise
  • Date: December 8, 2025
  • Reading time: 10 min

There's a comically anachronistic vintage payphone on Mark Pike's desk at Anthropic. Tap a "legal challenge coin" against it—yes, really—and it rings. An AI bot answers, figures out what you need, and routes you to the right attorney.

Mark built it. He doesn't know how to code.

"I wouldn't say what I'm doing is learning to code," says Mark, a product lawyer at Anthropic. "I partner with Claude to tackle certain projects that involve coding, but I am not the one coding. I'm just very good at troubleshooting."

The problem: Drowning in tactical work

Before Claude, Mark's day looked like any other in-house lawyer's: responding to compliance documents and customer questionnaires, drafting and updating terms of service and privacy policies, and reviewing blog posts and email copy in the hours before a launch.

"Before Claude, I had a ton of tactical busy work," Mark says. "Things I would put off until the end of the day because I just knew it would take a lot of time, but not using the best parts of my brain."

The flow was always the same: get a ping on Slack or an email, pull up the Google Doc, read it, insert comments, tell the client what needs to change, then go through two or three more rounds of back-and-forth to get things to a good place.

Anthropic's legal team decided to do something about it. They gathered in a conference room and whiteboarded their pain points: What's draining our energy? What feels repetitive? What prevents us from doing impactful work?

The list was long. Marketing review turnaround that stretched for days. Contract redlining that ate up hours of manual comparison. Privacy impact assessments that followed similar patterns but required recreating formats from scratch. Even physical mail triage.

"The goal was to turn the legal team from 'the department of no' into cross-functional thought partners," Mark explains. "When legal teams get excited about AI, we stop being the blocker for wider adoption. Other teams see what we're doing and they realize they can do it too."

The solutions: Four workflows in action

Over several months of experimentation, the legal team turned some of its biggest pain points into repeatable workflows.

Marketing review workflow

The legal team's Marketing Material Self-Review Tool lets go-to-market employees review their own content before sharing it with Legal for a final pass.

The problem was familiar to any legal team supporting marketing: last-minute blog post reviews with tight turnarounds.

The solution Mark and his team built is a self-service review tool pinned in Slack. Marketers paste their content, and Claude analyzes it using a "skill" (a file containing the legal team's historical guidance and review framework). The tool identifies issues like publicity rights concerns, overstated claims, and statistical accuracy problems, flagging them as low, medium, or high risk. It suggests fixes before the marketer even submits a ticket.
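
Here is a minimal sketch of how such a self-review step could be wired up, assuming the model is asked to return structured findings. The prompt wording, the JSON fields, and the ask_model callable are illustrative assumptions, not the team's actual tool; a canned function stands in for the call to Claude.

```python
import json
from dataclasses import dataclass
from typing import Callable

RISK_ORDER = {"high": 0, "medium": 1, "low": 2}


@dataclass
class Finding:
    # Hypothetical schema for one flagged issue.
    issue: str
    risk: str
    fix: str


def self_review(draft: str, guidance: str, ask_model: Callable[[str], str]) -> list[Finding]:
    """Send the draft plus legal guidance to a model; return findings, riskiest first."""
    prompt = (
        f"Review guidance:\n{guidance}\n\nDraft:\n{draft}\n\n"
        'Reply with only a JSON list of {"issue", "risk", "fix"} objects; '
        "risk must be low, medium, or high."
    )
    findings = [Finding(**item) for item in json.loads(ask_model(prompt))]
    for finding in findings:
        if finding.risk not in RISK_ORDER:
            raise ValueError(f"unexpected risk level: {finding.risk}")
    return sorted(findings, key=lambda f: RISK_ORDER[f.risk])


def fake_model(prompt: str) -> str:
    # Stand-in for a real model call; returns a fixed, made-up reply.
    return json.dumps([
        {"issue": "Trademark lacks a symbol", "risk": "low", "fix": "Add the symbol"},
        {"issue": "Logo rights unclear", "risk": "high", "fix": "Confirm permission"},
    ])


findings = self_review("Draft blog post", "Check logos, claims, and statistics", fake_model)
for f in findings:
    print(f"[{f.risk}] {f.issue}: {f.fix}")
```

Sorting by risk puts the most serious item at the top of the marketer's list. In the team's actual tool, Claude and the skill make those calls.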

"It flags things like 'Hey, do you have rights to this logo? Is this statistic accurate? This trademark needs a symbol,'" Mark explains. "Once you've done that, submit a ticket in the legal queue."

When content does get submitted for formal review, it's triaged to the right lawyer with the issues already flagged. Since the team added this tool to its queues, turnaround has dropped from two or three days to 24 hours.
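
One simple way to picture that triage step is to route each ticket by its riskiest flag. The rule, the issue categories, and the queue names in this sketch are all assumptions for illustration.

```python
RISK_RANK = {"low": 0, "medium": 1, "high": 2}

# Hypothetical mapping from issue category to lawyer queue.
QUEUES = {"publicity rights": "ip-counsel", "statistical accuracy": "product-counsel"}
DEFAULT_QUEUE = "marketing-counsel"  # Hypothetical fallback queue.


def triage(flags: list[tuple[str, str]]) -> dict:
    """Pick a queue from (category, risk) flags and attach all flags to the ticket."""
    top = max(flags, key=lambda flag: RISK_RANK[flag[1]], default=None)
    if top is None:
        # A draft with no flags is still assigned to a lawyer.
        return {"queue": DEFAULT_QUEUE, "priority": "low", "flags": []}
    category, risk = top
    return {"queue": QUEUES.get(category, DEFAULT_QUEUE), "priority": risk, "flags": flags}


ticket = triage([("statistical accuracy", "medium"), ("publicity rights", "high")])
print(ticket["queue"], ticket["priority"])  # ip-counsel high
```

No path through the function skips a lawyer; the flags only decide who reads the draft and how urgently.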

"I still read the blog post. I'm still reviewing the work," Mark notes. "But this is helping us move with more speed."

Contract redlining tool

Comparing contract versions and suggesting fallback language is time-consuming work.

Claude now compares document versions in tools like Google Docs and Office 365, highlights changes, and recommends language from the commercial playbook. Team members figured out how to have Claude work inside Google Docs, commenting with suggested edits in real time. Someone reviewing a contract can ask directly in the document: "Hey Claude, do you think this language would meet our needs?" and get immediate feedback.
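
To make the compare-and-recommend pattern concrete, this rough sketch uses a plain clause-level diff and a keyword lookup in place of Claude's reading of the contract. The playbook entry and sample clauses are invented for illustration.

```python
from difflib import SequenceMatcher

# Hypothetical playbook: topic keyword -> pre-approved fallback language.
PLAYBOOK = {"liability": "Liability is capped at twice the fees paid."}


def redline(ours: list[str], theirs: list[str]) -> list[dict]:
    """List changed clauses, each with any matching playbook fallbacks."""
    changes = []
    matcher = SequenceMatcher(a=ours, b=theirs, autojunk=False)
    for op, i1, i2, j1, j2 in matcher.get_opcodes():
        if op == "equal":
            continue  # Unchanged clauses need no comment.
        old, new = " ".join(ours[i1:i2]), " ".join(theirs[j1:j2])
        text = f"{old} {new}".lower()
        fallbacks = [language for topic, language in PLAYBOOK.items() if topic in text]
        changes.append({"op": op, "old": old, "new": new, "fallbacks": fallbacks})
    return changes


ours = ["Term is one year.", "Liability is capped at fees paid.", "Notices go by email."]
theirs = ["Term is one year.", "Liability is unlimited.", "Notices go by email."]
changes = redline(ours, theirs)
print(changes[0]["op"], "->", changes[0]["new"])  # replace -> Liability is unlimited.
```

A diff like this only shows that text changed. Judging whether the new language meets the company's needs is the part left to Claude and the reviewing lawyer.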

"Contract redlining is the use case everybody expects from AI," Mark says. "And Claude's really good at it – it saves us hours of manual comparison."

Mark and his colleagues also write Skills (files of specialized instructions and best practices that Claude reads when a task calls for them) to further streamline the review of specific document types, from NDAs to third-party vendor agreements.

Outside business activity review

The legal team's Outside Business Activity Request Form expedites conflict-of-interest reviews for Anthropic employees.

At Anthropic, if an employee wants to consult or join a nonprofit board, they fill out a form to clear conflicts. Employment lawyers were spending significant time on routine conflict-of-interest form reviews.

In the Claude-powered workflow, employees fill out a form with their department, their manager, and a description of the proposed activity. Claude analyzes each submission against the conflict-of-interest (COI) policy framework and sends a recommendation to lawyers via Slack for approval.
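
The routing logic might look something like the sketch below. The three required fields come from the form; the assess callable (a placeholder for Claude's policy analysis), its return shape, and the outcome labels are assumptions.

```python
from typing import Callable

REQUIRED_FIELDS = ("department", "manager", "description")


def process_request(form: dict[str, str], assess: Callable[[dict], dict]) -> dict:
    """Send the form back with questions, or queue it with a recommendation."""
    missing = [name for name in REQUIRED_FIELDS if not form.get(name, "").strip()]
    if missing:
        return {"to": "employee", "questions": [f"Please provide: {m}" for m in missing]}
    result = assess(form)  # Assumed shape: {"questions": [...], "outcome": str}
    if result.get("questions"):
        return {"to": "employee", "questions": result["questions"]}
    # The decision stays empty until a lawyer fills it in.
    return {"to": "lawyer_queue", "recommendation": result["outcome"], "decision": None}


def fake_assess(form: dict) -> dict:
    # Stand-in for the model's analysis; always returns a made-up outcome.
    return {"questions": [], "outcome": "no conflict identified"}


form = {"department": "Finance", "manager": "A. Example", "description": "Nonprofit board seat"}
routed = process_request(form, fake_assess)
print(routed["to"])  # lawyer_queue
```

Keeping the recommendation separate from the decision preserves the lawyer's approval step.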

"It used to be that you'd have to interview employees with a bit of back-and-forth to figure out the details and what conflicts might exist. With this workflow, Claude reads the form, asks for more information if it needs to, and suggests an outcome," Mark explains. "Then it goes to our queue with a recommendation."

Privacy impact assessments (PIAs)

Writing privacy impact assessments from scratch was tedious, even when they followed similar patterns. The team now uses MCP (Model Context Protocol) servers to connect Claude to a Google Drive folder of previous PIAs, along with a Skill that tells Claude which format to follow and which concerns to cover.
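
Conceptually, Claude ends up with three inputs: the Skill's instructions, the earlier PIAs, and the new request. This sketch assembles them into one prompt, swapping in a local folder for the Google Drive connection; the file names, tags, and wording are hypothetical.

```python
import tempfile
from pathlib import Path


def build_pia_prompt(skill: str, folder: Path, request: str) -> str:
    """Combine instructions, prior PIAs, and the new request into one prompt."""
    # Assumption: prior PIAs are plain-text files; each is wrapped in a labeled tag.
    examples = [
        f'<prior_pia name="{path.name}">\n{path.read_text(encoding="utf-8")}\n</prior_pia>'
        for path in sorted(folder.glob("*.txt"))
    ]
    if not examples:
        raise FileNotFoundError(f"no prior PIAs in {folder}")
    return "\n\n".join([skill, *examples, f"Task: {request}"])


with tempfile.TemporaryDirectory() as tmp:
    folder = Path(tmp)
    (folder / "feature_a.txt").write_text("Data collected: email address", encoding="utf-8")
    prompt = build_pia_prompt(
        "Follow the format of prior PIAs.", folder, "Draft a PIA for feature B."
    )
print(prompt)
```

In the workflow the team describes, the MCP connection fetches the documents and the request itself is made in plain language.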

For instance, a lawyer might ask Claude to write a new PIA based on a folder of previous ones.

"Claude is so good at reading that context and using that skill to create a new template and help me move on with my day," Mark says.

Mark's experience offers practical guidance for lawyers and legal professionals adopting AI.

Start with pain points, not technology

Ask yourself: What busywork are we dealing with? What's draining our energy? What feels repetitive? "Don't start with 'what can AI do?'" Mark advises. "Start with 'what do we wish we didn't have to do?'"

Use natural language to describe what you need

"The first time I saw Claude Code, it looked like something from the Matrix," Mark recalls. "Lines of code scrolling by, intimidating at first glance. But then I just typed a normal sentence, describing what I wanted. And it worked."

Build in human oversight

AI can still hallucinate. Always verify citations and outputs. Use AI for the first pass, triage, and drafting, not final judgment. Mark's workflows route to lawyers for approval, not around them. "We know that AI systems can still hallucinate, and we want to make sure that we're verifying and checking citations to make sure the AI is not making things up."
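
Part of that verification can be mechanical. As a minimal sketch, assuming a draft's citations are available as source-and-quote pairs, the check below confirms that each source exists and contains the quoted text. The source names and status labels are hypothetical.

```python
def normalize(text: str) -> str:
    # Collapse whitespace and ignore case so line breaks don't cause false alarms.
    return " ".join(text.split()).lower()


def check_citations(citations: list[tuple[str, str]], sources: dict[str, str]) -> list[str]:
    """Return one status per (source name, quote) pair."""
    statuses = []
    for name, quote in citations:
        if name not in sources:
            statuses.append("unknown source")
        elif normalize(quote) in normalize(sources[name]):
            statuses.append("quote found")
        else:
            statuses.append("quote not found")
    return statuses


sources = {"policy": "Employees must disclose\noutside board seats."}  # Made-up text.
statuses = check_citations(
    [
        ("policy", "must disclose outside board seats"),
        ("policy", "may never consult"),
        ("handbook", "anything"),
    ],
    sources,
)
print(statuses)  # ['quote found', 'quote not found', 'unknown source']
```

A match proves only that the words exist. A lawyer still has to confirm that they support the point being made.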

Use Skills for consistency and voice

Skills are files containing instructions, scripts, and resources that Claude loads dynamically when relevant to a task. They package expertise into reusable workflows that make Claude better at specialized tasks.

Mark uses Skills in two ways. First, for workflow consistency: his marketing review skill contains the legal team's guidance, helping Claude identify issues and coach marketers on how to fix them before submitting to legal.

Second, for voice and writing style: Mark had Claude analyze ten of his recent memos to learn his formatting preferences and what he typically includes in a product legal brief. Now he can upload a product roadmap into a Claude project, invoke his skill, and get a first draft in his voice.
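
One narrow slice of that analysis, finding the sections an author usually includes, can be approximated by counting. This sketch is not how Claude studied the memos; it assumes headings start with "# ", and the 80% threshold, skill name, and sample memos are invented.

```python
from collections import Counter


def common_sections(memos: list[str], min_share: float = 0.8) -> list[str]:
    """Return headings found in at least min_share of memos, in first-seen order."""
    counts: Counter[str] = Counter()
    for memo in memos:
        headings = [line[2:].strip() for line in memo.splitlines() if line.startswith("# ")]
        counts.update(list(dict.fromkeys(headings)))  # Count each heading once per memo.
    return [h for h, n in counts.items() if n / len(memos) >= min_share]


def draft_skill(sections: list[str]) -> str:
    """Render the findings as the text of a hypothetical skill file."""
    return (
        "---\nname: product-legal-brief\n"
        "description: Draft product legal briefs in the author's usual format\n---\n"
        f"Use these sections in order: {', '.join(sections)}."
    )


memos = [
    "# Background\ntext\n# Risks\ntext\n# Recommendation\ntext",
    "# Background\ntext\n# Timeline\ntext\n# Risks\ntext\n# Recommendation\ntext",
]
sections = common_sections(memos)
print(sections)  # ['Background', 'Risks', 'Recommendation']
```

Structure is the countable part; tone and phrasing are what a model's reading adds.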

Different skills serve different specialties: employment, commercial, privacy, corporate. A skill can teach Claude to write like an employment lawyer or format memos the way a product lawyer would.

Leverage MCP to connect your knowledge sources

MCP lets you pull information from other systems into Claude. The Anthropic legal team uses it to connect Claude to Google Drive, Jira tickets, Slack messages, and Google Calendar, so Claude can surface the right context at the right time.
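
Under the hood, MCP messages use JSON-RPC 2.0, and a client invokes a server's tool with the tools/call method. This minimal sketch builds such a request and reads the text out of a reply. The search_files tool name, its arguments, and the reply are hypothetical, and the transport and initialization handshake are omitted.

```python
import json


def tool_call(request_id: int, name: str, arguments: dict) -> str:
    """Serialize an MCP tools/call request."""
    return json.dumps({
        "jsonrpc": "2.0",
        "id": request_id,
        "method": "tools/call",
        "params": {"name": name, "arguments": arguments},
    })


def result_text(response: str) -> str:
    """Join the text blocks of a tool result, raising if the call failed."""
    message = json.loads(response)
    if "error" in message:  # Protocol-level failure.
        raise RuntimeError(message["error"]["message"])
    result = message["result"]
    text = "\n".join(b["text"] for b in result["content"] if b["type"] == "text")
    if result.get("isError"):  # The tool ran but reported a failure.
        raise RuntimeError(text)
    return text


# Hypothetical tool name and arguments; real ones come from the server's tools/list reply.
request = tool_call(1, "search_files", {"query": "vendor NDA"})
reply = '{"jsonrpc": "2.0", "id": 1, "result": {"content": [{"type": "text", "text": "nda.docx"}]}}'
print(result_text(reply))  # nda.docx
```

Because every server speaks the same message format, one client can reach documents, tickets, chat, and calendars in the same way.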

The bigger picture

Mark envisions a future where new lawyers inherit their team's accumulated knowledge through prompt libraries and skills. Instead of reading through old memos to learn the house style, a new hire could invoke a skill that teaches Claude how to write like the team's product lawyer or format board minutes the way the corporate group prefers.

"We're not replacing lawyers," he says. "We're pushing out the frontier of what's possible. We're empowering them with the skills and tools they need to get their best work done."

Get started with Claude for Enterprise today. Stay tuned for more stories in the "How Anthropic uses Claude" series.
