How Anthropic's Growth Marketing team cut ad creation time from 30 minutes to 30 seconds with Claude Code

Austin Lau, growth marketer at Anthropic, shares how he went from never having opened a terminal to building Figma plugins and automated ad generation workflows, without writing a single line of code.

  • Product: Claude Enterprise
  • Date: January 26, 2026
  • Reading time: 11 min

Before Claude Code, Austin Lau had never written a line of code in his life. When the product first launched, he had to Google how to open a terminal on his computer.

"My first reaction when we launched Claude Code was, I have zero idea what this product is for," says Austin, a growth marketer at Anthropic. "As a marketer, it just didn't really click—the use case wasn't obvious to me yet."

But curiosity won out.

An Anthropic colleague had posted a guide in the company’s Slack workspace on how to install Claude Code as a non-technical employee. Austin decided to follow its guidance.

One week later, Austin had built two workflows that fundamentally changed how he works: a Figma plugin that generates ad creative variations with a single click, and a Google Ads copy workflow that helps him brainstorm and refine ad copy, then exports it to upload-ready CSV files. What used to take 30 minutes per ad now takes 30 seconds.

Here's how he did it, and what marketers can learn from his experience using Claude Code.

The problem: Drowning in copy and creative variations

Running performance marketing at scale requires producing a constant stream of fresh creative. Google's responsive search ads alone demand 15 unique headlines. Every few weeks, that copy needs refreshing - all while maintaining brand voice and conveying value propositions.

"The challenging part of this is when you're operating at this level, you need to refresh your copy very, very frequently," Austin explains. "And the copy requirements for Google are less flexible due to the strict character counts."

The old process looked like this: open Google Sheets, brainstorm headlines and descriptions, manually check character counts, copy and paste into Google Ads, and repeat.
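
The character-count step is the most mechanical part of that loop, which makes it a natural thing to hand off. Here is a minimal sketch of such a check, assuming Google's limits of 30 characters per headline and 90 per description. The function name and sample headlines are made up for illustration, and it assumes plain Latin text (Google counts double-width characters differently).

```typescript
// Google's character limits for responsive search ad fields.
const CHAR_LIMITS = { headline: 30, description: 90 };

type AdField = keyof typeof CHAR_LIMITS;

interface TooLong {
  text: string;
  over: number; // how many characters need to be cut
}

// Hypothetical helper: returns only the lines that exceed the field's limit.
// Assumption: plain Latin text, where string length equals the character count.
function findTooLong(field: AdField, lines: string[]): TooLong[] {
  const limit = CHAR_LIMITS[field];
  return lines
    .filter((text) => text.length > limit)
    .map((text) => ({ text, over: text.length - limit }));
}

// Placeholder headlines, not real ad copy.
const draftHeadlines = [
  "Meet your new coding partner",
  "Automate the busywork in your ad workflow",
];

for (const item of findTooLong("headline", draftHeadlines)) {
  console.log(`${item.over} over: ${item.text}`);
}
// prints "11 over: Automate the busywork in your ad workflow"
```

Reporting how far over the limit a line runs, rather than just pass or fail, tells the writer whether to trim a word or start again.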

For visual ads, the process was even more involved. Austin would open Figma, duplicate an existing frame several times, switch to a Google Doc to grab his headline copy, switch back to Figma to paste it in, and repeat, across ten or more variations and multiple aspect ratios.

"All that time adds up very, very quickly," Austin says.

The solutions: Two workflows that eliminated marketing busywork

Using Claude, Austin eventually built two workflows that changed his day-to-day work. But his first project was a simple calculator app.

"The very first thing that I actually got Claude to do was make me a very simple calculator app just to see how it would respond," he recalls. "Claude basically created the back end, a little simplistic front end for me. And then it basically told me, 'Here's how you actually would run it.'"

That small experiment changed his perspective on what he could achieve across his work tasks.

Figma plugin for creative variations

Creating ad variations meant endless copying, pasting, and switching between Figma and Google Docs.

So Austin built a Figma plugin with Claude Code. The project took about 45 minutes to an hour, and it now saves him nearly 30 minutes every time he updates a large batch of creatives across multiple aspect ratios.

To start, he opened Claude Code and described his problem through a prompt: "Claude, I'm working in Figma. I really want to be able to solve this challenge of this repetitive copy and pasting. Can you help me build a Figma plugin to help me solve my challenge?"

Claude researched how best to build a plugin and what the limitations were, then started prototyping. After some troubleshooting, Austin had a working plugin installed in Figma.

Austin's plugin lets him paste headline copy from a Google Sheet and generate dozens of ad variants with a single click.
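
The core of a plugin like this can be surprisingly small: clone each template frame once per headline and swap the text. The sketch below is one plausible shape for that logic, not Austin's actual plugin. The two interfaces are simplified stand-ins for Figma's node types, and the function names, the "Headline" layer name, and the stacked layout are all assumptions.

```typescript
// Hypothetical, simplified stand-ins for Figma's text and frame nodes.
interface TextLayer {
  type: string;
  name: string;
  characters: string;
}

interface AdFrame {
  name: string;
  x: number;
  y: number;
  height: number;
  clone(): AdFrame;
  findOne(match: (layer: TextLayer) => boolean): TextLayer | null;
}

// Turns a pasted spreadsheet column into a list of non-empty headlines.
function parseHeadlines(pasted: string): string[] {
  return pasted
    .split(/\r?\n/)
    .map((line) => line.trim())
    .filter((line) => line.length > 0);
}

// Creates one copy of every template frame for every headline.
// Assumptions: templates are top-level frames placed side by side (one per
// aspect ratio), and each contains a text layer named "Headline".
function createVariants(
  templates: AdFrame[],
  headlines: string[],
  layerName = "Headline",
  gap = 40
): AdFrame[] {
  const isTarget = (layer: TextLayer) =>
    layer.type === "TEXT" && layer.name === layerName;
  const variants: AdFrame[] = [];

  for (const template of templates) {
    // Check before cloning so a bad template leaves no stray copies behind.
    if (template.findOne(isTarget) === null) {
      throw new Error(`No "${layerName}" text layer in ${template.name}`);
    }
    headlines.forEach((headline, i) => {
      const copy = template.clone();
      copy.findOne(isTarget)!.characters = headline;
      copy.name = `${template.name} / ${i + 1}`;
      // Stack each variant in a column below its template.
      copy.x = template.x;
      copy.y = template.y + (i + 1) * (template.height + gap);
      variants.push(copy);
    });
  }
  return variants;
}
```

Three aspect ratios and ten pasted headlines would yield 30 frames in one pass. Inside a real plugin, the templates could come from figma.currentPage.selection, and the headline's font has to be loaded with figma.loadFontAsync before its text can be changed.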

"All I would have to do is specify the frame of the creative, and then copy and paste just once all the different variations and copy that I wanted to update, and with the click of a button, the Figma plugin will create all the different permutations for that single image," Austin explains.

Google Ads copy generation

For responsive search ads, Austin built a workflow that brainstorms and creates upload-ready ad copy, drawing on existing campaign and ad performance data to show which types of messaging resonate with prospects. It saves hours per week on copy creation and character validation. With less time going to mechanical tasks, Austin can run more copy experiments and iterate faster on what performs best.
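
One simple way to turn performance data into brainstorming input is to shortlist the ads that earned the highest click-through rate. This is a rough sketch under that assumption; the metric, the impression cutoff, and the field and function names are illustrative choices, not details of Austin's workflow.

```typescript
// Hypothetical shape of one row in an ad performance export.
interface AdStats {
  copy: string;
  impressions: number;
  clicks: number;
}

// Hypothetical helper: returns the top `count` ads by click-through rate.
// Ads below `minImpressions` are dropped so tiny samples cannot top the list.
function topByClickThrough(
  rows: AdStats[],
  minImpressions: number,
  count: number
): AdStats[] {
  const ctr = (row: AdStats) => row.clicks / row.impressions;
  return rows
    .filter((row) => row.impressions > 0 && row.impressions >= minImpressions)
    .sort((a, b) => ctr(b) - ctr(a)) // highest rate first
    .slice(0, count);
}
```

The shortlist can then be handed to Claude as examples of messaging that has worked. A team that cares more about conversions than clicks would swap in that metric.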

To get started, he types /rsa, a custom slash command he created for responsive search ads (RSAs), into Claude Code. It asks for campaign data, existing copy, and keywords, then cross-references his inputs against Agent Skills he created for Anthropic's brand tone and voice, product accuracy, and Google Ads RSA best practices.
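
A custom slash command is a saved prompt in a Markdown file, so writing one takes no programming. As a rough sketch, a file at .claude/commands/rsa.md might look something like this. The wording is hypothetical rather than Austin's actual command, and it assumes skills for brand voice, product accuracy, and RSA best practices are already set up.

```markdown
---
description: Draft responsive search ad copy
---

<!-- Hypothetical prompt. Assumes the three skills mentioned below exist. -->

Help me draft copy for a Google responsive search ad.

1. Ask me for campaign data, existing copy, and keywords before writing anything.
2. Propose 15 headlines (30 characters max) and 4 descriptions (90 characters max).
3. Check every line against my skills for brand tone and voice, product
   accuracy, and RSA best practices. Flag anything that conflicts.
4. Wait for my feedback and revise until I approve the copy.
5. Only after approval, write the copy to a CSV file for me to review.
```

The file name becomes the command name, which is why rsa.md would be invoked as /rsa.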

But the output is just a starting point.

"Claude is a great brainstorming partner, but sometimes it doesn't get it right on the first try," Austin explains. "A lot of the work I do is riffing and going back and forth to help refine the copy over time."

That refinement matters because Austin is evaluating each headline against what he knows resonates with Anthropic's audiences. Does the value prop land? Is the tone right? Does it stand out from competitors? Once the copy feels right, Claude Code combines everything into a CSV file ready for upload.

And all of this builds on a human foundation. "All of the copy and examples that we provide Claude were written in partnership with the product marketing and copywriting teams," Austin says. That strong starting point means there's human judgment baked in before Claude even starts brainstorming.

The file contains the relevant campaign and ad group columns, along with 15 headlines and 4 descriptions per ad. After a manual review, it can be uploaded directly into Google Ads.
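
The export step amounts to flattening each ad into one fixed-width row. Below is a minimal sketch, assuming columns named Campaign, Ad group, Headline 1 to 15, and Description 1 to 4. Those column names and the helper names are assumptions; a real upload should follow Google's current template, which also expects fields such as the final URL.

```typescript
// Hypothetical shape of one approved ad.
interface RsaAd {
  campaign: string;
  adGroup: string;
  headlines: string[];
  descriptions: string[];
}

const HEADLINE_SLOTS = 15;
const DESCRIPTION_SLOTS = 4;

// Quotes a value if it contains a comma, quote, or line break,
// doubling any embedded quotes.
function csvField(value: string): string {
  return /[",\r\n]/.test(value) ? `"${value.replace(/"/g, '""')}"` : value;
}

// Pads with empty cells so every row has the same number of columns.
function fillSlots(values: string[], slots: number): string[] {
  if (values.length > slots) {
    throw new Error(`Got ${values.length} values for ${slots} slots`);
  }
  const padded = values.slice();
  while (padded.length < slots) padded.push("");
  return padded;
}

// Builds labels such as "Headline 1", "Headline 2", and so on.
function numberedColumns(label: string, count: number): string[] {
  const columns: string[] = [];
  for (let i = 1; i <= count; i++) columns.push(`${label} ${i}`);
  return columns;
}

// Returns a header row plus one row per ad. Column names are assumed.
function adsToCsv(ads: RsaAd[]): string {
  const header = [
    "Campaign",
    "Ad group",
    ...numberedColumns("Headline", HEADLINE_SLOTS),
    ...numberedColumns("Description", DESCRIPTION_SLOTS),
  ];
  const rows = ads.map((ad) => [
    ad.campaign,
    ad.adGroup,
    ...fillSlots(ad.headlines, HEADLINE_SLOTS),
    ...fillSlots(ad.descriptions, DESCRIPTION_SLOTS),
  ]);
  return [header, ...rows]
    .map((row) => row.map(csvField).join(","))
    .join("\r\n");
}
```

The quoting matters more than it looks: ad copy often contains commas, and an unquoted one would push every later headline into the wrong column.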

Best practices for building your own workflows

Austin's experience offers practical guidance for marketers, or really anyone without a technical background, looking to build custom tools with Claude Code.

Start with small, repetitive steps

"My advice would be: if you want to try a tool like Claude Code is to just think through, what are the areas of your work that you've identified that are either repetitive or you think could automate, and just start with a very, very small and easy thing,” explains Austin.

For instance, Austin's first project was to build his calculator app to first see how Claude worked.

Let curiosity drive your work

Austin describes himself as "the type of person who, if I'm very curious about something, it gets to the point of almost stubbornness where I have to find out the answer." That persistence is what took him from a blank terminal he didn't know how to use to working tools he relies on daily.

Talk to Claude like you're explaining a problem to a colleague

"You don't need to know how to code. All you need to know is how to explain your challenge and what you're trying to solve in a very clear, concise manner," says Austin.

Non-technical employees are already subject matter experts in their own domains. They understand their workflows, feel the friction points, and know exactly what they need from an output. Claude Code lets them fix those recurring problems themselves.

Build on resources that already exist

For the Figma plugin, Austin pointed Claude Code to the Figma API docs. Working from that documentation, Claude did its own research and built a prototype for Austin to experiment with. The prototype barely worked, but it was enough to prove the concept he had in mind, and it eventually became a functional product.

The bigger picture

For most of his career, Austin assumed certain things were out of reach. If he needed a tracking pixel installed, he had to ask an engineer. If he needed a custom workflow built, he had to file a ticket with support.

"I would say a few years ago, if you had an idea to build something like this workflow, you would probably need a team of engineers to help support you on it," Austin says. "Now, with a tool like Claude Code, as a non-technical marketer, I can actually go out and build these things. So the gap between 'I wish this existed' and 'I can actually build this myself' is actually much smaller than people realize."

He has since demoed his workflows to colleagues and customers, and they all have the same reaction: why haven't we done this?

What's next for marketers

Austin sees the growth marketer's role evolving rapidly. "I think growth marketing is going the way of almost like a product manager," he says. "We're not only able to execute on campaigns, we're able to actually build products in order to help us achieve our targets."

Austin isn't the only marketer at Anthropic building with Claude. Across the marketing organization, teams are finding similar results:

  • Influencer Marketing uses Claude to write scripts for influencers and podcasts, freeing up 100+ hours per month to focus on higher-value work
  • Customer Marketing drafts case studies in 30 minutes instead of 2.5 hours, saving 10 hours per week
  • Digital Marketing built web development workflows that increased team productivity by 5x year-over-year
  • Product Marketing uses Skills and Projects to create launch briefs, saving 5-10 hours per launch
  • Partner Marketing built self-serve event enablement for Sales, reducing time spent on trade show prep by 40%

"Most marketers probably approach AI in the same way, where they just see it as a way to help streamline things like writing copy or brainstorming," Austin says. "But they haven't really thought through what are the actual areas that they can truly embed tools like Claude into their workflow."

Teams that adopt tools like Claude Code have a growing opportunity to spend less time on repetitive execution and more on the work that matters most in their jobs.

Get started with Claude Code today. Stay tuned for more stories in the "How Anthropic uses Claude" series.
