How Anthropic's business development team uses Claude to run inbound and outbound at scale

John Albert, a business development rep at Anthropic, shares how his team uses Claude to research account books, draft customer replies, and address the ad-hoc requests that used to queue behind data teams.

  • Product: Claude Cowork
  • Author: John Albert
  • Date: August 7, 2026
  • Reading time: 9 min

Early in my business development career, account executives would hand me lists of hundreds of accounts, and I’d have to investigate each company, find the right contacts, hunt down emails, and draft outreach. Inbound work was just as manual and time-consuming.

When I joined Anthropic last summer, I took over our sales inbox. On top of managing my own book of business, I spent around 5 hours per day manually responding to inbound interest from prospects, often answering the same or similar questions about our products.

A lot of that work now runs as skills and scheduled tasks in Claude. Personalized customer emails arrive as drafts for me to review and customize before sending, and my outbound work begins with detailed research I didn’t have to spend hours compiling.

As a result, my teammates and I spend less time on manual, repetitive work and more time on what matters: helping our customers.

Here’s how Claude is changing the business development function at Anthropic, freeing up time for strategic work, for understanding customers’ problems, and for showing them how Claude can help solve those problems.

Automating administrative and repeatable tasks

Business development representatives (BDRs) sit at the beginning of the sales process, qualifying inbound demand and building outbound pipeline for the business. At Anthropic, both motions now run through Claude first.

A foundational piece of our inbound setup is a document that collects the questions we most commonly receive in our sales inbox, along with our best answers. It functions as our sales knowledge base, and Claude reads it before drafting any reply. Claude helped me create the document (I simply pointed it to the relevant sources of information), and it now checks the content continuously, flagging anything that may be stale so users can validate it.
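
Here is a minimal sketch of one way to flag stale entries, assuming each entry tracks when its source last changed and when someone last reviewed it. The Entry fields, the 90-day window, and the sample data are all hypothetical; in the team's setup, Claude flags information that might be stale, which users can validate.

```python
from dataclasses import dataclass
from datetime import date, timedelta


@dataclass
class Entry:
    """Hypothetical shape of one knowledge base entry."""
    question: str
    source_updated: date  # when the underlying source last changed
    last_reviewed: date   # when a person last confirmed the answer


def flag_stale(entries, today, max_age=timedelta(days=90)):
    """Return (question, reason) pairs for a person to validate."""
    flags = []
    for entry in entries:
        if entry.source_updated > entry.last_reviewed:
            flags.append((entry.question, "source changed since last review"))
        elif today - entry.last_reviewed > max_age:  # assumed 90-day window
            flags.append((entry.question, "not reviewed recently"))
    return flags


# Made-up entries for illustration.
entries = [
    Entry("How does billing work?", date(2026, 7, 20), date(2026, 7, 1)),
    Entry("How do we get support?", date(2026, 1, 5), date(2026, 2, 1)),
    Entry("Where are the docs?", date(2026, 6, 1), date(2026, 7, 15)),
]
flags = flag_stale(entries, today=date(2026, 8, 1))
print(flags)
```

The function only flags entries and never rewrites an answer, which leaves the final call with a person.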

The heaviest workflow built on that document is an inbox skill that runs every hour: it scans a rep’s inbox, finds every thread awaiting the rep’s answer, and drafts a reply for the rep to read, edit, and send. The skill has three parts: a thin system prompt, the knowledge base as context, and a profile of the rep’s writing style. Each of us creates that profile with a voice skill that reads through documents, messages, and emails we have written.

[Screenshot] The inbox skill runs on a thin system prompt, the team’s sales knowledge base as the source for product facts, and a customized voice profile for each rep.

[Screenshot] The inbox skill scans a rep’s inbox and leaves drafted replies for review. All information in this preview has been anonymized for publication.
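
The hourly pass can be pictured as two steps: pick the threads that need an answer, then assemble the three pieces of context. This is a rough sketch, assuming a thread needs a reply when the last message isn’t from the rep and hasn’t already been drafted against. The Message type, helper names, and prompt wording are hypothetical, and the model call itself is left out.

```python
from dataclasses import dataclass

# Hypothetical thin system prompt.
SYSTEM_PROMPT = "Draft a reply for review. Take product facts only from the knowledge base."


@dataclass
class Message:
    """Hypothetical email message; a thread is a list of these, oldest first."""
    id: str
    sender: str
    body: str


def needs_reply(thread, rep, drafted_ids):
    """True if someone else spoke last and no draft answers that message yet."""
    last = thread[-1]
    return last.sender != rep and last.id not in drafted_ids


def build_prompt(thread, knowledge_base, voice_profile):
    """Combine the system prompt, knowledge base, voice profile, and thread."""
    history = "\n".join(f"{m.sender}: {m.body}" for m in thread)
    return "\n\n".join([
        SYSTEM_PROMPT,
        f"Knowledge base:\n{knowledge_base}",
        f"Voice profile:\n{voice_profile}",
        f"Thread:\n{history}",
    ])


rep = "rep@example.com"
inbox = [  # made-up threads
    [Message("m1", "ana@example.org", "Can we set up a call?")],
    [Message("m2", "bo@example.org", "Thanks!"), Message("m3", rep, "Anytime.")],
    [Message("m4", "cy@example.org", "Any update?")],
]
drafted_ids = {"m4"}  # handled by an earlier hourly run

prompts = [
    build_prompt(thread, "Q&A document text", "Short, friendly, no jargon")
    for thread in inbox
    if needs_reply(thread, rep, drafted_ids)
]
print(prompts)
```

Tracking the last message rather than the thread means a new reply from the prospect triggers a fresh draft.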

I also lean on two lighter skills that help with my administrative workload. Every BDR knows the pain of meeting no-shows and prospects going dark, so I built a skill that watches Gmail and Google Calendar and notifies me when either happens, letting me follow up quickly.
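
One plausible way to define those two alerts is sketched here. The 15-minute grace period, the 7-day wait, and the function names are assumptions, as is the prospect_joined flag, which would have to be inferred from whatever attendance signal is available.

```python
from datetime import datetime, timedelta


def is_no_show(start, prospect_joined, now, grace=timedelta(minutes=15)):
    """True once the (assumed) grace period has passed with no prospect present."""
    return not prospect_joined and now >= start + grace


def has_gone_dark(last_from_rep, last_from_prospect, now, wait=timedelta(days=7)):
    """True if the rep wrote last and the (assumed) wait has passed without a reply."""
    return last_from_rep > last_from_prospect and now - last_from_rep >= wait


# Made-up timestamps for illustration.
now = datetime(2026, 8, 7, 10, 20)
no_show = is_no_show(datetime(2026, 8, 7, 10, 0), False, now)
dark = has_gone_dark(datetime(2026, 7, 28, 9, 0), datetime(2026, 7, 25, 9, 0), now)
print(no_show, dark)  # True True
```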

The other skill uses our CRM connector to scan for new leads and draft a personalized first touch for each one. It runs on a schedule throughout the day so no lead is left waiting.
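
A task that runs many times a day has to avoid drafting twice for the same lead. As a minimal sketch, assuming leads arrive as records with hypothetical id and created fields and that handled IDs persist between runs, each pass might select its work like this:

```python
from datetime import datetime


def next_batch(leads, handled_ids):
    """Return leads without a first-touch draft, longest-waiting first."""
    fresh = [lead for lead in leads if lead["id"] not in handled_ids]
    return sorted(fresh, key=lambda lead: lead["created"])


# Made-up CRM records; the field names are hypothetical.
leads = [
    {"id": "L2", "created": datetime(2026, 8, 7, 11, 0)},
    {"id": "L1", "created": datetime(2026, 8, 7, 9, 0)},
    {"id": "L0", "created": datetime(2026, 8, 6, 16, 0)},
]
handled_ids = {"L0"}  # drafted in an earlier run

first_run = next_batch(leads, handled_ids)
handled_ids.update(lead["id"] for lead in first_run)  # mark after drafting
second_run = next_batch(leads, handled_ids)
print([lead["id"] for lead in first_run], second_run)  # ['L1', 'L2'] []
```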

We also have a skill that keeps Salesforce current by reading our internal guidance on opportunity stages and comparing it with what’s actually happening in Gmail and Gong. For example, if we’ve met with a customer and moved on to pricing questions, the opportunity should probably advance a stage. Claude proposes each Salesforce update with the evidence behind it and waits for approval. When I edit or reject a proposal, it records the reason so it doesn’t repeat the mistake.

[Screenshot] The pipeline scanner skill proposes Salesforce updates for approval by the rep. Shown here with demo data and all information anonymized for publication.
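
The propose, approve, and remember loop can be sketched with a single rule: a meeting plus pricing questions suggests the next stage. The stage names, record fields, and rejection log are hypothetical stand-ins for internal guidance and Salesforce data, and nothing here writes to the CRM.

```python
STAGES = ["Discovery", "Evaluation", "Negotiation"]  # hypothetical stage names


def propose_update(opp, rejections):
    """Return a proposal with evidence, or None if no change is warranted."""
    evidence = opp["evidence"]  # signal name -> where it was observed
    if not {"meeting_held", "pricing_discussed"} <= evidence.keys():
        return None
    index = STAGES.index(opp["stage"])
    if index + 1 == len(STAGES):
        return None  # already at the last stage
    target = STAGES[index + 1]
    if (opp["id"], target) in rejections:
        return None  # the rep already turned this move down
    return {"id": opp["id"], "to": target, "evidence": evidence}


def reject(proposal, reason, rejections):
    """Record why the rep declined so the same move is not proposed again."""
    rejections[(proposal["id"], proposal["to"])] = reason


opp = {  # made-up opportunity
    "id": "O1",
    "stage": "Discovery",
    "evidence": {"meeting_held": "call on Aug 3", "pricing_discussed": "email on Aug 5"},
}
rejections = {}
first = propose_update(opp, rejections)
reject(first, "pricing question came from a non-buyer", rejections)
second = propose_update(opp, rejections)
print(first["to"], second)  # Evaluation None
```

This version suppresses a rejected move indefinitely; a fuller one would reopen it when new evidence arrives.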

Optimizing outbound and revenue work

I typically work upwards of a hundred accounts at a time, and I can cover them all thanks to a skill that runs overnight as a scheduled task. It prospects across my entire book and assesses the current state of each account: who we are in touch with, how they use Claude today, and which signals are relevant. To do this, Claude connects to Salesforce, sales tools like Apollo and Common Room, Gong, and our data warehouse, performs deep research, and validates the findings against the outbound guidance and ideal customer profile (ICP) criteria our team has curated.

That guidance and those criteria give Claude the context to work more like a BDR at Anthropic. In the morning, I open Claude to find a brief, a score, and an outbound play for each account.
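
To make the score and play concrete, here is a small sketch that swaps in a plain weighted checklist for Claude’s judgment. The criteria, weights, 50-point cutoff, and play names are invented for illustration and are not the team’s actual ICP.

```python
# Hypothetical ICP criteria and weights, summing to 100.
WEIGHTS = {
    "target_industry": 30,
    "uses_claude": 40,
    "known_contact": 20,
    "recent_signal": 10,
}


def score(criteria_met):
    """Sum the weights of the criteria an account satisfies."""
    return sum(w for name, w in WEIGHTS.items() if name in criteria_met)


def choose_play(criteria_met, cutoff=50):
    """Map the account's state to a suggested next step (assumed rules)."""
    if score(criteria_met) < cutoff:
        return "monitor"
    if "known_contact" not in criteria_met:
        return "find a contact"
    return "send tailored outreach"


book = {  # made-up accounts
    "Account A": {"target_industry", "uses_claude"},
    "Account B": {"uses_claude", "known_contact", "recent_signal"},
    "Account C": {"recent_signal"},
}
morning_view = {name: (score(met), choose_play(met)) for name, met in book.items()}
print(morning_view)
```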

The workflow improves over time because each BDR’s feedback on Claude’s results feeds back into the skill. The skill also keeps a small memory file and ledger so it doesn’t redo work it has already done.
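
A ledger like that can be very small. This sketch assumes an append-only file with one JSON record per line; the Ledger class, its fields, and the file name are hypothetical rather than the skill’s real format.

```python
import json
import tempfile
from pathlib import Path


class Ledger:
    """Hypothetical append-only record of work already done per account."""

    def __init__(self, path):
        self.path = Path(path)

    def _records(self):
        if not self.path.exists():
            return []
        lines = self.path.read_text(encoding="utf-8").splitlines()
        return [json.loads(line) for line in lines if line]

    def seen(self, account, action):
        """True if an earlier run already logged this action for the account."""
        return any(
            r["account"] == account and r["action"] == action
            for r in self._records()
        )

    def record(self, account, action, note=""):
        """Append the action along with any feedback from the rep."""
        entry = {"account": account, "action": action, "note": note}
        with self.path.open("a", encoding="utf-8") as f:
            f.write(json.dumps(entry) + "\n")


with tempfile.TemporaryDirectory() as tmp:
    path = Path(tmp) / "ledger.jsonl"
    Ledger(path).record("Account A", "hiring-signal outreach", "rep: wrong team")
    tonight = Ledger(path)  # a later run reads the same file
    repeat = tonight.seen("Account A", "hiring-signal outreach")
    new = tonight.seen("Account B", "hiring-signal outreach")
print(repeat, new)  # True False
```

Because the state lives in a file, it survives from one overnight run to the next.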

We use this research to tailor our outreach and to prepare for follow-up conversations. When we talk to customers, we understand their business and are close enough to their problems to have a deeper strategic discussion.

Discovery calls are another part of our outbound motion that we are working to improve with Claude. We use a skill that evaluates Gong transcripts against our discovery call playbook and builds a scorecard for each call, with specific feedback drawn from the conversation. The feedback includes the top three things done well, the top three areas to improve, an explicit pass or fail against our criteria, and the single highest-leverage thing to practice next.

[Screenshot] The call coach skill provides a scorecard for our discovery calls, along with specific recommendations on improving them. Shown here with demo data and all information anonymized for publication.
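
A fixed scorecard shape keeps feedback comparable from call to call. One way to express it is sketched here, assuming each criterion is graded separately and a call passes only when every criterion does. The field names and sample criteria are hypothetical, not the team’s playbook.

```python
from dataclasses import dataclass


@dataclass
class Scorecard:
    """Hypothetical structure for one discovery call's feedback."""
    strengths: list      # top three things done well
    improvements: list   # top three areas to improve
    criteria: dict       # criterion name -> True (pass) or False (fail)
    practice_next: str   # the single highest-leverage item

    def __post_init__(self):
        # Reject output that drifts from the agreed format.
        if len(self.strengths) != 3 or len(self.improvements) != 3:
            raise ValueError("need exactly three strengths and three improvements")
        if not self.criteria or not self.practice_next:
            raise ValueError("criteria and practice_next are required")

    @property
    def passed(self):
        # Assumption: one failed criterion fails the call.
        return all(self.criteria.values())


card = Scorecard(  # made-up feedback
    strengths=["clear agenda", "open questions", "good recap"],
    improvements=["quantify pain", "confirm timeline", "ask about buyers"],
    criteria={"pain identified": True, "next step booked": False},
    practice_next="book the next step before hanging up",
)
print(card.passed)  # False
```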

Streamlining one-off requests

Many requests reach the BDR team ad hoc, and Claude lets us handle them as more strategic partners to our account executives (AEs). If an AE is curious about usage trends for a top account, we are one prompt away from a clear, descriptive dashboard that highlights the relevant trends.

[Screenshot] A spend analysis report generated for target accounts.
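
Behind a trend view like this there is usually some simple arithmetic. As an illustrative sketch, assuming consecutive monthly spend totals keyed by YYYY-MM strings (the figures and function name are made up), month-over-month change could be computed as follows:

```python
def month_over_month(spend):
    """Percent change from the previous month; None when the base is zero."""
    months = sorted(spend)  # YYYY-MM strings sort chronologically
    changes = {}
    for prev, cur in zip(months, months[1:]):
        base = spend[prev]
        changes[cur] = None if base == 0 else round(100 * (spend[cur] - base) / base, 1)
    return changes


# Made-up monthly totals for one hypothetical account.
spend = {"2026-05": 1000, "2026-06": 1250, "2026-07": 1000}
trend = month_over_month(spend)
print(trend)  # {'2026-06': 25.0, '2026-07': -20.0}
```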

Data analysis and reporting with Claude help in outbound work, too. One of my favorite workflows is an undiscovered usage prompt: it looks across an AE’s full book and finds accounts that show usage signals but don’t yet have a sales opportunity. That is often a great cue to reach out and work with the customer to improve their usage of and experience with Claude.

[Screenshot] A product-focused sweep of one AE’s book returns every account already using the product with no matching opportunity. Shown with demo data and all information anonymized or modified for publication.
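
In data terms, this sweep is an anti-join: keep the usage rows that have no matching opportunity. A minimal sketch follows, assuming usage and opportunities are matched on account and product; the table shapes, names, and numbers are hypothetical.

```python
def undiscovered_usage(book, usage, opportunities, product):
    """Accounts in the book using a product with no matching opportunity."""
    covered = {account for account, prod in opportunities if prod == product}
    hits = [
        (account, amount)
        for account, prod, amount in usage
        if account in book and prod == product and amount > 0 and account not in covered
    ]
    # Heaviest usage first, as a rough outreach priority (an assumption).
    return sorted(hits, key=lambda hit: hit[1], reverse=True)


# Made-up data: usage rows are (account, product, amount).
book = {"A", "B", "C"}
usage = [("A", "P1", 120), ("B", "P1", 300), ("C", "P1", 450), ("D", "P1", 900)]
opportunities = [("B", "P1"), ("C", "P2")]

result = undiscovered_usage(book, usage, opportunities, "P1")
print(result)  # [('C', 450), ('A', 120)]
```

Account C still surfaces because its existing opportunity covers a different product, while D is skipped because it sits outside this AE’s book.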

We also use Claude for event outreach. One of my AEs recently flagged our upcoming Claude Code for Data Engineering webinar and asked if I could find accounts in his book that would be interested in attending. I don’t have a skill for that, but a prompt was enough for this type of request. Claude checked usage data and CRM history across the book, scored each account against our ICP, and flagged the best fits along with contacts worth inviting.

[Screenshot] Asked to find the right accounts for a webinar invite, Claude sweeps the book and scores each account against the team’s ideal customer profile.
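
The last step of that request, turning scored accounts into an invite list, might look roughly like this sketch. It assumes ICP scores already exist and uses a simple job-title keyword match as a stand-in for Claude’s judgment about relevant contacts; all names, fields, and scores are hypothetical.

```python
def invite_list(accounts, keywords, limit):
    """Top-scoring accounts that have at least one contact in a relevant role."""
    picks = []
    for account in sorted(accounts, key=lambda a: a["score"], reverse=True):
        contacts = [
            name for name, title in account["contacts"]
            if any(word in title.lower() for word in keywords)
        ]
        if contacts:  # a high score is no use without someone to invite
            picks.append((account["name"], contacts))
    return picks[:limit]


accounts = [  # made-up accounts; contacts are (name, job title)
    {"name": "A", "score": 60, "contacts": [("Ana", "Data Engineer")]},
    {"name": "B", "score": 90, "contacts": [("Bo", "Office Manager")]},
    {"name": "C", "score": 80, "contacts": [("Cy", "Head of Analytics"), ("Di", "CFO")]},
]
invites = invite_list(accounts, keywords=("data", "analytics"), limit=2)
print(invites)  # [('C', ['Cy']), ('A', ['Ana'])]
```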

Together, these skills, scheduled tasks, and the context we've curated turn Claude into an always-on business development partner.

“The same governed foundations that power BD's reporting are described in how Anthropic enables self-service data analytics with Claude.”

Advice for business development teams on getting started with Claude

Here are a few tips from our team’s experience:

  • Build the knowledge base before the workflows. Collect the questions your team answers repeatedly, and your best answers, into a single external-facing document. You don't have to write it by hand: point Claude at your relevant product docs and team channels and have it build the first version.
  • Give Claude examples of how your team works. Claude drafts against the context you give it. For outbound, this can include examples of messages that worked and your ideal customer profile. Each rep can also have Claude learn their writing style, so drafts arrive sounding like the sender.
  • Keep a person on every send. Claude can generate drafts, but we still read, edit, and send them.
  • Share skills across the team. Our team keeps its most-used skills in a shared plugin, promoting a skill there once we establish that reps use it consistently in their daily work.
  • Make skills general enough for the whole team. Segments, books, and workflows differ across reps, so we write shared skills to adapt to each rep rather than scoping them to one person's routine.
  • Write feedback back into the skills. When you dismiss a hook or correct a draft, have Claude record the reason in the skill so it doesn’t make the same mistake again.
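
Keeping a person on every send is easiest when it is enforced rather than remembered. Here is one possible sketch of such a gate, assuming a hypothetical Draft type and a deliver callback standing in for whatever actually sends the email:

```python
class Draft:
    """Hypothetical draft that cannot go out without human sign-off."""

    def __init__(self, body):
        self.body = body
        self._approved_body = None  # exact text a person signed off on

    def approve(self):
        """Called by the rep after reading and editing."""
        self._approved_body = self.body

    def send(self, deliver):
        # Any change after approval invalidates it and forces another review.
        if self._approved_body != self.body:
            raise PermissionError("draft needs review before sending")
        deliver(self.body)


sent = []  # stands in for the outbox
draft = Draft("Generated first pass")
try:
    draft.send(sent.append)
    blocked = False
except PermissionError:
    blocked = True

draft.body = "Edited by the rep"
draft.approve()
draft.send(sent.append)
print(blocked, sent)  # True ['Edited by the rep']
```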

My best advice? Just start experimenting. The more context and tools you give Claude, the more you can get done.

Watch John demo these skills during our Claude for Business Development Representatives webinar.

Get started with Claude today.

All UI mockups in this article are depicted with synthetic data and do not represent real companies or individuals.
