How Anthropic's engineers turn ideas into AI agents

The process our forward deployed engineers use to get agents through use case intake, design, evals, and sign-off, and into production in large enterprises.

  • Product: Claude Platform
  • Author: Abby Sticha
  • Date: December 7, 2026
  • Reading time: 28 min

In our Notes from the Field series, Anthropic forward deployed engineers and technical deployment leads share best practices from real customer deployments. This article walks through the process we run with customers to take a single agent from an idea to production. Our goal is to enable enterprises to run this process with their own technical and business teams.

Today, an enterprise team can build a working agent prototype in days. In our experience, getting that prototype into production takes much longer, especially in regulated industries, and most of that time goes to the work around the agent rather than the agent itself. For example, the working team needs:

  • Access to the systems the agent reads from and writes to;
  • Time from subject matter experts to review whether its outputs are right; and
  • Sign-off from the risk and compliance stakeholders who own the outcome if something goes wrong.

Without a clear methodology, that path can feel daunting.

Stakeholder groups across the organization often have different expectations of what the agent needs to do and what evidence they need before it goes live. As a result, the working team tends to face repeated setbacks as issues surface late. These include gaps in data access, a moving acceptance bar, and a first security review the week before go-live. A repeatable playbook lets the team anticipate those steps and keep momentum toward production.

Building agents is a new discipline, and many enterprises are still developing this operational muscle. This post lays out the playbook our forward deployed engineering (FDE) team built, so that enterprise teams have a clear set of steps from idea to production.

The methodology has five phases and 13 steps. The phases are:

  • Phase 1: Prioritize. Decide whether the work is agent-shaped, whether it is worth building, and whether the organization is ready to build it.
  • Phase 2: Discover and design. Run discovery on how the work is done today. Design the agent architecture, the agent platform, and the acceptance criteria.
  • Phase 3: Build, evaluate, and prove it in production. Build an agent prototype, create the evals, and hillclimb the agent against them. Set up production and run the agent in production shadow mode alongside the team that does the work today.
  • Phase 4: Go live. Make the go/no-go decision based on the evidence and finalize go-live sign-off.
  • Phase 5: Sustain. Roll the agent out, reduce human review as it earns trust, and name an owner who keeps measuring it.

Figure 1: The build loop of 13 steps, from idea to go-live and ongoing maintenance. A use case moves through the loop and out to Sustain, and each new use case starts again at Step 1 on the same platform.

Phase 1: Prioritize

Before prioritizing use cases, a company needs to define its AI strategy and its expected place in the AI ecosystem. Successful agent programs start with a clear ambition and alignment between company leadership and the transformation office: how far and how fast do you want to go, and how will you prepare your organization for that type of transformation?

Your ambition shapes the use cases you prioritize and how close to the frontier they are. Your pace shapes your approach: you can transform the organization piece by piece, run transformation in multiple places at once, or even spin up a mirror of the organization, built from the ground up in an AI-native way.

In this article, we focus mostly on what happens after ambition and strategy are defined.

01 Prioritize the use case

Most enterprises we work with have anywhere from tens to hundreds of proposed agentic use cases, and our FDE team's first job is to help them narrow that backlog down to the use cases that are high value and ready to build.

We put each use case through two checkpoints. Checkpoint 1 asks whether it is agent-shaped, through both a technical and a commercial lens. Checkpoint 2 asks whether it is ready to build.

Based on the two answers, we sort the use case into one of four buckets: Build, Delay, Redirect, or Backlog. Only Build advances the use case to the next phase, Discover and design (Figure 2).

Figure 2: The two prioritization checkpoints and the four routes out. A candidate use case passes the agent-shaped checkpoint and the readiness checkpoint to Build, or routes to Delay, Redirect, or Backlog.

Checkpoint: is this use case agent-shaped?

An agent-shaped use case both depends on a model's reasoning capabilities and delivers real impact to the business.

Rule out the other solutions first

Before scoping an agent, we ask whether another solution would handle the work better. For example, if an existing Claude product already covers the task, we suggest starting there.

In other cases, a tool other than an agent fits better. A machine learning (ML) model is often better for prediction, an operations research (OR) solver for optimization, plain code for fully deterministic workflows, and a single API call for a one-pass classification or summarization task.

Most real processes use a mix of solution types. A claim review, for example, usually has deterministic steps, a few judgment calls, and a lot of fetching and formatting in between.

So we judge the process step by step. Where deterministic rules are enough, we recommend writing code (Figure 3). A common failure is building an agent for work that turns out to be fully deterministic once someone writes the rules down.
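
A minimal sketch of that step-by-step split, using the claim review example. The Claim fields, the auto-approve limit, and the judge callable (a stand-in for the agent call) are all hypothetical.

```python
from dataclasses import dataclass
from typing import Callable


@dataclass(frozen=True)
class Claim:
    """Hypothetical claim record."""
    amount: float
    policy_active: bool
    narrative: str


AUTO_APPROVE_LIMIT = 500.0  # assumed threshold, for illustration only


def review_claim(claim: Claim, judge: Callable[[str], str]) -> str:
    # Deterministic steps: rules that can be written down stay in plain code.
    if not claim.policy_active:
        return "deny"
    if claim.amount <= AUTO_APPROVE_LIMIT:
        return "approve"
    # Judgment step: only the remaining cases reach the agent.
    return judge(claim.narrative)


def stub_judge(narrative: str) -> str:
    """Hypothetical placeholder for an agent call."""
    return "escalate"


print(review_claim(Claim(2000.0, True, "Water damage, cause unclear"), stub_judge))  # escalate
```

If the judge branch is never reached on real cases, the process probably did not need an agent.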

Once simpler options are ruled out, we move on to the checklist.

Figure 3: A deterministic workflow compared with a high-judgment agent.

The "should this be an agent?" checklist

If the answer is yes, or mostly yes, across this checklist, we advise an agent build.

Technical shape: can an agent do this work well?

Commercial shape: should we build it?

Together, the two halves of the checklist place a use case on the grid in Figure 4.

Figure 4: Technical fit and commercial fit grid, showing how a use case fits the criteria for agent development.

Checkpoint: is the use case ready to build?

A use case can be agent-shaped and valuable, but still not ready to build. This checkpoint looks at what the build will require and asks whether each of the items below is in place or has a firm date. Only then is a dedicated team assigned:

  • Systems and environments: source systems and APIs named, credentials and network paths confirmed, and a test environment that mirrors production, so neither the Model Context Protocol (MCP) servers nor the prod environment is blocked later.
  • Process knowledge: current standard operating procedures (SOPs), documented decision logic, and the edge cases experienced people handle by instinct.
  • Data access: read access to live production data, ideally with a way to snapshot it. This lets the team build evals from snapshots of live systems rather than hand-picked historical cases, and reach production shadow mode sooner.
  • People: a business DRI (directly responsible individual) with the authority to settle disputed cases, subject matter experts (SMEs) with dedicated weekly time for review, an engineer who can build and deploy the connectors, an executive sponsor who can remove blockers, and teams that are ready to adopt the new process. Even a strong agent will have little impact if the organization is not ready to change its ways of working.
  • Security and compliance: the review path identified and started early enough to run in parallel with the build, rather than at go-live.

In our experience, most of the schedule risk in a build sits in this list. We suggest starting access requests, environment provisioning, and security and architecture reviews on day one, since they often depend on other teams and can take longer than the build itself.

A use case that is agent-shaped but not yet ready goes to Delay (Figure 2), with a short list of what needs to change. Use cases that pass both checkpoints get a dedicated team and move on to Phase 2: Discover and design.
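
One way to sketch the two checkpoints as a routing function. The Build and Delay rules follow the text; the field names and status values are the example's own.

```python
from dataclasses import dataclass, field

READINESS_ITEMS = ("systems", "process_knowledge", "data_access", "people", "security")
READY_STATUSES = {"in_place", "firm_date"}  # hypothetical status labels


@dataclass
class UseCase:
    """Hypothetical intake record."""
    name: str
    technical_fit: bool
    commercial_fit: bool
    readiness: dict[str, str] = field(default_factory=dict)


def route(use_case: UseCase) -> tuple[str, list[str]]:
    """Return the bucket and, for Delay, the items that need to change."""
    # Checkpoint 1: agent-shaped?
    if not (use_case.technical_fit and use_case.commercial_fit):
        return "Redirect or Backlog", []
    # Checkpoint 2: every item must be in place or have a firm date.
    gaps = [item for item in READINESS_ITEMS
            if use_case.readiness.get(item) not in READY_STATUSES]
    return ("Delay", gaps) if gaps else ("Build", [])


status = {item: "in_place" for item in READINESS_ITEMS}
status["data_access"] = "requested"
print(route(UseCase("claim review", True, True, status)))  # ('Delay', ['data_access'])
```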

Phase 2: Discover and design

Once a use case has passed prioritization, the next phase is discovery and design. Discovery and design run together because each sharpens the other.

02 Discover the use case

In most enterprises, knowledge of how the work is done today is not written down, and where it is, it is often out of date. It sits with the time-constrained people who do the work, so discovery needs to use their time well.

Discovery moves fastest when you have:

  • Well-defined SOPs;
  • Clearly articulated edge cases;
  • One business DRI who settles conflicting information;
  • SMEs with dedicated review time; and
  • Recordings of discovery sessions for Claude to analyze.

We suggest running discovery as a series of deep-dive sessions with business subject matter experts (SMEs) and engineers. In these sessions, we observe the workflow end to end, capturing each step as well as the systems and tools used.

We also recommend recording baseline metrics (volume, cycle time, error rate, and whatever quality measure the team uses), which become the value baseline for the use case.
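
A small sketch of how those baseline numbers might be computed from a case export. The record fields, the use of rework as a proxy for errors, and the sample cases are assumptions made up for illustration.

```python
from datetime import datetime
from statistics import median


def baseline(cases: list[dict], period_days: int) -> dict[str, float]:
    """Summarize volume, cycle time, and error rate for one period."""
    hours = [(c["closed"] - c["opened"]).total_seconds() / 3600 for c in cases]
    return {
        "cases_per_day": len(cases) / period_days,
        # The median is less sensitive than the mean to a few stuck cases.
        "median_cycle_hours": median(hours),
        # Assumption: a reworked case counts as an error.
        "error_rate": sum(c["reworked"] for c in cases) / len(cases),
    }


# Hypothetical export rows.
export = [
    {"opened": datetime(2026, 3, 2, 9), "closed": datetime(2026, 3, 2, 13), "reworked": False},
    {"opened": datetime(2026, 3, 2, 10), "closed": datetime(2026, 3, 3, 10), "reworked": True},
    {"opened": datetime(2026, 3, 3, 9), "closed": datetime(2026, 3, 3, 17), "reworked": False},
    {"opened": datetime(2026, 3, 4, 9), "closed": datetime(2026, 3, 4, 11), "reworked": False},
]
print(baseline(export, period_days=4))
# {'cases_per_day': 1.0, 'median_cycle_hours': 6.0, 'error_rate': 0.25}
```

Running the same calculation on agent-handled cases later keeps the before and after comparison on identical definitions.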

These sessions produce an Agent Requirement Document (ARD), similar to a product requirement document. It covers:

  • Business problem and impact
  • Current-state workflow
  • Proposed agent scope
  • Guardrails and human review
  • Evaluation and success criteria
  • Security and governance
  • Roles, risks, and timeline

Surfacing the risks and dependencies in each of these sections during discovery gives each one an owner and time to resolve it alongside the build. The same issues found the week before go-live are the unwelcome surprises that typically push the timeline out.

The draft ARD also gives an early indication of whether the scope is too narrow to scale or too wide to be technically feasible. By the end of discovery, it is the working document the agent design starts from.

03 Design the agent architecture

The agent architecture design starts from the current-state process captured in discovery.

Before designing the agent, we suggest reimagining the process: what should the end-to-end workflow look like with an agent in it? Some steps will go away, some will be added, and the flow itself may change.

It helps to plan early how the new process will fit with the related workflows that depend on it. The target state then sets out which steps the agent takes, which stay with people, what those people will do differently, where a person reviews the agent's work, and what happens to a case the agent cannot handle.

We then design the agent architecture for that workflow: the triggers, the tools, the decision points, the escalation paths, and how the work splits into sub-agents and tools. "Building effective agents" lists the composable patterns we reach for first.
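
As a rough sketch, the target state can be written as data so that gaps in the design are easy to spot. The step names, fields, and the two checks are hypothetical examples, not a required schema.

```python
from dataclasses import dataclass
from typing import Optional


@dataclass(frozen=True)
class Step:
    """Hypothetical description of one step in the target workflow."""
    name: str
    owner: str  # "code", "agent", or "human"
    writes: bool = False
    human_review: bool = False
    escalate_to: Optional[str] = None


def design_gaps(steps: list[Step]) -> list[str]:
    """List agent steps that are missing an escalation path or a review point."""
    gaps = []
    for step in steps:
        if step.owner != "agent":
            continue
        if step.escalate_to is None:
            gaps.append(f"{step.name}: no escalation path")
        # Assumed rule for this sketch: agent writes start with a person reviewing.
        if step.writes and not step.human_review:
            gaps.append(f"{step.name}: writes without review")
    return gaps


workflow = [
    Step("check_policy_active", "code"),
    Step("assess_narrative", "agent"),
    Step("draft_decision", "agent", writes=True, human_review=True, escalate_to="reviewer"),
    Step("release_payment", "human", writes=True),
]
print(design_gaps(workflow))  # ['assess_narrative: no escalation path']
```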

04 Design the agent platform

Next, we design the agent platform, which includes the MCP servers that connect the agent to the company's systems, the runtime the agent runs in, and the supporting infrastructure around them.

On a first build, we typically design these platform components alongside the use case, because they are hard to get right in the abstract. After that, the platform should carry over, so each new agent in the same business unit builds on it rather than redesigning it.

MCP servers. We decide how each tool in the architecture connects to the company's systems, which in practice means designing the MCP servers. We list the reads and writes each step needs, group them into servers (usually one per source system), and design tools around the agent's tasks rather than mirroring every API endpoint. "Writing effective tools for agents" goes deeper on tool design.
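
A minimal sketch of a task-shaped tool, assuming a hypothetical claims system with three endpoints (faked here with in-memory data). The MCP server wiring is left out; the point is the shape of the function the server would expose.

```python
# Hypothetical data standing in for one source system.
CLAIMS = {"C-1": {"amount": 900, "status": "open", "internal_shard": 7}}
NOTES = {"C-1": ["intake call", "photos received", "adjuster visit booked"]}
DOCUMENTS = {"C-1": ["estimate.pdf"]}


# Hypothetical endpoint wrappers: kept private, not exposed one-to-one as tools.
def _get_claim(claim_id: str) -> dict:
    return CLAIMS[claim_id]


def _list_notes(claim_id: str) -> list[str]:
    return NOTES.get(claim_id, [])


def _list_documents(claim_id: str) -> list[str]:
    return DOCUMENTS.get(claim_id, [])


def get_claim_context(claim_id: str, max_notes: int = 2) -> dict:
    """Return what a reviewer needs to assess one claim, in a single call."""
    try:
        claim = _get_claim(claim_id)
    except KeyError:
        # An actionable message helps the agent recover instead of retrying blindly.
        return {"error": f"No claim {claim_id}. Check the ID format, e.g. C-1."}
    notes = _list_notes(claim_id)
    return {
        "amount": claim["amount"],  # internal-only fields are dropped
        "status": claim["status"],
        "recent_notes": notes[max(len(notes) - max_notes, 0):],
        "documents": _list_documents(claim_id),
    }


print(get_claim_context("C-1"))
```

One call replaces three, and the agent's context holds only the fields the task uses.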

Agent runtime. The agent runtime is the sandboxed environment where the agent runs and its tools execute, and its design must account for isolation, credential handling, and network access. "Securely deploying AI agents" goes deeper on sandboxing options.
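
One common pattern for network access and credentials is a broker outside the sandbox that allowlists hosts and attaches secrets, so the agent never holds them. A minimal sketch of that check, with a hypothetical host name and secret name:

```python
from typing import Mapping
from urllib.parse import urlsplit

# Hypothetical allowlist: host name -> name of the secret used for that host.
ALLOWED_HOSTS = {"claims.internal.example": "CLAIMS_TOKEN"}


def prepare_request(url: str, secrets: Mapping[str, str]) -> dict:
    """Runs outside the sandbox: validate the destination, then add credentials."""
    parts = urlsplit(url)
    # Compare the parsed host name, not a substring of the URL.
    if parts.scheme != "https" or parts.hostname not in ALLOWED_HOSTS:
        raise PermissionError(f"egress blocked: {url}")
    token = secrets[ALLOWED_HOSTS[parts.hostname]]
    return {"url": url, "headers": {"Authorization": f"Bearer {token}"}}


request = prepare_request("https://claims.internal.example/claims/C-1",
                          {"CLAIMS_TOKEN": "placeholder"})
print(request["url"])  # https://claims.internal.example/claims/C-1
```

This only helps if the sandbox has no other route to the network; process isolation still has to come from the runtime itself.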

Supporting infrastructure. Alongside the runtime, the platform must cover container lifecycle management, session state storage, and observability. Setting up these components early shortens production setup later.

The runtime and infrastructure can be hosted by Anthropic (see Claude Managed Agents in public beta), by a third-party provider, or inside your own infrastructure (see Self-hosted Claude Managed Agents, which keeps the managed harness while the agent runs on premises).

In our experience, teams usually decide based on existing constraints rather than on the agent itself: where the data can go, what the platform team already operates, and who will maintain the agent after handover. They also weigh how much infrastructure they are willing and able to manage themselves.

05 Design the acceptance criteria

The acceptance criteria are everything the approvers will judge the agent on, including the most critical components that define its value, risk, and functionality. The criteria cover:

  • Accuracy targets: how they are measured, including sampling coverage and the approach to regression testing.
  • Critical errors: a short list of mistakes, agreed upon with risk and compliance, that the agent must never make or that must always be caught. Tiering types of risk allows the team to set accuracy targets per risk tier.
  • Human-in-the-loop checkpoints: guardrails on high-risk or irreversible actions.
  • Entitlements: which systems and data the agent can read, which it can write to, and what stays human-only.
  • Interaction: how the agent is triggered, where users see its output, and how they escalate or override it.
  • Business metrics: the leading and lagging measures, and how each will be baselined.

We recommend agreeing on these criteria in writing, with the teams who will sign off on them, before the build starts. Treat specific quality targets as a starting point: it is often hard to know what is achievable until you have run real experiments with real data, so adjust them once you have. Then lock the targets before production testing, because a bar that keeps moving is a common reason a go-live is delayed (Figure 5). The agreed bar is a gate for go-live, not a ceiling: the team can continue improving the agent after it is live.

Figure 5: An acceptance bar set after the results compared with one agreed at design time. The first keeps moving, while the second turns go-live into a go/no-go decision.
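
One lightweight way to lock the bar is to keep the criteria as structured data and record a hash of them at sign-off, so any later change is visible. A sketch under that assumption; every key, tier, and number here is a hypothetical placeholder.

```python
import hashlib
import json

# Hypothetical criteria; real values come from the approvers.
criteria = {
    "accuracy_targets": {"critical": 1.0, "high": 0.98, "standard": 0.92},
    "critical_errors": ["approves a claim on a lapsed policy"],
    "human_checkpoints": ["payment release"],
    "entitlements": {"read": ["claims", "policies"], "write": ["case_notes"],
                     "human_only": ["payments"]},
    "interaction": {"trigger": "new case event", "override": "review UI"},
    "business_metrics": {"leading": ["cycle time"], "lagging": ["cost per case"]},
}


def fingerprint(document: dict) -> str:
    """Hash a canonical JSON form, so key order does not change the result."""
    canonical = json.dumps(document, sort_keys=True)
    return hashlib.sha256(canonical.encode("utf-8")).hexdigest()


locked = fingerprint(criteria)  # stored with the written agreement

criteria["accuracy_targets"]["standard"] = 0.95  # someone moves the bar
print(fingerprint(criteria) == locked)  # False
```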

Phase 3: Build, evaluate, and prove it in production

A team building agents typically runs the build in five steps:

  • Build a prototype of the agent;
  • Create the evals that define what good looks like;
  • Hillclimb the agent against those evals;
  • Set up production; and
  • Run the agent in production shadow mode alongside the team that does the work today.

In practice, the steps overlap, as we keep adding to the evals and hillclimbing through production shadow mode, but we find it useful to start them in this order.

06 Build the agent prototype

Here we build the day-zero prototype, using the SOP and the ARD as the basis of the first agent spec. The prototype brings together the agent's core building blocks: the system prompt, the skills that capture how the work is done, the tools it uses to reach company systems, and the knowledge it draws on. These are the same pieces the team will refine during hillclimbing.

We demo the prototype to the SMEs and, once they have reacted to it, build the first working version of the agent on the chosen runtime.

07 Create the evals

We measure the agent against a golden dataset: a set of real cases, with the inputs the agent sees and the outputs the work should produce.

The closer the eval data is to production, the better. The team improves the agent by tuning it against its eval cases, so the longer those cases differ from the work it will actually do, the longer it will underperform in production. The best starting point is a snapshot of every production system the agent reads, for all cases in a period, rather than a set of past cases that SMEs pick and export by hand.

Using production data has two benefits. First, it removes an intermediate step: the team does not need to hillclimb on historical offline data first and then rework the agent once it meets live data. Second, it moves the work of setting up the prod environment ahead of the build rather than leaving it until after.

This approach also spares SMEs from crafting test cases and saves their time for reviewing the agent's output, marking where it went wrong, and giving plain-text feedback on what it should have done.

We usually recommend building a simple review UI so SMEs can do this without touching code. Behind it sits an evaluation harness: one command runs every test case through the agent, grades the results, and reports a score, so each round of feedback can be compared with the last.
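
A minimal sketch of the core of such a harness. The Case fields, the stub agent, the exact-match grader, and the two sample cases are hypothetical stand-ins.

```python
from dataclasses import dataclass
from typing import Callable


@dataclass(frozen=True)
class Case:
    """Hypothetical golden-dataset entry."""
    case_id: str
    inputs: dict
    expected: str
    rationale: str


def run_evals(cases: list[Case], agent: Callable[[dict], str],
              grade: Callable[[str, Case], bool]) -> dict:
    """Run every case, grade it, and report per-case results plus a score."""
    results = {}
    for case in cases:
        try:
            results[case.case_id] = grade(agent(case.inputs), case)
        except Exception:
            # A crash counts as a failure instead of aborting the whole run.
            results[case.case_id] = False
    return {"score": sum(results.values()) / len(results), "results": results}


def stub_agent(inputs: dict) -> str:
    """Hypothetical placeholder for the real agent."""
    return "approve" if inputs["amount"] <= 500 else "deny"


golden = [
    Case("c1", {"amount": 120}, "approve", "small claim, active policy"),
    Case("c2", {"amount": 900}, "escalate", "cause of damage is unclear"),
]
report = run_evals(golden, stub_agent, lambda output, case: output == case.expected)
print(report)  # {'score': 0.5, 'results': {'c1': True, 'c2': False}}
```

Keeping per-case results, not just the score, is what lets one round be compared with the last.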

An agent turns that feedback into proposed prompt or skill changes for an engineer to review, and each correction becomes a new eval case.

If read access to live data is not available early, the team can start from historical cases, with SMEs annotating the reasoning behind each outcome. This gets the build moving, but usually creates more work in production shadow mode, because historical records lean toward the common paths and rarely include the reasoning.

Synthetic data can also look like a good workaround, but we advise against relying on it beyond first prototypes, since it is hard to build high-quality evals from it. A better option is sanitized and masked historical data that keeps the structure and messiness the agent will actually face.

Whichever source the team uses to create evals, a few rules hold:

  • Freeze inputs as the agent sees them. No pre-cleaning or cherry-picking: if production data is messy, the eval data should be messy too.
  • Match production proportions. Cover common paths, edge cases, and known hard variants in roughly the same mix the team sees today.
  • Keep the rationale, not just the label. A pass or fail with no reasoning tells you the agent is wrong, but gives no context to help fix the issue.
  • Version and lock the set. Hillclimb against a frozen version and add new cases to the next one. Sometimes a case turns out to be wrong and needs to be removed or corrected, especially when the set is small. When that happens, account for it before comparing two agent runs, so that a score change reflects a change in the agent and not in the eval set.
  • Keep a held-out set. Repeated changes to prompts and skills can tune the agent to the eval set rather than the task. Keep a set of cases the team does not use for hillclimbing and check against it before each release.
  • Agree on sensitive data handling. Settle how sensitive data is handled before any of it moves.
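
The versioning and held-out rules can be sketched in a few lines. Hash-based assignment is one possible way to keep the held-out set stable as cases are added; the 20 percent share, the data layout, and the sample runs are assumptions.

```python
import hashlib


def is_held_out(case_id: str, percent: int = 20) -> bool:
    """Stable split: a case keeps its assignment across dataset versions."""
    bucket = int(hashlib.sha256(case_id.encode("utf-8")).hexdigest(), 16) % 100
    return bucket < percent  # percent=20 is an assumed share


def comparable_delta(old_set: dict, new_set: dict,
                     old_run: dict[str, bool], new_run: dict[str, bool]) -> float:
    """Score change over cases that are identical in both dataset versions."""
    shared = [cid for cid, case in old_set.items() if new_set.get(cid) == case]
    if not shared:
        raise ValueError("no unchanged cases to compare")
    old_score = sum(old_run[cid] for cid in shared) / len(shared)
    new_score = sum(new_run[cid] for cid in shared) / len(shared)
    return new_score - old_score


# Hypothetical sets: case ID -> (inputs, expected). c3 was relabeled, c4 is new.
v1 = {"c1": ("a", "approve"), "c2": ("b", "deny"), "c3": ("c", "approve")}
v2 = {"c1": ("a", "approve"), "c2": ("b", "deny"), "c3": ("c", "deny"), "c4": ("d", "deny")}
run_on_v1 = {"c1": True, "c2": False, "c3": False}
run_on_v2 = {"c1": True, "c2": False, "c3": True, "c4": True}
print(comparable_delta(v1, v2, run_on_v1, run_on_v2))  # 0.0
```

The raw score here rises from 1 of 3 to 3 of 4, yet nothing improved on the unchanged cases: the gain came entirely from the relabeled and newly added cases.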

Next, we recommend turning the acceptance criteria from Phase 2 into graders. These are either code-based checks, where an answer can be matched, or model-based scoring against an SME-drafted rubric for judgment calls (with SMEs reviewing a sample).

We typically weight the graders by what an error costs. In most regulated workflows, a missed error matters far more than a false alarm. "Demystifying evals for AI agents" is the reference we work from.
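
A small sketch of cost weighting for a task where the agent flags errors. The 10-to-1 ratio between a miss and a false alarm is an assumed value; the real weights would come from the acceptance criteria.

```python
MISS_COST = 10.0         # assumed: an error was present but not flagged
FALSE_ALARM_COST = 1.0   # assumed: a clean case was flagged


def cost_per_case(has_error: list[bool], flagged: list[bool]) -> float:
    """Average weighted error cost; lower is better."""
    total = 0.0
    for actual, predicted in zip(has_error, flagged):
        if actual and not predicted:
            total += MISS_COST
        elif predicted and not actual:
            total += FALSE_ALARM_COST
    return total / len(has_error)


# Hypothetical labels: both versions get 4 of 5 cases right.
truth = [True, True, False, False, False]
version_a = [True, False, False, False, False]  # one miss
version_b = [True, True, True, False, False]    # one false alarm
print(cost_per_case(truth, version_a), cost_per_case(truth, version_b))  # 2.0 0.2
```

Plain accuracy would rank the two versions as equal, while the weighted cost separates them.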

08 Hillclimb on the evals

By hillclimbing, we mean iteratively refining the agent's instructions to improve its performance on a benchmark until the agent meets the acceptance criteria. The team typically uses Claude Code-based workflows to review agent runs, identify failure modes, and propose improvements. An iteration usually looks like this:

  1. Run the full set. Run every case, ideally with several trials each.
  2. Read the traces. Have SMEs look at the output and the full transcript (the tool calls, reasoning, and intermediate results) to identify which steps the agent got right and which it got wrong.
  3. Cluster the failures. The team uses Claude Code to parse large numbers of agent trajectories and SME feedback. This helps identify root causes and report clusters of failure modes, such as stopping before verifying the output or choosing the wrong tool. We typically fix the most common mode first, rather than the most recent case. Clustering before patching is what keeps the agent tuned to the end-to-end workflow rather than to individual cases.
  4. Patch the primitives. Change the system prompt, tools, or skills to close that failure mode, then rerun the full set to confirm it improved and that nothing else regressed.
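
The bookkeeping behind steps 3 and 4 might look like the sketch here. It assumes each failing trial has already been tagged with a failure mode by a reviewer or a model; the tags, trial results, and noise tolerance are hypothetical.

```python
from collections import Counter


def rank_failure_modes(failures: list[tuple[str, str]]) -> list[tuple[str, int]]:
    """Rank modes by distinct cases affected, so repeat trials do not inflate counts."""
    counts = Counter(mode for _case_id, mode in set(failures))
    return sorted(counts.items(), key=lambda item: (-item[1], item[0]))


def regressions(before: dict[str, list[bool]], after: dict[str, list[bool]],
                tolerance: float = 0.34) -> list[str]:
    """Cases whose pass rate across trials fell by more than the tolerance."""
    def rate(trials: list[bool]) -> float:
        return sum(trials) / len(trials)

    # Assumed tolerance: with three trials, a single flip is treated as noise.
    return [cid for cid in before if rate(before[cid]) - rate(after[cid]) > tolerance]


tagged = [("c2", "wrong tool"), ("c2", "wrong tool"),
          ("c5", "no verification"), ("c7", "no verification")]
print(rank_failure_modes(tagged))  # [('no verification', 2), ('wrong tool', 1)]

before_patch = {"c1": [True, True, True], "c2": [False, False, True]}
after_patch = {"c1": [True, False, False], "c2": [True, True, True]}
print(regressions(before_patch, after_patch))  # ['c1']
```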

We often fix the ground truth as well as the agent. For example, a claims reviewer might have labeled a case "approve," while the agent correctly denied it because the policy was updated last quarter.

We also recommend shipping versioned releases so there is a clear record of which version produced which result, and continuing until the agent meets the acceptance criteria on the golden dataset.

Before starting, teams may set a budget and a stop rule for hillclimbing, since each round runs every case along with the graders, and the cost of long agent runs can add up quickly. Teams can use a smaller subset of cases for quick checks outside of the hillclimb loop, and save full runs for changes worth confirming.
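
A sketch of what a budget and stop rule could look like: stop when the target is met, when the next round would exceed the budget, or when scores plateau. The prices, patience window, and minimum gain are all assumed values.

```python
from typing import Optional


def round_cost(cases: int, trials: int, agent_cost: float, grader_cost: float) -> float:
    """Every trial pays for one agent run and one grading pass."""
    return cases * trials * (agent_cost + grader_cost)


def stop_reason(scores: list[float], spent: float, next_cost: float, target: float,
                budget: float, patience: int = 3, min_gain: float = 0.01) -> Optional[str]:
    """Return why hillclimbing should stop, or None to run another round."""
    if scores and scores[-1] >= target:
        return "target met"
    if spent + next_cost > budget:
        return "budget reached"
    # Plateau: the last `patience` rounds barely beat the best earlier round.
    if len(scores) > patience and max(scores[-patience:]) - max(scores[:-patience]) < min_gain:
        return "plateau"
    return None


# Hypothetical numbers: 200 cases, 3 trials, 0.75 per run, 0.25 per grading pass.
cost = round_cost(200, 3, 0.75, 0.25)
history = [0.70, 0.82, 0.82, 0.825, 0.82]
print(cost, stop_reason(history, cost * len(history), cost, target=0.92, budget=5000))
# 600.0 plateau
```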

Figure 6: The four-step hillclimb loop, next to versioned releases rising toward the acceptance bar. Figures are illustrative.

09 Set up the prod environment

Once the agent clears the bar on the golden dataset, we promote the stack into the production environment. The internal build team:

  • Deploys the MCP servers, containers, and agent runtime from the test environment into production;
  • Repoints each tool at the production systems of record with production credentials;
  • Integrates the agent with the surrounding systems it reads from and writes back to, such as case management, ticketing, or document stores;
  • Implements the trigger workflow that starts the agent, such as a schedule, an event from an upstream system, or a user request;
  • Deploys the agent UI where users and reviewers see its output and act on it; and
  • Implements the agent identity, access controls, and entitlements agreed in the acceptance criteria.

Once the environment is set up, we recommend running a production smoke test to confirm the agent reaches every tool and can complete a case.
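
A minimal sketch of such a smoke test, assuming each tool has a cheap read-only probe and that a designated test case can be run end to end. The tool names and probes are hypothetical.

```python
from typing import Callable


def smoke_test(probes: dict[str, Callable[[], object]],
               run_test_case: Callable[[], bool]) -> list[str]:
    """Return a list of problems; an empty list means the smoke test passed."""
    problems = []
    for tool, probe in probes.items():
        try:
            probe()
        except Exception as error:
            # Keep going so one run reports every unreachable tool.
            problems.append(f"{tool}: {type(error).__name__}: {error}")
    # The end-to-end case is only attempted once all tools respond.
    if not problems and not run_test_case():
        problems.append("end-to-end case did not complete")
    return problems


def denied_probe() -> None:
    """Hypothetical probe simulating a missing production entitlement."""
    raise PermissionError("missing entitlement")


found = smoke_test({"case_management": lambda: "ok", "ticketing": denied_probe},
                   run_test_case=lambda: True)
print(found)  # ['ticketing: PermissionError: missing entitlement']
```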

10 Run in production shadow mode

With the production stack in place, we run the agent on live cases alongside the current process, without acting on its outputs. SMEs grade the agent and the current process on the same rubric.

Any agent errors found through this process are added to the golden dataset, and the team continues hillclimbing. Shadow mode also builds confidence in the agent before go-live, measures cost and latency, and surfaces the integration problems that never appear in a test environment.
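
One possible way to run without acting on outputs is to swap the agent's write tool for a recorder. In this sketch, the recorder, the stub agent, and the sample cases are all hypothetical.

```python
import time
from typing import Callable


class RecordingWriter:
    """Hypothetical stand-in for a write tool: logs the call, changes nothing."""

    def __init__(self) -> None:
        self.intended: list[tuple[str, str]] = []

    def __call__(self, case_id: str, decision: str) -> None:
        self.intended.append((case_id, decision))


def run_shadow(cases: list[dict], agent: Callable[[dict, RecordingWriter], str],
               current_outcomes: dict[str, str]) -> list[dict]:
    """Run the agent on live cases and pair its output with the current process."""
    rows = []
    for case in cases:
        writer = RecordingWriter()
        start = time.perf_counter()
        decision = agent(case, writer)
        rows.append({
            "id": case["id"],
            "agent": decision,
            "current": current_outcomes[case["id"]],
            "seconds": time.perf_counter() - start,
            "intended_writes": writer.intended,
        })
    return rows


def stub_agent(case: dict, write: RecordingWriter) -> str:
    """Hypothetical placeholder for the real agent."""
    decision = "approve" if case["amount"] <= 500 else "escalate"
    write(case["id"], decision)
    return decision


live = [{"id": "c1", "amount": 120}, {"id": "c2", "amount": 900}]
shadow_rows = run_shadow(live, stub_agent, {"c1": "approve", "c2": "deny"})
print([row["id"] for row in shadow_rows if row["agent"] != row["current"]])  # ['c2']
```

A disagreement is not automatically an agent error, since either side may be wrong until SMEs grade both. Withholding write credentials during shadow mode is a stronger safeguard than the recorder alone.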

Phase 4: Go live

11 Finalize go-live sign-off

By this point, the go-live decision should be close to mechanical: stakeholder teams agreed to the criteria in Phase 2, and the evidence against those criteria was gathered in Phase 3.

The team records the go/no-go decision with the evidence and finalizes sign-off from the business sponsor as well as any required governance stakeholders.
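
To show how mechanical the check can be, here is a minimal sketch that compares evidence with the agreed targets and lists any blockers. The tiers, numbers, and approver roles are hypothetical.

```python
def go_no_go(targets: dict[str, float], measured: dict[str, float],
             uncaught_critical_errors: int, required: set[str], signed: set[str]) -> dict:
    """Return the decision together with the blockers behind it."""
    blockers = []
    for tier, target in targets.items():
        if tier not in measured:
            # Missing evidence blocks the decision just as a miss does.
            blockers.append(f"{tier}: no evidence")
        elif measured[tier] < target:
            blockers.append(f"{tier}: {measured[tier]} is below {target}")
    if uncaught_critical_errors > 0:
        blockers.append(f"uncaught critical errors: {uncaught_critical_errors}")
    blockers += [f"missing sign-off: {role}" for role in sorted(required - signed)]
    return {"decision": "no-go" if blockers else "go", "blockers": blockers}


# Hypothetical inputs.
record = go_no_go(
    targets={"critical": 1.0, "standard": 0.92},
    measured={"critical": 1.0, "standard": 0.94},
    uncaught_critical_errors=0,
    required={"business_sponsor", "risk", "security"},
    signed={"business_sponsor", "risk"},
)
print(record)  # {'decision': 'no-go', 'blockers': ['missing sign-off: security']}
```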

Two failure modes are still common at this phase:

  • No single decision owner. Several stakeholders each hold part of the decision, so go/no-go stalls with no one able to make the call.
  • Operations are not ready. There is no named owner, rollback trigger, or trained team yet. In regulated settings, the governance documents may not reflect the new process.

This is where agreeing on acceptance criteria early, with the right stakeholders, pays off. The approvers are confirming a bar they set, using evidence they asked for.

Phase 5: Sustain

Once the agent is signed off, the last phase is to roll it out and keep it working. Unlike Phases 1 to 4, this phase does not end until the agent is retired.

12 Plan the rollout

Teams need to decide whether to roll an agent out all at once, for certain case types first, or through a time-boxed pilot. In a phased rollout, the team starts with the case types where the agent did best in production shadow mode and then widens the scope.

Human review comes down the same way. Most agents in regulated work launch with a person checking some or all of their output, along with an agreement with the business and risk teams on the evidence that lets them move to reviewing smaller samples.
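
One way to frame that evidence is a standard binomial bound: how many error-free reviews are needed before the team can claim the error rate is under an agreed level? The sketch assumes randomly sampled, independent cases and zero observed errors; the 1 percent level and 95 percent confidence are placeholder values.

```python
import math


def upper_error_bound(clean_reviews: int, confidence: float = 0.95) -> float:
    """Exact one-sided upper bound on the error rate after zero errors in n reviews."""
    # Solve (1 - p) ** n = 1 - confidence for p.
    return 1 - (1 - confidence) ** (1 / clean_reviews)


def reviews_needed(max_error_rate: float, confidence: float = 0.95) -> int:
    """Smallest number of error-free reviews that supports the claimed rate."""
    return math.ceil(math.log(1 - confidence) / math.log(1 - max_error_rate))


# Placeholder agreement: under 1% errors at 95% confidence.
print(reviews_needed(0.01))  # 299
```

If the case mix shifts or the agent changes, the earlier reviews no longer support the bound and the count should restart.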

We also recommend planning the cutover before go-live, including cases already in flight, and defining a rollback trigger specific enough for whoever is on call to act on without a meeting.
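
A rollback trigger that specific could be written as explicit thresholds over a recent window of cases. The metrics and limits in this sketch are assumptions standing in for whatever the business and risk teams agree.

```python
from dataclasses import dataclass

# Assumed limits, for illustration only.
MAX_QA_ERROR_RATE = 0.05
MIN_QA_SAMPLE = 50
MAX_TOOL_FAILURE_RATE = 0.10


@dataclass(frozen=True)
class Window:
    """Hypothetical counters for a recent window of live cases."""
    critical_errors: int
    qa_reviewed: int
    qa_errors: int
    tool_calls: int
    tool_failures: int


def rollback_reasons(w: Window) -> list[str]:
    """Any returned reason means roll back now and discuss afterward."""
    reasons = []
    if w.critical_errors > 0:
        reasons.append("critical error reached production")
    # Require a minimum sample so a handful of reviews cannot trip the trigger.
    if w.qa_reviewed >= MIN_QA_SAMPLE and w.qa_errors / w.qa_reviewed > MAX_QA_ERROR_RATE:
        reasons.append("QA error rate over limit")
    if w.tool_calls > 0 and w.tool_failures / w.tool_calls > MAX_TOOL_FAILURE_RATE:
        reasons.append("tool failure rate over limit")
    return reasons


print(rollback_reasons(Window(0, 60, 5, 400, 12)))  # ['QA error rate over limit']
```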

The team also trains the people who will work with the agent. They need to know what it does, what it does not do, how to escalate, and how to override it. And they need to know that overriding it is expected rather than a sign that something has gone wrong.

Training is not enough on its own, so plan for change management too. Explaining how the agent works often does not change how people work. For each group of users, explain why they should use it: what gets easier for them, what changes in their day, and what stays with them.

13 Maintain the agent

We recommend naming an owner for the agent before it goes live, usually the tech lead for the use case along with the SME lead. The owner keeps the runbooks, eval suite, prompts, and rollback procedure current. This allows people other than the original build team to run and change the agent.

We also help the owner bring the agent into the company's existing release process, so that changes to prompts, tools, or the model are reviewed, tested against the eval suite, and rolled out in stages, as they would be for any other production system. In some cases, we review these release processes and governance frameworks ahead of the build and recommend changes to adapt them for agent building.

Once the agent is live, the owner is responsible for two key things:

  • Measuring the agent. Run sampled QA on live output and regression evals on every change, including model upgrades, and set alerts on drift and on cost per case. When reviewers find a case the agent got wrong, add it to the golden dataset so the next change is tested against it. With the eval suite in place, the team can treat a model upgrade as a routine change rather than a project.
  • Keeping the agent and the SOP in step. When a procedure changes, update the agent's instructions at the same time, so the agent is not working from old and new guidance side by side. The same applies in reverse: each decision SMEs make during the build goes back into the SOP, so the enterprise ends up with sharper procedures for its people as well as for its agent.
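
The drift and cost alerts mentioned under measuring the agent could start as simply as this sketch. Using total variation distance on the case-type mix is one choice among several, and the thresholds and sample counts are assumptions.

```python
def mix_shift(baseline: dict[str, int], live: dict[str, int]) -> float:
    """Total variation distance between two case-type mixes (0 = same, 1 = disjoint)."""
    base_total, live_total = sum(baseline.values()), sum(live.values())
    return 0.5 * sum(
        abs(baseline.get(kind, 0) / base_total - live.get(kind, 0) / live_total)
        for kind in baseline.keys() | live.keys()
    )


def alerts(baseline_mix: dict[str, int], live_mix: dict[str, int],
           baseline_cost: float, live_cost: float,
           max_shift: float = 0.15, max_cost_ratio: float = 1.25) -> list[str]:
    """Compare live traffic with the launch baseline; both limits are assumed values."""
    raised = []
    if mix_shift(baseline_mix, live_mix) > max_shift:
        raised.append("case mix drift")
    if live_cost > baseline_cost * max_cost_ratio:
        raised.append("cost per case")
    return raised


# Hypothetical counts and costs.
launch_mix = {"standard": 80, "complex": 20}
this_week = {"standard": 55, "complex": 45}
print(alerts(launch_mix, this_week, baseline_cost=1.0, live_cost=1.1))  # ['case mix drift']
```

A shift in the case mix also suggests the golden dataset may no longer match production proportions.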

A repeatable process is as valuable an output as the agent

The production agent is just one output. The others are:

  • Use case prioritization checkpoints
  • MCP servers
  • Agent runtime
  • Eval suite
  • Acceptance criteria framework
  • Runbooks
  • A team that has now been through the loop once and has a deeper understanding of the agent build methodology

We are often asked how long this takes. In our experience, the build itself is rarely the long pole. Environment setup, system access, expert availability, scope definition, and sign-off are.

Teams shorten these by checking technical readiness before kickoff, naming SMEs with time actually allocated, and agreeing on acceptance criteria with the approvers up front.

Acknowledgements

Written by Abby Sticha, with contributions from Giorgio Demarchi, Alex Paris, Garvan Doyle, Joe Sweeny, Alena Fedorenko, and the rest of Anthropic's FDE team.
