How Anthropic's finance team uses Claude to shape the narrative behind the numbers

Alice Fong, on the corporate finance and strategy team at Anthropic, shares how she uses Claude to maintain a single coherent financial narrative for the CFO and board, and free up 10 to 20 hours a week for higher-impact work.

  • Product: Claude Cowork
  • Date: May 22, 2026
  • Reading time: 8 min

In finance, your job is to shape the story behind the numbers: explaining why a key metric shifted, setting expectations based on market trends, and connecting financial results to product strategy. But it's easy to spend most of your time just making sure the numbers are right—re-reading a deck for the fourth time after the figures refresh again—instead of thinking about what those figures mean.

For example, I'm responsible for running the analysis and pulling the metrics that go into the quarterly board deck our team prepares for the CFO. By the time a deck ships, I’ve usually revised it several times. The numbers keep getting refreshed until the morning the deck goes out, and every refresh means checking the commentary against the latest figures. On top of that, the deck is collaborative, with partners updating their own slides simultaneously. Every update means the entire narrative has to be re-baselined: Does the commentary on slide 4 still reconcile with the figure on slide 17? Did someone introduce a metric without defining it? I used to re-read the entire deck each time to make sure the story was still consistent.
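
To show how mechanical part of that re-reading is, here is a minimal sketch of the "undefined metric" check. It assumes metrics appear as all-caps abbreviations and are defined by writing them in parentheses; the function name `undefined_metrics` and the slide text are hypothetical, and this is an illustration of the check rather than how Claude performs it.

```python
import re

# Assumption: metrics are 2-5 letter all-caps abbreviations, and a slide
# defines one by putting it in parentheses, e.g. "gross margin (GM)".
ABBREVIATION = re.compile(r"\b[A-Z]{2,5}\b")
DEFINITION = re.compile(r"\(([A-Z]{2,5})\)")


def undefined_metrics(slides: dict[int, str]) -> dict[str, int]:
    """Hypothetical helper: map each abbreviation to the first slide that
    uses it before it has been defined."""
    defined: set[str] = set()
    flagged: dict[str, int] = {}
    for number in sorted(slides):  # read the deck in slide order
        text = slides[number]
        # A definition on the same slide counts for that slide.
        defined.update(DEFINITION.findall(text))
        for term in ABBREVIATION.findall(text):
            if term not in defined:
                flagged.setdefault(term, number)  # keep the earliest slide
    return flagged


# Made-up slide text, for illustration only.
deck = {
    4: "Annual recurring revenue (ARR) grew on enterprise demand.",
    9: "NRR held steady while ARR grew.",
    17: "Net revenue retention (NRR) is shown by cohort.",
}
print(undefined_metrics(deck))  # {'NRR': 9}
```

Slide order matters here: a definition on slide 17 does not help a reader who first meets the term on slide 9.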

Claude does all of this for me now: it holds the integrity layer underneath the work, so my time goes to the narrative on top. It is also part of my monthly review process and my model audits, giving me back time for collaborating with my team, thinking creatively, and handling the parts of finance that require judgment.

A bird’s-eye view of a fast-moving business

I joined Anthropic's corporate finance and strategy team in March 2025. Corporate finance sits at the center of the finance organization: the other finance teams partner directly with the business—go-to-market finance with sales, for example—and everything they learn flows back to us. Our job is to prepare the narrative that the CFO and the board need to see: how revenue performed, what's happening to margins, how cash is being deployed, and what it means for the rest of the year.

That narrative has to stay coherent while the business changes underneath it. At Anthropic, that means product launches, model launches, pricing changes, and shifts in how we segment our sales motion, among other factors, often all in the same week. Corporate finance has to absorb the full rate of change of the company and still hand the board a story that holds together.

How I use Claude across my workflows

I use Claude Cowork and Claude for Excel in parallel: Claude Cowork helps me write and synthesize information in a document or deck, and Claude for Excel lets me edit with Claude directly in the financial model.

Working on the board deck I mentioned earlier, I hand the file to Claude Cowork and ask it to validate that every number and claim reconciles to a single source of truth. I also ask it to read the narrative the way a board member would, flagging where it contradicts itself or assumes context the reader doesn't have. Claude catches things I'd otherwise miss, and it does it every time the numbers move, not just once.
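
The numeric half of that request can be sketched as a comparison of each printed figure against one table of source values. The sketch below assumes the figures have already been extracted from the slides, and that a figure reconciles if it equals the source value rounded to the precision shown; the `Claim` type, the metric names, and all values are hypothetical.

```python
from dataclasses import dataclass
from decimal import ROUND_HALF_UP, Decimal


@dataclass(frozen=True)
class Claim:
    """Hypothetical record of one figure printed on a slide."""
    slide: int
    metric: str
    shown: str  # kept as text so the printed precision is preserved


def reconcile(claims: list[Claim], source: dict[str, Decimal]) -> list[str]:
    """Return one message per claim that does not tie to the source."""
    issues = []
    for claim in claims:
        if claim.metric not in source:
            issues.append(f"slide {claim.slide}: {claim.metric} has no source value")
            continue
        shown = Decimal(claim.shown)
        # Assumption: slides round half up. quantize() rounds the source
        # value to the same number of decimal places the slide displays.
        expected = source[claim.metric].quantize(shown, rounding=ROUND_HALF_UP)
        if shown != expected:
            issues.append(
                f"slide {claim.slide}: {claim.metric} shows {shown}, "
                f"source rounds to {expected}"
            )
    return issues


# Made-up values, for illustration only.
source = {"revenue_musd": Decimal("102.46"), "gross_margin_pct": Decimal("61.25")}
claims = [
    Claim(4, "revenue_musd", "102.5"),
    Claim(6, "gross_margin_pct", "61"),
    Claim(9, "cash_musd", "40"),
    Claim(17, "revenue_musd", "101.9"),  # stale after a refresh
]
for issue in reconcile(claims, source):
    print(issue)
# slide 9: cash_musd has no source value
# slide 17: revenue_musd shows 101.9, source rounds to 102.5
```

Comparing every slide to the source, rather than slides to each other, also catches the case where two slides agree on the same stale number.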

Another example is our monthly financial review, a Google Doc with a tab for each month, structured as a variance analysis against forecast. When I'm ready to write up a month, I drop the relevant financial table from our model into the doc, link the supporting context, and ask Claude Cowork to write the first pass in the voice we already use: revenue was A versus B, off by C%, driven by D. I edit from there. A consistent voice from month to month matters as much as the numbers, and Claude maintains it when I point it to the prior month’s write-up.
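
The "A versus B, off by C%, driven by D" pattern has simple arithmetic behind it. A minimal sketch, assuming C is the variance as a percentage of forecast, amounts are in millions of dollars, and D is the largest driver pushing in the same direction as the variance; the function name `variance_line`, the driver labels, and the figures are hypothetical.

```python
import math


def variance_line(metric: str, actual: float, forecast: float,
                  drivers: dict[str, float]) -> str:
    """Hypothetical helper: draft one line of variance commentary."""
    if forecast == 0:
        raise ValueError("percentage variance is undefined for a zero forecast")
    variance = actual - forecast
    # The drivers should explain the whole gap, or the story is incomplete.
    if not math.isclose(sum(drivers.values()), variance, abs_tol=0.05):
        raise ValueError("drivers do not sum to the variance")
    # Assumption: C = (A - B) / |B|, expressed as a percentage.
    pct = variance / abs(forecast) * 100
    # Assumption: D is the biggest driver in the direction of the variance.
    pick = max if variance >= 0 else min
    top = pick(drivers, key=drivers.get)
    return (f"{metric} was ${actual:.1f}M versus ${forecast:.1f}M forecast, "
            f"off by {pct:+.1f}%, driven by {top}.")


# Made-up figures, for illustration only.
line = variance_line("Revenue", 94.0, 100.0,
                     {"delayed renewals": -8.0, "new customers": 2.0})
print(line)
# Revenue was $94.0M versus $100.0M forecast, off by -6.0%, driven by delayed renewals.
```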

As Claude and our product surfaces improve, so does the way I work with them. Claude for Excel, for example, once couldn't follow references across tabs; now it can trace a balance sheet that won't balance through multiple tabs to find the root cause. When I open a model I haven't seen before, I ask Claude to summarize the key drivers and flag structural issues before I invest time in it.
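
One way to picture that kind of trace is as a depth-first walk over cell references, starting at the balance check. The sketch below assumes every reference is written as `Tab!Cell` (no ranges or named cells), that constants belong only on an `Inputs` tab, and that the culprit is a hardcoded value. The workbook and the function name `hardcode_paths` are hypothetical, and this is not a description of how Claude for Excel works internally.

```python
import re

# Assumption: every reference is fully qualified, e.g. "IS!B7".
REFERENCE = re.compile(r"\b[A-Za-z]+![A-Z]+[0-9]+\b")


def hardcode_paths(book: dict, start: str, input_tab: str = "Inputs") -> list[list[str]]:
    """Hypothetical helper: follow precedents from `start` and return the
    path to each constant that sits outside the input tab."""
    paths, seen, stack = [], set(), [[start]]
    while stack:
        path = stack.pop()
        cell = path[-1]
        if cell in seen:  # skip shared precedents and circular references
            continue
        seen.add(cell)
        content = book[cell]
        if isinstance(content, str) and content.startswith("="):
            stack.extend(path + [ref] for ref in REFERENCE.findall(content))
        elif not cell.startswith(input_tab + "!"):
            paths.append(path)
    return paths


# Made-up model: the check cell works out to 65 - 20 - 42 = 3 instead of 0.
workbook = {
    "BS!B10": "=BS!B2-BS!B5-BS!B6",       # assets - debt - equity
    "BS!B2": "=CF!B9",                    # cash
    "BS!B5": "=Inputs!B3",                # debt
    "BS!B6": "=Equity!B4",                # equity
    "CF!B9": "=Inputs!B1+IS!B7",          # opening cash + net income
    "IS!B7": "=Inputs!B4-Inputs!B5",      # net income = 15
    "Equity!B4": "=Inputs!B2+Equity!B3",  # opening equity + net income
    "Equity!B3": 12,                      # pasted value; should be =IS!B7
    "Inputs!B1": 50, "Inputs!B2": 30, "Inputs!B3": 20,
    "Inputs!B4": 100, "Inputs!B5": 85,
}
for found in hardcode_paths(workbook, "BS!B10"):
    print(" -> ".join(found))
# BS!B10 -> BS!B6 -> Equity!B4 -> Equity!B3
```

Returning the full path, not just the offending cell, gives a reviewer the chain of references to confirm before changing anything.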

Across all of these workflows (narrative integrity on board materials, model diagnostics in Sheets and Excel, and first-pass commentary in Claude Cowork), I've reclaimed hours that now go straight into the work that requires judgment: framing, scenario questions, and forward-looking analysis.

| Workflow                 | Cadence    | Tool                                  | What Claude does                                                  |
|--------------------------|------------|---------------------------------------|-------------------------------------------------------------------|
| Board deck               | Quarterly  | Claude Cowork                         | Reconciles numbers across slides and checks narrative consistency |
| Monthly financial review | Monthly    | Claude Cowork                         | Drafts first-pass commentary in the established voice             |
| Financial model work     | As needed  | Claude for Excel                      | Traces references across tabs and diagnoses model issues          |
| Cross-team context       | Continuous | Google Workspace and Slack connectors | Pulls decisions and reasoning from docs, email, and Slack         |

Context makes it all work

Claude Cowork works because it sees the same context I do: documents and local files, email, and Slack, to name a few sources of team knowledge. When I come across a doc that matters, I commit it to project memory. When a decision gets made in a long cross-functional thread, I have Claude pull out the conclusion and the reasoning so it's on hand the next time the topic surfaces in a board cycle.

I also keep separate projects for separate audiences: one for the monthly review, one for the board deck. The tone and conventions differ, so the memory does too, and Claude generates the content accordingly.

Claude Cowork across the finance org

Across the finance organization, my colleagues use many of the skills that are now packaged into Claude Cowork plugins for financial services. Here are a few examples of how the CFO organization uses Claude Cowork today:

  • Finance & strategy: Interactive forecasting and cohort dashboards that analysts build themselves from a prompt, with no SQL or engineering involvement needed. A daily revenue and metrics digest lands in leadership’s Slack at 7 a.m.
  • Accounting: General ledger (GL)-to-subledger and bank reconciliations, with breaks classified and reviewer commentary drafted as a first pass. Flux (period-over-period fluctuation) analysis runs on all three financial statements. Anyone on the team can ask Claude a question in Slack and get a sourced answer.
  • Corporate development and IR: Screening reports for three to four acquisition targets a day, built from notes and public data, then rolled up into memos in minutes. The team spends its time on judgment and making the call, not on the first draft.
  • Tax & treasury: Transfer pricing, R&D credit, and nexus questions answered with primary-source citations. Indirect-tax and cash reconciliations run on the same skill pattern as accounting.
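
The reconciliation and flux patterns in the accounting and treasury examples above can be sketched in a few lines. This assumes both ledgers are keyed by a shared reference ID and that a line is flagged for flux only when it crosses both an absolute and a percentage threshold; the break categories, thresholds, function names, and amounts are all hypothetical, not the contents of the plugins.

```python
from decimal import Decimal


def classify_breaks(gl: dict[str, Decimal], subledger: dict[str, Decimal],
                    tolerance: Decimal = Decimal("0.01")) -> dict[str, str]:
    """Hypothetical helper: label every reference that does not tie out."""
    breaks = {}
    for ref in sorted(gl.keys() | subledger.keys()):
        if ref not in subledger:
            breaks[ref] = "missing in subledger"
        elif ref not in gl:
            breaks[ref] = "missing in GL"
        elif abs(gl[ref] - subledger[ref]) <= tolerance:
            continue  # ties out within the assumed one-cent tolerance
        elif gl[ref] == -subledger[ref]:
            breaks[ref] = "sign reversal"
        else:
            breaks[ref] = "amount mismatch"
    return breaks


def flux(current: dict[str, Decimal], prior: dict[str, Decimal],
         min_abs: Decimal, min_pct: Decimal) -> dict[str, Decimal]:
    """Hypothetical helper: return period-over-period changes to explain."""
    flagged = {}
    for line in sorted(current.keys() | prior.keys()):
        before = prior.get(line, Decimal(0))
        change = current.get(line, Decimal(0)) - before
        # Assumption: both thresholds must be met. Multiplying instead of
        # dividing avoids a zero division for lines that are new this period.
        if abs(change) >= min_abs and abs(change) >= min_pct * abs(before):
            flagged[line] = change
    return flagged


# Made-up amounts, for illustration only.
gl = {"INV-1": Decimal(500), "INV-2": Decimal(120),
      "INV-3": Decimal(75), "INV-4": Decimal(300)}
sub = {"INV-1": Decimal(500), "INV-2": Decimal(-120),
       "INV-3": Decimal(57), "INV-5": Decimal(40)}
for ref, label in classify_breaks(gl, sub).items():
    print(ref, label)
# INV-2 sign reversal
# INV-3 amount mismatch
# INV-4 missing in subledger
# INV-5 missing in GL

this_month = {"Revenue": Decimal(112), "Hosting": Decimal(52), "Travel": Decimal(3)}
last_month = {"Revenue": Decimal(100), "Hosting": Decimal(50), "Travel": Decimal(1)}
print(flux(this_month, last_month, Decimal(5), Decimal("0.10")))
# {'Revenue': Decimal('12')}
```

Requiring both thresholds keeps small lines with large percentage swings, like travel here, out of the reviewer's queue.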

Advice for finance teams on getting started with Claude

When I joined Anthropic a year ago, AI tools were mostly LLMs: great at text, not so great with numbers. What pulled me in was watching Claude for Excel improve. I can literally track the difference as models get better.

If you're on the fence, start simple: ask Claude to read a doc and summarize it, then keep pushing the boundaries. It's most valuable on workflows that recur, including board cycles and monthly reviews, where consistency compounds and project memory gets richer every pass. You don't need an elaborate stack; I run almost entirely on Claude Cowork projects, Claude for Excel, and Google Suite Connector.

And if you don't know which Claude surface to use, just ask Claude. With Claude in the loop, I can keep up with the pace of change underneath the work. I get to the insights faster, with fewer surprises or bottlenecks, and I can spend more time on the framing and forward-looking analysis.

Get started with Claude Cowork today.

How Anthropic's finance team uses Claude to shape the narrative behind the numbers | Claude by Anthropic