How Anthropic's sales team rebuilt inbound with Claude Managed Agents

Carl Johnson, a sales development leader at Anthropic, shares how a Claude-powered buying agent now answers most inbound customers, and how that changed the way our sales team works.

  • Product Claude Platform
  • Author Carl Johnson
  • Date September 30, 2026
  • Reading time 10 min

It pains me as a sales leader to admit that not long ago, people who wanted to buy Claude for their company weren’t getting the answers they needed quickly enough. They filled out our Contact Sales form and then waited too long to hear back, sometimes for several days. Most of their questions were simple: what a plan costs, whether there's a seat minimum, or whether we can meet HIPAA’s contract requirements. The answers were in our documentation and support articles, but customers wanted someone to walk them through those answers, quickly.

So we built a buying agent on Claude Managed Agents (beta) that takes a prospect from "I want Claude for my company" to a completed purchase. The buying agent now holds thousands of conversations a day, answers customers’ most pressing questions, and gets them through checkout. The customers it escalates to our team arrive informed and more ready to make purchase decisions: they turn into opportunities more than twice as often as leads from the old form, and close about five days faster. We intentionally made the experience opt-in: customers choose at the start whether they’d like to talk to the agent or to a sales rep.

Why the old inbound process broke

Before we built the buying agent, our inbound process was fairly straightforward. A buyer filled out a form. The lead was routed to a business development rep (BDR), who qualified it and passed it to an account executive. That model works well as long as a team can talk to everyone who’s interested in the product.

We had tens of thousands of inbound requests every month, and our inbound BDR team couldn’t keep up. Reps spent their days answering questions the docs already covered, and we didn’t have an effective way to reach all of the customers in the queue. This wasn't the experience we wanted for our customers.

We wanted every customer to get a knowledgeable answer at any hour and in any language, and to be able to buy however they preferred, which often means without talking to a sales rep. We also wanted our reps to spend their time on the conversations where they could change the outcome.

A buying agent that closes the gap

We deployed the agent where customers were already asking questions: on our Contact Sales and Pricing pages, inside the product, and in our emails. Any customer can find the buying agent within our Claude.ai product as a simple chat experience that helps them understand which plan is best for them. A customer describes what their team needs, the agent asks a few follow-up questions, answers the customer's questions about pricing, security, and data, and then recommends a plan and seat count. Each conversation ends one of three ways:

  • Purchase. The buyer goes straight to checkout.
  • Hand-off. For larger or more complex deals, the agent passes the buyer to a rep along with the full conversation details.
  • A quick answer. Sometimes that's all a customer needs.
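
The three endings can be sketched as a small data model. This is a minimal illustration, not the production agent: the field names and the payload shapes are the sketch's own, and a real agent would likely leave this judgment to the model rather than to hard-coded conditions.

```python
from dataclasses import dataclass, field
from enum import Enum


class Outcome(Enum):
    PURCHASE = "purchase"
    HAND_OFF = "hand_off"
    QUICK_ANSWER = "quick_answer"


@dataclass
class Conversation:
    # Hypothetical fields the agent might fill in as it talks to the buyer.
    seats: int = 0
    is_large_deal: bool = False
    needs_custom_terms: bool = False
    ready_to_buy: bool = False
    transcript: list[str] = field(default_factory=list)


def close_conversation(convo: Conversation) -> tuple[Outcome, dict]:
    """Pick an ending and return the payload the next step needs."""
    if convo.is_large_deal or convo.needs_custom_terms:
        # Larger or more complex deal: the rep receives the full conversation.
        payload = {"seats": convo.seats, "transcript": list(convo.transcript)}
        return Outcome.HAND_OFF, payload
    if convo.ready_to_buy:
        # Checkout only needs the recommended seat count in this sketch.
        return Outcome.PURCHASE, {"seats": convo.seats}
    return Outcome.QUICK_ANSWER, {}
```

The hand-off check comes first so that a complex deal reaches a rep even when the buyer says they are ready to purchase.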

We built the agent to do the same work our sales reps do: understand what the customer is trying to solve, what their current Claude usage looks like, and how we can best help them.

Why did we use Claude Managed Agents?

Under the hood, the buying agent is simple: a prompt, a handful of tools, and Claude, running on Claude Managed Agents. Because the platform takes care of hosting, session management and tool orchestration, our engineers spent their time with sales designing the buying experience instead of building the infrastructure.
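
To make that division of labor concrete, here is a minimal sketch of a generic tool-calling loop. It does not use the Managed Agents API: `search_docs`, `run_turn`, the message and action formats, and the scripted stand-in for Claude are all hypothetical. The prompt and tools are the parts a team writes; the loop is the kind of plumbing a managed platform runs on its behalf.

```python
from typing import Callable

# What the team writes: a prompt, a knowledge base, and tools (all placeholders).
SYSTEM_PROMPT = "Understand customer requirements and recommend the best plan."
KNOWLEDGE = {"billing": "Placeholder article about billing cycles."}


def search_docs(topic: str) -> str:
    """Hypothetical tool: look up an article by topic."""
    return KNOWLEDGE.get(topic, "No article found.")


TOOLS: dict[str, Callable[..., str]] = {"search_docs": search_docs}


# What a platform would run: the loop between the model and the tools.
def run_turn(model: Callable, messages: list[dict], max_steps: int = 5) -> str:
    for _ in range(max_steps):
        action = model(SYSTEM_PROMPT, messages)
        if action["type"] == "reply":
            messages.append({"role": "assistant", "content": action["text"]})
            return action["text"]
        # Record the tool call, run the tool, and feed the result back.
        messages.append({"role": "assistant", "tool_call": action})
        result = TOOLS[action["name"]](**action["args"])
        messages.append({"role": "tool", "content": result})
    raise RuntimeError("no reply within max_steps")


def scripted_model(system: str, messages: list[dict]) -> dict:
    """Stand-in for Claude: calls one tool, then answers from its result."""
    last = messages[-1]
    if last["role"] == "user":
        return {"type": "tool", "name": "search_docs", "args": {"topic": "billing"}}
    return {"type": "reply", "text": f"From our docs: {last['content']}"}


history = [{"role": "user", "content": "When do billing cycles run?"}]
reply = run_turn(scripted_model, history)
```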

We ultimately landed on Managed Agents for the following reasons:

  • Fast to production. One engineer built the initial buying agent on Managed Agents in just a few weeks.
  • Tech & non-tech contributors. Engineering owned the code, but sales and content leads reviewed and edited the system prompt directly in the Console. Changes went to our staging agent first, so anyone could try a tweak before it reached customers.
  • Focus on the domain, not the harness. Managed Agents runs the agent loop, sessions, and hosting. We spent our time on the three things that are specific to selling: the prompt, the tools, and the knowledge base.
  • Versioning makes iteration less expensive. Every change to the agent is saved as its own version. We were on v7 about a week into internal testing, and we kept shipping prompt changes weekly after launch. When needed, we could easily point new sessions back to a previous version.
  • Flexibility to support more use cases. Today, customers discover the agent on our website. Managed Agents supports scheduled runs, which gives us a path to explore other types of customer engagement.
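
The staging and versioning workflow in the list above can be modeled as an append-only list of versions plus a pointer per environment. This is a conceptual sketch rather than the Managed Agents API: `AgentRegistry`, `Session`, and the environment names are hypothetical, and it assumes a session keeps the version it started with.

```python
from dataclasses import dataclass


@dataclass(frozen=True)
class Session:
    # Assumption: a session is pinned to the version it started on.
    version: int
    prompt: str


class AgentRegistry:
    """Hypothetical in-memory store of agent versions."""

    def __init__(self) -> None:
        self._prompts: list[str] = []
        self._pointers: dict[str, int] = {}

    def save(self, prompt: str) -> int:
        """Store a change as a new version and expose it on staging first."""
        self._prompts.append(prompt)
        version = len(self._prompts)
        self._pointers["staging"] = version
        return version

    def point(self, env: str, version: int) -> None:
        """Promote or roll back by moving the environment's pointer."""
        if not 1 <= version <= len(self._prompts):
            raise ValueError(f"unknown version {version}")
        self._pointers[env] = version

    def start_session(self, env: str) -> Session:
        version = self._pointers[env]
        return Session(version, self._prompts[version - 1])


registry = AgentRegistry()
v1 = registry.save("first prompt")
registry.point("production", v1)
v2 = registry.save("tweaked prompt")  # Staging only; production is unchanged.
registry.point("production", v2)      # Promote after review.
in_flight = registry.start_session("production")
registry.point("production", v1)      # Roll back: affects new sessions only.
```

Because old versions are never overwritten, promotion and rollback are the same cheap operation.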

What we learned building the buying agent

Give Claude a goal, not rules. Explaining the goal of the agent worked better than a detailed list of instructions. For example, something as simple as "Your goal is to understand customer requirements, qualify prospects, and recommend the best plan" was more effective than listing out every qualification requirement in a flowchart.

Less is more. We experimented with prompts of varying length, complexity, and structure, and found that the leaner ones worked best. Models today can understand complex, nuanced goals and work backwards from them. In practice, that has meant getting out of Claude's way and giving it the knowledge and context it needs to succeed, such as what seat-based pricing covers or when billing cycles run.
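
A prompt built this way might be little more than a goal followed by reference material. In the sketch below, the goal sentence is the example quoted earlier; the `build_system_prompt` helper, the section layout, and the knowledge entries are placeholders assumed for illustration, not the production prompt.

```python
GOAL = (
    "Your goal is to understand customer requirements, qualify prospects, "
    "and recommend the best plan."
)

# Placeholder entries: real text would come from docs and support articles.
KNOWLEDGE = {
    "Seat-based pricing": "What a seat covers goes here.",
    "Billing cycles": "When billing cycles run goes here.",
}


def build_system_prompt(goal: str, knowledge: dict[str, str]) -> str:
    """Hypothetical helper: one goal, then facts, with no step-by-step rules."""
    sections = [f"{topic}:\n{text}" for topic, text in knowledge.items()]
    return "\n\n".join([goal, *sections])


prompt = build_system_prompt(GOAL, KNOWLEDGE)
```

With this layout, closing a gap in the agent's answers usually means adding a fact to the knowledge entries rather than another branch to a flowchart.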

Use subject matter experts (SMEs) in the development loop. Their input becomes more valuable as agentic coding speeds up development cycles. Because Managed Agents and Claude Code saved them time, our engineers could spend more of it with the sales team shaping a customer-centric experience. We tested the agent early and often, which let us iterate quickly.

Focus on what’s right for the customer. The agent often points small teams to our Team plan instead of Enterprise when that's the better fit for them. We decided that's a feature. A buyer who lands on the right plan instead of being upsold is more likely to stay and to have a better experience.
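
One way to keep that behavior honest would be an offline check that flags any recommendation larger than the smallest plan that fits. The plan names, seat cap and feature names below are placeholder data.

```python
from typing import Optional

# Ordered smallest to largest. Placeholder plans, seat caps and features.
PLANS: list[tuple[str, Optional[int], set[str]]] = [
    ("small_plan", 50, {"feature_a"}),
    ("large_plan", None, {"feature_a", "feature_b"}),
]


def smallest_fit(seats: int, needs: set[str]) -> Optional[str]:
    """Return the first plan whose seat cap and features cover the buyer."""
    for name, max_seats, features in PLANS:
        if (max_seats is None or seats <= max_seats) and needs <= features:
            return name
    return None


def is_upsell(recommended: str, seats: int, needs: set[str]) -> bool:
    """True when the recommended plan is larger than the smallest fit."""
    fit = smallest_fit(seats, needs)
    if fit is None:
        return False  # No listed plan fits, so there is nothing to compare.
    order = [name for name, _, _ in PLANS]
    return order.index(recommended) > order.index(fit)
```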

Treat every agent-to-rep escalation as feedback. Each time the agent passes a buyer to a rep, it explains why. Early on, most of those reasons pointed to things customers couldn't yet do on their own with our self-service products. That feedback shaped how we improved the experience, and the share of conversations that need a person to help close the deal has fallen by about half.
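
A minimal version of that feedback loop is a tally of escalation reasons alongside the share of conversations that were escalated. The record fields, the reason labels, and the sample data below are all made up for illustration, and the sketch assumes the agent's free-text explanations have already been grouped into labels.

```python
from collections import Counter


def escalation_report(
    conversations: list[dict],
) -> tuple[float, list[tuple[str, int]]]:
    """Return the escalated share and the reasons, most frequent first."""
    reasons = Counter(c["reason"] for c in conversations if c["escalated"])
    share = sum(reasons.values()) / len(conversations) if conversations else 0.0
    return share, reasons.most_common()


# Made-up sample records with hypothetical reason labels.
sample = [
    {"escalated": True, "reason": "self_serve_gap"},
    {"escalated": True, "reason": "self_serve_gap"},
    {"escalated": True, "reason": "custom_terms"},
    {"escalated": False, "reason": None},
]
share, top_reasons = escalation_report(sample)
```

The ranked reasons suggest what to fix next, and tracking the share over time shows whether the fixes are working.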

What changed for customers

The agent now holds thousands of conversations a day, around the clock. Customers get their questions answered instantly instead of waiting for a scheduled call or exchanging emails over several days. Many prefer talking to an agent rather than a human, because it gives them quick, informed answers as questions arise. Many of our new self-serve Enterprise customers talk to the buying agent before they buy, and we've found that those who do have a better understanding of what they are buying.

How the agent changed our sales organization

The agent changed how our reps spend their days. Most of the team's time and energy now goes to educating customers earlier in their buying journey, holding more live customer conversations, and meeting people in person at events.

The most impactful change is that our reps now get better-informed leads, which convert to sales opportunities more often than leads from our old contact form and close about five days faster. A rep starts the conversation already knowing what the customer needs, what they've been told, and how we can best help them.

For example, one of our inside sales reps, Ojas, used to exchange about 10 emails to close a deal; now it takes about six. His output on closed-won deals has grown 2.5x since we launched the buying agent, because it lets him focus on well-informed, ready-to-buy customers who just need help getting across the line.

Not long ago, inbound was a queue our team couldn't keep up with. Now it's a conversation any buyer can start at any hour, and our reps spend their time more efficiently. The buying agent is our first step toward agents across the whole customer relationship.

Ready to build your own? Learn more about Claude Managed Agents, or talk to our team about bringing agents to your sales motion.

This article was written by Carl Johnson, with contributions from Izzy Lee, Bobby P., Lina Ochman, Yana Gevorgyan, Jerico Johns, and Taylre Duarte.
