How Brex improves code quality and productivity with Claude Code

Learn how Claude Code breaks down barriers between technical and non-technical teams by making programming easier and more accessible.

  • Product: Claude Code
  • Date: October 30, 2025
  • Reading time: 9 min
Customer story: Brex
94% compliance rate vs. 70% industry standard

When Andy Reed joined Brex as a content designer two years ago, he never imagined he'd be writing code and building Figma plugins.

But that's exactly what happened when Reed embraced Claude Code, Anthropic’s agentic coding solution. His story is just one example of how the intelligent finance platform is transforming the way its teams work.

"I don't know how I would have gotten even half my work done in the past month without Claude Code," Reed said.

To learn more, we spoke with three Brex team members about how they’re using Claude Code:

  • Hércules Gimenes, Software Engineering Lead on the Product AI team
  • Sumeet Marwaha, Head of Data & Analytics
  • Andy Reed, Senior Content Designer

What emerged from these conversations wasn't just a story about productivity gains, though teams report 3-4x improvements on specific tasks. It was a story about reimagining how the company works together to streamline workflows, inspire creative problem-solving, and drive collaboration at scale.

Adopting a mindset shift with agentic coding

For Hércules Gimenes and the Product AI team, Claude Code represented something more profound than a new tool.

"Claude Code offers a mindset shift," he explained. "Instead of being in the driver's seat, you're the reviewer of the changes that Claude introduces. You're guiding the vision and direction."

Anthropic's own approach to this shift is described in The AI-native SDLC playbook.

For how the Claude Code team handles review itself, see How the Claude Code team does code review.

This shift has redefined what "writing code" means at Brex, putting the company’s AI-first principles into action. Rather than spending time on implementation details, engineers now focus on architecture and problem-solving. The result? Better code, not just faster code.

"I don't think I save time using Claude Code," Gimenes said. "I refine the problem itself much more. You can try three approaches for the same problem during the same amount of time, and after the third approach, you have a much clearer understanding and a much cleaner interface."

Breaking down barriers between technical and non-technical roles

While the Product AI team was discovering new ways to iterate on code quality, Reed was experiencing his own revelation.

As a content designer, he found in Claude Code something unexpected: independence.

Previously, updating a simple string meant filing a ticket and waiting for an engineer. Now, Reed opens pull requests (PRs) himself. The real transformation came when he tackled a project that had sat in the backlog indefinitely: integrating comprehensive content guidelines into every component of Brex's design system.

"It would have taken me probably weeks if not months doing it manually," Reed explained. Using Claude Code, he completed the project in a few days, systematically adding content-specific guidelines pulled from internal style guides, accessibility standards, and external best practices.

The impact rippled across teams. Engineers and designers now have content guidelines embedded directly in their tools, eliminating the need for constant cross-referencing and reducing errors before they happen. It’s a small but powerful example of intelligent finance at work: systems running in the background, allowing people to focus on higher-value, creative work.
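
To make "embedded directly in their tools" concrete, here is a minimal sketch of one way to attach guidelines to every component. It assumes each component lives in its own folder with a README.md; the folder layout, marker comments, and function names are hypothetical, not Brex's actual setup.

```python
from pathlib import Path

# Assumption: these marker comments are hypothetical and only delimit the generated section.
START = "<!-- content-guidelines:start -->"
END = "<!-- content-guidelines:end -->"


def render(rules):
    """Format (source, text) pairs as one marked section, keeping each rule's source."""
    lines = [f"- {text} (source: {source})" for source, text in rules]
    return "\n".join([START, "## Content guidelines", *lines, END])


def upsert(doc, rules):
    """Replace an existing guidelines section, or append one if none exists."""
    block = render(rules)
    start, end = doc.find(START), doc.find(END)
    if start != -1 and end > start:
        return doc[:start] + block + doc[end + len(END):]
    return doc.rstrip("\n") + "\n\n" + block + "\n"


def apply_guidelines(root, guidelines):
    """Update every <component>/README.md; return the components that still lack rules."""
    missing = []
    for readme in sorted(Path(root).glob("*/README.md")):  # hypothetical layout
        name = readme.parent.name
        if name not in guidelines:
            missing.append(name)
            continue
        updated = upsert(readme.read_text(encoding="utf-8"), guidelines[name])
        readme.write_text(updated, encoding="utf-8")
    return missing
```

Because the section sits between markers, rerunning the script after a style guide changes replaces the old rules instead of duplicating them.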

Democratizing data access across the organization

Meanwhile, Sumeet Marwaha's Data & Analytics team was solving a different but equally important challenge: making data accessible to everyone at Brex, not just SQL experts.

The team built Brex Explorer, a text-to-SQL interface powered by Claude Code and Model Context Protocol (MCP) servers. Now, a sales manager can ask in plain text: "How many customers exist with over $10 million in their Brex account in Jacksonville, Florida and were onboarded in the last year?" The system translates the question into SQL, runs the query, and summarizes the results.
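
The translate, run, and summarize steps can be sketched in a few lines. This is an illustration rather than Brex Explorer itself: the customers table, its columns, and its rows are made up, an in-memory SQLite database stands in for the real data source, and translate() returns a canned query where a model call would go.

```python
import sqlite3
from datetime import date, timedelta

# Assumption: hypothetical schema and sample rows, for illustration only.
SCHEMA = "CREATE TABLE customers (city TEXT, state TEXT, balance_usd INTEGER, onboarded_on TEXT)"
recent = (date.today() - timedelta(days=30)).isoformat()
old = (date.today() - timedelta(days=800)).isoformat()

conn = sqlite3.connect(":memory:")
conn.execute(SCHEMA)
conn.executemany("INSERT INTO customers VALUES (?, ?, ?, ?)", [
    ("Jacksonville", "FL", 12_000_000, recent),  # meets every condition
    ("Jacksonville", "NC", 15_000_000, recent),  # wrong state
    ("Jacksonville", "FL", 20_000_000, old),     # onboarded too long ago
    ("Jacksonville", "FL", 2_000_000, recent),   # balance too low
])
conn.commit()
conn.execute("PRAGMA query_only = ON")  # reject any write the generated SQL attempts


def translate(question, schema):
    """Hypothetical stand-in for the model call; always returns the same query."""
    return (
        "SELECT COUNT(*) FROM customers "
        "WHERE balance_usd > 10000000 AND city = 'Jacksonville' AND state = 'FL' "
        "AND onboarded_on >= date('now', '-1 year')"
    )


def answer(question):
    sql = translate(question, SCHEMA)        # 1. translate
    (count,) = conn.execute(sql).fetchone()  # 2. run
    return f"{count} matching customer(s)"   # 3. summarize


print(answer("How many Jacksonville, Florida customers over $10 million joined in the last year?"))
# prints "1 matching customer(s)"
```

Running generated SQL on a read-only connection is a design choice of this sketch: a badly translated question can produce a wrong count, but it cannot modify data.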

The real multiplier effect came from the team's AI data engineering agent. Any engineer can now complete tasks that previously required specialized knowledge, like adding a data table along with all the necessary file edits and test configurations.
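
Much of that specialized knowledge amounts to knowing which files have to change together. A minimal sketch, assuming a new table needs a schema file, a test configuration, and a docs page (the paths, check names, and helper functions are all hypothetical), shows how such a convention could be written down for an agent or an engineer to follow.

```python
import json
import sqlite3


def required_files(name):
    # Assumption: hypothetical repository layout.
    return [f"schemas/{name}.sql", f"tests/{name}.json", f"docs/{name}.md"]


def plan_table(name, columns, key):
    """Return {path: contents} for every file a new table needs."""
    if key not in columns:
        raise ValueError(f"key column {key!r} is not defined")
    body = ",\n  ".join(f"{col} {kind}" for col, kind in columns.items())
    ddl = f"CREATE TABLE {name} (\n  {body}\n);\n"

    # Fail early if the generated statement is not valid SQL (SQLite as a stand-in parser).
    scratch = sqlite3.connect(":memory:")
    scratch.executescript(ddl)
    scratch.close()

    # Assumption: hypothetical check names for the test configuration.
    checks = [{"column": key, "rule": rule} for rule in ("not_null", "unique")]
    tests = json.dumps({"table": name, "checks": checks}, indent=2) + "\n"
    docs = f"# {name}\n\nKey column: {key}\n"
    return dict(zip(required_files(name), [ddl, tests, docs]))


def missing_files(name, changed_paths):
    """List required files that a proposed change forgot to include."""
    return [path for path in required_files(name) if path not in changed_paths]


print(missing_files("invoices", {"schemas/invoices.sql"}))
# prints ['tests/invoices.json', 'docs/invoices.md']
```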

"It's like a 4x speed increase across maybe 2x more people that are contributing," Marwaha noted. Claude Code has seen 50% adoption across the org, with Marwaha hoping to reach 100% adoption by month's end.

The unexpected benefits of having an “everything tool”

As teams across Brex adopted Claude Code, surprising use cases emerged. During a company hackathon, Gimenes used Claude Code's headless (non-interactive) mode to build a sophisticated submission agent in just a few hours, work that would typically take days of development.
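
Headless mode lets a script call Claude Code like any other command-line tool. The wrapper below is a minimal sketch, not Gimenes's agent. It assumes the claude CLI is installed and authenticated, and that its JSON output carries result and is_error fields, which is worth checking against the installed version; the function names and tool list are hypothetical.

```python
import json
import subprocess


def build_command(prompt, tools=("Read", "Grep")):
    """Assemble a non-interactive call; the read-only tool list is an example choice."""
    return [
        "claude", "-p", prompt,             # -p prints the response and exits
        "--output-format", "json",          # machine-readable output
        "--allowedTools", ",".join(tools),  # tools that may run without a permission prompt
    ]


def run_headless(prompt, runner=subprocess.run):
    """Run one prompt and return its text; `runner` can be swapped out in tests."""
    done = runner(build_command(prompt), capture_output=True, text=True, check=True)
    payload = json.loads(done.stdout)
    # Assumption: the JSON object includes "is_error" and "result" fields.
    if payload.get("is_error"):
        raise RuntimeError(payload.get("result", "headless run failed"))
    return payload["result"]
```

A call such as run_headless("Summarize the README in three sentences") returns plain text that the next step of a larger agent could validate or submit.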

Reed discovered he could now build tools he never imagined creating, like a Figma plugin that automatically reviews designs against Brex's standards. "It feels like I have the world's best intern," he said.
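
One plausible core for a plugin like this is a walk over a design's layers that tests each text layer against a list of rules. Real Figma plugins are written in JavaScript or TypeScript; this Python sketch shows only the review logic, and its layer fields and three rules are invented examples rather than Brex's standards or Figma's API.

```python
# Assumption: hypothetical rules; each pairs a message with a test that detects a violation.
RULES = [
    ("Text is smaller than 12 px", lambda n: n["font_size"] < 12),
    ("Avoid vague link text", lambda n: "click here" in n["text"].lower()),
    ("Button labels do not end with a period",
     lambda n: n.get("role") == "button" and n["text"].endswith(".")),
]


def walk(node):
    """Yield a layer and all of its descendants, depth first."""
    yield node
    for child in node.get("children", []):
        yield from walk(child)


def review(root):
    """Return (layer name, message) for every rule a text layer breaks."""
    return [
        (node["name"], message)
        for node in walk(root) if "text" in node
        for message, violated in RULES if violated(node)
    ]


# Hypothetical design: one frame holding two text layers.
frame = {"name": "Checkout", "children": [
    {"name": "Title", "text": "Review your payment", "font_size": 20},
    {"name": "Submit", "text": "Pay now.", "font_size": 14, "role": "button"},
]}
print(review(frame))
# prints [('Submit', 'Button labels do not end with a period')]
```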

But perhaps the most significant unexpected benefit has been Claude Code's role as an organizational knowledge repository. In Brex's complex monorepo, built with Kotlin and Bazel, understanding how different systems connect has always been challenging. Now, Claude Code serves as an "oracle" that can answer questions about how the codebase works on demand.

"Traditionally, a design meeting would involve talking about how something should work, but nobody really understands how the sausage was made," Reed explained. "Now I've got the oracle sitting on my other monitor."

Scaling Claude Code best practices across the company

As Claude Code adoption spread across Brex, teams developed best practices that have become standard:

  • Structured Context Management: Each major directory in the monorepo now has its own CLAUDE.md file containing domain-specific context. New engineers can understand Mastercard integration details or banking regulations without relying on tribal knowledge.
  • Automated Documentation: The Product AI team implemented CI/CD checks that flag code changes likely to make documentation outdated and prompt an update. "Having up-to-date documentation is something you can trust. It's so powerful," Gimenes emphasized.
  • Context-Aware Commands: Teams created custom commands that automatically load relevant context. The /submit-pr command, for instance, fetches git status, recent changes, and related PR information before executing.
  • Start with Discovery: "Being able to find what you need is not really stored in some staff engineer's brain anymore," Marwaha observed. "It's in the codebase, accessible to everyone."
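
The first two practices fit together: once each major directory has a CLAUDE.md, a CI job can notice when code changed but its nearest CLAUDE.md did not. The sketch below uses that simple path heuristic, which is an assumption rather than the Product AI team's actual check; the sample paths, the origin/main base branch, and the function names are hypothetical.

```python
import subprocess
from pathlib import PurePosixPath


def git_lines(*args):
    """Run a git command and return its output lines."""
    out = subprocess.run(["git", *args], capture_output=True, text=True, check=True)
    return out.stdout.splitlines()


def nearest_doc(path, docs):
    """Find the closest CLAUDE.md at or above the file's directory."""
    for parent in PurePosixPath(path).parents:
        candidate = str(parent / "CLAUDE.md")
        if candidate in docs:
            return candidate
    return None


def possibly_stale(changed, docs):
    """Return docs whose code changed while the doc itself was left untouched."""
    code = [path for path in changed if not path.endswith(".md")]
    owners = {nearest_doc(path, docs) for path in code}
    return sorted(doc for doc in owners if doc and doc not in changed)


def check_branch(base="origin/main"):  # assumption: base branch name
    changed = git_lines("diff", "--name-only", f"{base}...HEAD")
    docs = {p for p in git_lines("ls-files") if PurePosixPath(p).name == "CLAUDE.md"}
    return possibly_stale(changed, docs)


# Hypothetical change set: only the banking doc was updated alongside its code.
docs = {"CLAUDE.md", "payments/CLAUDE.md", "banking/CLAUDE.md"}
changed = ["payments/mastercard/Client.kt", "banking/Rules.kt", "banking/CLAUDE.md"]
print(possibly_stale(changed, docs))
# prints ['payments/CLAUDE.md']
```

A path match only suggests that a document might be outdated, so the output works better as a prompt for the author than as a hard build failure.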

The future of Claude Code at Brex

Teams at Brex are already planning next-generation applications:

  • The Data team is preparing to tackle projects that were previously out of reach, like analyzing trillions of itemized data points from credit card transactions, work that was too tedious to justify before Claude Code made it feasible. The team is also developing role-specific agents, including one for revenue operations (RevOps) tasks.
  • The Product AI team envisions more sophisticated context management, where documentation updates itself automatically and context remains decentralized yet accessible.

With content designers building technical tools and data analysts democratizing access, Claude Code has become what Gimenes calls an “everything tool,” useful for integrating Brex’s domain knowledge with external best practices.

This adoption also highlights a parallel: the philosophy behind the intelligent finance Brex delivers to customers, helping them spend smarter and move faster, also shapes how Brex teams work internally. Every employee, regardless of technical background, is empowered to build with speed and confidence.
