How Claude Code works in large codebases: Best practices and where to start

The most successful Claude Code deployments share a set of recognizable patterns across configurations, tooling, and org structure. This article is part of Claude Code at scale, a new series covering best practices for engineering organizations building with Claude Code at enterprise scale.

  • Product: Claude Code
  • Date: May 14, 2026
  • Reading time: 18 min

Claude Code is running in production in multi-million-line monorepos, decades-old legacy systems, distributed architectures spanning dozens of repositories, and organizations with thousands of developers. These environments present challenges that smaller, simpler codebases don’t, such as build commands that differ in every subdirectory or legacy code spread across folders with no shared root.

This article covers the patterns we've seen lead to successful adoption of Claude Code at scale. We use “large codebase” to refer to a wide range of deployments: monorepos with millions of lines, legacy systems built over decades, dozens of microservices across separate repositories, or any combination of the above. That also includes codebases written in languages that teams don't always associate with AI coding tools, such as C, C++, C#, Java, and PHP. (Claude Code performs better than most teams expect in those cases, particularly with recent model releases.) While every large codebase deployment is shaped by its own version control, team structure, and accumulated conventions, the patterns here generalize across them and are a good starting point for teams considering Claude Code.

How Claude Code navigates large codebases

Claude Code navigates a codebase the way a software engineer would: it traverses the file system, reads files, uses grep to find exactly what it needs, and follows references across the codebase. It operates locally on the developer’s machine and doesn’t require a codebase index to be built, maintained, or uploaded to a server.
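
To make that style of navigation concrete, here is a minimal sketch of a grep-and-follow step over the live file system. It is not how Claude Code is implemented: the helper names (grep, trace_symbol), the Python-only file glob, and the regex that spots definitions are all assumptions for illustration.

```python
import re
from pathlib import Path


def grep(root, pattern, glob="*.py"):
    """Hypothetical helper: yield (path, line number, line) for each match under root."""
    regex = re.compile(pattern)
    for path in sorted(Path(root).rglob(glob)):
        if not path.is_file():
            continue
        # Files are read at query time, so there is no index to go stale.
        lines = path.read_text(encoding="utf-8", errors="ignore").splitlines()
        for number, line in enumerate(lines, start=1):
            if regex.search(line):
                yield path, number, line.strip()


def trace_symbol(root, name):
    """Hypothetical helper: split whole-word matches into definitions and references."""
    escaped = re.escape(name)
    # Assumption: a definition is a line starting with def, async def, or class.
    definition = re.compile(rf"(?:async\s+)?(?:def|class)\s+{escaped}\b")
    found = {"definitions": [], "references": []}
    for path, number, line in grep(root, rf"\b{escaped}\b"):
        kind = "definitions" if definition.match(line) else "references"
        found[kind].append((path.relative_to(root).as_posix(), number))
    return found
```

An agent would repeat this step: open the definition, pick out the next name worth chasing, and search again.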

AI coding tools powered by retrieval-augmented generation (RAG) work by embedding the entire codebase and retrieving relevant chunks at query time. At large scale, those systems can fail because embedding pipelines can’t keep up with active engineering teams. By the time a developer queries the index, it reflects the codebase as it existed hours, days, or even weeks earlier. Retrieval then returns a function the team renamed two weeks ago, or references a module that was deleted in the last sprint, with no indication that either is out of date.

Agentic search avoids those failure modes. There's no embedding pipeline or centralized index to maintain as thousands of engineers commit new code. Each developer's instance works from the live codebase.
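
A toy comparison shows the difference. This sketch swaps the embedding index for a plain name-to-file dictionary, which is enough to reproduce the staleness problem; the file name, function names, and helpers are all hypothetical.

```python
import re


def build_index(files):
    """Snapshot each function name and its file (a stand-in for an embedding index)."""
    return {
        name: path
        for path, text in files.items()
        for name in re.findall(r"def (\w+)", text)
    }


def live_search(files, name):
    """Scan the current file contents for a definition of name."""
    pattern = re.compile(rf"def {re.escape(name)}\b")
    return [path for path, text in files.items() if pattern.search(text)]


# Hypothetical one-file repository, indexed once.
repo = {"billing.py": "def calc_total(order): ..."}
index = build_index(repo)

# A teammate renames the function after the index was built.
repo["billing.py"] = "def compute_total(order): ..."

stale_hit = index.get("calc_total")            # "billing.py", though the name is gone
live_old = live_search(repo, "calc_total")     # []
live_new = live_search(repo, "compute_total")  # ["billing.py"]
```

The index answers confidently with a name that no longer exists, while the live scan pays for a fresh read and reflects the rename.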

But the approach has a tradeoff: it works best when Claude has enough starting context to know where to look. The quality of Claude's navigation therefore depends on how well the codebase is set up, in particular on how context is layered through CLAUDE.md files and skills. If you ask it to find all instances of a vague pattern across a billion-line codebase, you’ll hit context-window limits before the work begins. Teams that invest in codebase setup see better results.
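
Some back-of-the-envelope arithmetic suggests why. The billion-line figure comes from the example above and the context budget is the 1M-token context window of current Claude models; the match rate, tokens per match, and size of a single service are assumed round numbers, not measurements or product limits.

```python
# The first two constants are illustrative assumptions.
LINES_PER_MATCH = 10_000   # a vague pattern hits one line in every 10,000
TOKENS_PER_MATCH = 25      # file path, line number, and the matching line
CONTEXT_BUDGET = 1_000_000 # context window of current Claude models


def search_cost(total_lines):
    """Estimate the tokens needed just to list every match."""
    return total_lines // LINES_PER_MATCH * TOKENS_PER_MATCH


whole_repo = search_cost(1_000_000_000)  # 100,000 matches * 25 = 2,500,000 tokens
one_service = search_cost(200_000)       # 20 matches * 25 = 500 tokens

whole_repo_fits = whole_repo <= CONTEXT_BUDGET
one_service_fits = one_service <= CONTEXT_BUDGET
```

Under these assumptions, the unscoped search overshoots the budget by 2.5 times before a single file is opened, while the scoped one barely registers.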

The harness matters as much as the model

One of the most common misconceptions about Claude Code is that its capabilities are defined solely by the model. Teams focus on a model’s benchmarks and how it performs on test tasks. In practice, the ecosystem built around the model (the harness) does more to determine how Claude Code performs than the model alone.

The harness is built from five extension points, each serving a different function: CLAUDE.md files, hooks, skills, plugins, and Model Context Protocol (MCP) servers. The order in which teams build them matters, as each layer builds on what came before. Two additional capabilities, LSP integrations and subagents, round out the setup. Below, we explain what each of these components and capabilities does:

CLAUDE.md files come first. These are context files that Claude reads automatically in every session: a root file for the big picture and subdirectory files for local conventions. They give Claude the codebase knowledge it needs to do anything well. Because they load regardless of the task, keeping them focused on what applies broadly prevents them from becoming a drag on performance.
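
A small script can help you audit that layering by listing which CLAUDE.md files sit in a working directory and the directories above it. This is a sketch rather than Claude Code's loader: the context_files name and the root-first ordering are the script's own.

```python
from pathlib import Path


def context_files(start):
    """Hypothetical helper: list CLAUDE.md files from the top of the tree down to start."""
    start = Path(start).resolve()
    found = []
    # Walk upward from the working directory, one parent at a time.
    for directory in [start, *start.parents]:
        candidate = directory / "CLAUDE.md"
        if candidate.is_file():
            found.append(candidate)
    # Reverse so the big-picture file comes before the local conventions.
    return found[::-1]


def total_size(files):
    """Sum file sizes in bytes as a rough proxy for per-session context cost."""
    return sum(path.stat().st_size for path in files)
```

Running it for a few busy directories shows how much CLAUDE.md text sits on the path up from each one and which file contributes the most.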

Hooks make the setup self-improving. Most teams think of hooks as scripts that prevent Claude from doing something wrong, but their more valuable use is continuous improvement. A stop hook can reflect on what happened during a session and propose CLAUDE.md updates while the context is fresh. A start hook can load team-specific context dynamically so every developer gets the right setup for their module without manual configuration. For automated checks like linting and formatting, hooks enforce the rules deterministically and produce more consistent results than relying on Claude to remember an instruction.
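
As a minimal sketch of such a start hook, the script below picks team context from the directory where the session begins. It assumes the hook receives a JSON event with a cwd field on stdin, that whatever it prints is added to the session context, and that the script lives in .claude/hooks/; check those details against the hooks documentation. The directories, messages, and the --hook flag are hypothetical.

```python
import json
import sys
from pathlib import Path

# Hypothetical mapping from module directory to team-specific context.
TEAM_CONTEXT = {
    "services/payments": "Payments: amounts are stored as integer cents.",
    "services/search": "Search: rebuild fixtures before integration tests.",
}


def context_for(cwd, repo_root):
    """Return the context of the nearest mapped directory at or above cwd."""
    try:
        relative = Path(cwd).relative_to(repo_root)
    except ValueError:
        return ""  # the session started outside the repository
    for directory in [relative, *relative.parents]:
        if directory.as_posix() in TEAM_CONTEXT:
            return TEAM_CONTEXT[directory.as_posix()]
    return ""


def main():
    # Assumption: the hook event arrives as JSON on stdin with a "cwd" field.
    event = json.load(sys.stdin)
    # Assumption: this file is two directories below the repository root.
    repo_root = Path(__file__).resolve().parents[2]
    print(context_for(Path(event["cwd"]).resolve(), repo_root))


# Hypothetical flag, so the script only reads stdin when run as a hook.
if __name__ == "__main__" and "--hook" in sys.argv:
    main()
```

Keeping the lookup in a pure function makes the hook easy to test without starting a session.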

Skills keep the right expertise available on-demand without bloating every session. In a large codebase with dozens of task types, not all expertise needs to be present in every session. Skills solve this through progressive disclosure, offloading specialized workflows and domain knowledge that would otherwise compete for context space and loading them only when the task calls for it. For example, a security review skill loads when Claude is assessing code for vulnerabilities, while a document processing skill loads when a code change is made and documentation needs to be updated.
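
Progressive disclosure can be modeled in a few lines, assuming a short description of each skill is always visible and the full body loads only on a match. Keyword overlap stands in here for Claude's own judgment of relevance, and the Skill fields and sample skills are hypothetical.

```python
import re
from dataclasses import dataclass


@dataclass(frozen=True)
class Skill:
    """Hypothetical skill record, not Claude Code's internal format."""
    name: str
    description: str     # short, present in every session
    keywords: frozenset  # stand-in for the model's relevance judgment
    body: str            # long, loaded only when relevant


SKILLS = [
    Skill("security-review", "Assess code for vulnerabilities",
          frozenset({"security", "vulnerability", "vulnerabilities"}),
          "SECURITY CHECKLIST: validate inputs, review auth paths."),
    Skill("docs-update", "Update documentation after a code change",
          frozenset({"docs", "documentation"}),
          "DOCS WORKFLOW: update the reference page and changelog."),
]


def build_context(skills, task):
    """List every description, then append bodies only for matching skills."""
    words = set(re.findall(r"[a-z]+", task.lower()))
    parts = [f"{skill.name}: {skill.description}" for skill in skills]
    parts += [skill.body for skill in skills if skill.keywords & words]
    return "\n".join(parts)
```

In this model, adding a skill costs every session one line, and only the sessions that need it pay for the full body.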

Skills can also be scoped to specific paths so they activate only in the relevant part of the codebase. A team that owns a payments service can bind its deployment skill to that directory, so the skill never auto-loads when someone is working elsewhere in the monorepo.
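
The scoping rule amounts to a path filter, sketched here with the standard library's fnmatch. The skill names, patterns, and the convention that an empty scope means "everywhere" are assumptions; Claude Code's actual syntax and glob semantics may differ.

```python
from fnmatch import fnmatchcase

# Hypothetical scopes. In fnmatch, * also matches "/", so nested files are covered.
SKILL_SCOPES = {
    "payments-deploy": ["services/payments/*"],
    "security-review": [],  # assumption: no patterns means available everywhere
}


def eligible_skills(path):
    """Return the skills allowed to auto-load for a repo-relative file path."""
    return sorted(
        name
        for name, patterns in SKILL_SCOPES.items()
        if not patterns or any(fnmatchcase(path, pattern) for pattern in patterns)
    )
```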

Plugins distribute what works. One challenge with large codebases is that good setups can stay tribal. A plugin bundles skills, hooks, and MCP configurations into a single installable package, so a new engineer who installs it on day one immediately has the same context and capabilities as colleagues already using Claude. Plugin updates can be distributed across the organization through managed marketplaces.

For example, a large retail organization we work with built a skill connecting Claude to their internal analytics platform so that business analysts could pull performance data without leaving their workflow. They distributed it as a plugin before the broad rollout to the business.
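
To give a sense of what such a bundle looks like on disk, this sketch scaffolds a skeleton plugin with one skill and empty hook and MCP configurations. It is unrelated to the retailer's plugin. The file layout and JSON keys are assumptions to verify against the plugin documentation, and the scaffold_plugin helper and onboarding skill are hypothetical.

```python
import json
from pathlib import Path

# Hypothetical skill: YAML frontmatter followed by instructions.
SKILL_TEXT = """---
name: onboarding
description: Explain team conventions to new engineers
---

Summarize the build, test, and review steps for the current module."""


def scaffold_plugin(parent, name, description):
    """Hypothetical helper: write a skeleton plugin and return its directory."""
    manifest = {"name": name, "description": description, "version": "0.1.0"}
    # Assumed layout: manifest, skills, hooks, and MCP config in one package.
    files = {
        ".claude-plugin/plugin.json": json.dumps(manifest, indent=2),
        "skills/onboarding/SKILL.md": SKILL_TEXT,
        "hooks/hooks.json": json.dumps({"hooks": {}}, indent=2),
        ".mcp.json": json.dumps({"mcpServers": {}}, indent=2),
    }
    plugin_dir = Path(parent, name)
    for relative, text in files.items():
        path = plugin_dir / relative
        path.parent.mkdir(parents=True, exist_ok=True)
        path.write_text(text + "\n", encoding="utf-8")
    return plugin_dir
```

Because the whole setup is a directory of text files, it can be versioned and reviewed like any other code.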

Language Server Protocol (LSP) integrations give Claude the same navigation a developer has in their IDE. Most IDEs used on large codebases already have a language server running, powering "go to definition" and "find all references." Surfacing this to Claude gives it symbol-level precision: it can follow a function call to its definition, trace references across files, and distinguish between identically named functions in different languages. Without it, Claude pattern-matches on text and can land on the wrong symbol. One enterprise software company we worked with deployed LSP integrations org-wide before its Claude Code rollout, specifically to make C and C++ navigation reliable at scale. For multi-language codebases, this is one of the highest-value investments.
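
The precision comes from the shape of the query: an LSP request identifies a position in a file rather than a string. The sketch below builds a "find all references" message following the LSP specification. It omits the initialize handshake and the server process, and the helper name, file URI, and position are hypothetical.

```python
import json


def references_request(request_id, uri, line, character):
    """Frame a textDocument/references request. Positions are zero-based."""
    message = {
        "jsonrpc": "2.0",
        "id": request_id,
        "method": "textDocument/references",
        "params": {
            "textDocument": {"uri": uri},
            # No symbol name is sent; the server resolves what is at this spot.
            "position": {"line": line, "character": character},
            "context": {"includeDeclaration": True},
        },
    }
    body = json.dumps(message).encode("utf-8")
    # Content-Length counts bytes of the body and ends with a blank line.
    header = f"Content-Length: {len(body)}\r\n\r\n".encode("ascii")
    return header + body


# Hypothetical target: the symbol on the 42nd line, 9th column, of parser.cpp.
request = references_request(1, "file:///repo/src/parser.cpp", 41, 8)
```

Two functions that share a name sit at different positions and resolve to different symbols, so their reference lists stay separate.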

MCP servers extend everything. They are how Claude connects to internal tools, data sources, and APIs that it can't otherwise reach. The most sophisticated teams have built MCP servers that expose structured search as a tool Claude can call directly. Others connect Claude to internal documentation, ticketing systems, or analytics platforms.
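
As a rough sketch of structured search exposed as a tool, the handler below answers the two JSON-RPC methods MCP uses for tools, tools/list and tools/call. It leaves out the transport and initialization handshake, which an MCP SDK would normally handle, and the search_services tool and its catalog data are hypothetical.

```python
import json

# Hypothetical internal service catalog.
SERVICES = [
    {"name": "ledger", "team": "payments", "language": "java"},
    {"name": "refunds", "team": "payments", "language": "go"},
    {"name": "indexer", "team": "search", "language": "go"},
]

# Hypothetical tool; inputSchema is a JSON Schema describing its arguments.
TOOL = {
    "name": "search_services",
    "description": "Find services by owning team and/or language",
    "inputSchema": {
        "type": "object",
        "properties": {"team": {"type": "string"}, "language": {"type": "string"}},
    },
}


def search_services(filters):
    """Return names of services whose fields equal every supplied filter."""
    return [
        service["name"]
        for service in SERVICES
        if all(service.get(key) == value for key, value in filters.items())
    ]


def handle(request):
    """Map one JSON-RPC request to one JSON-RPC response."""
    response = {"jsonrpc": "2.0", "id": request["id"]}
    params = request.get("params", {})
    if request["method"] == "tools/list":
        response["result"] = {"tools": [TOOL]}
    elif request["method"] != "tools/call":
        response["error"] = {"code": -32601, "message": "Method not found"}
    elif params.get("name") != TOOL["name"]:
        response["error"] = {"code": -32602, "message": "Unknown tool"}
    else:
        matches = search_services(params.get("arguments", {}))
        response["result"] = {"content": [{"type": "text", "text": json.dumps(matches)}]}
    return response
```

The filtering happens on the server, so Claude receives a short answer instead of raw search output.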

Subagents split exploration from editing. A subagent is an isolated Claude instance with its own context window that takes a task, does the work, and returns only the final result to the parent. Once the harness is in place, some teams spin up a read-only subagent to map a subsystem and write findings to a file, then have the main agent edit with the full picture.
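
One way to set up such an explorer is a definition file with a restricted tool list. This sketch assumes subagents are defined as markdown files with name, description, and tools frontmatter under .claude/agents/, and that the tools are named Read, Grep, and Glob; confirm both in the subagent documentation. The agent name, prompt, and write_agent helper are hypothetical.

```python
from pathlib import Path

# Assumed tool names; nothing here can modify files.
READ_ONLY_TOOLS = ["Read", "Grep", "Glob"]


def write_agent(repo_root, name, description, tools, prompt):
    """Hypothetical helper: write a subagent definition and return its path."""
    text = "\n".join([
        "---",
        f"name: {name}",
        f"description: {description}",
        f"tools: {', '.join(tools)}",
        "---",
        "",
        prompt,
        "",
    ])
    # Assumed location for project-level subagent definitions.
    path = Path(repo_root, ".claude", "agents", f"{name}.md")
    path.parent.mkdir(parents=True, exist_ok=True)
    path.write_text(text, encoding="utf-8")
    return path


def write_mapper(repo_root):
    """Define a hypothetical read-only agent that maps a subsystem."""
    return write_agent(
        repo_root,
        "subsystem-mapper",
        "Maps a subsystem before any edits are made",
        READ_ONLY_TOOLS,
        "List entry points, key types, and dependencies. Return a short summary.",
    )
```

Since this version has no write access at all, it returns its findings and the main agent saves them to a file.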

[Figure: Claude Code’s extension layer at a glance.]

The table below summarizes what each component does, when it loads, and the most common mistakes we see with each:

| Component | What it is | When it loads | Best for | Common confusion |
| --- | --- | --- | --- | --- |
| CLAUDE.md | Context file Claude reads automatically | Every session | Project-specific conventions, codebase knowledge | Using it for reusable expertise that belongs in a skill |
| Hooks | Scripts that run at key moments | Triggered by events | Automating consistent behavior, capturing session learnings | Using prompts for things that should run automatically |
| Skills | Packaged instructions for specific task types | On demand, when relevant | Reusable expertise across sessions and projects | Loading everything into CLAUDE.md instead |
| Plugins | Bundled skills, hooks, MCP configs | Always available once configured | Distributing a working setup across the org | Letting good setups stay tribal |
| Language Server Protocol (LSP)* | Real-time code intelligence via language-specific servers | Always available once configured | Symbol-level navigation and automatic error detection in typed languages | Assuming that it's automatic |
| MCP servers | Connections to external tools and data | Always available once configured | Giving Claude access to internal tools it can't otherwise reach | Building MCP connections before the basics are working |
| Subagents* | Separate Claude instances for specific tasks | When invoked | Splitting exploration from editing, parallel work | Running exploration and editing in the same session |

*LSP is accessed through the plugin layer. Subagents are a delegation capability rather than a configured extension point.

Three configuration patterns from successful deployments

How you configure Claude Code for a large codebase depends heavily on how that codebase is structured. Still, three patterns appeared consistently across the deployments we observed.

Making the codebase navigable at scale

Claude’s ability to help in a large codebase is bounded by its ability to find the right context. Too much context loaded into every session degrades performance, while too little context leaves Claude to navigate blind. The most effective deployments invest upfront in making the codebase legible to Claude. A few patterns appear consistently:

  • Keeping CLAUDE.md files lean and layered. Claude loads them additively as it moves through the codebase: the root file for the big picture, subdirectory files for local conventions. The root file should contain only pointers and critical gotchas; everything else drifts into noise.
  • Initializing in subdirectories, not at the repo root. Claude works best when it's scoped to the part of the codebase that's actually relevant to the task. In monorepos, this can feel counterintuitive because tooling often assumes root access, but Claude automatically walks up the directory tree and loads every CLAUDE.md file it finds along the way, so root-level context is never lost.
  • Scoping test and lint commands per subdirectory. Running the full suite when Claude changed one service causes timeouts and wastes context on irrelevant output. CLAUDE.md files at the subdirectory level should specify the commands that apply to that part of the codebase. This works well for service-oriented codebases where each directory has its own test and build commands. In compiled-language monorepos with deep cross-directory dependencies, per-subdirectory scoping is harder to achieve and may require project-specific build configurations.
  • Using .ignore files and deny rules to exclude generated files, build artifacts, and third-party code. Committing permissions.deny rules in .claude/settings.json keeps the exclusions version-controlled, so every developer on the team gets the same noise reduction without configuring it themselves. In some codebases, generated files are themselves the subject of development work; developers who work on code generators can override project-level exclusions in their local settings without affecting the rest of the team.
  • Building codebase maps when the directory structure doesn’t do the work. For organizations where code isn’t consolidated in a conventional directory structure, a lightweight markdown file at the repo root listing each top-level folder with a one-line description of what lives there gives Claude a table of contents it can scan before opening files. For codebases with hundreds of top-level folders, this works best as a layered approach: the root file describes only the highest-level structure, and subdirectory CLAUDE.md files provide the next level of detail, loading on demand as Claude moves through the tree. For simpler cases, @-mentioning the specific files or directories Claude should reference can do the same job.
  • Running LSP servers so Claude searches by symbol, not by string. Grepping for a common function name in a large codebase can return thousands of matches, and Claude burns context opening files to figure out which ones matter. LSP returns only the references that point to the same symbol, so the filtering happens before Claude reads anything. Setting this up requires installing a code intelligence plugin for your language and the corresponding language server binary; the Claude Code documentation covers the available plugins and troubleshooting.
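
Two of these patterns, shared exclusions and a codebase map, are easy to script. The permissions.deny key and the .claude/settings.json path come from the list above; the Read(...) rule syntax is an assumption to check against the settings documentation. The helper names and the idea of borrowing each folder's summary from its README.md are hypothetical.

```python
import json
from pathlib import Path


def add_deny_rules(repo_root, directories):
    """Hypothetical helper: merge deny rules into settings without dropping other keys."""
    path = Path(repo_root, ".claude", "settings.json")
    settings = json.loads(path.read_text(encoding="utf-8")) if path.exists() else {}
    deny = settings.setdefault("permissions", {}).setdefault("deny", [])
    for directory in directories:
        rule = f"Read(./{directory}/**)"  # assumed rule syntax
        if rule not in deny:  # safe to run repeatedly
            deny.append(rule)
    path.parent.mkdir(exist_ok=True)
    path.write_text(json.dumps(settings, indent=2) + "\n", encoding="utf-8")
    return deny


def codebase_map(repo_root, skip=()):
    """Hypothetical helper: one line per top-level folder, as markdown."""
    lines = ["# Codebase map", ""]
    for folder in sorted(p for p in Path(repo_root).iterdir() if p.is_dir()):
        if folder.name.startswith(".") or folder.name in skip:
            continue
        summary = "TODO: describe this folder"
        readme = folder / "README.md"
        if readme.is_file():
            # Assumption: the first non-empty, non-heading line is a usable summary.
            text = [line.strip() for line in readme.read_text(encoding="utf-8").splitlines()]
            summary = next((line for line in text if line and not line.startswith("#")), summary)
        lines.append(f"- {folder.name}/: {summary}")
    return "\n".join(lines)
```

Passing the same directory list to both functions keeps excluded folders out of the map, and the TODO entries show which folders still need an owner to describe them.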

One caveat: there are edge cases where even the hierarchical CLAUDE.md approach breaks down, such as codebases with hundreds of thousands of folders and millions of files, or legacy systems on non-Git version control. We will address those challenges in future installments of this series. For legacy estates, see how AI is breaking the cost barrier to COBOL modernization.

Actively maintaining CLAUDE.md files as model intelligence evolves

As models evolve, instructions written for your current model can work against a future one. CLAUDE.md files that guided Claude through patterns it used to struggle with may become either unnecessary or actively constraining when the next model ships. For example, a CLAUDE.md rule that tells Claude to break every refactor into single-file changes may have helped an earlier model stay on track, but it would prevent a newer one from making the coordinated cross-file edits it handles well.

Skills and hooks built to compensate for specific model limitations, whether in the model’s reasoning or in Claude Code’s own tooling, become overhead once those limitations no longer exist. A hook that intercepted file writes to enforce p4 edit in a Perforce codebase, for example, became redundant once Claude Code added native Perforce mode.

Teams should expect to do a meaningful configuration review every three to six months, and it's also worth doing one whenever performance seems to have plateaued after a major model release.
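
That cadence can be encoded as a simple reminder check. This sketch assumes you record a last-reviewed date per configuration file and treats six months as 180 days; the file names, dates, and the plateaued flag are hypothetical inputs.

```python
from datetime import date, timedelta

MAX_AGE = timedelta(days=180)  # assumption: six months, the upper end of the range


def due_for_review(last_reviewed, today, latest_release, plateaued):
    """Return files that are overdue, or that predate a release followed by a plateau."""
    return sorted(
        path
        for path, reviewed in last_reviewed.items()
        if today - reviewed > MAX_AGE or (plateaued and reviewed < latest_release)
    )


# Hypothetical review log and dates.
log = {"CLAUDE.md": date(2025, 10, 1), "services/payments/CLAUDE.md": date(2026, 3, 1)}
routine = due_for_review(log, date(2026, 5, 14), date(2026, 4, 1), plateaued=False)
after_plateau = due_for_review(log, date(2026, 5, 14), date(2026, 4, 1), plateaued=True)
```

A check like this only says when to look; deciding which rules have become overhead still takes a person who knows why they were added.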

Assigning ownership for Claude Code management and adoption

Technical configuration alone doesn't drive adoption. The organizations that got it right invested in the organizational layer, too.

The rollouts that spread fastest made a dedicated infrastructure investment before granting broad access. A small team, sometimes just one person, wired up the tooling so Claude already fit existing workflows when developers first touched it. At one company, a couple of engineers built a suite of plugins and MCP servers that were available on day one. At another, an entire team focused on managing AI coding tools had the infrastructure in place before the rollout began. In both cases, developers' first experience was productive rather than frustrating, and adoption spread from there.

The teams doing this work today tend to sit under developer experience or developer productivity, typically the function responsible for onboarding new engineers and building developer tooling. An emerging role in several organizations is the agent manager: a hybrid PM/engineer function dedicated to managing the Claude Code ecosystem. For organizations without a dedicated team, the minimum viable version is a directly responsible individual (DRI): one person who owns the Claude Code configuration; has the authority to make calls on settings, permissions policy, the plugin marketplace, and CLAUDE.md conventions; and is responsible for keeping them current.

Bottom-up adoption generates enthusiasm but can fragment without someone to centralize what works. You need an individual or a team to assemble and evangelize the right Claude Code conventions (such as a standardized CLAUDE.md hierarchy or a curated set of skills and plugins). Without that work, knowledge will stay tribal and adoption will plateau.

In large organizations, especially those in regulated industries, governance questions come up early. Who controls which skills and plugins are available? How do you prevent thousands of engineers from independently rebuilding the same thing? How do you make sure AI-generated code goes through the same review process as human-written code? To address these, we suggest starting with a defined set of approved skills, required code review processes, and limited initial access, then expanding as confidence builds.

We’ve observed the smoothest deployments at organizations that establish cross-functional working groups early, bringing together engineering, information security, and governance representatives to define requirements and build a rollout roadmap.

Applying these patterns to your organization

Claude Code is designed around conventional software engineering environments where engineers are the primary codebase contributors, the repo uses Git, and code follows standard directory structures. Most large codebases fit this mold, but non-traditional setups require additional configuration work: game engines with large binary assets, environments with unconventional version control, or codebases with non-engineer contributors, for example. Our guidance assumes a conventional setup, and the patterns we’ve described have worked across many of our customers. Any remaining complexity requires judgment specific to your codebase, tooling, and organization. That's where Anthropic's Applied AI team comes in, working directly with engineering teams to adapt these patterns to their requirements.

Acknowledgements: Special thanks to Alon Krifcher, Charmaine Lee, Chris Concannon, Harsh Patel, Henrique Savelli, Jason Schwartz, Jonah Dueck, and Kirby Kohlmorgen from Anthropic’s Applied AI team for sharing their experience deploying Claude Code at scale, and to Amit Navindgi at Zoox for providing feedback on this article.
