How CodeRabbit, Power Digital, and ThoughtSpot scale with Snowflake and Vercel on Claude Marketplace

CodeRabbit expanded its Vercel plan through Claude Marketplace, and Power Digital and ThoughtSpot expanded their Snowflake capacity using their existing Anthropic commitment.

  • Category: Enterprise
  • Product: Claude Platform
  • Date: September 23, 2026
  • Reading time: 5 min

Companies building with Claude also rely on other software to get the work done, like Snowflake to store and analyze their data or Vercel to run their apps. Claude Marketplace lets companies with an Anthropic commitment put part of it toward those tools, so one investment covers more of what their teams use every day, without a new budget request.

Here's how CodeRabbit, Power Digital and ThoughtSpot used Claude Marketplace to expand their work with Vercel and Snowflake.

Power Digital runs its clients' data on Snowflake

Power Digital is a marketing agency that builds Nova, a platform for its teams and clients. Clients connect their data through Nova, which runs on Snowflake and powers reporting, in-house tools and models that improve marketing performance. Snowflake lets Power Digital quickly set up a secure data environment for each client, and with Snowflake Cortex AI the agency runs models like Claude directly on that data within the existing governance framework.
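To make that pattern concrete, here is a minimal sketch of calling a model from SQL under a client-scoped role, so the query can read only what that role has been granted. It is not Power Digital's code. The one-role-and-one-database-per-client layout, the names CLIENT_ANALYST, CLIENT_DB.MARKETING.CAMPAIGNS, campaign_id and notes, and the prompt are all hypothetical. It assumes a cursor from the Snowflake Python connector with %s parameters, and that the role is allowed to use a warehouse and call SNOWFLAKE.CORTEX.COMPLETE.

```python
import re

# Identifiers are interpolated into the SQL text below, so allow only plain names.
_IDENTIFIER = re.compile(r"[A-Za-z_][A-Za-z0-9_]*")

# Hypothetical prompt, prepended to each row's notes.
PROMPT = "Summarize this campaign note in one sentence: "


def summarize_campaigns(cursor, client: str, model: str):
    """Run a model over one client's rows under that client's role."""
    if not _IDENTIFIER.fullmatch(client):
        raise ValueError(f"invalid client name: {client!r}")
    name = client.upper()

    # Hypothetical naming scheme: one role and one database per client.
    cursor.execute(f"USE ROLE {name}_ANALYST")
    # Turn off secondary roles so they cannot widen what the query may read.
    cursor.execute("USE SECONDARY ROLES NONE")

    # The model call is part of the query, so it runs where the rows are stored.
    cursor.execute(
        "SELECT campaign_id, SNOWFLAKE.CORTEX.COMPLETE(%s, CONCAT(%s, notes)) "
        f"FROM {name}_DB.MARKETING.CAMPAIGNS",
        (model, PROMPT),
    )
    return cursor.fetchall()
```

The model name is left as a parameter because the models on offer can vary by account and region.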

Claude now runs across Power Digital, from client deliverables and finance operations to the models built into its own products. Usage has grown from about 12 engineers in January to more than 800 people today.

A Snowflake customer for five years, Power Digital expanded its Snowflake commitment through Claude Marketplace this year. Because the spend comes from a budget that's already approved, its teams can quickly scale their Snowflake usage.

“We’ve centralized so much of how we run on Claude, and we manage hundreds of tools across the company. Claude Marketplace let us bring Snowflake, which holds our clients’ data, into the same Anthropic commitment. By the time we asked, the contract was already being drawn up,” said John Saunders, Senior Vice President, Innovation at Power Digital.

ThoughtSpot builds AI analytics on Snowflake

ThoughtSpot's agentic analytics platform delivers decision-ready insights to business users. Its answers are grounded in each company's semantic and context layer and come from deterministic, verifiable queries, so users can trust them.
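One common way to get deterministic queries is to have the model pick from defined metrics and dimensions while ordinary code writes the SQL. The sketch below shows that general idea, not ThoughtSpot's implementation. The metric and dimension definitions, the sales table and its rows are made up, and SQLite stands in for the warehouse.

```python
import sqlite3

# Hypothetical semantic layer: business terms mapped to approved SQL.
METRICS = {"revenue": "SUM(amount)", "orders": "COUNT(*)"}
DIMENSIONS = {"region": "region", "channel": "channel"}


def compile_query(metric: str, dimension: str) -> str:
    """Turn a structured request into SQL; the same input gives the same text."""
    if metric not in METRICS or dimension not in DIMENSIONS:
        raise ValueError("request uses a term outside the semantic layer")
    column = DIMENSIONS[dimension]
    return (
        f"SELECT {column}, {METRICS[metric]} FROM sales "
        f"GROUP BY {column} ORDER BY {column}"
    )


# Made-up rows, for illustration only.
conn = sqlite3.connect(":memory:")
conn.execute("CREATE TABLE sales (region TEXT, channel TEXT, amount INTEGER)")
conn.executemany(
    "INSERT INTO sales VALUES (?, ?, ?)",
    [("east", "web", 100), ("east", "store", 50), ("west", "web", 70)],
)

# Stand-in for what a model might return for "revenue by region".
request = {"metric": "revenue", "dimension": "region"}
sql = compile_query(**request)
rows = conn.execute(sql).fetchall()  # [('east', 150), ('west', 70)]
```

Because the SQL comes from fixed definitions, it can be shown next to the answer and rerun to check it.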

To power its AI features, ThoughtSpot uses Snowflake's inference API to run models like Claude directly against customers' data in Snowflake, keeping the data, business context, access controls and AI inside one ecosystem. ThoughtSpot applied its purchase of the inference API to its existing Anthropic commitment, so its product team could start building on budget already set aside.

“Our Agentic Analytics platform runs on Claude, so buying Snowflake’s inference API through Claude Marketplace was the natural path. We applied a commitment we’d already made, so the purchase came out of budget we’d already approved,” said Francois Lopitaux, SVP Product Management at ThoughtSpot.

ThoughtSpot is also growing alongside Claude. Its AI analyst, Spotter, is available as a connector for Claude, so users can analyze their data, build and explore dashboards, and take actions without leaving Claude.

“Spotter, our AI analyst, is already in Claude’s connectors directory, and we’d like to sell our agentic products through the marketplace ourselves so our customers can do exactly what we just did,” Lopitaux added.

CodeRabbit runs its coding agents on Vercel

CodeRabbit builds on Claude to validate AI-generated code so engineering teams can control what ships. Its agents write and test code, so they need a safe place to run it. Vercel Sandbox runs each agent's code in an isolated Linux microVM with its own filesystem and network, away from other jobs and CodeRabbit's own systems. Vercel Workflows coordinates the work, so long-running jobs can pause, resume and finish without hitting a time limit.
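The pause-and-resume behavior can be sketched with checkpointing: save each finished step's result, and skip saved steps on the next run. This is a generic illustration, not the Vercel Workflows API or CodeRabbit's pipeline, and it does not model sandbox isolation. The run_workflow helper, the JSON journal file, the time budget and the step names are all hypothetical.

```python
import json
import tempfile
import time
from pathlib import Path


def run_workflow(steps, journal: Path, budget_s: float, clock=time.monotonic) -> bool:
    """Hypothetical runner: returns True when finished, False when paused."""
    done = json.loads(journal.read_text()) if journal.exists() else {}
    deadline = clock() + budget_s
    for name, step in steps:
        if name in done:
            continue  # finished in an earlier run, so reuse the saved result
        if clock() >= deadline:
            return False  # out of time: stop here and resume on a later run
        done[name] = step(done)
        # Write to a temporary file, then rename, so the journal is never half-written.
        scratch = journal.with_suffix(".tmp")
        scratch.write_text(json.dumps(done))
        scratch.replace(journal)
    return True


# Hypothetical steps; each receives the results of the steps before it.
steps = [
    ("write_patch", lambda done: "patch-v1"),
    ("run_tests", lambda done: f"tested {done['write_patch']}"),
]

with tempfile.TemporaryDirectory() as tmp:
    journal = Path(tmp) / "job.json"
    while not run_workflow(steps, journal, budget_s=60):
        pass  # a real scheduler would start a fresh invocation here
    results = json.loads(journal.read_text())
```

A crash after a step runs but before its result is saved would repeat that step, so steps in this design should be safe to run twice.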

When CodeRabbit's engineering and product leaders wanted to move from a pay-as-you-go Vercel plan to a committed one, the company funded the upgrade from its recently expanded Anthropic commitment. With the budget already approved, the deal closed within a week.

“The value for us is flexibility: backing the tools our engineers trust with a budget we’ve already approved. The fact that we can deliver that same value to our customers directly on the Claude Marketplace is the ultimate win-win,” said Blair Pierson, Head of Global Partnerships, CodeRabbit.

Snowflake and Vercel grow with customers building on Claude

For sellers like Snowflake and Vercel, Claude Marketplace is a way to reach customers who already build on Claude and offer those with an Anthropic commitment a faster way to buy.

“AI is trusted when it’s grounded in data and context. Claude runs directly in Snowflake, so our customers’ governance, context and permissions are already in place as the foundation for trusted insights on day one. Claude Marketplace makes it easy to extend that relationship, letting customers direct part of their Anthropic commitment straight to Snowflake for AI workloads. It’s a motion we’re growing with Anthropic across our shared accounts,” said Omar Bed-Mohamed, Director, Enterprise Technology Partnerships, Snowflake.

“The Claude Marketplace enables customers like CodeRabbit to quickly procure Vercel’s Agentic Infrastructure and scale their platform. We look forward to helping run agents for every company building on Claude,” said Zack Ciesinski, Head of Product Partnerships, Vercel.

Buying through Claude Marketplace

Building with Claude often means pulling in the data platforms and infrastructure your teams already depend on. Claude Marketplace lets customers put part of their Anthropic commitment toward partners like Vercel and Snowflake, so teams spend less time on procurement and more time on what they're building.

Using your Anthropic commitment this way is in limited preview. If you have one, talk to your account team or submit a request to see if you're eligible. Learn more about Claude Marketplace.
