How CodeRabbit used Claude to build an agent orchestration system

CodeRabbit built a layer on Claude that sits between a coding request and a coding agent, producing a structured coding plan the team can review before any code gets generated.

  • Product: Claude Code
  • Date: May 27, 2026
  • Reading time: 7 min

In our series, How startups build with Claude, we highlight how startups are transforming their industries with AI. In this article, we share how CodeRabbit built an agent orchestration layer that plans before AI generates code.

The quick pitch
Name: CodeRabbit
Founded: 2023
Founders: Harjot Gill, CEO
Stack: Claude Platform, Claude Code
Scale: Reviews 2 million PRs per week across 15,000+ customers

AI coding tools have collapsed the time between idea and working prototype. CodeRabbit, an AI code review platform, has noticed a second trend rising alongside that speed: code that compiles and passes tests but doesn't do what the team actually meant to build.

David Loker, VP of AI at CodeRabbit, locates the cause upstream of the model. Experienced developers often assume coding agents understand the same context they do, so they don’t write down requirements that feel obvious to them. The coding agent then fills the gaps with whatever it considers plausible.

To close that gap, CodeRabbit used Claude to design and build an agent orchestration system that runs a structured planning phase before any code is generated. The team's working thesis is that planning quality determines output quality, and the cheaper code generation gets, the more expensive it becomes to move in the wrong direction.

Addressing the internal knowledge gap in AI coding

When the CodeRabbit team studied AI-generated pull requests across their customer base, the most frequent failure mode they found was code that compiled and passed tests yet still didn't solve the problem it was written for.

"As we gain experience as developers, we internalize knowledge," Loker says. "All those things are in our head, and we assume other developers know them too. But then we make that assumption of the AI system as well, that it also implicitly understands. We're not even aware that we're assuming those things."

Vague prompts force the coding agent to guess at whatever was left unsaid, and that guess often diverges from what the developer had in mind.

Loker offers a personal example. While building a memory system on a side project, he spent hours iterating with a coding agent until everything ran. When he asked the agent how to use it, the instructions told him to pass in a user token. There was no login page. He had specified that the system required users but never said users needed a way to sign in. The agent filled the gap with its own guess, and hours of work landed in a product missing a front door.

"What ends up happening is you build a lot more stuff on top of it, then much later you find there's a problem," Loker says. "In AI workflows, late validation can be very expensive."

An orchestration layer that runs before code generation

CodeRabbit's response was to insert a planning system in front of code generation. It coordinates multiple Claude models to analyze requirements and surface assumptions before producing a structured execution plan that defines what should be built and what constraints it needs to satisfy.
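
CodeRabbit has not shared its code here, but the shape of such a pipeline can be sketched in a few lines. In this minimal sketch, the role names, the prompts, the ExecutionPlan fields, and the ask callable are all hypothetical, and a canned stub stands in for real Claude calls. It shows one idea: surfacing assumptions is its own step, and it runs before the constraints are written.

```python
from dataclasses import dataclass
from typing import Callable

# Hypothetical interface: (role, prompt) -> model reply.
# A real system would call a Claude model here.
AskModel = Callable[[str, str], str]


@dataclass
class ExecutionPlan:
    # Hypothetical fields: what to build, what was unstated, what must hold.
    requirements: list[str]
    assumptions: list[str]
    constraints: list[str]


def to_items(text: str) -> list[str]:
    """Split a one-item-per-line reply into non-empty items."""
    return [line.strip() for line in text.splitlines() if line.strip()]


def plan_request(request: str, ask: AskModel) -> ExecutionPlan:
    # Step 1: extract what the developer explicitly asked for.
    requirements = to_items(ask("analyst", f"List the requirements in: {request}"))

    # Step 2: ask a separate pass what those requirements leave unstated.
    stated = "\n".join(requirements)
    assumptions = to_items(ask("critic", f"What is left unstated?\n{stated}"))

    # Step 3: derive constraints from both lists, so assumptions are covered too.
    context = "\n".join(requirements + assumptions)
    constraints = to_items(ask("planner", f"List constraints for:\n{context}"))
    return ExecutionPlan(requirements, assumptions, constraints)


def fake_model(role: str, prompt: str) -> str:
    """Stub with canned replies so the sketch runs offline."""
    canned = {
        "analyst": "Store memories per user\nRetrieve memories by user",
        "critic": "Users have a way to sign in",
        "planner": "Provide a login flow before any memory access",
    }
    return canned[role]


plan = plan_request("Build a memory system that has users", fake_model)
print(plan.assumptions)
```

Applied to Loker's side project, the second step is where the missing login page would have had a chance to show up, before hours of work were built on top of it.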

"This planning system is not meant to replace Claude Code's Plan Mode," Loker says. "It's a higher-level orchestration that happens before Claude Code, to point it in a really narrow and right direction where everything that needs to be explicit is made explicit, and we are aware of all assumptions that are being made."

The output is a collaborative product requirements document (PRD): a plan created with full context, validated by stakeholders across the team, and reviewed before implementation starts. Claude Code picks up the PRD and uses it to generate a fine-grained implementation plan. The PRD becomes a shared artifact that captures what was decided and why, which helps teams avoid rework, validate later that the output matched the original intent, and onboard new engineers.
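
One way to picture that artifact is a record that never stores a decision without its reason. The sketch below is an assumption about structure, not CodeRabbit's format: the PRD and Decision classes, their fields, and the render and unmet methods are hypothetical names chosen for illustration.

```python
from dataclasses import dataclass, field


@dataclass(frozen=True)
class Decision:
    # Both fields are required, so a decision cannot be saved without a reason.
    what: str
    why: str


@dataclass
class PRD:
    # Hypothetical layout; a real PRD would carry far more context.
    goal: str
    decisions: list[Decision] = field(default_factory=list)

    def render(self) -> str:
        """Produce text for a coding agent or a new engineer to read."""
        lines = [f"Goal: {self.goal}", "Decisions:"]
        lines += [f"- {d.what} (why: {d.why})" for d in self.decisions]
        return "\n".join(lines)

    def unmet(self, delivered: set[str]) -> list[str]:
        """List decisions whose text is absent from the delivered set."""
        return [d.what for d in self.decisions if d.what not in delivered]


prd = PRD(
    goal="Per-user memory system",
    decisions=[
        Decision("Login page", "users need a way to sign in"),
        Decision("Per-user storage", "memories must not be shared across users"),
    ],
)
print(prd.render())
print(prd.unmet({"Per-user storage"}))
```

The same object serves two moments: render covers the handoff at the start, and unmet covers the later check that the output matched the intent.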

Routing across the Claude model family

CodeRabbit matches each model tier to task complexity to optimize for cost and latency. Opus drives the orchestration loop and the higher-level strategic work of understanding the problem and setting overall direction. Sonnet takes that output and sequences it into structured planning steps. Haiku handles narrowly scoped operations like context distillation and targeted tool use, where the question is specific enough that a smaller model can answer it well.
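
That division of labor can be sketched as a simple lookup table. The tier assignments follow the description above, while the task labels and the route function are hypothetical, and the tier values are informal labels rather than API model identifiers.

```python
from enum import Enum


class Tier(Enum):
    # Informal labels, not API model identifiers.
    OPUS = "opus"
    SONNET = "sonnet"
    HAIKU = "haiku"


# Hypothetical task labels mapped to the tier described for that kind of work.
ROUTES: dict[str, Tier] = {
    "orchestrate": Tier.OPUS,        # drive the overall loop
    "set_direction": Tier.OPUS,      # understand the problem, choose a direction
    "sequence_steps": Tier.SONNET,   # turn direction into structured steps
    "distill_context": Tier.HAIKU,   # narrow, well-specified operation
    "targeted_tool_use": Tier.HAIKU, # narrow, well-specified operation
}


def route(task: str) -> Tier:
    """Return the tier for a task, failing loudly on unknown task types."""
    if task not in ROUTES:
        raise ValueError(f"no route defined for task: {task}")
    return ROUTES[task]


for name in ("set_direction", "sequence_steps", "distill_context"):
    print(name, "->", route(name).value)
```

Raising on an unknown task, instead of falling back to a default tier, keeps every routing choice explicit.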

"If Haiku does as well as Sonnet on a given task, we use Haiku," Loker says. "If the evaluation harness tells us the plan quality improves when we give Opus more room, we give it more room. We don't guess."
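
One plausible reading of that rule is to pick the cheapest tier whose evaluation score is close enough to the best one. In this minimal sketch, the 0 to 100 scale, the two-point tolerance, and the pick_tier function are assumptions, and the scores are made-up placeholders, not CodeRabbit results.

```python
from statistics import fmean

# Assumed ordering from cheapest to most expensive.
TIERS_BY_COST = ["haiku", "sonnet", "opus"]


def pick_tier(scores: dict[str, list[int]], tolerance: float = 2.0) -> str:
    """Return the cheapest tier whose mean score is within tolerance of the best."""
    means = {tier: fmean(values) for tier, values in scores.items()}
    best = max(means.values())
    for tier in TIERS_BY_COST:
        if tier in means and means[tier] >= best - tolerance:
            return tier
    raise ValueError("no known tier qualifies")


# Placeholder scores on an assumed 0 to 100 scale.
narrow_task = {"haiku": [90, 88], "sonnet": [90, 90], "opus": [91, 89]}
strategic_task = {"haiku": [60, 64], "sonnet": [78, 80], "opus": [90, 92]}

print(pick_tier(narrow_task))     # haiku
print(pick_tier(strategic_task))  # opus
```

With real data, the tolerance would need to be at least as wide as the run-to-run noise in the scores, otherwise the choice would flip between evaluations.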

Building an eval harness for plan quality

CodeRabbit had a mature evaluation system for code review, but nothing for evaluating planning output. Building that infrastructure became its own project.

The harness started with hand-tuned examples and manual inspection. The team then developed a library of LLM judges that scored specific dimensions of plan quality. Because plans eventually produce code, the team could also measure whether the generated code worked, whether it contained extra scope, and how many tokens it took to get there. Running the same task with and without the planning step gave them a way to isolate the value of planning itself.
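
That with-and-without comparison amounts to a paired difference on the three downstream measures. The sketch below assumes a hypothetical Run record and planning_lift function, and its numbers are invented placeholders that only exercise the arithmetic.

```python
from dataclasses import dataclass
from statistics import fmean


@dataclass(frozen=True)
class Run:
    # Hypothetical record of one attempt at one task.
    worked: bool      # did the generated code work?
    extra_scope: int  # count of things built that nobody asked for
    tokens: int       # total tokens spent, including any planning


def planning_lift(pairs: list[tuple[Run, Run]]) -> dict[str, float]:
    """Average (with plan - without plan) over runs of the same task."""
    return {
        "worked": fmean(int(p.worked) - int(n.worked) for p, n in pairs),
        "extra_scope": fmean(p.extra_scope - n.extra_scope for p, n in pairs),
        "tokens": fmean(p.tokens - n.tokens for p, n in pairs),
    }


# Placeholder data: each pair is (with plan, without plan) for one task.
pairs = [
    (Run(True, 0, 9000), Run(False, 2, 12000)),
    (Run(True, 1, 8000), Run(True, 1, 7000)),
]
print(planning_lift(pairs))
# {'worked': 0.5, 'extra_scope': -1.0, 'tokens': -1000.0}
```

Pairing by task matters because it cancels out task difficulty. A positive value is good for worked, and negative values are good for extra_scope and tokens.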

"We didn't realize what the right level of detail was going to be for that plan," Loker says. Plans that were too granular went stale the moment the codebase shifted. Plans that were too high-level left room for the agent to fill in assumptions, which was the original problem the planning layer was meant to solve. Finding the working level of abstraction took iteration, which is what the eval harness made possible.
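
The two failure directions can each be given a rough proxy. This is a swapped-in heuristic, not a description of CodeRabbit's judges: it assumes staleness can be approximated by references to files that no longer exist, and vagueness by requirements with no acceptance criteria. The function names and file paths are hypothetical.

```python
def staleness(referenced: set[str], existing: set[str]) -> float:
    """Share of files named in the plan that are missing from the codebase."""
    if not referenced:
        return 0.0
    return len(referenced - existing) / len(referenced)


def vagueness(criteria: dict[str, list[str]]) -> float:
    """Share of requirements that have no acceptance criteria."""
    if not criteria:
        return 1.0  # assumption: an empty plan counts as fully vague
    return sum(1 for checks in criteria.values() if not checks) / len(criteria)


# Hypothetical codebase after a refactor removed auth/token.py.
codebase = {"auth/login.py", "auth/session.py"}

# Too granular: tied to specific files, one of which is gone.
print(staleness({"auth/login.py", "auth/token.py"}, codebase))  # 0.5

# Too high-level: one requirement has nothing to check it against.
print(vagueness({"Has users": [], "Memories persist": ["survive restart"]}))  # 0.5
```

A plan at a workable level of abstraction would keep both numbers low at once.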

Catching errors before any code gets written

In an AI-native coding workflow, many of the decisions that used to surface during code review are now made earlier, in the planning layer. A plan the team can review and align on before code generation starts catches mistakes before more work gets built on top of them.

"What we've built, using the Claude ecosystem, is a team-wide planning system," Loker says. "The plan itself becomes a quality gate. If we can make sure the quality of that plan is really good upfront, the downstream effect is very pronounced. You end up with a lot better code at the end of it."
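
A quality gate of that kind might look like a check that returns everything still blocking code generation. This is a minimal sketch under stated assumptions: the PlanReview fields, the reviewer roles, the score dimensions, and the threshold of 70 are all hypothetical.

```python
from dataclasses import dataclass


@dataclass
class PlanReview:
    # Hypothetical inputs to the gate.
    open_assumptions: list[str]
    judge_scores: dict[str, int]  # assumed 0 to 100 scale per dimension
    approvals: set[str]


def blockers(review: PlanReview, required: set[str], min_score: int = 70) -> list[str]:
    """Return reasons the plan is not ready; an empty list means proceed."""
    problems = [f"unresolved assumption: {a}" for a in review.open_assumptions]
    problems += [
        f"low {dimension} score: {score}"
        for dimension, score in sorted(review.judge_scores.items())
        if score < min_score
    ]
    problems += [
        f"missing approval: {role}" for role in sorted(required - review.approvals)
    ]
    return problems


draft = PlanReview(
    open_assumptions=["how users sign in"],
    judge_scores={"clarity": 85, "completeness": 60},
    approvals={"engineering"},
)
for problem in blockers(draft, required={"engineering", "product"}):
    print(problem)
```

Returning reasons instead of a bare pass or fail gives the team a concrete list to resolve together.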

Best practices from the CodeRabbit team
  • What outcome are you actually trying to create, and how do you measure it? Be explicit in the specifications you give the AI, and also define what you want in the MPP (maximum possible product).
  • What assumptions are still implicit? Ask Claude: What is missing? Are any parts of the plan coming out as implicit assumptions instead of explicit specifications?
  • What workflows or edge cases are easy to forget? Ask Claude to help identify cases you may not have taken into account.
  • How will you know the output matches intent before rollout? Create a record of work: a chronicle of planning artifacts that is saved and reused.
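
The record of work in the last practice could start as small as an append-only log. This sketch assumes a JSON Lines file; the record and load helpers, the entry fields, and the kind labels are hypothetical choices, not a format CodeRabbit describes.

```python
import json
import tempfile
from datetime import datetime, timezone
from pathlib import Path
from typing import Optional


def record(log: Path, kind: str, content: str) -> None:
    """Append one planning artifact; earlier entries are never rewritten."""
    entry = {
        # Hypothetical schema.
        "at": datetime.now(timezone.utc).isoformat(),
        "kind": kind,
        "content": content,
    }
    with log.open("a", encoding="utf-8") as handle:
        handle.write(json.dumps(entry) + "\n")


def load(log: Path, kind: Optional[str] = None) -> list[dict]:
    """Read entries in write order, optionally filtered by kind."""
    if not log.exists():
        return []
    lines = log.read_text(encoding="utf-8").splitlines()
    entries = [json.loads(line) for line in lines]
    return [e for e in entries if kind is None or e["kind"] == kind]


# A temporary directory keeps the demo from leaving files behind.
with tempfile.TemporaryDirectory() as folder:
    path = Path(folder) / "planning_log.jsonl"
    record(path, "outcome", "Users can store and retrieve their own memories")
    record(path, "assumption", "Users have a way to sign in")
    record(path, "edge_case", "A new user has no memories yet")
    assumptions = [e["content"] for e in load(path, "assumption")]

print(assumptions)  # ['Users have a way to sign in']
```

Because entries are only appended, the log preserves the order in which decisions were made, which is what makes it useful to check against before rollout.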
