How Cresta turned CX expertise into an agent builder on the Claude Agent SDK

See how Cresta built Conductor, an agent that builds other agents, on the Claude Agent SDK, and how the team evaluates it with every new Claude model.

  • Product: Claude Platform
  • Date: October 5, 2026
  • Reading time: 9 min

In our series, How startups build with Claude, we look at the decisions behind AI products. Here, we explore how Cresta brought its expertise in building AI-native customer experiences to Conductor, an agent that helps developers build and improve other agents.

The quick pitch
  • Name: Cresta
  • Founded: 2017
  • CEO: Ping Wu
  • Growth: $270M+ raised. $100M+ ARR. Helping organizations like United Airlines, CVS Health, and Marriott deliver exceptional customer experiences.

Building enterprise AI agents for customer experience (CX) requires understanding the context embedded across a wide range of customer interactions. For example, customers may:

  • Ask for a refund without saying which purchase they mean,
  • Report a billing problem and a login issue in the same message, or
  • Request a refund after the return window has closed.

To respond correctly, the agent may need to check what the customer bought, the refund policy, their account history, or the payment status.
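
Here is a minimal sketch of why that context matters for the two refund cases: the same request leads to a different next step depending on what the lookups return. The 30-day window, the field names, the step names, and the choice to escalate late requests are all hypothetical, not Cresta's policy or code.

```python
from dataclasses import dataclass
from datetime import date, timedelta
from typing import Optional

RETURN_WINDOW = timedelta(days=30)  # assumption: illustrative policy value


@dataclass(frozen=True)
class Purchase:  # hypothetical record from an order system
    order_id: str
    purchased_on: date
    paid: bool


def next_step(history: list[Purchase], order_id: Optional[str], today: date) -> str:
    """Pick the next action for a refund request (hypothetical step names)."""
    # With no order ID, every past purchase is a candidate.
    candidates = [p for p in history if order_id in (None, p.order_id)]
    if len(candidates) != 1:
        return "ask_which_purchase"

    purchase = candidates[0]
    if not purchase.paid:
        return "explain_payment_pending"  # nothing to refund yet
    if today - purchase.purchased_on > RETURN_WINDOW:
        return "escalate_to_human"  # assumption: exceptions go to a person
    return "issue_refund"


history = [
    Purchase("A1", date(2026, 8, 1), paid=True),
    Purchase("B2", date(2026, 9, 20), paid=True),
]
today = date(2026, 10, 5)
print(next_step(history, None, today))  # ask_which_purchase
print(next_step(history, "A1", today))  # escalate_to_human
print(next_step(history, "B2", today))  # issue_refund
```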

Cresta sees these interactions at volume. Its platform powers customer experience, AI agents that handle conversations on their own, provide real-time guidance for the human agents working alongside them, and surface conversation intelligence that shows the business where to improve.

Building and maintaining customer experience agents requires organizations to make key decisions on operating requirements: what the agent needs to know, which systems it must access, and where its behavior should be flexible or deterministic. Cresta wanted to make that judgment available to more teams without each one starting from scratch.
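
One way to picture those three decisions is as an explicit spec that can be checked for gaps before anything is built. This sketch is an illustration only: the classes, fields, and two checks are assumptions, not Conductor's format.

```python
from dataclasses import dataclass
from enum import Enum


class Mode(Enum):
    FLEXIBLE = "flexible"
    DETERMINISTIC = "deterministic"


@dataclass(frozen=True)
class Workflow:  # hypothetical: one thing the agent does
    name: str
    mode: Mode
    systems: frozenset[str]
    rules: tuple[str, ...] = ()


@dataclass(frozen=True)
class AgentSpec:  # hypothetical: the operating requirements in one place
    knowledge: tuple[str, ...]  # what the agent needs to know
    allowed_systems: frozenset[str]  # which systems it may access
    workflows: tuple[Workflow, ...]  # where it is flexible or deterministic


def find_gaps(spec: AgentSpec) -> list[str]:
    """List workflows that lack system access or explicit rules."""
    gaps = []
    for wf in spec.workflows:
        for system in sorted(wf.systems - spec.allowed_systems):
            gaps.append(f"{wf.name}: no access to {system}")
        if wf.mode is Mode.DETERMINISTIC and not wf.rules:
            gaps.append(f"{wf.name}: deterministic but has no rules")
    return gaps


spec = AgentSpec(
    knowledge=("refund policy",),
    allowed_systems=frozenset({"orders"}),
    workflows=(
        Workflow("order_status", Mode.FLEXIBLE, frozenset({"orders"})),
        Workflow("refund", Mode.DETERMINISTIC, frozenset({"orders", "payments"})),
    ),
)
for gap in find_gaps(spec):
    print(gap)
```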

Conductor is the result: a natural-language agent builder that helps teams turn complex business context into production-ready agents. Users describe what they want to build, and Conductor guides the work from a grounded blueprint through implementation, evaluation, and optimization.

Cresta built an early version of Conductor on Claude Sonnet and Claude Opus to help internal teams support customer deployments. The open question was whether Cresta could turn that system into a product customers could use to build agents directly within the platform.

To carry out open-ended development work, Conductor uses the Claude Agent SDK as a general-purpose harness to gather context, use tools, write and run code, and adapt based on the results.
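
To show the general shape of such a harness, here is a toy loop in which a model picks a tool, sees the result, and decides what to do next. It is a sketch of the pattern, not the Claude Agent SDK's API: a scripted function stands in for the model, and every name here is hypothetical.

```python
def run_loop(model, tools, task, max_turns=10):
    """Hypothetical harness: act, observe, and adapt until the model finishes."""
    transcript = [("task", task)]
    for _ in range(max_turns):
        action, arg = model(transcript)
        if action == "finish":
            return arg, transcript
        try:
            result = tools[action](arg)
        except Exception as exc:
            result = f"error: {exc}"  # errors become context for the next turn
        transcript.append((action, result))
    raise RuntimeError("turn budget exhausted")


files = {"policy.txt": "window=14"}  # made-up workspace


def write(text):
    files["policy.txt"] = text
    return "written"


tools = {
    "read": lambda name: files[name],
    "write": write,
    "check": lambda _: "pass" if files["policy.txt"] == "window=30" else "fail",
}


def scripted_model(transcript):
    """Stand-in for the model: chooses an action from the latest result."""
    last_action, last_result = transcript[-1]
    if last_action == "task":
        return "read", "policy.txt"  # gather context first
    if last_action in ("read", "write"):
        return "check", ""  # verify the current state
    if last_result == "fail":
        return "write", "window=30"  # adapt to the failed check
    return "finish", "checks pass"


answer, transcript = run_loop(scripted_model, tools, "set a 30-day window")
print(answer)  # checks pass
```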

“We used Claude Code internally as a dev tool because it was very effective at the software development aspects of building an agent,” said Renjie Li, Engineering Lead for Cresta Conductor. “The Claude Agent SDK gave us a way to use that same agentic development harness programmatically. With Conductor, we’ve connected it with Cresta’s deep conversation intelligence, CX expertise, evaluations, and runtime to give users the agent-building experience we wish we’d had from day one.”

Cresta reports that in early use cases across Cresta and its partners, Conductor cut initial deployment time roughly in half.

A meta-agent that helps build the next agent

Conductor is a self-improving meta-agent built on established best practices for CX agent development. As teams build and refine more agents with it, they capture their own proven patterns, workflows, and expert judgment. This creates a knowledge flywheel that makes future development faster and more consistent.

After launch, production interactions, workflow outcomes, and feedback become new signals for the next improvement.

Conductor helps builders turn what they learn from an agent build into a reusable memory artifact that captures patterns, business rules, and evaluation approaches. They can then share it as a skill with the rest of the team, so others can build from the same proven practices.

Making the important decisions easier

Writing the first prompt is only one part of building a useful agent. One of the harder calls is where a conversation should stay flexible and where it needs explicit business rules and controlled tool behavior.

"You don't want to go too deterministic, otherwise you create a giant decision tree trying to map out every possible branch… but there are enterprise-critical workflows that you need to make sure work all the time, especially for highly regulated industries with low risk tolerance," said Renjie. "Conductor helps discover and harden those deterministic requirements and the implementation with the flexibility to improve the overall experience."

Conductor draws on historical conversations to help teams identify where a human should stay in the loop and where the model can be given room to adapt. Once those boundaries are set, developers still need to test the deterministic pieces against the requirements they're meant to enforce, and revise those tests as the underlying business rules change.
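
A simple heuristic makes the idea concrete: count how often each intent needed a person in past conversations, then propose a boundary. This is a minimal sketch rather than Conductor's method. The thresholds, labels, and sample data are made up, and the output is a starting proposal for a team to review.

```python
from collections import Counter


def propose_boundaries(history, regulated, min_samples=3, max_rate=0.2):
    """history holds (intent, needed_human) pairs; thresholds are assumptions."""
    totals, escalated = Counter(), Counter()
    for intent, needed_human in history:
        totals[intent] += 1
        escalated[intent] += int(needed_human)

    proposal = {}
    for intent, total in totals.items():
        if total < min_samples or escalated[intent] / total > max_rate:
            proposal[intent] = "human_in_loop"  # too little data, or often escalated
        elif intent in regulated:
            proposal[intent] = "deterministic"  # automate under explicit rules
        else:
            proposal[intent] = "flexible"  # let the model adapt
    return proposal


# Made-up conversation history.
history = (
    [("order_status", False)] * 5
    + [("refund", False)] * 5
    + [("dispute", True)] * 3
    + [("dispute", False)] * 2
)
proposal = propose_boundaries(history, regulated={"refund"})
print(proposal)
```

Intents with too few samples default to a human in the loop, so missing data leads to the cautious choice.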

How Cresta evaluates Conductor

Conductor is measured on how well it builds agents. To that end, Cresta runs Conductor through a set of build tasks:

  • Build a new agent
  • Write a test case for one
  • Change an agent that already exists
  • Perform root cause analysis

Finishing the task is not the only bar. The team also looks at the outcome, how Conductor got there, and what resources it used along the way.

Evaluation       Question it answers
Outcome          Did Conductor produce the requested, usable artifact?
Execution path   Did it use the appropriate tools and required context?
Quality          How does the result compare with a curated reference?
Resource use     How much time and model usage did the task require?
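
The four dimensions could be recorded per run along these lines. This is a sketch under stated assumptions, not Cresta's scoring: the fields are hypothetical, and quality is approximated here as the fraction of reference items the result covers.

```python
from dataclasses import dataclass


@dataclass(frozen=True)
class Run:  # hypothetical trace of one build task
    artifact_usable: bool
    tools_used: frozenset[str]
    items_produced: frozenset[str]
    seconds: float
    tokens: int


def score(run, required_tools, allowed_tools, reference_items):
    """Report each dimension separately instead of one blended number."""
    return {
        "outcome": run.artifact_usable,
        # Every required tool was used, and nothing outside the allowed set.
        "execution_path": required_tools <= run.tools_used <= allowed_tools,
        # Assumption: quality is coverage of a non-empty curated reference.
        "quality": len(run.items_produced & reference_items) / len(reference_items),
        "resource_use": {"seconds": run.seconds, "tokens": run.tokens},
    }


run = Run(
    artifact_usable=True,
    tools_used=frozenset({"write_file"}),
    items_produced=frozenset({"greeting", "refund_rule", "handoff"}),
    seconds=95.0,
    tokens=42_000,
)
report = score(
    run,
    required_tools={"read_policy", "write_file"},
    allowed_tools={"read_policy", "write_file", "run_tests"},
    reference_items={"greeting", "refund_rule", "handoff", "id_check"},
)
print(report["outcome"], report["execution_path"], report["quality"])  # True False 0.75
```

Keeping the dimensions separate exposes runs like this one, which produced a usable artifact without reading the policy it was supposed to rely on.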

Those tasks also serve as a safety net. When a new Claude model launches or the Conductor framework is updated, Cresta reruns its evaluations with the same tasks and the same scoring to identify what improved and what still needs work before anyone commits to the change.
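
A before-and-after comparison of that kind might look like the following sketch. The single score per task, the 0.02 noise tolerance, and the numbers are all assumptions for illustration, not Cresta's results.

```python
def compare(baseline, candidate, tolerance=0.02):
    """Group tasks by how their score moved; tolerance is an assumed noise band."""
    if baseline.keys() != candidate.keys():
        raise ValueError("both runs must cover the same tasks")
    result = {"improved": [], "regressed": [], "unchanged": []}
    for task in sorted(baseline):
        delta = candidate[task] - baseline[task]
        if delta > tolerance:
            result["improved"].append(task)
        elif delta < -tolerance:
            result["regressed"].append(task)
        else:
            result["unchanged"].append(task)
    return result


# Made-up scores for the four kinds of build task.
baseline = {"build": 0.80, "write_test": 0.90, "modify": 0.70, "root_cause": 0.60}
candidate = {"build": 0.88, "write_test": 0.91, "modify": 0.60, "root_cause": 0.60}

diff = compare(baseline, candidate)
print(diff["improved"], diff["regressed"])  # ['build'] ['modify']
```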

That same evaluation discipline is built into Conductor, so users can check whether their agents are performing as intended. Conductor turns the requirements and edge cases captured during the build into tests within its evaluation module.
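
One plausible shape for this is to attach edge cases to the requirement they exercise, so a failure points back to the rule it breaks. In this sketch the data model, the 30-day rule, and the deliberately buggy decision function are all hypothetical.

```python
from dataclasses import dataclass


@dataclass(frozen=True)
class Requirement:  # hypothetical: a rule plus the cases that exercise it
    text: str
    cases: tuple[tuple[int, str], ...]  # (days since purchase, expected decision)


def failing_cases(decide, requirements):
    """Map each violated requirement to the inputs that violated it."""
    failures = {}
    for req in requirements:
        bad = [days for days, expected in req.cases if decide(days) != expected]
        if bad:
            failures[req.text] = bad
    return failures


requirements = [
    Requirement("Approve refunds within 30 days", ((10, "approve"), (30, "approve"))),
    Requirement("Escalate refunds after 30 days", ((31, "escalate"),)),
]


def draft_decision(days):
    # Deliberate off-by-one bug: day 30 should still be approved.
    return "approve" if days < 30 else "escalate"


print(failing_cases(draft_decision, requirements))
# {'Approve refunds within 30 days': [30]}
```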

Teams can then monitor the workflows that need to work every time as policies, connected systems, and conversation patterns change. That gives them a practical way to update an agent as the business changes without losing the reliability of the workflows they have already hardened.
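
A minimal sketch of that monitoring, assuming each production run reports a simple success flag: critical workflows alert on any failure, while the rest alert only when their rolling success rate drops. The class, window size, and threshold are hypothetical.

```python
from collections import defaultdict, deque


class WorkflowMonitor:  # hypothetical, not part of Conductor
    def __init__(self, critical, window=100, min_rate=0.95):
        self.critical = set(critical)
        self.window = window
        self.min_rate = min_rate
        # Keep only the most recent outcomes for each workflow.
        self.recent = defaultdict(lambda: deque(maxlen=window))

    def record(self, workflow, ok):
        """Store one outcome and return True if it should raise an alert."""
        outcomes = self.recent[workflow]
        outcomes.append(ok)
        if workflow in self.critical:
            return not ok  # must work every time
        if len(outcomes) < self.window:
            return False  # not enough data for a rate yet
        return sum(outcomes) / len(outcomes) < self.min_rate


monitor = WorkflowMonitor(critical={"refund"}, window=4, min_rate=0.75)
refund_alert = monitor.record("refund", False)
faq_alerts = [monitor.record("faq", ok) for ok in (True, True, True, False, False)]
print(refund_alert)  # True
print(faq_alerts)  # [False, False, False, False, True]
```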

Building Conductor on the Claude Agent SDK

Cresta designed Conductor as the CX-specific control plane for agent development. It brings together conversation data, domain expertise, and development practices, then governs each agent run through policy, observability, verification, and feedback-driven improvement.

The Claude Agent SDK sits beneath Conductor as a general-purpose execution harness. It manages the work of gathering context, calling tools, and writing and running code; Conductor layers Cresta's CX workflows, tools, and domain context on top.
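
The division of labor can be sketched as a thin control layer around a harness: the layer decides which tools are allowed, logs what happens, and verifies the result, while the harness does the work. A stub stands in for the harness here, so none of these names reflect the SDK's API or Cresta's implementation.

```python
def governed_run(harness, task, tools, allowed, verify):
    """Hypothetical control plane: policy, observability, and verification."""
    log = []

    def gate(name, fn):
        def wrapped(arg):
            if name not in allowed:  # policy
                log.append(("denied", name))
                raise PermissionError(f"{name} is not allowed")
            log.append(("called", name))  # observability
            return fn(arg)
        return wrapped

    artifact = harness(task, {name: gate(name, fn) for name, fn in tools.items()})
    ok = verify(artifact)  # verification
    log.append(("verified", ok))
    return (artifact if ok else None), log


def stub_harness(task, tools):
    """Stand-in for a general-purpose execution harness."""
    policy = tools["lookup_policy"]("refunds")
    try:
        tools["deploy"]("production")
    except PermissionError:
        pass  # carry on without the denied tool
    return f"{task}: {policy}"


tools = {  # made-up domain tools
    "lookup_policy": lambda topic: f"{topic} within 30 days",
    "deploy": lambda env: f"deployed to {env}",
}
artifact, log = governed_run(
    stub_harness,
    "draft prompt",
    tools,
    allowed={"lookup_policy"},
    verify=lambda text: "30 days" in text,
)
print(artifact)  # draft prompt: refunds within 30 days
```

Because the domain rules live outside the harness, either layer can change without rewriting the other.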

The team evaluated the SDK against the work Conductor needed to perform: tasks with multiple steps, substantial context, and repeated tool use. Its review covered data privacy, tenant architecture, organization-level key distribution, controls, and observability across the implementation.

"Anthropic gives us a strong, general-purpose foundation for agentic software development. That lets us put our engineering investment where Cresta creates the most durable customer value," said Xiangru Chen, VP of Engineering at Cresta.

Putting Cresta's engineering expertise directly in customers' hands

Conductor started inside Cresta, helping its own forward-deployed team learn which development tasks could become repeatable, where context mattered most, and what builders needed to inspect along the way. Its success in that internal work gave the team confidence to bring the same capabilities to customers and partners.

For any team that needs to deploy custom agents faster than its engineers can hand-build them, Cresta's approach is a useful reference point: with agents or meta-agents, the work after the initial build is often the hardest part.

See how Conductor turns business context into better agent design, implementation, and ongoing improvement.

Best practices from the Cresta team
  • Dogfood your products: Conductor ran as an internal tool first and became a product only once its output matched what an engineer with deep AI expertise would build.
  • Focus on your unique advantages: Cresta drew a hard line between the expertise only it could bring (its conversation data and understanding of customer experience) and what it could take off the shelf from the Agent SDK, and refused to build anything on the wrong side of that line.
  • Decide which parts of your agent need to be deterministic: Harden the enterprise-critical workflows that can never go wrong and leave the rest flexible, or you won't end up with the interactive agentic experience you want.
  • Getting to production is the easy part: The initial build is only about 20% of the effort. The other 80% is the testing, optimization, and continuous improvement that follows, so design your tooling around the iteration loop, not the launch.
