How Curative is building a national provider network with agents on Claude

Curative’s deal-making agent negotiates 2,000+ provider contracts a week.

  • Product: Claude Platform, Claude Code
  • Authors: Camy Pearson, Michael Segner
  • Date: November 10, 2026
  • Reading time: 10 min

In our series, How startups build with Claude, we highlight how startups are transforming their industries with AI. In this article, we share how Curative built a hierarchy of agents on Claude to sign provider contracts about 50 times faster than its team did in 2025.

The quick pitch
Name: Curative
Founded: 2020; launched its health plan in 2022
Founders: Fred Turner (CEO), Isaac Turner (CTO), Tami Wilson-Ciranna (President)
Stack: Claude Platform, Claude Code, bespoke claims system
Growth: $150M Series B at a $1.275B valuation. 165,000+ members and 1,200+ employers (Dec 2025). 23,000 provider contracts signed with Gwen. 2,000 to 2,400 new contracts a week, up from 2,100 in all of 2025.

Curative sells health insurance to employers, with $0 copays and $0 deductibles for in-network care once members complete a Baseline Visit. Curative didn’t start out in insurance. It began as a lab startup and, by its own internal estimates, ended up processing 10% of all US COVID-19 tests. That work put it in contact with nearly every insurer in the country.

Its British founders, used to a system where patients don’t pay for care, saw inefficiencies and set out to build a payer focused on prevention. Then they realized they had significantly underestimated how hard it would be to build a national network.

“Sometimes naivety is good in startups, because you don’t know that it’s impossible. And then along the way you figure out a way to make it not impossible,” said Curative CEO Fred Turner. “Last year we signed 2,100 contracts, twice as many as we did the year before, but at 2,000 a year, we realized it would still be a 30-year build. There is a reason there are only a handful of national networks and they were all built about 30 years ago.”
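To put the gap in numbers, here is a back-of-the-envelope sketch using only the figures quoted in this article. The 60,000-contract target is an assumption inferred from Fred’s quote (2,000 a year for 30 years), not a number Curative has stated, and the annualized pace assumes a steady rate over 52 weeks.

```python
# Figures quoted in the article.
contracts_2025 = 2_100               # signed in all of 2025
old_pace_per_year = 2_000            # the rounded pace in Fred's quote
build_years = 30                     # the "30-year build"
new_pace_per_week = (2_000, 2_400)   # current weekly range

# Assumption: network size implied by the quote, not a stated target.
implied_network = old_pace_per_year * build_years

# Assumption: the weekly pace holds steady for 52 weeks.
speedups = [round(p * 52 / contracts_2025, 1) for p in new_pace_per_week]
weeks_to_build = [implied_network / p for p in new_pace_per_week]

print(implied_network)  # 60000
print(speedups)         # [49.5, 59.4]
print(weeks_to_build)   # [30.0, 25.0]
```

The low end of the range lines up with the “about 50 times faster” figure, and it would turn 30 years of signing into roughly 30 weeks.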

Curative needed to accelerate contract signings, but hiring alone couldn’t close a gap that size.

Its solution: Gwen, an agent that works one provider deal from initial outreach to signature, surrounded by smaller agents that review its rates, check its messages, answer its questions, and escalate non-standard pricing to humans.

Diagram of Gwen, Curative’s provider deal agent on Claude Opus, showing what it reads, the actions it takes, and the Haiku judge, Sonnet rate reviewer, and person who check its work.

Here is how they built it and what broke along the way.

Gwen: the provider contracts agent

Gwen works both inbound and outbound leads. Each run of Gwen handles a single provider, mostly on Claude Opus, so nothing from other deals influences it.

For example, if a practice fills in the form on Curative’s website, Gwen researches the practice and replies with proposed rates based on a purchased claims data set and the price-transparency files payers are now required to publish. Gwen shows providers this market-rate data to support the negotiation.

The rate reviewer runs on Sonnet. When Gwen wants to exceed its standard rate template, it writes out why, and the reviewer decides whether the rate makes sense.

“For a long time there was a big approval queue where Gwen had to get rates approved if she wanted to go a certain amount above the template, but we relaxed over time. Having a second agent review rates worked better than just giving Gwen more authority,” said Fred.

The Sonnet rate reviewer clears about two-thirds of Gwen’s requests, and anything non-standard goes to Fred for approval.

“The requests I see are from a big medical group or someone with a weird request that would come to me even if this wasn’t an agent-led motion,” said Fred.
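The approval path (template, then reviewer, then a person) can be sketched as a small routing function. All names here are hypothetical, and a simple 10% rule stands in for the Sonnet reviewer’s judgment so the example runs without a model call.

```python
from dataclasses import dataclass
from enum import Enum


class Route(Enum):
    WITHIN_TEMPLATE = "within template"
    REVIEWER_CLEARED = "cleared by reviewer"
    HUMAN = "escalated to a person"


@dataclass(frozen=True)
class RateRequest:
    """Hypothetical shape of what the deal agent submits."""
    template_rate: float
    requested_rate: float
    justification: str = ""
    non_standard: bool = False  # e.g. unusual terms or a large group


def stub_reviewer(request):
    """Stand-in for a reviewer model. The 10% cap is an assumption."""
    has_reason = bool(request.justification.strip())
    return has_reason and request.requested_rate <= request.template_rate * 1.10


def route(request, reviewer):
    """Decide who signs off on a rate."""
    if request.non_standard:
        return Route.HUMAN
    if request.requested_rate <= request.template_rate:
        return Route.WITHIN_TEMPLATE
    if reviewer(request):
        return Route.REVIEWER_CLEARED
    return Route.HUMAN  # whatever the reviewer doesn't clear


requests = [
    RateRequest(100, 100),
    RateRequest(100, 108, "few alternatives in the area"),
    RateRequest(100, 130, "provider asked for more"),
    RateRequest(100, 95, non_standard=True),
]
routes = [route(r, stub_reviewer) for r in requests]
for r in routes:
    print(r.value)
```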

Outbound deals take more persistence because practices are busy. Some providers reply only after the fourteenth email and the ninth fax.

Line chart of the running total of provider contracts closed by Gwen, from March to October 2026, rising past 23,000, with fax added on July 24, 2026.
Image used with permission from Curative.

A judge, which runs on Haiku, reads every communication before it’s sent. Curative added it after Gwen copied providers on internal notes about how high it could go. A blocked message comes back with the reason, so Gwen can rewrite it and try again.
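A minimal sketch of that check-and-retry loop might look like the following. The function names, the `INTERNAL:` marker, and the three-attempt limit are assumptions, and plain string checks stand in for both the Haiku judge and Gwen’s rewrite.

```python
from dataclasses import dataclass


@dataclass(frozen=True)
class Verdict:
    allowed: bool
    reason: str = ""


def stub_judge(message):
    """Stand-in for a judge model. The INTERNAL: marker is hypothetical."""
    if any(line.startswith("INTERNAL:") for line in message.splitlines()):
        return Verdict(False, "contains an internal negotiation note")
    return Verdict(True)


def stub_rewrite(message, reason):
    """Stand-in for the agent's revision; a model would read `reason`."""
    kept = [ln for ln in message.splitlines() if not ln.startswith("INTERNAL:")]
    return "\n".join(kept)


def send_with_judge(draft, judge, rewrite, send, max_attempts=3):
    """Send only text the judge approved. Return False if none passed."""
    for _ in range(max_attempts):  # assumption: cap the retries
        verdict = judge(draft)
        if verdict.allowed:
            send(draft)
            return True
        draft = rewrite(draft, verdict.reason)
    return False


outbox = []
draft = "We can offer the template rate.\nINTERNAL: ceiling is higher"
sent = send_with_judge(draft, stub_judge, stub_rewrite, outbox.append)
print(sent, outbox)  # True ['We can offer the template rate.']
```

Because `send` is reachable only through an approving verdict, a draft that keeps failing is never delivered.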

Each contract takes about 20 million tokens to complete, at roughly a tenth of the original cost. That efficiency enables one of Curative’s core strategies: signing smaller providers that larger networks have often overlooked.

“The agent will happily give you the same level of attention whether you are a large hospital system or if you’re a solo provider,” Fred explained. “From that agent’s perspective, this provider is its only focus.”
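For a rough sense of the volume behind that attention, the per-contract token figure can be multiplied by the weekly pace. This sketch assumes the 20 million tokens is an average per signed contract, which the article doesn’t spell out.

```python
# Assumption: 20 million tokens is the average per signed contract.
tokens_per_contract = 20_000_000
contracts_per_week = (2_000, 2_400)  # weekly range quoted in the article

# Convert to billions of tokens per week.
weekly_billions = [n * tokens_per_contract / 1e9 for n in contracts_per_week]
print(weekly_billions)  # [40.0, 48.0]
```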

During negotiations, Gwen checks a practice’s redlines against Curative’s policy document, then writes Python to merge both sides’ changes into a final document.
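One way to sketch that step is a three-way merge against the original contract, with a policy check on the provider’s edits. The sketch below assumes clauses are already extracted into dictionaries and that policy is a lookup of acceptable wording. The clause names and terms are hypothetical, and Gwen’s real scripts operate on docx files.

```python
def merge_redlines(base, ours, theirs, policy_allows):
    """Clause-level three-way merge. Added or deleted clauses are not handled."""
    merged, unresolved = {}, []
    for clause, original in base.items():
        our_text = ours.get(clause, original)
        their_text = theirs.get(clause, original)
        if their_text in (original, our_text):
            merged[clause] = our_text      # provider left it alone or agrees
        elif our_text == original and policy_allows(clause, their_text):
            merged[clause] = their_text    # provider-only edit, within policy
        else:
            merged[clause] = our_text      # conflicting or off-policy edit
            unresolved.append(clause)
    return merged, unresolved


# Hypothetical policy: wording that is acceptable for each clause.
POLICY = {
    "term": {"12 months", "24 months"},
    "payment": {"within 30 days", "within 45 days"},
}


def policy_allows(clause, text):
    return text in POLICY.get(clause, set())


base = {"term": "12 months", "payment": "within 45 days", "notice": "90 days"}
ours = {"notice": "60 days"}
theirs = {"term": "24 months", "payment": "within 10 days"}

merged, unresolved = merge_redlines(base, ours, theirs, policy_allows)
print(merged)      # {'term': '24 months', 'payment': 'within 45 days', 'notice': '60 days'}
print(unresolved)  # ['payment']
```

Clauses in `unresolved` are the ones still worth negotiating or escalating.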

From form to signature, the process can be as quick as an hour. Once the contract is signed, a separate credentialing agent checks the provider’s licenses, and agents load the provider’s data and contract so claims can price against it.

Curative’s contracting team has grown from 45 to about 55 people since Gwen launched, and each person is about 2.5 times as productive. They hand Gwen cold outreach and paperwork and take over warm leads by phone. Curative pays its contracting team on Gwen’s deals too, so people and agents share one target.

“People’s work becomes more about the relationship and less about paperwork,” said Fred.

Fred also believes faster contracting helps small practices stay independent. “If you start a medical practice and it takes three months to get in network and credentialed, you’re just not getting paid for three months,” he said.

Gwen is not Curative’s only agent. Brad, another Opus-based agent, helps sell Curative’s plan to employers, mainly through brokers. Brad follows up with brokers on each quote and helps underwriters move faster by pulling employee data out of the spreadsheets they used to scrub by hand.

Using human-agent teams, Curative can now answer emailed or faxed claims disputes in under 30 minutes, with a letter specific to that claim. “Claims dispute responses used to take about 90 days and now take under 30 minutes by email or fax,” said Fred. “Most payers use a set of templates that are mail-merged together. That leaves a provider deeply unsatisfied, because usually the template doesn’t actually explain what’s going on. Now providers get a customized letter that explains the specifics of the individual claim, what’s happening, and why.”

All of Curative’s agents sit on bespoke claims, prior authorization, and finance systems that 13 engineers rebuilt this year with Claude Code. The team had once estimated that building the claims system alone would take 100 engineer-years.

“We’re not trying to plug [these agents] into a claim system,” Fred said. “The claim system is Python running in AWS, and it has an MCP and it has an API, and Claude wrote it, so it understands it.”

What Curative learned from building agents that negotiate with people

Here’s what the Curative team learned about how to build agents that negotiate with people.

  • Start with one general tool. “We started off with, ‘Oh, we’ll have tools,’ and that doesn’t work that well, because redlining is quite complex,” Fred said. “What we found works best is that the model just has one tool, which is run Python, and it does all the redlining with a docx library. It works beautifully.”
  • Meet people on their channel. A fax tool more than doubled Gwen’s win rate. Many providers now handwrite on a printed fax and fax it back. “It’s meeting people where they are,” said Curative CTO Isaac Turner. “Yes, they have email, but really they’re comfortable in fax.”
  • Keep each run isolated. One Gwen run sees one provider and keeps no memory across deals. Brad, Curative’s sales agent, does keep memories, which works but needs care. “You can end up making notes that are wrong and then get into these doom loops, where it has a bad memory that can never be cleared,” Fred noted.
  • Improve the system from outside the run. Every few days, Fred gives Claude Code the same prompt: sample the last 10,000 runs, flag anything weird, and open a PR to fix it. “The improvement loops come from running Claude Code over lots of historic conversations and asking how could this have gotten better,” he said.
  • Experiment away from PHI first. For a long time Gwen was barred from protected health information (PHI), so early mistakes were in lower-risk settings. Where agents touch PHI now, back-end controls limit what enters a conversation, and agent activity is logged for audit. “We learned how to do it there and then transferred it over into PHI land,” said Fred. Signing Business Associate Agreements (BAAs), the contracts HIPAA requires before a vendor can handle PHI, has gotten easier too. “Anthropic especially has been very good about getting HIPAA-compliant versions of the latest services out very quickly,” said Isaac. “We’ve been able to onboard these new technologies very quickly despite it being regulated.”
  • Watch what the agent starts doing on its own and make sure it matches your risk profile. When providers asked for a flyer to share internally, Gwen made one with its Python tool, with no policy telling it to. When a front desk turned away a member at an in-network practice, Gwen asked the office to train its staff, then checked that the member got in.
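Two of these lessons, one general tool and isolated runs, can be sketched together. The tool name, its description, the timeout, and the throwaway directory per run are assumptions rather than Curative’s setup, and hard-coded snippets stand in for the code a model would write.

```python
import subprocess
import sys
import tempfile

# Hypothetical definition of the single tool offered to the model.
RUN_PYTHON_TOOL = {
    "name": "run_python",
    "description": "Run a Python script and return its output.",
    "input_schema": {
        "type": "object",
        "properties": {"code": {"type": "string"}},
        "required": ["code"],
    },
}


def run_python(code, workdir, timeout_s=30):
    """Execute code in a child process. This is not a security sandbox."""
    try:
        result = subprocess.run(
            [sys.executable, "-c", code],
            cwd=workdir,
            capture_output=True,
            text=True,
            timeout=timeout_s,  # assumption: 30 seconds is enough
        )
    except subprocess.TimeoutExpired:
        return "error: timed out"
    # Return stderr too, so the model can read tracebacks and retry.
    return result.stdout + result.stderr


def run_deal(snippets):
    """One provider, one working directory, deleted when the run ends."""
    with tempfile.TemporaryDirectory() as workdir:
        return [run_python(code, workdir).strip() for code in snippets]


first = run_deal([
    "from pathlib import Path; Path('note.txt').write_text('provider A')",
    "from pathlib import Path; print(Path('note.txt').read_text())",
])
second = run_deal(["import os; print(os.path.exists('note.txt'))"])
print(first)   # ['', 'provider A']
print(second)  # ['False']
```

Files persist between tool calls within a deal but not across deals, so a bad note can’t follow the agent to the next provider. Model-written code would still need a real sandbox, such as a container, in production.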

Where Curative is going next

Next, Curative plans to bring agents to care navigation, extending the reach of the 130 people who guide and coach its members.

Fred expects agents on the provider side too. A large share of claims disputes already appear to be written by agents, and he hopes providers will use agents to negotiate contracts. “There’s a clearing price, and the faster you find the clearing price, everybody can get on with providing care,” he said.

Best practices from the Curative team
How much authority should an agent start with?
Less than you think it can handle. Gwen began with a human approval queue for any rate above the template. Curative loosened the limits in steps, focusing on the more deterministic decisions, then added the rate reviewer, with Fred still approving what it doesn’t clear.

What happens when the agent gets it wrong?
Plan for it, and compare it with the alternative. “The bar isn’t perfect,” Isaac said. “The bar is, if you had a thousand people signing contracts, how many mistakes would they make that you regret?”

How do you audit hundreds of thousands of messages?
Log everything, put a judge agent on every outbound message, and have Claude Code sample the runs.
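The log-and-sample half of that audit advice could be wired up along these lines. The JSON Lines format, the event fields, the sample size, and the “blocked twice” rule are all assumptions; at Curative, Claude Code reads the runs and decides what looks odd.

```python
import io
import json
import random


def log_event(stream, run_id, kind, **fields):
    """Append one event per line. The field names are hypothetical."""
    stream.write(json.dumps({"run_id": run_id, "kind": kind, **fields}) + "\n")


def sample_recent_runs(lines, window=10_000, k=100, seed=0):
    """Group events by run, keep the last `window` runs, and sample up to k."""
    runs = {}
    for line in lines:
        event = json.loads(line)
        runs.setdefault(event["run_id"], []).append(event)
    recent = list(runs)[-window:]  # dicts keep first-seen order
    picked = random.Random(seed).sample(recent, min(k, len(recent)))
    return {run_id: runs[run_id] for run_id in picked}


def looks_odd(events):
    """Stand-in heuristic (assumption): the judge blocked two or more drafts."""
    blocks = sum(e["kind"] == "judge" and not e["allowed"] for e in events)
    return blocks >= 2


log = io.StringIO()  # stands in for a log file
log_event(log, "run-1", "judge", allowed=True)
log_event(log, "run-2", "judge", allowed=False)
log_event(log, "run-2", "judge", allowed=False)
log_event(log, "run-2", "judge", allowed=True)
log_event(log, "run-3", "tool_call", tool="run_python")

sample = sample_recent_runs(log.getvalue().splitlines())
flagged = sorted(r for r, events in sample.items() if looks_odd(events))
print(flagged)  # ['run-2']
```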

Start building with the Claude Platform today.
