How Datadog built a “universal machine tool” for Claude Code

Datadog has an agent write specifications for a deterministic kernel to write application code.

‍

  • Product: Claude Code
  • Author: Michael Segner
  • Date: July 21, 2026
  • Reading time: 4 min

Agents, mechanization, and industrialization

All of Datadog's engineers use AI coding tools for production code, and Claude Code drives at least two-thirds of that work. With Claude Code, engineers build personalized flows into their software development lifecycle (SDLC), and the work falls into four categories:

  • Targeted changes: dozens of gnarly bug fixes, performance optimizations, and bridges to existing services.
  • Large refactors: refactoring a custom protobuf parser in three days as well as rewriting a metrics control from FoundationDB to Postgres in under three months.
  • Replacing large parts: new sharding algorithms and autoscaling redesigns.
  • Building entire systems: a Postgres replacement for MongoDB, plus BYOC control planes and ingestion pipelines built from scratch.

As work moved through these categories, however, it got harder along two axes: it became more complex to generate and more ambiguous to verify.

The flow problem

For engineers, flow used to mean a direct relationship between intent and code. You understood the problem, wrote the code, tested it, reviewed it, shipped it, operated it, repeated. With agents, the abstraction is changing rapidly.

“You're no longer writing the code; you're shaping the work. You're deciding what the agent should see. What tools it should have, what success means, how failure should be detected…It's like everyone's promoted three levels up into the management chain, which they didn’t sign up for because they're engineers,” says Sesh Nalla, VP of engineering, Datadog.

With approaches like Claude Managed Agents, Datadog’s sessions run longer, sometimes for days. Each agent invents its own tools, its own glue code, and its own conventions. The agents become significantly more useful, but need humans to bridge the gap between agent execution and tools designed for humans.

Machine tools are the jigs, fixtures, gauges, and mills you see in manufacturing. They produce precise, repeatable parts that you assemble into larger, more complex machines like engines, aircraft, nuclear reactors, and lunar landing modules. They were the breakthrough of industrialization because they made parts composable, inspectable, and replaceable.

Sesh describes Temper as Datadog’s attempt at a universal machine tool for agentic systems: the smallest kernel that lets agents build what they need safely and precisely.

“This is the point where I felt we needed something more structural,” says Sesh. “If agents are going to build and operate large parts of our systems, of our databases, which are mission critical, they need the equivalent of this machine tool concept. Temper is that machine tool for Datadog.”

The road to Temper

Mechanization means agents do more of the work. Industrialization means the work becomes repeatable, verifiable, controllable, and scalable. At Datadog, this didn’t happen all at once. The path to Temper led through three other projects: Courier, BitsEvolve, and Helix. Each one exposed the bottleneck the next had to address, and each let the team grow its ambition.

In 2024, Datadog introduced Courier, a distributed queuing system. It took one year to build, entirely by hand and from scratch.

“The difficulty was not building the parts; it was making the interactions between them observable, testable, and verifiable,” says Sesh. “So we were rigorous with formal modeling and simulation… identified the parts where mistakes would be expensive or hard to reverse, and raised the rigor [there].”

In September 2025, they built BitsEvolve, a closed-loop evolutionary optimization harness. A council of models generates code variants. A cascade of benchmarks, tests, and production observability decides what survives.
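
A loop of that shape can be sketched in a few lines. This is a toy illustration, not BitsEvolve: random mutations of a single hypothetical `batch` setting stand in for model-generated variants, and the gates, thresholds, and function names are all assumptions.

```python
import random

# All names and numbers here are hypothetical, for illustration only.
TARGET_BATCH = 64  # the value the toy benchmark rewards


def propose(parent, rng):
    """Stand-in for the council of models: three different mutations."""
    size = parent["batch"]
    return [
        {"batch": size + rng.randint(1, 8)},
        {"batch": size - rng.randint(1, 8)},
        {"batch": size * 2},
    ]


def passes_tests(variant):
    return variant["batch"] >= 1  # cheap correctness gate


def healthy_in_production(variant):
    return variant["batch"] <= 128  # stand-in for an observability signal


def benchmark_cost(variant):
    return abs(variant["batch"] - TARGET_BATCH)  # lower is better


GATES = [passes_tests, healthy_in_production]


def evolve(seed, generations=50):
    rng = random.Random(seed)
    best = {"batch": 4}
    for _ in range(generations):
        # all() stops at the first failed gate, so later gates run less often.
        survivors = [v for v in propose(best, rng) if all(g(v) for g in GATES)]
        # The incumbent competes too, so the best cost never gets worse.
        best = min(survivors + [best], key=benchmark_cost)
    return best
```

The proposers only supply variation. Everything that decides what survives lives in `GATES` and `benchmark_cost`.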

“This was the first glimpse for me that parts of software could be cultivated like living organisms — grown through variation with feedback, and adaptation,” says Sesh.

The catch: evolution is only as good as the environment it adapts within, and that feedback loop was BitsEvolve’s bottleneck. Next, the team built Helix, a Kafka-comparable streaming service. Claude Code did most of the construction with one human steering it.

“To our disbelief, in a few days we had a fully functional Kafka comparable system,” says Sesh. “[It was quick to build] and we started shadowing it and we saw opportunities where it could be 2x to 5x cheaper.”

Getting it to production, though, took a lot more mileage: operational hardening is earned only over time and by more than one person, and the rollout is still in progress.

“The bottleneck moved again where agents could build large parts of the system…but then humans still have to coordinate to ship the work to production through tools and mechanisms built for humans,” says Sesh.

Datadog needed a way for agents to build their own tools in a verified, policy-driven runtime environment. That runtime was Temper.

Temper

Agents can produce code faster than any team can review by hand, but they can make mistakes.

For Sesh, that gap between what an agent generates and what passes verification is where the failure modes accumulate. However, simply wrapping an agent around a traditional codebase treats this as a throughput problem without closing the verification gap itself.

Temper reverses this equation: instead of producing application code, agents produce specifications. The kernel reads each specification, verifies it through four layers of analysis, and deploys the running system the specification describes. Because the specification is both the artifact that gets proved and the artifact that gets executed, there is no drift between what was verified and what is running.
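
A minimal sketch of the no-drift idea, assuming a spec is just states plus a transition map. The spec format, the names, and the two structural checks are hypothetical and far simpler than Temper's four layers. What matters is that the checks and the runtime read the same frozen object.

```python
from types import MappingProxyType

# Hypothetical spec format and checks; not Temper's API.


class SpecRejected(Exception):
    pass


def initial_declared(spec):
    return spec["initial"] in spec["states"]


def endpoints_declared(spec):
    return all(
        src in spec["states"] and dst in spec["states"]
        for (src, _action), dst in spec["transitions"].items()
    )


CHECKS = [initial_declared, endpoints_declared]


class Runtime:
    """Interprets the verified spec directly; no code is generated from it."""

    def __init__(self, spec):
        self._transitions = spec["transitions"]
        self.state = spec["initial"]

    def apply(self, action):
        key = (self.state, action)
        if key not in self._transitions:
            raise ValueError(f"{action!r} not allowed in {self.state!r}")
        self.state = self._transitions[key]
        return self.state


def load(spec):
    # Copy and freeze first, so later edits to the input cannot reach the runtime.
    frozen = {
        "initial": spec["initial"],
        "states": frozenset(spec["states"]),
        "transitions": MappingProxyType(dict(spec["transitions"])),
    }
    for check in CHECKS:
        if not check(frozen):
            raise SpecRejected(check.__name__)
    return Runtime(frozen)


SPEC = {
    "initial": "draft",
    "states": ["draft", "review", "live"],
    "transitions": {("draft", "submit"): "review", ("review", "approve"): "live"},
}
```

Since `load` only returns a runtime after every check passes, a spec that fails verification is never started through it.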

“Temper changes the center of the system. The agent no longer needs to keep inventing disconnected tools for every local need. Instead, it produces precise descriptions as specifications of the intent and problem domain. It is a machine tool in the same sense that a jig or a CNC machine, where you give them specifications of what your screw threading needs to be. It's extremely repeatable. You can run them and you can build aircraft and complex things like that with them,” says Sesh.

The agent no longer improvises the final mechanism each time. It produces a precise description and iterates with Temper (or a Temper-like mechanism) to get something working first, then turns that into something repeatable, checkable, and reusable. That is what lets you build a software factory around your codebase.

Each capability is described by three contracts:

  • Behavior: the states, the transitions, the preconditions, and the safety properties that must hold.
  • Data contract: the entity types, their properties, and the actions each type supports, published in machine-parseable form so an agent can discover the full API without documentation.
  • Authorization: default-deny, scope-based approval, with denials recorded as pending decisions a human can approve and hot-load into the policy engine.
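
One way to picture the three contracts working together is the sketch below. The `Ticket` entity, the `Entity:action` scope strings, and every name in it are assumptions for illustration, not Temper's actual formats or policy engine.

```python
import json
from dataclasses import dataclass, field

# Hypothetical contracts; not Temper's real schemas.
# Behavior: (state, action) -> next state. A missing key means the precondition fails.
BEHAVIOR = {("open", "assign"): "assigned", ("assigned", "close"): "closed"}

# Data contract: plain data an agent can parse to discover the API.
DATA_CONTRACT = {
    "Ticket": {
        "properties": {"id": "string", "state": "string"},
        "actions": ["assign", "close"],
    }
}


def describe():
    return json.dumps(DATA_CONTRACT)


@dataclass
class Policy:
    """Authorization: default-deny, with denials kept for human review."""

    grants: set = field(default_factory=set)
    pending: list = field(default_factory=list)

    def allows(self, agent, scope):
        request = (agent, scope)
        if request in self.grants:
            return True
        if request not in self.pending:
            self.pending.append(request)  # record the denial once
        return False

    def approve(self, agent, scope):
        # Takes effect on the next call, with no restart.
        self.pending.remove((agent, scope))
        self.grants.add((agent, scope))


def invoke(policy, agent, ticket, action):
    if action not in DATA_CONTRACT["Ticket"]["actions"]:
        raise ValueError(f"unknown action {action!r}")
    if not policy.allows(agent, f"Ticket:{action}"):
        raise PermissionError(f"{agent} needs approval for {action!r}")
    key = (ticket["state"], action)
    if key not in BEHAVIOR:
        raise ValueError(f"{action!r} not allowed in {ticket['state']!r}")
    return {**ticket, "state": BEHAVIOR[key]}
```

An agent's first `assign` call is denied and lands in `pending`. After a human calls `approve`, the same call goes through.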

Every spec must pass four independent layers before the kernel will load it. Symbolic reasoning proves that each guard is satisfiable and each invariant is inductive. Exhaustive state exploration visits every reachable state.
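
An invariant is inductive when it holds in the initial state and every enabled action preserves it from any state that satisfies it, reachable or not. The sketch below shows both layers on a hypothetical work queue. It swaps symbolic reasoning for brute-force enumeration of a small finite domain, and the model, bounds, and names are assumptions.

```python
from collections import deque
from itertools import product

# Hypothetical model. A state is (queued, running).
INIT = (0, 0)
ACTIONS = {  # name -> (guard, effect)
    "enqueue": (lambda s: s[0] < 3, lambda s: (s[0] + 1, s[1])),
    "start": (lambda s: s[0] > 0 and s[1] < 2, lambda s: (s[0] - 1, s[1] + 1)),
    "finish": (lambda s: s[1] > 0, lambda s: (s[0], s[1] - 1)),
}
# Enumeration stands in for a solver; the domain includes unreachable states.
DOMAIN = list(product(range(5), repeat=2))


def successors(state):
    return [effect(state) for guard, effect in ACTIONS.values() if guard(state)]


def guards_satisfiable():
    return all(any(guard(s) for s in DOMAIN) for guard, _ in ACTIONS.values())


def is_inductive(inv):
    return inv(INIT) and all(
        inv(nxt) for s in DOMAIN if inv(s) for nxt in successors(s)
    )


def reachable():
    """Breadth-first search over every state reachable from INIT."""
    seen, frontier = {INIT}, deque([INIT])
    while frontier:
        for nxt in successors(frontier.popleft()):
            if nxt not in seen:
                seen.add(nxt)
                frontier.append(nxt)
    return seen


def bounded(s):
    return 0 <= s[0] <= 3 and 0 <= s[1] <= 2


def total_at_most_five(s):
    return s[0] + s[1] <= 5
```

The two layers answer different questions. `total_at_most_five` holds in all 12 reachable states but is not inductive, because the unreachable state (2, 3) satisfies it and `enqueue` leads to (3, 3). The stronger `bounded` passes both checks.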

Deterministic simulation runs the actual production code path with seeded fault injection (drops, delays, reordering, crashes), so failures reproduce exactly under the same seed.
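
A minimal sketch of the technique, assuming a single-threaded event loop with a virtual clock. The `Consumer` class stands in for production code, and the fault rates and names are hypothetical.

```python
import heapq
import random

# Hypothetical consumer and fault rates, for illustration only.


class Consumer:
    """Buffers messages in memory and stores them in batches of three."""

    def __init__(self):
        self.buffer, self.stored = [], []

    def handle(self, msg):
        self.buffer.append(msg)
        if len(self.buffer) >= 3:
            self.stored.extend(self.buffer)
            self.buffer.clear()

    def crash(self):
        self.buffer.clear()  # in-memory state is lost; stored data survives


def simulate(seed, messages=20):
    rng = random.Random(seed)  # the only source of randomness
    consumer, trace, events = Consumer(), [], []
    for msg in range(messages):  # message n is sent at virtual time n
        if rng.random() < 0.1:
            trace.append((msg, "drop", msg))
            continue
        # Random delays let later messages overtake earlier ones.
        heapq.heappush(events, (msg + rng.randint(0, 5), msg))
    while events:
        now, msg = heapq.heappop(events)
        if rng.random() < 0.05:
            consumer.crash()  # crash and restart just before this delivery
            trace.append((now, "crash", msg))
        consumer.handle(msg)
        trace.append((now, "deliver", msg))
    return trace, consumer.stored
```

With no wall clock, threads, or real network involved, the seed determines the whole trace, so a failing run can be reported and replayed as a single number.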

Randomized property testing runs about a thousand pseudorandom action sequences and shrinks any violation to a minimal counterexample. On a small spec, the whole cascade runs in well under a second.
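
To show what shrinking buys you, here is a sketch with a deliberately buggy bounded queue. The model and names are hypothetical, and the shrinker is a simple greedy one that deletes one action at a time; the article does not say which strategy Temper uses.

```python
import random

CAPACITY = 2  # hypothetical bound, for illustration only


def violates(actions):
    """Replays a sequence and reports whether size ever exceeds CAPACITY."""
    size = 0
    for action in actions:
        if action == "push" and size <= CAPACITY:  # planted bug: should be <
            size += 1
        elif action == "pop" and size > 0:
            size -= 1
        if size > CAPACITY:
            return True
    return False


def shrink(actions):
    """Deletes actions until removing any single one makes the failure vanish."""
    i = 0
    while i < len(actions):
        candidate = actions[:i] + actions[i + 1:]
        if violates(candidate):
            actions, i = candidate, 0  # keep the smaller case and rescan
        else:
            i += 1
    return actions


def find_counterexample(seed, runs=1000, max_len=20):
    rng = random.Random(seed)
    for _ in range(runs):
        length = rng.randint(1, max_len)
        actions = [rng.choice(["push", "pop"]) for _ in range(length)]
        if violates(actions):
            return shrink(actions)
    return None
```

In this model any failing sequence shrinks to three consecutive pushes, which points straight at the off-by-one guard.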

The dark factory for Helix

Simon Willison popularized the term dark factory, a software process where agents keep working without humans on the virtual factory floor. In the Helix dark factory, Temper plays three roles:

  • Agent control plane: sessions, roles, work queues, and lifecycle for managed agents.
  • Tool-builder layer: lets agents bridge SDLC tooling (Git, CI, deployment) with small Temper apps.
  • Helix control API: the lifecycle surface around the data plane that exercises the workload.
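
As a rough picture of the control plane role, the sketch below ties sessions, roles, work queues, and lifecycle together in memory. The class, its methods, and the rule that unfinished work is requeued are assumptions, not a description of Temper.

```python
from collections import defaultdict, deque


class ControlPlane:
    """Hypothetical in-memory control plane, for illustration only."""

    def __init__(self):
        self.queues = defaultdict(deque)  # role -> tasks waiting for that role
        self.sessions = {}  # session id -> role and current task

    def submit(self, role, task):
        self.queues[role].append(task)

    def start_session(self, session_id, role):
        self.sessions[session_id] = {"role": role, "task": None}

    def claim(self, session_id):
        """Returns the session's task, taking the next one if it is idle."""
        session = self.sessions[session_id]
        queue = self.queues[session["role"]]
        if session["task"] is None and queue:
            session["task"] = queue.popleft()
        return session["task"]

    def complete(self, session_id):
        self.sessions[session_id]["task"] = None

    def end_session(self, session_id):
        session = self.sessions.pop(session_id)
        if session["task"] is not None:
            # Assumed rule: unfinished work returns to the front of its queue.
            self.queues[session["role"]].appendleft(session["task"])
```

When nobody is on the floor to notice a dead session, a rule like the one in `end_session` is what keeps work from silently disappearing.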

“The surprise was it started to feel more general than agent infrastructure. A lot of software, if you squint, is just control logic around database APIs: state, policies around mutation, lifecycle transitions, integrations with external systems. Temper could be universal in a sense that it can be applied to any software that has the shape I described,” says Sesh.

Why not just build a CRUD app?

“Claude Code can [build a CRUD app in TypeScript or Python] very well. However, in normal CRUD apps, the control logic is spread across routes, database constraints, service code, background jobs, and documentation. It may have good tests and coverage, but the operational mode, which generally takes the form of a state machine, is implicit in the codebase,” says Sesh.

“Temper makes that state machine explicit. The agent produces a precise description, not arbitrary code. The compilation step is outside the LLM, the same way you hand Rust code to the Rust compiler. The transition table is data, not spaghetti control flow buried in service methods. Agents can change it dynamically, with safety, and hot-reload it without going through CI,” he explains.
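
A small sketch of a transition table held as data and swapped at runtime. The JSON layout, the `approved` flag, and the single safety check (no live entity may end up in a state the new table does not mention) are assumptions standing in for Temper's policy engine and verification layers.

```python
import json

# Hypothetical table format and engine; not Temper's API.


def parse(table_json):
    return {(r["from"], r["action"]): r["to"] for r in json.loads(table_json)}


class Engine:
    def __init__(self, table_json):
        self.table = parse(table_json)
        self.entities = {}  # entity id -> current state

    def fire(self, entity, action):
        key = (self.entities[entity], action)
        if key not in self.table:
            raise ValueError(f"no transition for {key}")
        self.entities[entity] = self.table[key]
        return self.entities[entity]

    def reload(self, table_json, approved):
        if not approved:
            raise PermissionError("table change needs approval")
        candidate = parse(table_json)
        known = {src for src, _ in candidate} | set(candidate.values())
        stranded = set(self.entities.values()) - known
        if stranded:
            raise ValueError(f"would strand entities in {sorted(stranded)}")
        self.table = candidate  # swapped only after every check passes


RULES = [
    {"from": "pending", "action": "pay", "to": "paid"},
    {"from": "paid", "action": "ship", "to": "shipped"},
]
V1 = json.dumps(RULES)
V2 = json.dumps(RULES + [{"from": "paid", "action": "refund", "to": "refunded"}])
```

Adding refunds is a one-row change from `V1` to `V2`, and a rejected reload leaves the old table in place.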

Where this is going

The idea behind Temper is that each artifact should be small enough to fit in your head. High-assurance software, such as the systems used in aviation and finance, has been built this way for decades, but achieving that rigor with human effort alone was too costly for general software until agents entered the picture.

The industrial revolution became possible because machine tools made parts composable, inspectable, and replaceable, so we could build ever-larger and more complex machines.

“If agents can build software autonomously inside factories with this kind of discipline, maybe we don't need to stop at dark factories. Software built this way starts to feel like an organism we can grow, cultivate, and evolve through feedback, selection, and adaptation,” says Sesh.

Best practices from the Datadog team

  • Is your real bottleneck generation or verification? Assume verification. Agents already produce code faster than any team can review it, and the gap between what's generated and what's proven is where the failure modes pile up. Invest there, not in more throughput.
  • What should the agent actually emit? Specs (not code) for control logic, and accompanying proofs for arbitrary code. Put compilation and proof outside the LLM: hand the spec to a deterministic kernel so the artifact that gets verified is the artifact that runs.
  • Is your control logic explicit, or scattered across the codebase? Pull the state machine out of routes, service methods, and background jobs and make it data: a transition table an agent can read, modify, and hot-reload under policy.
  • Can a human hold each artifact in their head? If not, you're back where you started. Keep every generated piece small enough to reason about.

Watch the full session for a live demo and deeper discussion of how Datadog built Temper, a constrained framework that turns one-off agent tools into secure, reusable components that compound across sessions and teams.
