How enterprises are building AI agents in 2026

How are organizations deploying AI agents today, and what's in store for tomorrow? We surveyed over 500 technical leaders across industries to find out.

  • Category: Insights
  • Date: December 9, 2025
  • Reading time: 5 min

AI agents have gone from an experiment to an essential part of an organization’s tech stack. But how are enterprises actually using them?

In partnership with research firm Material, we surveyed over 500 technical leaders across industries and company sizes to understand how organizations are deploying agents today and where they see opportunity ahead.

The findings show a clear pattern: organizations are shifting from simple task automation to complex, multi-step workflows that span teams and business functions.

What the data shows

More than half of organizations (57%) now deploy agents for multi-stage workflows, and 16% run cross-functional processes that span multiple teams. In 2026, 81% plan to tackle more complex use cases, with 39% developing agents for multi-step processes and 29% deploying them for cross-functional projects.

Coding leads adoption. Nearly 90% of organizations use AI to assist with development, and 86% deploy agents for production code. Organizations report time savings across the entire development lifecycle: planning and ideation (58%), code generation (59%), documentation (59%), and code review and testing (59%).

But the impact extends beyond engineering. Data analysis and report generation (60%) and internal process automation (48%) rank among the highest-impact use cases. Looking ahead, 56% plan to implement agents for research and reporting over the next year.

Perhaps most notably, 80% of organizations report their AI agent investments are already delivering measurable economic returns.

What this looks like in practice

The organizations seeing results treat agents as a core part of their infrastructure, not as experiments.

Thomson Reuters uses Claude to power CoCounsel, its AI legal platform. Lawyers who once spent hours manually searching through documents can now access 150 years of case law and 3,000 domain experts in minutes.

Cybersecurity company eSentire cut expert threat analysis from 5 hours to 7 minutes, and the AI-driven analysis agreed with its senior security experts 95% of the time. In healthcare, Doctolib rolled out Claude Code across its entire engineering team, replacing legacy testing infrastructure in hours instead of weeks and shipping features 40% faster.

The retail sector is seeing similar gains. L'Oréal achieved 99.9% accuracy on conversational analytics, enabling 44,000 monthly users to query data directly instead of waiting for custom dashboards.

The path forward

The question for leaders in 2026 isn't whether to adopt AI agents but how to scale them strategically. The data points to three primary challenges: integration with existing systems (46%), data access and quality (42%), and change management (39%).

Nine in 10 leaders report that agents are shifting how their teams work, with employees spending more time on strategic activities, relationship building, and skill development rather than routine execution.

This transition requires purpose-built infrastructure: models optimized for coding and enterprise workflows, frameworks like the Agent SDK, and tools like Claude Code that help teams move from prototype to production faster.

We're also finding that coding, the proving ground for AI agents so far, is just the beginning. As agents expand into research, customer service, financial planning, and supply chain operations, the organizations that build expertise now will capture disproportionate value as the technology matures.

Read the full 2026 State of AI Agents Report here.
