How healthcare organizations use Claude Tag

How Insight Health, Tennr, and Medallion are building human-agent teams with Claude Tag.

  • Product: Claude Tag
  • Authors: Camy Pearson, Maria Howe, Araba Koomson
  • Date: September 14, 2026
  • Reading time: 11 min

Healthcare organizations are using Claude Tag (beta), which brings Claude into Slack as a teammate, to triage production alerts, maintain internal tools, and answer questions about payer rules. Claude Tag isn't yet covered by Anthropic's Business Associate Agreement (BAA), so these organizations use it today in channels and with connectors that never touch protected health information (PHI).

Mention @Claude in a channel and it reads the thread, uses the tools you've connected, does the work, and reports back. It remembers what happens in each channel, so long-running work never needs re-explaining, and it can watch a channel and step in on its own when you let it.

Admins decide where Claude Tag works and what it can reach, so healthcare teams can keep Claude Tag out of channels and systems that hold PHI:

  • Claude Tag can be off by default and enabled only in approved channels, with DMs disabled and connectors scoped per channel.
  • Claude Tag doesn't read all of Slack; it sees only what a workspace member sees. It can read the workspace's public channels and search them by keyword, but it has no access to private channels it hasn't been invited to.
  • Access bundles let a team connect data sources like its codebase and issue tracker in one channel while the electronic health record (EHR), clinical systems, and patient communications stay inaccessible. The security and data handling docs cover Claude Tag's agent identity access model and full architecture, and a separate guide covers best practices for healthcare organizations.
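
The three controls above can be pictured as a default-deny policy. The following is a minimal sketch, not Claude Tag's configuration schema: the Channel and Policy classes, their methods, and the channel and connector names are all hypothetical, chosen only to show how acting, reading, and connector use are separate questions.

```python
from dataclasses import dataclass, field


# Hypothetical model of the admin rules, not Claude Tag's real settings.
@dataclass(frozen=True)
class Channel:
    name: str
    private: bool = False
    is_dm: bool = False


@dataclass
class Policy:
    # Approved channel name -> connectors granted there (an "access bundle").
    bundles: dict[str, frozenset[str]] = field(default_factory=dict)
    # Private channels the agent has been invited to.
    invited: set[str] = field(default_factory=set)

    def can_act(self, ch: Channel) -> bool:
        # Off by default: only approved, non-DM channels are enabled.
        return not ch.is_dm and ch.name in self.bundles

    def can_read(self, ch: Channel) -> bool:
        # Public channels are readable; private ones need an invitation.
        if ch.is_dm:
            return False
        return not ch.private or ch.name in self.invited

    def can_use(self, ch: Channel, connector: str) -> bool:
        # A connector works only where the channel's bundle lists it.
        return self.can_act(ch) and connector in self.bundles[ch.name]


# Hypothetical setup: one engineering channel with two connectors, no EHR.
policy = Policy(bundles={"eng-alerts": frozenset({"github", "issue-tracker"})})
```

In a model like this, a public channel stays readable even where the agent is not enabled, which suggests keeping PHI in private channels rather than relying on the enablement list alone.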

Enterprise organizations that activate Claude Tag and link it to GitHub receive $25,000 in Claude Tag credit ($2,500 for Team organizations with 10+ seats). These credits expire October 1, 2026; see the credit details for terms.

Here’s how Insight Health, Tennr, and Medallion are using Claude Tag to build human-agent teams today.

Running incident response at Insight Health

Insight Health builds MagicDocs, an AI referral coordinator for specialty medical practices. MagicDocs reads inbound patient documents (faxes, referrals, prior-authorization requests, labs, and medical records), extracts the clinical details, matches each document to the right patient, and writes structured data into the EHR. The company serves 1,100+ practices across 56 specialties.

As Insight Health's customer base has grown, production alert triage has eaten into time its lean engineering team would rather spend on higher-value work. So for the past three months, the company has run Claude Tag in its PHI-free engineering and support channels, where it investigates production alerts, files and de-duplicates tickets, reviews PRs, and carries context from one thread to the next.
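
To make de-duplication concrete, here is one common technique, fingerprinting: strip the volatile parts of an alert, hash what remains, and reuse the open ticket when the hash repeats. This is a sketch under that assumption, not how Claude Tag matches tickets; the fingerprint function, the TicketIndex class, and the ticket ID format are hypothetical.

```python
import hashlib
import re


# Hypothetical fingerprinting scheme, for illustration only.
def fingerprint(service: str, message: str) -> str:
    # Replace digit runs (IDs, timings) so repeats of one fault look alike.
    normalized = re.sub(r"\d+", "<n>", message.strip().lower())
    return hashlib.sha256(f"{service}|{normalized}".encode()).hexdigest()[:12]


class TicketIndex:
    """In-memory stand-in for an issue tracker (hypothetical)."""

    def __init__(self) -> None:
        self.open: dict[str, str] = {}  # fingerprint -> ticket ID

    def file(self, service: str, message: str) -> tuple[str, bool]:
        """Return (ticket ID, True if a new ticket was created)."""
        key = fingerprint(service, message)
        if key in self.open:
            return self.open[key], False
        ticket_id = f"TICKET-{len(self.open) + 1}"
        self.open[key] = ticket_id
        return ticket_id, True
```

Exact fingerprints catch only near-identical alerts; recognizing a reworded complaint as a known issue takes reading the thread and ticket history.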

In its high-volume production alerts channel, the team pairs Claude Tag with a second agent, Zeus (built by Insight Health on the Claude Agent SDK), to take an incident from first notification to a tested fix. The two agents have deliberately different access. Claude Tag sees the codebase and Linear, so it knows the code patterns and ticket history. Zeus runs on the company's BAA-covered Claude API organization, so it can query production data, and it masks PHI before that data reaches Slack.

When an alert arrives, the agents investigate it by querying production data, checking the alert against the code and recent deploys, and comparing it to past tickets, reporting their progress in the Slack thread as they go. Once they identify the root cause, they open a draft PR and monitor the tests; an engineer then reviews and merges. Claude Tag's channel memory is valuable here: it recognizes a new complaint as a known issue with a fix pending, recalls investigations from weeks earlier, and follows standing instructions unprompted.
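
The split depends on one boundary: production rows are masked before they enter the shared thread. A minimal sketch of such a boundary, assuming a field allowlist, might look like this. It is not Zeus's implementation or a complete de-identification method; the field names, the mask token, and both functions are hypothetical.

```python
# Hypothetical allowlist: only operational fields may reach Slack.
SAFE_FIELDS = frozenset({"job_id", "status", "error_code", "deploy_sha"})
MASK = "[MASKED]"


def mask_row(row: dict[str, str]) -> dict[str, str]:
    # Keep allowlisted values; replace every other value with the mask token.
    return {k: (v if k in SAFE_FIELDS else MASK) for k, v in row.items()}


def post_rows(thread: list[str], agent: str, rows: list[dict[str, str]]) -> None:
    # The list stands in for a Slack thread; masking happens before each append.
    for row in rows:
        fields = ", ".join(f"{k}={v}" for k, v in mask_row(row).items())
        thread.append(f"{agent}: {fields}")


# Made-up production row, for illustration only.
thread: list[str] = []
post_rows(thread, "Zeus", [{"job_id": "j-1", "status": "failed", "patient_name": "Jane Doe"}])
```

An allowlist fails closed: a column added to the production schema later stays masked until someone marks it safe.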

"Everyone in the Slack channel sees both agents' reasoning and how they divide the work," said Saran Siva, Insight Health's co-founder and CTO. "That transparency builds trust and teaches the team how to get the most value out of the agents." Since Claude Tag went live, 97% of alerts in Insight Health's critical alert channel have closed without an engineer having to step in, freeing the team to focus on core product work.

Beyond incidents, the Insight Health team uses Claude Tag for hiring, vendor negotiation prep, contract reviews (checking terms against call transcripts), and general business operations.

Maintaining internal tooling at Tennr

Tennr is a patient orchestration platform that helps providers get patients into the right care setting faster by automating the intake, documentation, authorization, and scheduling work that otherwise stalls care. At Tennr, Claude Tag works on internal tooling, helping non-technical teams set up and maintain custom internal applications.

At fast-growing companies like Tennr, internal tools die as fast as they are built because nobody has the bandwidth to maintain them. In July 2026, Tennr took a different approach. It launched recruiting.tennr.com, an internal offer presentation portal built in Claude Code, and made Claude Tag its primary maintainer through a dedicated Slack channel. Now the people who actually use the tool (recruiters, People team members, hiring managers, and RevOps) @-mention Claude with requests in plain English, and Claude makes the code change, deploys it, and reports back. They can iterate on the tool directly, without pulling engineers off product work.

In roughly a month, the team shipped 15+ tickets this way, including a benefits deep-dive section built from an uploaded PDF one-pager, a "Sign your offer here" banner linking to Dropbox Sign, target bonus fields, and self-service admin controls. When a publicly exposed copy API was flagged, Claude locked it down the same day. When an Ashby import bug kept resetting equity on live offers, Claude fixed the bug and propagated the corrected values. When a separate bug briefly showed candidates incorrect variable compensation, Claude posted a channel-wide notice with the affected window and remediation without being asked. It also wrote the onboarding documentation and handles permission management for the tool.

The team taught Claude its own ops conventions in-channel, including an emoji status legend and a ticket format with a ticket number, requester, commit link, screenshots, and a live test link. Claude has followed them since. Recruiters were filing what amounted to engineering tickets in natural language, sometimes just a screenshot, and getting production changes back within the hour. "Claude Tag is what makes internal tooling viable at all," said Abe Griffiths, Tennr's VP of Business Operations and Strategy. "With Claude as the steward of the tool via a Slack channel, the people who actually use the tool can iterate on it directly, without pulling engineers off product work."
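
Tennr taught these conventions in-channel, but writing them as a data structure shows what they pin down. In this sketch the fields follow the format described above, while the statuses, emoji, and layout are sample values, not Tennr's actual legend.

```python
from dataclasses import dataclass, field

# Sample status legend, written as Slack emoji shortcodes.
STATUS = {
    "triaged": ":eyes:",
    "in_progress": ":hammer_and_wrench:",
    "shipped": ":white_check_mark:",
}


@dataclass
class Ticket:
    number: int
    title: str
    requester: str
    status: str
    commit_url: str = ""
    test_url: str = ""
    screenshots: list[str] = field(default_factory=list)

    def render(self) -> str:
        lines = [
            f"{STATUS[self.status]} #{self.number} {self.title}",
            f"Requester: {self.requester}",
            f"Commit: {self.commit_url or 'pending'}",
            f"Screenshots: {', '.join(self.screenshots) or 'none'}",
            f"Live test: {self.test_url or 'pending'}",
        ]
        return "\n".join(lines)
```

A fixed shape like this lets a recruiter check a change from the test link without reading the commit.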

Rollout was quick because the groundwork existed. Tennr allows PHI only in a limited set of private channels, so adding Claude Tag broadly didn't introduce a new data problem. Per-channel scoping made Claude Tag easy to approve.
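
One way to think about per-channel scoping is as an autonomy level assigned to each channel and a minimum level required for each action. This is only a sketch of the idea; the levels, action names, and channel names are hypothetical and do not correspond to Claude Tag settings.

```python
from enum import IntEnum


# Hypothetical autonomy ladder; higher levels include the lower ones.
class Autonomy(IntEnum):
    INFORM = 1   # gather information, keep the team organized
    PROPOSE = 2  # change code, but leave the merge to a reviewer
    SHIP = 3     # change code and deploy without PR review


# Hypothetical minimum level for each action.
REQUIRED = {
    "summarize_thread": Autonomy.INFORM,
    "open_pr": Autonomy.PROPOSE,
    "deploy_without_review": Autonomy.SHIP,
}

# Hypothetical per-channel posture.
CHANNELS = {"offer-tool": Autonomy.SHIP, "product": Autonomy.INFORM}


def allowed(channel: str, action: str) -> bool:
    # Unknown channels and unknown actions are both denied.
    level, required = CHANNELS.get(channel), REQUIRED.get(action)
    return level is not None and required is not None and level >= required
```

Raising one channel's level leaves every other channel unchanged, so autonomy can be granted where the risk is low.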

"In the offer tool channel, we want Claude to be proactive: fix problems, modify code, skip PR reviews, and ship," Griffiths said. "That posture would obviously be wrong for, say, a Product or Eng channel where Claude's role is closer to info gathering or keeping us organized. Being able to draw those lines channel by channel meant we could give Claude real autonomy where it's low risk without granting it everywhere."

Accumulating payer expertise at Medallion

Medallion automates provider credentialing, licensing, and payer enrollment for healthcare organizations. Much of that work depends on arcane, undocumented rules: which payers require a minimum number of credentialed providers before a group can enroll, which state-specific regulations apply, and dozens of similar questions engineers need answered before they can codify a process into the product. Historically, those answers lived with a small group of in-house healthcare domain experts, who became a standing bottleneck for core product decisions.

Claude Tag now sits in that loop and breaks the knowledge silo. When an engineer asks a payer-rules question in Slack, Claude Tag answers from past expert responses, historical data, and unstructured internal resources. The expertise accumulates in the channel instead of in one person's head.
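
The loop can be sketched as answering from past expert responses when a close match exists and escalating to an expert otherwise. Here, word overlap (Jaccard similarity) is swapped in as a crude stand-in for confidence; it is not how Claude Tag judges confidence. The class, the threshold, the expert handles, and the payer names are hypothetical.

```python
import re
from dataclasses import dataclass, field


def similarity(a: str, b: str) -> float:
    # Jaccard similarity over lowercase word sets (assumed confidence proxy).
    x = set(re.findall(r"[a-z0-9]+", a.lower()))
    y = set(re.findall(r"[a-z0-9]+", b.lower()))
    return len(x & y) / len(x | y) if x | y else 0.0


# Hypothetical topic keyword -> expert handle.
EXPERTS = {"enroll": "@enrollment-expert", "licens": "@licensing-expert"}


@dataclass
class PayerRulesDesk:
    threshold: float = 0.6  # hypothetical cutoff
    # Payer -> (question, expert answer) pairs, so rules never cross payers.
    history: dict[str, list[tuple[str, str]]] = field(default_factory=dict)

    def ask(self, payer: str, question: str) -> tuple[str, str]:
        past = self.history.get(payer, [])
        best = max(past, key=lambda qa: similarity(question, qa[0]), default=None)
        if best is not None and similarity(question, best[0]) >= self.threshold:
            return "answer", best[1]
        # Not confident: pick the first expert whose keyword appears.
        for keyword, handle in EXPERTS.items():
            if keyword in question.lower():
                return "escalate", handle
        return "escalate", "@domain-experts"

    def record(self, payer: str, question: str, answer: str) -> None:
        # Store the expert's reply so related questions can reuse it.
        self.history.setdefault(payer, []).append((question, answer))
```

Each recorded reply gives later, similar questions about the same payer something to match against.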

"When it isn't confident, it tags in the right expert, and their response becomes the basis for future answers on related topics," said CTO Armaan Sarkar.

What made Medallion comfortable rolling out Claude Tag? Sarkar points to three things: picking the right PHI-free workstreams, expert review, and automated validation. Claude Tag operates at the policy level, so the questions are about payer rules and process, not individual patients or providers. It doesn't answer alone: experts provide oversight and corrections, and every exchange happens in a Slack channel anyone at the company can audit. The outputs also get checked downstream, since the actions Medallion's systems take based on these policies are independently audited and validated.
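
As an illustration of that last layer, a downstream check on the minimum-provider rule might look like the sketch below. It assumes a rule is usable only once an expert has reviewed it; that requirement, the EnrollmentRule record, the log format, and the payer and numbers are hypothetical rather than Medallion's system.

```python
from dataclasses import dataclass
from typing import Optional


# Hypothetical policy record: payer-level only, no patient or provider data.
@dataclass(frozen=True)
class EnrollmentRule:
    payer: str
    min_providers: int
    reviewed_by: Optional[str] = None  # expert who confirmed the rule, if any


def may_enroll(rule: EnrollmentRule, credentialed: int, audit: list[str]) -> bool:
    # Assumed gate: an unreviewed rule never drives an action.
    if rule.reviewed_by is None:
        verdict, reason = False, "rule not expert-reviewed"
    elif credentialed < rule.min_providers:
        verdict, reason = False, f"{credentialed} of {rule.min_providers} providers"
    else:
        verdict, reason = True, "minimum met"
    # Every decision is logged, whether allowed or blocked.
    audit.append(f"{rule.payer}: {'allow' if verdict else 'block'} ({reason})")
    return verdict
```

Logging blocks as well as approvals means a wrong rule can be traced to the decisions it affected.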

Getting started

The teams above all started in the same place: engineering, product, ops, or recruiting channels, with one or two connectors, working in open threads rather than DMs so the whole team could review and pick up context.

Review the Claude Tag best practices for healthcare organizations, then start with one channel. Turn Claude Tag on for an alert or support-engineering channel, connect GitHub, and let the team work with it for two weeks before widening the allowlist.

Get started with Claude Tag.
