How Kepler built verifiable AI for financial services with Claude

Inside a platform that indexes 26M+ SEC filings, earnings call transcripts, IR presentations, consensus estimates, and private data across 14,000+ companies and 27 global markets, and how the team behind it built AI that validates every number against the exact filing, page, and line item.

  • Product: Claude Platform
  • Date: April 30, 2026
  • Reading time: 9 min

In our series, How startups build with Claude, we highlight how startups are transforming their industries with AI. In this article, we share how Kepler built a trust and verification layer for AI in financial services.

The quick pitch
Name: Kepler
Founded: 2025
Founders: Vinoo Ganesh (CEO) and John McRaven (CTO)
Stack: AWS, Rust, Python, containers for orchestration
Growth: Indexed 26M+ SEC filings, 50M+ public documents, 1M+ private documents, and 14,000+ companies across 27 global markets in less than three months.

Financial firms operate in a heavily regulated environment where reporting has to be auditable and accountable. Every figure in a regulatory filing, deal pitch, or research report needs to be verifiable against source documents.

The tools the financial industry has traditionally relied on can pull data, but they still leave verification to analysts. An analytics system can’t interpret a freeform question, decompose it into steps, or work out that a single metric requires pulling three different line items across specific fiscal periods. AI systems can do that interpretation, but they perform it in the same step as the computation, so the numbers they produce are generated by a model that can make mistakes.

Vinoo Ganesh and John McRaven spent years at Palantir building data systems for defense, energy, and financial firms. That work shaped how they think about trust in environments where answers must be verifiable. Before founding Kepler, they spoke with 147 financial firms, including private equity, hedge funds, and investment banks, and heard the same thing at nearly all of them: everyone wanted to use AI for research, but nobody trusted the output. As one managing director told them, "How am I supposed to trust something I can't audit?"

The duo’s answer was to build deterministic infrastructure that serves as a trust and verification layer for AI. That infrastructure, together with Claude as the reasoning and interpretation layer, powers Kepler Finance: a research platform where financial analysts ask questions in plain English and receive instantly verifiable answers.
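
A minimal sketch of that split might look like the following: the model produces a plan that names line items but contains no numbers, and ordinary code looks up and combines the values. The Plan shape, the fact store, the figures, and the simplified EBITDA definition are all hypothetical, not Kepler’s actual design.

```python
from dataclasses import dataclass
from decimal import Decimal

# Hypothetical fact store: (line item, fiscal period) -> reported value.
# The figures are made up for illustration.
FACTS = {
    ("operating_income", "FY2024"): Decimal("120"),
    ("depreciation", "FY2024"): Decimal("30"),
    ("amortization", "FY2024"): Decimal("10"),
}


@dataclass(frozen=True)
class Plan:
    """Hypothetical model output: it says what to compute, never the answer."""
    operation: str
    line_items: tuple[str, ...]
    period: str


def execute(plan: Plan, facts: dict) -> Decimal:
    """Deterministic layer: look up each line item and do the arithmetic."""
    if plan.operation != "sum":
        raise ValueError(f"unsupported operation: {plan.operation}")
    # A missing fact raises KeyError instead of being guessed.
    values = [facts[(item, plan.period)] for item in plan.line_items]
    return sum(values, Decimal(0))


# Assumed plan for "What was EBITDA in FY2024?", using a simplified definition.
plan = Plan("sum", ("operating_income", "depreciation", "amortization"), "FY2024")
print(execute(plan, FACTS))  # 160
```

Because the plan holds no figures, a reviewer can check the interpretation and the arithmetic separately.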

Handling long, multi-step tasks and flagging ambiguity

Financial analysis involves complex, multi-step calculations, dense data, and overloaded terminology, and has no tolerance for error. With that in mind, Kepler needed a model that could hold a long plan together without drift and flag ambiguity.

For example, if an analyst asks for a company’s inventory days outstanding over the last eight quarters, the model has to work out what the answer requires: the right formula, the correct fiscal periods, and any restatements that might affect the numbers.
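
The sketch below shows how those three decisions change the result. It assumes one common convention (average inventory divided by the quarter’s cost of goods sold, times the days in the quarter) and assumes the most recently filed version of a quarter wins. The Quarter record and all figures are hypothetical.

```python
from dataclasses import dataclass
from datetime import date
from decimal import Decimal


@dataclass(frozen=True)
class Quarter:
    """Hypothetical record for one reported version of a fiscal quarter."""
    label: str
    end: date
    inventory: Decimal  # balance at quarter end
    cogs: Decimal       # assumed to cover this quarter only, not year to date
    filed: date


def latest_versions(rows: list[Quarter]) -> list[Quarter]:
    """Keep the last-filed version of each quarter, ordered by period end."""
    latest = {}
    for row in sorted(rows, key=lambda r: r.filed):
        latest[row.label] = row  # a later filing (restatement) overwrites
    return sorted(latest.values(), key=lambda r: r.end)


def inventory_days(rows: list[Quarter]) -> dict[str, Decimal]:
    """Average inventory * days in quarter / COGS, for consecutive quarters."""
    quarters = latest_versions(rows)
    result = {}
    for prev, cur in zip(quarters, quarters[1:]):
        days = (cur.end - prev.end).days  # actual period length, not a fixed 90
        average = (prev.inventory + cur.inventory) / 2
        result[cur.label] = (average * days / cur.cogs).quantize(Decimal("0.1"))
    return result


# Made-up figures; the third row restates Q1 inventory from 120 to 140.
rows = [
    Quarter("2023Q4", date(2023, 12, 31), Decimal(100), Decimal(400), date(2024, 2, 15)),
    Quarter("2024Q1", date(2024, 3, 31), Decimal(120), Decimal(455), date(2024, 5, 1)),
    Quarter("2024Q1", date(2024, 3, 31), Decimal(140), Decimal(455), date(2024, 8, 1)),
]
print(inventory_days(rows))  # {'2024Q1': Decimal('24.0')}
```

Without the restated row, the same quarter comes out at 22.0 days. Under this convention, eight quarters of results also need nine inventory balances, since the first quarter requires an opening balance.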

The team benchmarked all the frontier models and found that they performed comparably on straightforward queries. On long, multi-step plans with interdependencies, however, all but Claude started taking shortcuts or losing track of constraints by the fourth or fifth step. "On our workloads, Claude was the model that consistently held the plan together," Ganesh says. "Other models would start strong and then quietly drop a constraint by step five."
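
One way to make that kind of drift measurable is to have each plan step list the constraints it honors and then check the list mechanically. This is a sketch under that assumption; the step format and constraint names are hypothetical, and Kepler’s benchmark may work differently.

```python
def dropped_constraints(steps: list[dict], required: set[str]) -> list[tuple]:
    """Return (step number, missing constraints) for each step that lost one.

    Assumes every required constraint applies to every step of the plan.
    """
    problems = []
    for number, step in enumerate(steps, start=1):
        missing = required - set(step["constraints"])
        if missing:
            problems.append((number, sorted(missing)))
    return problems


# Hypothetical constraints taken from the analyst's question.
required = {"fiscal_periods", "use_restated"}
both = ["fiscal_periods", "use_restated"]

# Hypothetical five-step plan that silently loses a constraint at the end.
steps = [
    {"action": "resolve periods", "constraints": both},
    {"action": "pull inventory", "constraints": both},
    {"action": "pull COGS", "constraints": both},
    {"action": "average balances", "constraints": both},
    {"action": "compute ratio", "constraints": ["fiscal_periods"]},
]
print(dropped_constraints(steps, required))  # [(5, ['use_restated'])]
```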

The clearest difference was in how each model handled uncertainty and whether it kept humans in the loop. For example, when a term had two possible meanings, most models picked one and kept going. Claude stopped and asked the analyst to decide. "That behavior matters more than any benchmark score," Ganesh says. "One wrong assumption early in a financial analysis breaks everything downstream."
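
In Kepler’s account, the model itself makes that call. The surrounding system still needs a way to represent it, and one possible contract is a result that is either a resolved meaning or a question for the analyst. In this sketch a small hypothetical glossary stands in for the model’s judgment, and all type names are assumptions.

```python
from dataclasses import dataclass

# Hypothetical glossary standing in for the model's judgment about a term.
MEANINGS = {
    "free cash flow": ("levered free cash flow", "unlevered free cash flow"),
    "cogs": ("cost of goods sold",),
}


@dataclass(frozen=True)
class Resolved:
    meaning: str


@dataclass(frozen=True)
class AskAnalyst:
    question: str
    options: tuple[str, ...]


def resolve(term: str):
    """Proceed only when exactly one meaning fits; otherwise escalate."""
    options = MEANINGS.get(term.lower(), ())
    if len(options) == 1:
        return Resolved(options[0])
    # Zero matches and multiple matches both stop the plan.
    return AskAnalyst(f"Which definition of '{term}' should be used?", options)


print(resolve("COGS"))
print(resolve("free cash flow"))
```

Making the question a distinct result type gives later stages something explicit to check for, so they can pause instead of computing on a guess.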

Engineering the context around Claude

The Kepler team found that Claude produced better results when given precisely defined tasks enhanced with structured domain knowledge, definitions, and hard boundaries on what to resolve versus what to escalate. "In finance, the model can’t be the whole system. We treat it as one stage in a pipeline whose job is to hand the model exactly what it needs to succeed at exactly that stage," says McRaven. “Prompt engineering optimizes a call while content engineering optimizes the system around it.”
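
A rough sketch of that idea is a per-stage spec that lists the task, the definitions it depends on, and the resolve/escalate boundary, with a builder that includes nothing else. The StageSpec fields, definitions, and rules here are hypothetical.

```python
from dataclasses import dataclass

# Hypothetical, abbreviated domain definitions.
DEFINITIONS = {
    "gross_margin": "(revenue - cost of goods sold) / revenue",
    "fiscal_quarter": "a quarter of the company's own fiscal year",
    "net_debt": "total debt - cash and equivalents",
}


@dataclass(frozen=True)
class StageSpec:
    """Hypothetical description of what one pipeline stage needs."""
    task: str
    concepts: tuple[str, ...]
    resolve: tuple[str, ...]
    escalate: tuple[str, ...]


def build_context(spec: StageSpec, definitions: dict[str, str]) -> str:
    """Assemble the stage's context from only the concepts it declares."""
    lines = [f"Task: {spec.task}", "Definitions:"]
    lines += [f"- {name}: {definitions[name]}" for name in spec.concepts]
    lines.append("Resolve on your own:")
    lines += [f"- {rule}" for rule in spec.resolve]
    lines.append("Escalate to the analyst:")
    lines += [f"- {rule}" for rule in spec.escalate]
    return "\n".join(lines)


spec = StageSpec(
    task="Produce an execution plan for quarterly gross margin.",
    concepts=("gross_margin", "fiscal_quarter"),
    resolve=("which line items the formula needs",),
    escalate=("any term with more than one valid definition",),
)
context = build_context(spec, DEFINITIONS)
print(context)
```

The net debt definition never reaches this stage, because the stage did not declare it.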

The team built deterministic execution environments that Claude can invoke for every operation that needs to be provably correct, such as computing a ratio or resolving a fiscal period. They developed a proprietary ontology that maps financial concepts to precise definitions and formulas, customizable on a per-use basis. Security and access controls are enforced at every step, governing which data sources each user can pull from.

On top of this, they built reusable, customizable skills for the most common workflows in their pipeline, such as calculating enterprise value across complex capital structures (e.g., handling preferred shares, convertibles, and minority interests) and reconciling segment revenue waterfalls across reporting period changes. These skills coordinate between deterministic and nondeterministic stages and are idempotent by design: running a skill again on the same input always produces the same output.
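
The deterministic core of an enterprise value skill could be sketched as a pure function with an access check in front. This example assumes the standard bridge (equity value plus debt, preferred shares, and minority interests, minus cash) and a simple if-converted treatment of convertibles. The field names, source labels, and figures are hypothetical, and this is not Kepler’s formula.

```python
from dataclasses import dataclass
from decimal import Decimal


@dataclass(frozen=True)
class CapitalStructure:
    """Hypothetical inputs; shares and debt exclude the convertible."""
    source: str
    share_price: Decimal
    shares: Decimal
    debt: Decimal
    preferred: Decimal
    minority_interest: Decimal
    cash: Decimal
    convertible_face: Decimal
    conversion_price: Decimal  # assumed to be greater than zero


def enterprise_value(cap: CapitalStructure, allowed_sources: set[str]) -> Decimal:
    """Pure function: no state is read or written, so reruns match."""
    if cap.source not in allowed_sources:
        raise PermissionError(f"no access to {cap.source}")
    shares, debt = cap.shares, cap.debt
    if cap.share_price > cap.conversion_price:
        # In the money: assume conversion and count it as equity.
        shares += cap.convertible_face / cap.conversion_price
    else:
        # Out of the money: count the face value as debt.
        debt += cap.convertible_face
    equity = shares * cap.share_price
    return equity + debt + cap.preferred + cap.minority_interest - cap.cash


# Made-up figures: 11 shares after conversion, so 550 + 200 + 30 + 20 - 60.
cap = CapitalStructure(
    source="sec_filings",
    share_price=Decimal(50), shares=Decimal(10), debt=Decimal(200),
    preferred=Decimal(30), minority_interest=Decimal(20), cash=Decimal(60),
    convertible_face=Decimal(40), conversion_price=Decimal(40),
)
print(enterprise_value(cap, {"sec_filings"}))  # 740
```

The convertible is counted exactly once, as either equity or debt, which avoids double counting it.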

Next, they decomposed their workflows into a multi-stage pipeline, matching different Claude models to different stages: Opus 4.7 for complex reasoning like decomposing intent, resolving ambiguity, and producing structured execution plans, and Sonnet 4.6 for higher-throughput stages where tasks are more constrained. They also trained their own specialized models for recall (some use Claude as the foundation, others are proprietary to Kepler). These score 94% accuracy on tasks like mapping financial statement labels to standardized taxonomy codes, compared with 38-46% for other models.
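
That assignment can be kept as a small routing table rather than scattered across call sites. In this sketch the stage identifiers are hypothetical, the two constrained stages are invented examples, and the model strings are display labels rather than API model IDs.

```python
from enum import Enum


class Tier(Enum):
    # Display labels only; these are not API model IDs.
    REASONING = "Opus 4.7"
    THROUGHPUT = "Sonnet 4.6"
    RECALL = "specialized recall model"


# Hypothetical stage identifiers mapped to a model tier.
ROUTES = {
    "decompose_intent": Tier.REASONING,
    "resolve_ambiguity": Tier.REASONING,
    "produce_plan": Tier.REASONING,
    "extract_fields": Tier.THROUGHPUT,   # assumed constrained stage
    "format_answer": Tier.THROUGHPUT,    # assumed constrained stage
    "map_labels_to_taxonomy": Tier.RECALL,
}


def model_for(stage: str) -> str:
    """Return the model label for a stage; unknown stages are an error."""
    if stage not in ROUTES:
        raise ValueError(f"no model assigned to stage: {stage}")
    return ROUTES[stage].value


print(model_for("produce_plan"))  # Opus 4.7
```

With no default route, every new stage forces an explicit choice between quality and cost.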

The team tests every prompt change, model upgrade, and context modification against thousands of cases before going to production. They’ve built automated evaluation pipelines that compare Claude's output against known-correct answers at every stage, checking both the structured plan and the final computed result. When a test fails, they can trace whether the issue was in Claude's reasoning, the context provided, or the downstream execution. When Anthropic ships a new model version, Kepler benchmarks it within hours and knows exactly which stages improve, which regress, and which need prompt adjustments.
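
A minimal sketch of that failure attribution, assuming each test case records the context it requires, the expected plan, and the expected result: check the stages in pipeline order and blame the first one that diverges. The record shapes and values are hypothetical.

```python
from collections import Counter
from dataclasses import dataclass


@dataclass(frozen=True)
class Trace:
    """Hypothetical record used for both the expected and the observed run."""
    context: frozenset[str]
    plan: tuple[str, ...]
    result: str


def diagnose(expected: Trace, observed: Trace) -> str:
    """Name the earliest stage that diverged from the known-correct trace."""
    if not expected.context <= observed.context:
        return "context"    # the model never saw something it needed
    if observed.plan != expected.plan:
        return "reasoning"  # full context, wrong plan
    if observed.result != expected.result:
        return "execution"  # right plan, wrong number
    return "pass"


needed = frozenset({"revenue", "cogs"})
expected = Trace(needed, ("pull", "subtract", "divide"), "0.4")

# Made-up runs: one pass and one failure of each kind.
runs = [
    expected,
    Trace(frozenset({"revenue"}), ("pull",), "500"),
    Trace(needed, ("pull", "divide"), "0.6"),
    Trace(needed, ("pull", "subtract", "divide"), "0.39"),
]
summary = Counter(diagnose(expected, run) for run in runs)
print(dict(summary))
```

Comparing these counts before and after a model upgrade is one way to see which stage improved and which regressed.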

Scaling with Claude

Kepler Finance has indexed 26M+ SEC filings, 50M+ public documents, and 1M+ private documents, spanning 14,000+ companies and 27 global markets. Claude makes that volume of unstructured data usable, interpreting questions against the entire corpus and reconciling differences in terminology across companies and time periods. Kepler's retrieval layer then pulls figures from verified SEC filings, runs the computation, and assembles the results in the desk's Excel template, where analysts can trace each number with a single click back to its exact line item, highlighted in the source document.
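
One way to support that traceability is to make every value carry its sources, so that derived numbers inherit the filing, page, and line item of their inputs. This is a sketch under that assumption; the type names, filing label, page number, and figures are hypothetical.

```python
from dataclasses import dataclass
from decimal import Decimal


@dataclass(frozen=True)
class Source:
    filing: str
    page: int
    line_item: str


@dataclass(frozen=True)
class Traced:
    """Hypothetical wrapper pairing a value with everywhere it came from."""
    value: Decimal
    sources: tuple[Source, ...]


def derive(formula, *inputs: Traced) -> Traced:
    """Apply a formula and merge input sources, without duplicates, in order."""
    value = formula(*(item.value for item in inputs))
    sources = dict.fromkeys(s for item in inputs for s in item.sources)
    return Traced(value, tuple(sources))


# Made-up filing references and figures.
revenue = Traced(Decimal(500), (Source("example 10-K", 42, "Revenue"),))
cogs = Traced(Decimal(300), (Source("example 10-K", 42, "Cost of sales"),))

gross_profit = derive(lambda r, c: r - c, revenue, cogs)
gross_margin = derive(lambda g, r: g / r, gross_profit, revenue)

print(gross_margin.value)  # 0.4
for source in gross_margin.sources:
    print(source.filing, source.page, source.line_item)
```

A spreadsheet cell built from gross_margin could then link to both underlying line items without a separate lookup.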

The separation between Claude's reasoning and Kepler's deterministic infrastructure lets a small team build at this scale. Claude handles the interpretation layer, which would otherwise require many domain-specific NLP engineers, and Kepler's infrastructure handles the rest. New capabilities that would take a large team months to ship can be built in weeks because the architecture is modular: the team can improve the reasoning at one stage without touching the rest of the pipeline.
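
As a toy illustration of that modularity, assume each stage is a function with a fixed input and output, so one stage can be swapped while the others stay put. The stage names and values are hypothetical, and simple keyword matching stands in for the model.

```python
# Made-up store of reported values.
REPORTED = {"revenue": 500}


def interpret_v1(question: str) -> str:
    """Hypothetical stand-in for the model: recognizes one term."""
    if "revenue" in question.lower():
        return "revenue"
    raise ValueError("unrecognized question")


def interpret_v2(question: str) -> str:
    """Improved stand-in: same output contract, more synonyms."""
    if any(term in question.lower() for term in ("revenue", "sales", "top line")):
        return "revenue"
    raise ValueError("unrecognized question")


def run(pipeline: dict, question: str):
    """Feed each stage's output into the next, in insertion order."""
    value = question
    for stage in pipeline.values():
        value = stage(value)
    return value


pipeline = {
    "interpret": interpret_v1,
    "retrieve": lambda concept: REPORTED[concept],
    "render": lambda number: f"${number}M",
}

# Overriding an existing key keeps its position, so only one stage changes.
upgraded = {**pipeline, "interpret": interpret_v2}
print(run(upgraded, "What was the top line?"))  # $500M
```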

Because financial institutions require compliance infrastructure before they engage, Kepler built in full audit logging, siloed customer environments, and end-to-end provenance from the start. It has SOC 2 Type II certification, with ISO 27001 certification underway.
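
This article does not describe how Kepler’s audit log is built. One generic technique is a hash chain, where each entry’s hash covers the previous entry’s hash so that later edits become detectable. The sketch below shows that technique with hypothetical event fields.

```python
import hashlib
import json


def digest(previous: str, event: dict) -> str:
    """Hash the previous hash together with a stable encoding of the event."""
    payload = previous + json.dumps(event, sort_keys=True)
    return hashlib.sha256(payload.encode("utf-8")).hexdigest()


class AuditLog:
    """Hypothetical in-memory hash chain; not Kepler's implementation."""

    def __init__(self):
        self.entries = []

    def append(self, event: dict) -> None:
        previous = self.entries[-1]["hash"] if self.entries else ""
        self.entries.append({"event": dict(event), "hash": digest(previous, event)})

    def verify(self) -> bool:
        """Recompute the chain and report whether every hash still matches."""
        previous = ""
        for entry in self.entries:
            if entry["hash"] != digest(previous, entry["event"]):
                return False
            previous = entry["hash"]
        return True


log = AuditLog()
log.append({"user": "analyst_1", "action": "query", "source": "sec_filings"})
log.append({"user": "analyst_1", "action": "export", "source": "sec_filings"})
print(log.verify())  # True

log.entries[0]["event"]["user"] = "someone_else"  # simulate tampering
print(log.verify())  # False
```

A chain alone does not reveal a truncated or fully rewritten log, so the latest hash would also need to be stored somewhere independent.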

Kepler’s platform is domain-agnostic by design. The team deliberately started in finance because it’s one of the most demanding environments for AI, with dense data, overloaded terminology, complex calculations, and zero tolerance for error. The architecture built to survive that scrutiny applies wherever professionals need verifiable answers from large document collections. From healthcare providers reconciling clinical trial data against treatment protocols to legal teams tracing precedent across decades of case law, the pattern is the same: Claude reasons about the question, and the infrastructure guarantees the answer.

"Kepler Finance is our first product," says Ganesh. "It won’t be the last."

Best practices from the Kepler team
Give Claude the right job: Retrieval is a job for a query engine. Computation is a job for a formula engine. Ask Claude to interpret, decompose, or reason.
Match models to stages: Use Opus for complex reasoning and Sonnet for constrained, high-throughput tasks. Running everything on one model leaves either quality or cost on the table.
Invest in evaluation before prompts: Build automated pipelines that test Claude's output against known-correct answers at every stage. Test each stage independently and the full pipeline end-to-end. In finance, a silent regression is how you lose a client permanently.
Build for provenance from day one: Professionals are trained to verify everything. Provenance has to shape the entire system, not get added at the end.
