How leading retailers are turning AI pilots into enterprise-wide transformation

Most enterprise AI initiatives start strong and stall fast. We've spent the past year working with retail organizations at different stages of AI adoption: some stuck in pilot purgatory, others scaling AI across thousands of employees.

Drawing on our work alongside organizations seeing measurable ROI, our new guide identifies the three steps that separate AI leaders from laggards.

What we're seeing

Retailers face a familiar squeeze: margins are thin, customer expectations keep rising, and the pressure to automate runs headlong into the need to preserve service quality. PwC reports 88% of executives plan to increase AI investment this year.

But investment isn't the main bottleneck. Technology stacks are fragmented across e-commerce, point-of-sale (POS), inventory, and CRM systems that weren't designed to work together. Seasonal demand cycles make ROI hard to model. And teams that understand both retail operations and AI capabilities are hard to find and harder to keep.

The organizations making progress have stopped treating these obstacles as reasons to wait.
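
A little arithmetic shows why seasonality complicates ROI. Here is a minimal sketch, assuming a pilot that runs in the busiest quarter and savings that scale with interaction volume. Every figure and name in it is hypothetical, chosen only to keep the math easy to follow.

```python
# Assumption: all figures are hypothetical, not data from any retailer.
quarterly_volume = {"Q1": 200_000, "Q2": 200_000, "Q3": 250_000, "Q4": 350_000}
pilot_quarter = "Q4"        # the pilot happens to run in the peak season
pilot_savings = 175_000.0   # savings measured during the pilot quarter
annual_cost = 400_000.0     # full-year cost of running the system


def roi(savings: float, cost: float) -> float:
    """Return net gain as a fraction of cost."""
    return (savings - cost) / cost


# Naive projection: treat the pilot quarter as typical and multiply by four.
naive_roi = roi(pilot_savings * 4, annual_cost)

# Seasonal projection: derive savings per interaction, then apply it to the
# full year's volume. Assumption: savings per interaction stay constant.
savings_per_interaction = pilot_savings / quarterly_volume[pilot_quarter]
seasonal_roi = roi(savings_per_interaction * sum(quarterly_volume.values()), annual_cost)

print(f"naive ROI: {naive_roi:.0%}")        # naive ROI: 75%
print(f"seasonal ROI: {seasonal_roi:.0%}")  # seasonal ROI: 25%
```

With these numbers, the same pilot projects to a 75% or a 25% return depending on how it is annualized. A pilot run in a slow quarter would skew the naive estimate the other way.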

What this looks like in practice

The organizations pulling ahead each started with a specific operational problem, proved value within weeks, and expanded from there.

Shopify deployed Claude to power Sidekick, an AI assistant that translates complex merchant requests into actionable insights. When a merchant asks a question in natural language, Claude converts it into ShopifyQL queries that previously took technical expertise to write.
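
One common shape for this kind of feature is to let the model draft the query and have the application check it before running it. The sketch below illustrates that pattern and is not Shopify's implementation. The function names, the allowlist, and the simplified ShopifyQL-style grammar are all assumptions, and a lookup table stands in for the model call.

```python
import re

# Assumption: hypothetical allowlist of tables and the metrics each exposes.
ALLOWED_METRICS = {"sales": {"total_sales", "orders"}}

# Assumption: a simplified, ShopifyQL-style grammar, not the real language.
QUERY_PATTERN = re.compile(r"FROM (\w+) SHOW (\w+(?:, \w+)*)(?: SINCE -\d+d)?")


def draft_query(question: str) -> str:
    """Hypothetical stand-in for the model call that drafts a query."""
    canned = {
        "How were sales last month?": "FROM sales SHOW total_sales, orders SINCE -30d",
        "Show me staff pay": "FROM payroll SHOW salary",
    }
    return canned[question]


def to_checked_query(question: str) -> str:
    """Draft a query, then reject it unless it parses and is allowlisted."""
    query = draft_query(question)
    match = QUERY_PATTERN.fullmatch(query)
    if match is None:
        raise ValueError(f"unparseable query: {query!r}")
    table, metrics = match.group(1), match.group(2).split(", ")
    # An unknown table maps to an empty set, so all of its fields are rejected.
    unknown = set(metrics) - ALLOWED_METRICS.get(table, set())
    if unknown:
        raise ValueError(f"fields not allowed for {table}: {sorted(unknown)}")
    return query


print(to_checked_query("How were sales last month?"))
# FROM sales SHOW total_sales, orders SINCE -30d
```

Keeping validation in ordinary code means a malformed or out-of-scope draft fails before it touches any data.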

L'Oréal built a multi-agent system with Claude at the core, orchestrating 15+ specialized agents that work together to transform user questions into insights and visualizations for 44,000 employees across 150 countries.
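
To make the orchestration idea concrete, here is a minimal sketch, assuming a planner picks which specialists to run and each one adds its result to shared state. It is not L'Oréal's architecture: the three agents, their names, and the sample rows are hypothetical, and a keyword rule stands in for the model that would do the planning.

```python
from typing import Any, Callable

State = dict[str, Any]


def data_agent(state: State) -> State:
    """Hypothetical agent: returns fixed sample rows instead of querying a store."""
    return {"rows": [("North", 120), ("South", 80)]}


def insight_agent(state: State) -> State:
    """Hypothetical agent: names the region with the most units."""
    region, units = max(state["rows"], key=lambda row: row[1])
    return {"insight": f"{region} leads with {units} units"}


def chart_agent(state: State) -> State:
    """Hypothetical agent: draws a text bar chart, one '#' per 20 units."""
    return {"chart": [f"{name:<5} {'#' * (units // 20)}" for name, units in state["rows"]]}


AGENTS: dict[str, Callable[[State], State]] = {
    "data": data_agent,
    "insight": insight_agent,
    "chart": chart_agent,
}


def plan(question: str) -> list[str]:
    """Assumption: a keyword rule stands in for a model-written plan."""
    steps = ["data", "insight"]
    if "chart" in question.lower():
        steps.append("chart")
    return steps


def orchestrate(question: str) -> State:
    """Run the planned agents in order, merging each result into shared state."""
    state: State = {"question": question}
    for step in plan(question):
        state.update(AGENTS[step](state))
    return state


result = orchestrate("Chart units by region")
print(result["insight"])  # North leads with 120 units
print("\n".join(result["chart"]))
```

In this design, adding a specialist means registering one more function and teaching the planner when to call it; the orchestration loop stays the same.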

Lotte Homeshopping deployed an AI assistant to provide 24/7 support for partner suppliers, handling QA inquiries, validating documentation, and guiding partners through regulatory requirements.
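
Documentation checks like these can pair an assistant with plain rules that decide what is missing or out of date. The sketch below shows one possible rule layer, not Lotte Homeshopping's system. The product category, document types, and function names are hypothetical and do not reflect actual regulatory requirements.

```python
from dataclasses import dataclass
from datetime import date
from typing import Optional

# Assumption: hypothetical checklist, not real regulatory requirements.
REQUIRED_DOCS = {"cosmetics": ["ingredient_list", "safety_test_report"]}


@dataclass(frozen=True)
class Document:
    kind: str
    expires: Optional[date] = None  # None means the document does not expire


def review_submission(category: str, docs: list[Document], today: date) -> list[str]:
    """Return the issues to relay to the supplier; an empty list means it passes."""
    if category not in REQUIRED_DOCS:
        # No checklist exists for this category, so hand off rather than guess.
        return [f"escalate: no checklist for {category}"]
    by_kind = {doc.kind: doc for doc in docs}
    issues = []
    for kind in REQUIRED_DOCS[category]:
        doc = by_kind.get(kind)
        if doc is None:
            issues.append(f"missing: {kind}")
        elif doc.expires is not None and doc.expires < today:
            issues.append(f"expired: {kind}")
    return issues


submission = [Document("safety_test_report", expires=date(2025, 6, 30))]
print(review_submission("cosmetics", submission, today=date(2026, 1, 15)))
# ['missing: ingredient_list', 'expired: safety_test_report']
```

The assistant could then turn each issue into plain-language guidance for the supplier, while the pass or fail decision stays auditable.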

The path forward

For organizations planning their 2026 priorities, the guide covers three essential steps: laying a foundation of stakeholder alignment and governance, launching carefully selected pilots that start with lower-risk applications, and scaling what works while building organizational capability.


Read the full Enterprise AI Transformation Guide for Retail.
