How monday.com transformed its platform into an agent-first product where humans and agents collaborate

After it hit a ceiling with add-on AI features, monday rebuilt its platform around Claude. Two months and five million agent interactions later, its team shares five lessons from the transition to an agent-first product.

  • Product: Claude Enterprise
  • Author: Aleksandra Todorova
  • Date: August 20, 2026
  • Reading time: 10 min

More than 250,000 companies, from small and midsize businesses to Fortune 500 organizations, use monday.com to manage their work. When the company launched more than a decade ago, its core product was a visual interface that helped teams automate workflows and manage projects. Today, it has rearchitected its product from the ground up around a human-agent collaboration model where AI is woven into work at every level. With Claude at the core, monday’s new platform handles the technical complexity so customers can work at the AI frontier inside workflows they already know.

"The shift to an agent-first product was one of the most significant decisions we've made as a company," said Daniel Lereya, chief product and technology officer at monday.com. "It meant fundamentally reimagining what the platform should do, not just adding AI to existing workflows. Our vision is for monday to be the place where people and AI agents work together seamlessly and Anthropic and Claude have been trusted partners in helping us bring that vision to life."

Hitting the “AI dust” ceiling

monday’s rebuild unfolded in three phases. In the first, as frontier LLM technology matured and customer excitement grew, monday’s teams worked on embedding AI capabilities into the original platform. The effort culminated in May 2025 with an internal “AI month,” four weeks dedicated to shipping AI features or products across the company.

Adoption was strong and generated excitement, but soon the team hit a ceiling. “We were building ‘AI dust’, sprinkling automations onto existing workflows without embedding them within or changing the product’s fundamental value proposition,” says Orly Stern Izhaki, VP of Product, AI Works Platform at monday.com. “Our features helped users summarize text and categorize information, but they weren’t creating sustained usage patterns.”

The company needed to shift its focus from layering AI onto product features to building it natively into the platform. "Adopting AI features is not the same as becoming an AI company," Izhaki says. "Once we understood that, everything changed."

With that realization, Izhaki’s team set out to reimagine monday completely: from a work management tool to a place where people and agents get work done together. While the mandate to transform the product came from the top, it was up to each team and each employee to translate that north star into concrete product choices and build their own agents.

After months of intense work, the company announced the most significant change in its history: it had rebuilt its entire product experience around humans and agents working together, drawing on the context, workflows, boards, permissions, and governance already built into the platform. Since the launch in May 2026, monday’s customers have had more than 5 million interactions with agents on its platform.

Agents as teammates

Along with access permissions and restrictions, each monday agent is given a name and an avatar, and colleagues can assign agents work through triggers and mentions in the monday platform.

This design was intentional, addressing a pattern monday noticed across its customer base: many enterprises want to put AI to work but often stall at an AI chat that runs in parallel to the place where the work actually happens. Embedding agents directly into workflows and letting people interact with them as they would with colleagues turned agentic AI from an abstract concept into a concrete, actionable one.
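
One way to picture the agent-as-teammate design is a minimal sketch in which an agent has a name, an avatar, and permissions, and receives work through either a trigger or a mention. The Agent class, the route function, the event names, the @name mention syntax, and board-level permissions are all assumptions made for illustration; they are not monday's data model or API.

```python
import re
from dataclasses import dataclass, field

# Hypothetical model: none of these names come from monday's API.
MENTION = re.compile(r"@(\w+)")  # assumed mention syntax


@dataclass
class Agent:
    name: str
    avatar: str
    boards: set[str]  # boards the agent is permitted to work on
    triggers: set[str] = field(default_factory=set)  # events it reacts to
    queue: list[str] = field(default_factory=list)  # items assigned to it


def route(agents: list[Agent], board: str, item: str,
          event: str, text: str = "") -> list[str]:
    """Assign an item to every agent that is triggered or mentioned."""
    mentioned = set(MENTION.findall(text))
    assigned = []
    for agent in agents:
        wanted = event in agent.triggers or agent.name in mentioned
        # Permissions apply regardless of how the work was requested.
        if wanted and board in agent.boards:
            agent.queue.append(item)
            assigned.append(agent.name)
    return assigned


triage = Agent("Triage", "triage.png", {"IT"}, {"item_created"})
screener = Agent("Screener", "screener.png", {"HR"})
team = [triage, screener]

print(route(team, "IT", "T-1", "item_created"))  # ['Triage']
# Screener is mentioned but has no access to the IT board.
print(route(team, "IT", "T-2", "comment", "@Screener take a look?"))  # []
```

In this sketch, triggers and mentions lead to the same permission check, so an agent's restrictions hold whether an automation or a colleague hands it the work.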

The jobs monday has mapped for agents range from IT ticket triage and knowledge-base upkeep to candidate sourcing and interview scheduling, competitive-intelligence briefings for sales and marketing, and chief-of-staff work like meeting prep and converting decisions into tracked tasks.

Use cases and the jobs within each:
IT — From ticket to resolution
  • Intake & Triage Agent — classify tickets, auto-resolve common requests, escalate with full context
  • Knowledge Agent — detect knowledge gaps, draft new KB articles
  • Incident Agent — detect incidents, open war rooms, trigger post-mortems
HR — From job post to hire
  • Resume Screener — score applications, surface top candidates, send rejections
  • Interview Scheduler — handle all scheduling and confirmations
  • Hiring Coordinator — keep all stakeholders updated throughout the process, so there is always a human in the loop
  • Feedback Manager — collect structured interviewer feedback automatically
Marketing — Competitive intelligence
  • Competitive Intelligence Agent — monitor competitors, detect and categorize signals, send alerts and weekly briefings
  • Battlecard Agent — update battlecards on approved signals, notify sales immediately
Executive Office — Chief of Staff as a Service
  • Operator Agent — book meetings, prep briefings, convert decisions into tracked tasks, monitor priorities
  • Org Health Agent — scan for revenue risks, cost leaks, and failing initiatives
  • Strategy Consultant Agent — identify growth opportunities, generate action plans

Agent teams and their jobs for four common workflows.
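
To make one of these jobs concrete, the Intake & Triage Agent's three duties (classify, auto-resolve common requests, escalate with full context) might be sketched as follows. A keyword lookup stands in for the model that would do the classifying, and the categories, canned fix, and field names are hypothetical.

```python
from dataclasses import dataclass, field

# Hypothetical lookup tables; a real agent would presumably use a model.
KEYWORDS = {"password": "access", "vpn": "network"}
KNOWN_FIXES = {"access": "Sent self-service password reset steps."}


@dataclass
class Ticket:
    id: str
    text: str
    history: list[str] = field(default_factory=list)


def classify(text: str) -> str:
    """Return the category of the first matching keyword, else 'other'."""
    lowered = text.lower()
    for keyword, category in KEYWORDS.items():
        if keyword in lowered:
            return category
    return "other"


def triage(ticket: Ticket) -> dict:
    category = classify(ticket.text)
    if category in KNOWN_FIXES:
        # Common request with a known fix: close it automatically.
        return {"status": "resolved", "note": KNOWN_FIXES[category]}
    # Otherwise escalate, carrying the request and its history along.
    return {
        "status": "escalated",
        "context": {"id": ticket.id, "category": category,
                    "text": ticket.text, "history": list(ticket.history)},
    }


print(triage(Ticket("T-1", "Forgot my password"))["status"])  # resolved
print(triage(Ticket("T-2", "VPN drops hourly"))["status"])  # escalated
```

Bundling the category and history into the escalation means whoever picks up the ticket does not have to start from scratch.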

Four ways to run Claude in monday

Customers use Claude inside the monday platform through four capabilities:

With monday Agents, teams can build custom agents using prompts and choose Claude as the underlying model. The platform gives each agent a name, a face, and a place on the board where anyone can assign it work.

Bring Your Own Agent (BYOA) makes it possible for Claude Managed Agents to join the platform. Once on the monday platform, an agent one person has built can become a teammate the whole team can mention and assign work to.

Pre-built Agents, available in the monday Agents Store, turn Claude plugins into specialized teammates: a legal team can run a legal plugin as an agent inside its own workflows, and finance teams can do the same with theirs.

The Claude Coding integration lets teams connect Claude in the monday dashboard, then plan tasks and assign them to agents. Claude Managed Agents executes the work in the customer's own environment, and results and updates land back on the ticket before the task passes to the next agent or to a human for review. The work runs from business need to working code and back to the business user.

From brief to landing page without leaving the board

One end-to-end example: a marketing team runs a campaign production line inside a single board item. The marketer and content lead shape the brief on the item, aligning on goal, audience, key message, and channels. A Strategist Agent built with monday Agents turns that raw input into a structured brief covering the campaign objective, messaging pillars, channel breakdown, and success metrics.

From there, a Landing Page Builder takes over. Running on Claude Managed Agents in the company's own environment, it pulls the approved brief and generates a new variant of an existing landing page, with copy, structure, and messaging adapted to the campaign. The output lands back on the monday item automatically. Before the page reaches approval, a Brand Reviewer, a Claude Managed Agent, checks it against brand guidelines and legal standards and flags anything that needs human attention. The marketing manager then makes one decision: publish or refine.
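
The campaign flow above can be sketched as a series of steps that all read from and write to one board item. Simple string operations stand in for the three agents, and the field names, page template, success metric, flagged phrases, and approval flag are assumptions for illustration, not monday's implementation.

```python
from dataclasses import dataclass, field

# Hypothetical stand-ins for the existing page and brand/legal rules.
TEMPLATE = "{headline}\n{objective}"
RISKY_PHRASES = ["guaranteed", "best in the world"]


@dataclass
class Item:
    notes: dict  # goal, audience, key message, channels
    brief: dict = field(default_factory=dict)
    brief_approved: bool = False
    page: str = ""
    flags: list[str] = field(default_factory=list)
    status: str = "drafting"


def strategist(item: Item) -> None:
    """Turn raw notes into a structured brief."""
    item.brief = {
        "objective": item.notes["goal"],
        "pillars": [item.notes["key_message"]],
        "channels": item.notes["channels"],
        "metrics": ["signups"],  # placeholder metric
    }


def page_builder(item: Item) -> None:
    """Fill the existing template, but only from an approved brief."""
    if not item.brief_approved:
        raise ValueError("brief is not approved")
    item.page = TEMPLATE.format(headline=item.brief["pillars"][0],
                                objective=item.brief["objective"])


def brand_reviewer(item: Item) -> None:
    """Flag risky phrases for a human; never publish on its own."""
    text = item.page.lower()
    item.flags = [p for p in RISKY_PHRASES if p in text]
    item.status = "awaiting decision"


def manager_decides(item: Item, publish: bool) -> None:
    item.status = "published" if publish else "refine"


item = Item({"goal": "Grow trial signups", "audience": "IT leads",
             "key_message": "Guaranteed faster onboarding",
             "channels": ["web"]})
strategist(item)
item.brief_approved = True  # assumed sign-off on the brief
page_builder(item)
brand_reviewer(item)
print(item.flags)  # ['guaranteed']
manager_decides(item, publish=False)
print(item.status)  # refine
```

The reviewer in this sketch only raises flags, so the publish-or-refine call stays with the marketing manager.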

A family business at the AI frontier

Cooke, a family seafood business founded in 1985 in Blacks Harbour, New Brunswick, has grown from a single farm site with 5,000 salmon into the world's largest family-owned seafood company, operating in 16 countries. Today, Cooke runs project delivery, resource management, and contract management on Claude and monday together. Across roughly 200 active and proposed projects, product managers use Claude to turn approved charters and requirements into initial project plans, generate status reports, and surface risks and issues that feed straight into their monday RAID logs. Claude also automates the reporting and data prep that keep lifecycle workflows accurate across 130 contracts, upkeep that used to be tedious and manual.

“Together, monday and Claude help us read team capacity and make smarter allocation calls,” says Patti Stevens, director of strategy at Cooke. “Monday used to be a platform we had to update. Now we operate from it.”

What monday.com learned

For companies planning a similar rebuild, monday’s team shares five lessons from transforming its platform into an agent-first product:

  • The mental model is harder to change than the technology. People naturally want to protect quality and keep improving what already works. Moving teams from "how do we responsibly improve the current product?" to "how do we responsibly rebuild it for a different future?" took longer than the technical work.
  • Small teams move faster when everything is changing at once. Direction, UX, technology, pricing, the trust model, and the company's own definition of good were all in motion. That much detail would have been lost across layers of stakeholders, but small teams with clear ownership and fast decision rights stayed close to it.
  • Adoption depends on trust as much as on capability. Product-market fit rests on users' confidence and readiness to let agents into how work actually gets done. Governance, permissions, transparency, and reliability determine whether agents move beyond pilot programs and into production.
  • Capability needs infrastructure to match. Agents perform better when they're grounded in live project data, team history, and structured workflows, and at enterprise scale the backend has to hold up under the load. Alongside the agent layer, monday invested in monday DB so the data infrastructure could support the volume, speed, and complexity of agents operating across an organization.
  • Build on what already works. monday has always described itself as the place where people team up to drive business outcomes, and the agent-first rebuild extends that promise to a new kind of team member. People still come to monday to achieve their goals; the difference is that some of the team members working alongside them are now agents.

How monday.com transformed its platform into an agent-first product where humans and agents collaborate | Claude by Anthropic