How our partners are putting Opus to work for cybersecurity

Learn how companies like Wiz, Palo Alto Networks, and Accenture are using Claude Opus to find and fix vulnerabilities faster and deploy AI defense at scale.

  • Product: Claude Security, Claude Platform
  • Date: May 21, 2026
  • Reading time: 8 min

AI is changing how quickly security vulnerabilities are found and exploited, and the clearest response is for security teams to put highly capable models to work on their own defenses.

When we launched Claude Security in public beta, we also introduced a set of technology and services partners building on Claude Opus. The fastest path to adoption looks different for every team: some may use Claude directly, others through a platform they already run, and others through a services partner who knows their environment.

Several of those offerings are now live, and the early results show what frontier-model defense looks like in practice.

Early results

Partners are reporting significant gains from Opus-powered defense, both internally and in customer environments:

  • Continuous pentesting across more than 150,000 production assets a week, surfacing thousands of validated high- and critical-severity findings weekly with zero false positives (Wiz, in customer production).
  • The equivalent of a year's worth of penetration testing effort completed in under three weeks (Palo Alto Networks, internal testing).
  • Security testing coverage taken from roughly 10% to over 80%, across 1,600 applications and 500,000+ APIs, with scan turnaround cut from 3–5 days to under an hour (Accenture, on its own infrastructure).

The work falls into three areas: testing offensively at scale, closing the gap between finding and fixing vulnerabilities, and deploying governed AI into production.

Continuous offensive testing at production scale

Offensive testing means attacking your own systems the way an adversary would, so you find the exploitable paths first.

Wiz Red Agent is an AI-powered attacker that uses Opus to reason like a human pentester across production web applications and APIs. It analyzes application logic, chains steps, and adapts to real-time server responses to surface the logic-driven flaws traditional scanners miss. Running continuously across more than 150,000 production assets a week, it's surfacing thousands of high- and critical-severity findings, each validated with proof of exploitability and business context from the Wiz Security Graph. "Security teams are no longer limited by a lack of data, but by the ability to act on it," said Alon Schindel, VP AI & Threat Research, Wiz. "By embedding frontier models into Wiz Agents, we're enabling organizations to defend at the speed of AI."
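
To make "validated with proof" concrete, here is a minimal sketch of a multi-step check for one kind of logic flaw, where a user can read another user's record. It runs against a toy in-memory app. The app, the function names, and the criticality label are all hypothetical, and this is not how Wiz Red Agent is built.

```python
from dataclasses import dataclass
from typing import Callable, Optional

# Hypothetical data: order ID -> owner.
ORDERS = {101: "alice", 102: "bob"}


def flawed_get_order(user: str, order_id: int) -> int:
    """Toy endpoint that never checks ownership; returns an HTTP status."""
    return 200 if order_id in ORDERS else 404


def fixed_get_order(user: str, order_id: int) -> int:
    """Toy endpoint that serves an order only to its owner."""
    if order_id not in ORDERS:
        return 404
    return 200 if ORDERS[order_id] == user else 403


@dataclass(frozen=True)
class Finding:
    title: str
    evidence: str      # the observation that proves the flaw
    criticality: str   # business context (an assumed label)


def check_cross_user_access(
    get_order: Callable[[str, int], int],
    user: str, own_id: int, other_id: int, criticality: str,
) -> Optional[Finding]:
    # Step 1: confirm normal access works, so step 2 is meaningful.
    if get_order(user, own_id) != 200:
        return None
    # Step 2: request a record owned by someone else.
    status = get_order(user, other_id)
    if status != 200:
        return None  # no proof, so nothing is reported
    return Finding(
        title="Cross-user order access",
        evidence=f"{user} read order {other_id} with status {status}",
        criticality=criticality,
    )


print(check_cross_user_access(flawed_get_order, "alice", 101, 102, "high"))
print(check_cross_user_access(fixed_get_order, "alice", 101, 102, "high"))
```

Each request here is well-formed on its own, so the flaw only shows up once you know who should own what. Reporting nothing unless the second step succeeds is one way to keep false positives down.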

Unit 42 Frontier AI Defense is Palo Alto Networks' expert-led service that uses Opus to find hidden vulnerabilities, map how they chain into critical attack paths, and build a roadmap for hardening against AI-enabled attacks. The service pairs that exposure analysis with a benchmarked blueprint for machine-speed defense and hands-on transformation work. "As attackers weaponize frontier models to automate cyberattacks, the defense must move faster," said Sam Rubin, SVP of Unit 42, Palo Alto Networks.
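
One way to picture how vulnerabilities chain into attack paths is as a graph: systems are nodes, and each weakness is an edge an attacker could cross. The sketch below enumerates paths with a depth-first search and ranks weaknesses by how many paths they sit on. The systems, weaknesses, and ranking rule are invented for illustration and are not Unit 42's method.

```python
from collections import Counter

# Hypothetical environment: system -> [(reachable system, weakness used)].
EDGES = {
    "internet": [("web-app", "SSRF in image fetcher"),
                 ("vpn", "missing MFA")],
    "web-app": [("ci-runner", "over-broad service token")],
    "vpn": [("ci-runner", "flat network segment")],
    "ci-runner": [("customer-db", "hardcoded database credential")],
}


def attack_paths(edges, start, target):
    """Return every cycle-free chain of weaknesses from start to target."""
    paths = []
    stack = [(start, [start], [])]
    while stack:
        node, visited, chain = stack.pop()
        if node == target:
            paths.append(chain)
            continue
        for nxt, weakness in edges.get(node, []):
            if nxt not in visited:  # skip systems already on this path
                stack.append((nxt, visited + [nxt], chain + [weakness]))
    return paths


def hardening_order(paths):
    """Rank weaknesses by how many paths they appear on (assumed rule)."""
    return Counter(w for path in paths for w in path).most_common()


paths = attack_paths(EDGES, "internet", "customer-db")
print(hardening_order(paths)[0])  # ('hardcoded database credential', 2)
```

In this toy graph a single fix breaks both paths, which is the kind of choke point a hardening roadmap would put first. Enumerating every path grows quickly with graph size, so a real environment would need pruning.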

CrowdStrike’s Frontier AI Readiness and Resilience Service brings the same class of capability to a platform trusted by more than 60% of the Fortune 500, pairing Opus with CrowdStrike's AI Red Team Services and proprietary agent frameworks to continuously hunt for latent zero-days in customer applications, validate findings, and accelerate remediation before new code reaches production.

"Frontier models like Anthropic's Claude Opus are giving defenders a capability advantage that didn't exist a year ago, pushing vulnerability management all the way to the left." - Mark Manglicmot, Global VP of Consulting Services, CrowdStrike
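
In practice, pushing left often takes the form of a release gate that holds new code until validated findings are resolved. This is a minimal sketch, assuming a hypothetical finding format and severity threshold; it does not reflect CrowdStrike's service or tooling.

```python
# Assumed policy: only these severities can hold a release.
BLOCKING_SEVERITIES = {"high", "critical"}


def release_blockers(findings):
    """Return IDs of validated, unresolved findings severe enough to block."""
    return [
        f["id"] for f in findings
        if f["validated"]
        and not f["resolved"]
        and f["severity"] in BLOCKING_SEVERITIES
    ]


# Hypothetical findings for a pending build.
build_findings = [
    {"id": "F-1", "severity": "critical", "validated": True, "resolved": False},
    {"id": "F-2", "severity": "high", "validated": False, "resolved": False},
    {"id": "F-3", "severity": "high", "validated": True, "resolved": True},
]

print(release_blockers(build_findings))  # ['F-1']
```

Gating only on validated findings keeps unconfirmed reports from stalling a release.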

Closing the gap between finding and fixing

Much of an organization's exposure lives in the gap between finding a vulnerability and fixing it, because triage, prioritization, patch testing, and cross-team handoffs all take time.
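
A rough way to see this is to add up the stages. The sketch below assumes they run one after another, and the durations are made-up placeholders rather than measurements from any partner.

```python
# Hypothetical hours spent in each stage after a vulnerability is found.
STAGE_HOURS = {
    "triage": 24,
    "prioritization": 8,
    "patch testing": 72,
    "cross-team handoffs": 48,
}


def exposure_hours(stages):
    """Time from discovery to fix, assuming strictly sequential stages."""
    return sum(stages.values())


def slowest_stage(stages):
    """The stage that contributes the most to the gap."""
    return max(stages, key=stages.get)


print(exposure_hours(STAGE_HOURS))  # 152
print(slowest_stage(STAGE_HOURS))   # patch testing
```

Discovery time does not appear in the sum, so faster scanning alone leaves this window unchanged.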

Accenture's Cyber.AI is an agentic platform that connects assets, identities, threats, and controls into a single operational model that Opus reasons across, running detection, prioritization, and remediation as a continuous loop. Accenture first validated it at scale on its own global IT infrastructure, taking security testing coverage from roughly 10% to over 80% across 1,600 applications and 500,000+ APIs, and cutting scan turnaround from 3–5 days to under an hour. Those results underpin what Cyber.AI now delivers to clients.

"Business leaders are navigating the fastest moving and most complex cyber threat landscape in history. We’re partnering with Anthropic to deliver the tools clients need to stay ahead." - Harpreet Sidhu, Global Lead, Accenture Cybersecurity
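
The value of joining assets, identities, threats, and controls is easiest to see in prioritization. Below is a minimal sketch of one pass through a detect, prioritize, remediate loop. The scoring formula, weights, and field names are assumptions chosen for illustration, with simple arithmetic standing in for model reasoning; none of it describes Cyber.AI's internals.

```python
from dataclasses import dataclass


@dataclass(frozen=True)
class Finding:
    asset: str
    severity: float
    exploited_in_wild: bool  # threat signal


# Hypothetical model: asset criticality, identity reach, control coverage.
MODEL = {
    "payments-api": {"criticality": 1.0, "privileged_ids": 3, "coverage": 0.2},
    "wiki": {"criticality": 0.3, "privileged_ids": 0, "coverage": 0.5},
}


def risk(finding, model):
    """Assumed score: severity scaled by context, reduced by controls."""
    ctx = model[finding.asset]
    threat = 2.0 if finding.exploited_in_wild else 1.0
    identity = 1.0 + 0.1 * ctx["privileged_ids"]
    return (finding.severity * ctx["criticality"] * threat * identity
            * (1.0 - ctx["coverage"]))


def run_cycle(backlog, detect, remediate, model, budget):
    """Run one pass and return the backlog for the next pass."""
    ranked = sorted(backlog + detect(), key=lambda f: risk(f, model),
                    reverse=True)
    attempted, deferred = ranked[:budget], ranked[budget:]
    # Findings whose fix did not succeed stay open.
    failed = [f for f in attempted if not remediate(f)]
    return failed + deferred


new_findings = [Finding("wiki", 9.0, False), Finding("payments-api", 7.0, True)]
remaining = run_cycle([], lambda: new_findings, lambda f: True, MODEL, budget=1)
print([f.asset for f in remaining])  # ['wiki']
```

With room for one fix, the lower-severity finding on the payments API goes first because its context makes it the larger risk. Feeding the returned backlog into the next call is what makes the loop continuous.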

TrendAI™ Vision One uses Opus-assisted vulnerability research to help enterprises across 185 countries identify exposure and mitigate risk through virtual patching. Validated findings also flow into the TrendAI Zero Day Initiative for coordinated disclosure, helping protect at-risk systems up to 96 days before a vendor patch is available. “As AI accelerates vulnerability discovery, the real challenge for defenders becomes remediation at scale,” said Rachel Jin, Chief Platform and Business Officer, Head of TrendAI. “Together with Anthropic, we’re helping customers reduce risk through mitigation and virtual patching before attackers can exploit the gap.”
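
A virtual patch blocks the input that would trigger a flaw without changing the vulnerable code. As a minimal sketch, the WSGI middleware below rejects unexpected values for one query parameter on one path. The path, parameter, and pattern are hypothetical, and middleware is a stand-in chosen for brevity, not TrendAI's enforcement mechanism.

```python
import re
from urllib.parse import parse_qs


def virtual_patch(app, path, param, allowed):
    """Wrap a WSGI app so `param` on `path` must fully match `allowed`."""
    pattern = re.compile(allowed)

    def middleware(environ, start_response):
        if environ.get("PATH_INFO") == path:
            query = parse_qs(environ.get("QUERY_STRING", ""),
                             keep_blank_values=True)
            # Check every value, since a parameter can be repeated.
            if not all(pattern.fullmatch(v) for v in query.get(param, [])):
                start_response("403 Forbidden", [("Content-Type", "text/plain")])
                return [b"blocked by virtual patch\n"]
        return app(environ, start_response)

    return middleware


def legacy_app(environ, start_response):
    """Hypothetical unpatched app, assumed unsafe for non-numeric IDs."""
    start_response("200 OK", [("Content-Type", "text/plain")])
    return [b"ok\n"]


# Assumed rule: /report only ever needs an ID of 1 to 10 digits.
protected_app = virtual_patch(legacy_app, "/report", "id", r"[0-9]{1,10}")
```

Allowing known-good input tends to hold up better than matching known-bad strings. This sketch only inspects the query string on an exact path, and the underlying flaw remains until the vendor patch is applied.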

Deloitte's Continuous Threat Exposure Management (CTEM), built on Deloitte Ascend™, runs discovery, validation, prioritization, and remediation as one workflow, including countermeasure design when no patch exists. Opus's code reasoning and automated stability testing give teams the confidence to remediate in hours rather than days or weeks. "CTEM built on Ascend exists to help reduce decision latency in vulnerability remediation," said Adnan Amjad, partner and US Cyber leader, Deloitte. "The gap helps determine whether attackers or defenders win the window."
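
Decision latency shrinks when the branches are agreed in advance. This minimal sketch shows one plausible remediation decision; the field names, outcomes, and the stability-test callback are assumptions, not Deloitte's workflow.

```python
from dataclasses import dataclass
from typing import Callable, Optional


@dataclass(frozen=True)
class Exposure:
    name: str
    exploitable: bool     # outcome of the validation step
    patch: Optional[str]  # None when no patch exists


def plan_remediation(exposure: Exposure,
                     passes_stability: Callable[[str], bool]) -> str:
    """Pick the next step (outcome labels are hypothetical)."""
    if not exposure.exploitable:
        return "monitor"
    # Deploy only a patch that exists and survives stability testing.
    if exposure.patch is not None and passes_stability(exposure.patch):
        return "deploy patch"
    # No patch, or an unstable one: reduce exposure another way.
    return "design countermeasure"


unpatched = Exposure("example flaw", exploitable=True, patch=None)
print(plan_remediation(unpatched, lambda p: True))  # design countermeasure
```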

Getting AI into production, governed

Agentic AI presents a new challenge for many teams. Without clear frameworks, the work of setting up controls, audit evidence, and autonomy boundaries for deployment can leave AI adoption for security stuck in pilot purgatory.

PwC's Claude Native Cybersecurity offering addresses the two problems CISOs raise together: getting AI safely into production, and modernizing the cyber function itself. Secure AI Adoption moves enterprises from sandbox to production in weeks rather than quarters, with the deployment, governance, and audit evidence that help the CISO and CRO bring innovation to their teams with confidence. Scaled Frontier Defense integrates Opus-powered agentic reasoning into existing vulnerability management, detection, security engineering, and GRC workflows, enabling auditable, autonomous execution within defined guardrails.

"This is a defining moment for cybersecurity, where AI-driven transformation becomes essential to staying resilient and competitive." - Morgan Adamski, U.S. Cyber, Data & Tech Leader, PwC
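
Autonomy boundaries and audit evidence can be sketched together as a policy gate that an agent's proposed actions pass through. The action names, policy tiers, and the hash-chained log below are assumptions for illustration, not PwC's design.

```python
import hashlib
import json

# Hypothetical autonomy boundary; unlisted actions are denied.
POLICY = {
    "read_logs": "allow",
    "open_ticket": "allow",
    "isolate_host": "needs_approval",
}
GENESIS = "0" * 64


def _digest(entry):
    return hashlib.sha256(json.dumps(entry, sort_keys=True).encode()).hexdigest()


class PolicyGate:
    def __init__(self, policy):
        self.policy = policy
        self.audit = []

    def submit(self, action, target, approved_by=None):
        """Decide on a proposed action and log it; the caller executes."""
        rule = self.policy.get(action, "deny")
        if rule == "allow" or (rule == "needs_approval" and approved_by):
            decision = "execute"
        elif rule == "needs_approval":
            decision = "pending"
        else:
            decision = "deny"
        # Each entry includes the previous entry's hash.
        entry = {
            "action": action, "target": target, "approved_by": approved_by,
            "decision": decision,
            "prev": self.audit[-1]["hash"] if self.audit else GENESIS,
        }
        self.audit.append({**entry, "hash": _digest(entry)})
        return decision

    def verify(self):
        """Return True if every hash and back-link is consistent."""
        prev = GENESIS
        for record in self.audit:
            entry = {k: v for k, v in record.items() if k != "hash"}
            if entry["prev"] != prev or _digest(entry) != record["hash"]:
                return False
            prev = record["hash"]
        return True


gate = PolicyGate(POLICY)
print(gate.submit("open_ticket", "host-1"))   # execute
print(gate.submit("isolate_host", "host-1"))  # pending
print(gate.submit("wipe_disk", "host-1"))     # deny
```

Denying by default means new agent capabilities need an explicit policy change. The chain exposes an edited entry, though someone able to rewrite the whole log could recompute it, so the latest hash would need to be stored somewhere separate.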

The growing ecosystem

BCG, Infosys, and SentinelOne are also building defensive cyber offerings on Opus, and we'll share more on each as they become available.

Every offering above runs on the same underlying Opus capability: reasoning about code, understanding which exposures translate into real-world risk, and sustaining long agentic workflows. We're excited to be working with these partners to bring frontier defense to more security teams through the access points that fit them best.

Learn more about Claude for security use cases.
