How people are using Claude Cowork

In a sample of Claude Cowork sessions, we found that roughly half of usage is “the work around the work”: tasks that appear in a broad swath of jobs but are rarely a person’s core responsibility.

When we released Claude Code in 2025, we were surprised at how many non-technical users started playing around with it. People who had never opened the terminal before were using it to create agents that organized folders, deduplicated files, and wrote spreadsheet formulas.

But for others, the terminal remained a slightly intimidating place—a literal “black box.” We built Claude Cowork to extend the agentic capabilities of Claude Code to the same chat interface people were already using to talk to Claude.

Since we launched Claude Cowork in January, it’s become an especially potent tool for people whose work centers on creating and exchanging information, what many call “knowledge work.” They are using it for tasks that aren’t necessarily the hallmark of a specific role, but instead make up the connective work that moves projects forward and keeps businesses running: drafting a status update, building a slide deck, or condensing reams of research into a single report.

In this post, we share data from a sample of Claude Cowork sessions in May 2026, and explore what it tells us about how people are using AI in their day-to-day work, beyond the terminal.

What the data shows

We sampled 1.2 million anonymized and aggregated Claude Cowork sessions from May 11–31, 2026, and classified them according to a taxonomy of 20 categories of work. The largest category, at 33.4% of sessions, is “business process and operations”: things like pulling scattered updates into a single report, building onboarding checklists, and reconciling spreadsheets. This makes sense, because business operations tasks span many different roles. People in finance, HR, and administrative jobs, for example, are all likely to use Claude Cowork for these tasks.

Next is content creation and copywriting, at 16.4%: synthesis-intensive business communications work like producing drafts, slide decks, posts, and proposals. A blank page is often the first barrier to getting started, and Claude Cowork is a useful tool for threading thoughts and information into a rough draft. These tasks also cross roles: people in marketing, communications, business development, and project management, among others, are likely to collaborate with Claude Cowork on them.

The next-largest categories are software development, at 8.7%; DevOps and infrastructure, at 7%; research and intelligence, at 6.4%; data analysis and business intelligence, at 5.8%; document processing and extraction, at 4.1%; and sales and revenue operations, at 4%.

Each of the remaining categories accounted for less than 4% of the data set, including personal assistance at 3.8%, education at 2.4%, and meeting intelligence at 1.8%.

In our May 2026 sample, business process and operations accounted for a third of Claude Cowork sessions (33.4%), more than double the next-largest category, content creation and copywriting (16.4%).
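The headline comparisons can be checked from the reported percentages alone. The short sketch below does that arithmetic. It assumes each session receives exactly one label, so that all 20 shares sum to 100%, and it inherits the rounding in the published figures. The variable names are ours for illustration.

```python
# Shares of sampled sessions (percent) for the eight largest categories, as reported.
reported = {
    "business process and operations": 33.4,
    "content creation and copywriting": 16.4,
    "software development": 8.7,
    "DevOps and infrastructure": 7.0,
    "research and intelligence": 6.4,
    "data analysis and business intelligence": 5.8,
    "document processing and extraction": 4.1,
    "sales and revenue operations": 4.0,
}
TOTAL_CATEGORIES = 20

first = reported["business process and operations"]
second = reported["content creation and copywriting"]

top_two = first + second  # combined share of the two largest categories
ratio = first / second    # how much larger the first is than the second

# Assumption: one label per session, so all shares add up to 100%.
remainder = 100 - sum(reported.values())
remaining_categories = TOTAL_CATEGORIES - len(reported)

print(f"Top two combined: {top_two:.1f}%")  # Top two combined: 49.8%
print(f"First vs. second: {ratio:.2f}x")    # First vs. second: 2.04x
print(f"{remainder:.1f}% across {remaining_categories} categories")  # 14.2% across 12 categories
```

Under that assumption, the long tail of 12 smaller categories shares about 14% of sessions, or a little over 1% each on average.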

How knowledge workers are using AI

It’s telling that the top two categories, business process and operations and content creation and copywriting, together make up roughly half (49.8%) of sampled Claude Cowork sessions. These categories are overwhelmingly connective in nature: spreadsheets pull disparate data points into a context where they can be read, compared, and tracked; decks convey an idea or decision to a broader audience with varying levels of context; and onboarding checklists help a new hire tap into institutional knowledge.

Our data suggests that people are using Claude Cowork to assemble and structure the information they need to act on their expertise. A lawyer, for example, might use Claude Cowork to handle document formatting and filing, leaving more time to apply legal judgment to challenging cases. A hiring manager might use it to schedule meetings and synthesize interview feedback, leaving more time for talking with candidates and evaluating work samples. And a team lead might use it to produce the slide deck that explains a difficult decision, freeing them up to actually make those tough calls.

This pattern contrasts with Claude Code, which software developers most often use for the core parts of their role: building, debugging, and shipping code. So it’s perhaps unsurprising that software development makes up such a small share (8.7%) of Claude Cowork use. Developers are much more likely to write code in Claude Code; the work they do in Claude Cowork is the connective, communications-focused work that surrounds every role, software engineering included.

The rise of AI in knowledge work

While coding understandably remains one of the uses of AI that gets the most attention, the use of AI for everyday business work is on the rise, and the kinds of tasks people find it most helpful for are coming into focus. People are turning to Claude Cowork for the work of tracking and communicating information and ideas across teams: status reports, decks, trackers, and more.

This is just a single snapshot, and Claude Cowork is still new; its uses are evolving quickly. Our goal is to make this a reference point for people who are figuring out how to integrate AI products into their daily work, and to show where use is most concentrated. We plan to continue publishing data as usage grows and shifts, and we’ll report on what changes over time.

Getting started with Cowork

Claude Cowork is available to all Claude users. Learn more or take our Introduction to Claude Cowork course to get started.

Additional details about our research

See below for more information about how we conducted this analysis of Claude Cowork usage.

How we measured

This analysis draws on a sample of Claude Cowork sessions classified by an automated system into a 20-category taxonomy of work. The data was gathered using a privacy-preserving analysis tool that keeps all user information anonymous; no individual session was read by a human analyst, and we worked only with aggregate category-level statistics.
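To illustrate what working only with aggregate, category-level statistics can look like, here is a minimal sketch. It is not the analysis tool or classifier used in this study: the keyword rules, the function names, and the sample sessions are all hypothetical stand-ins. The point is the shape of the pipeline, in which each session is reduced to a label and only the resulting shares come out.

```python
from collections import Counter
from typing import Iterable

# Hypothetical keyword rules standing in for the real automated classifier.
RULES = {
    "business process and operations": ("spreadsheet", "checklist"),
    "content creation and copywriting": ("draft", "deck"),
    "software development": ("debug", "unit test"),
}


def classify(session_text: str) -> str:
    """Return the first category whose keywords appear in the session text."""
    text = session_text.lower()
    for category, keywords in RULES.items():
        if any(keyword in text for keyword in keywords):
            return category
    return "other"


def category_shares(sessions: Iterable[str]) -> dict[str, float]:
    """Reduce sessions to percentage shares; no session text is returned."""
    counts = Counter(classify(session) for session in sessions)
    total = sum(counts.values())
    return {category: 100 * n / total for category, n in counts.most_common()}


# Made-up sessions, for illustration only.
toy_sessions = [
    "Reconcile these two spreadsheets",
    "Build an onboarding checklist",
    "Draft a proposal",
    "Fix this failing unit test",
]
shares = category_shares(toy_sessions)
print(shares["business process and operations"])  # 50.0
```

In this toy version, a session that matches two categories goes to whichever rule comes first, a small example of how category definitions can shape the final shares.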

The sample was collected at a capped rate (a fixed maximum number of sessions per hour) rather than as a fixed percentage of traffic. As a result, every percentage in this report is a share of sampled sessions, not a measure of absolute volume. The data was gathered between May 11 and 31, 2026, and covers 1.2 million sampled sessions from more than 600,000 organizations.
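One way such a cap could be implemented is per-hour reservoir sampling, sketched below. The choice of reservoir sampling, the cap of 100, and the traffic numbers are assumptions for illustration; the post doesn’t specify how sessions were selected within an hour. The sketch shows why sampled counts say little about total volume.

```python
import random
from collections import defaultdict
from typing import Iterable


def rate_capped_sample(
    sessions: Iterable[tuple[int, str]], cap: int, seed: int = 0
) -> dict[int, list[str]]:
    """Keep at most `cap` sessions per hour, chosen uniformly within each hour.

    Assumption: reservoir sampling (Algorithm R) is a hypothetical stand-in
    for whatever selection method the study actually used.
    """
    rng = random.Random(seed)
    seen: dict[int, int] = defaultdict(int)
    kept: dict[int, list[str]] = defaultdict(list)
    for hour, session_id in sessions:
        seen[hour] += 1
        if len(kept[hour]) < cap:
            kept[hour].append(session_id)
        else:
            # Replace a kept session with probability cap / seen[hour].
            slot = rng.randrange(seen[hour])
            if slot < cap:
                kept[hour][slot] = session_id
    return dict(kept)


def make_traffic(quiet: int, busy: int) -> list[tuple[int, str]]:
    """Hypothetical traffic: a quiet hour (3) and a busy hour (14)."""
    return [(3, f"q{i}") for i in range(quiet)] + [(14, f"b{i}") for i in range(busy)]


before = rate_capped_sample(make_traffic(quiet=40, busy=5_000), cap=100)
after = rate_capped_sample(make_traffic(quiet=40, busy=10_000), cap=100)

print(len(before[3]), len(before[14]))  # 40 100
print(len(after[3]), len(after[14]))    # 40 100
```

Doubling traffic in the busy hour leaves the sample size unchanged, so growth above the cap is invisible in the sampled counts.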

Limitations

  • Taxonomy granularity: The taxonomy we used classifies sessions by the work being done, not by the job title of the person doing it. Several categories map cleanly onto recognizable knowledge-work functions, such as research and intelligence (6.4% of sessions), data analysis and business intelligence (5.8%), sales and revenue operations (4%), and legal and compliance (1.3%). Meeting and conversation intelligence (1.8%) and customer support (0.8%) appear as well. But there are limits to what the taxonomy can split out. There are no standalone categories for marketing, finance, or HR; those functions are best represented by the “business process and operations” category, which is likely part of why it accounts for a third of sampled sessions.
  • Shares versus volumes: Because the sample is rate-capped, the sampled session and organization counts do not reflect total Cowork usage or growth, and usage during busier hours of the day is somewhat underrepresented relative to usage during quieter hours.
  • Window choice: We used three recent complete weeks rather than a longer time span because the category shares shifted around May 11 in a way more consistent with a change in our labeling pipeline than with a change in user behavior. The shares reported here were computed entirely from data gathered after the shift, so they hold under either explanation.
  • Mix of work and personal use: The sample covers use among external organizations, not individuals. But the Claude Cowork sessions sampled include some personal, non-work use (personal assistance, hobbies, and companionship-style conversations together account for roughly 5% of sessions), so the sample doesn’t purely represent workplace activity.
  • Automated classification: Category labels were applied by an automated system, not by a human reviewer, and any classifier can make errors. Where sessions could plausibly fit multiple categories, the results depended on the definitions in our taxonomy; the “Taxonomy granularity” bullet above notes where those definitions most affect interpretation.
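The “Shares versus volumes” caveat matters when the mix of work differs between busy and quiet hours. The sketch below uses made-up numbers (two hours, a cap of 100, and invented category rates) and assumes sessions are selected uniformly within each hour. It shows the direction of the effect, not its size in this data set.

```python
from typing import Optional


def expected_share(hours: list[tuple[int, float]], cap: Optional[int] = None) -> float:
    """Expected share of one category, given (volume, category rate) per hour.

    Assumption: selection is uniform within an hour, so the cap changes how
    many sessions an hour contributes but not that hour's category rate.
    """
    kept_total = 0.0
    kept_in_category = 0.0
    for volume, rate in hours:
        kept = volume if cap is None else min(volume, cap)
        kept_total += kept
        kept_in_category += kept * rate
    return kept_in_category / kept_total


# Hypothetical traffic: the category is more common in the quiet hour.
different_mix = [(100, 0.30), (900, 0.10)]
print(f"{expected_share(different_mix):.1%}")           # 12.0% (all traffic)
print(f"{expected_share(different_mix, cap=100):.1%}")  # 20.0% (capped sample)

# Hypothetical traffic: the category rate is the same in both hours.
same_mix = [(100, 0.10), (900, 0.10)]
print(f"{expected_share(same_mix, cap=100):.1%}")       # 10.0% (no distortion)
```

In this toy case, the cap gives both hours equal weight, which inflates a category that skews toward quiet hours. When the mix is the same in every hour, the cap leaves the share unchanged.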
