How T-Mobile uses Claude to reimagine the customer experience

From launching new wireless experiences to tackling complex engineering challenges in minutes, T-Mobile is using Claude to improve how it builds technology and to deliver better customer experiences.

  • Category: Enterprise
  • Product: Claude Code
  • Date: December 17, 2026
  • Reading time: 8 min

T-Mobile has expanded its use of Claude across its software engineering teams to fundamentally change how it builds technology, bringing new experiences to customers faster and improving the ones they already rely on. With Claude playing a growing role across the software development lifecycle, the company is finding new ways to tackle complex engineering challenges, accelerate innovation, and put more choice in customers' hands.

One of the clearest examples is T-Mix. Launched nationwide on November 5, T-Mix gives customers more freedom to personalize their wireless plans and choose the benefits that matter most to them, a significant evolution in how T-Mobile delivers plans and benefits. But that kind of flexibility requires much more than changing what's included in a plan. Behind every customer interaction are thousands of interconnected systems, from commerce and orders to partner integrations and provisioning. Making those systems work together is complex, especially when a new experience changes how customers shop for and manage wireless service.

T-Mobile, which serves more than 140 million customers, is modernizing its technology, bringing more engineering in-house, and using Claude to help its teams design, build, test, and improve software. With Claude helping engineers work across complex systems and accelerate development, T-Mobile brought T-Mix to life in just a few months.

"One of the most exciting ways that we're using Claude is to deliver new value propositions to our customers faster and easier than ever before," said Jeff Simon, Executive Vice President and Chief Information Officer at T-Mobile.

Building better customer experiences starts behind the scenes

For customers, the technology behind a wireless transaction should be invisible. Whether they're adding a line, upgrading a device, or choosing benefits, they should be able to get what they need without thinking about all the systems that make it possible. For T-Mobile's engineers, that means understanding how thousands of systems interact, many of them built at different times and for different purposes. Even a seemingly simple change can affect multiple applications.

Claude is helping manage that complexity. Instead of relying solely on engineers' knowledge of individual systems, teams start by asking Claude to build a knowledge graph, a map of how a system works and what it connects to. Before changing any code, they use that map to understand how neighboring applications behave and identify dependencies. Most of this work happens in Claude Code, directly in the terminal where engineers already work. In one case, T-Mobile used Claude to map one of its most complex systems over a single weekend and propose fixes for problems customers had recently experienced.

That capability is increasingly important as T-Mobile introduces more personalized experiences. With T-Mix, teams had to rethink how plans and benefits are configured, how orders are processed, and how different systems work together across digital channels and stores.
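
To see why a map like this matters before any code changes, here is a minimal sketch, assuming the knowledge graph can be reduced to "which system calls which." The system names, their connections, and the `impacted_by` helper are all hypothetical, and the breadth-first search is our own choice for illustration rather than T-Mobile's method.

```python
from collections import defaultdict, deque

# Hypothetical dependency map: each system lists the systems it calls.
DEPENDS_ON = {
    "app_checkout": ["commerce"],
    "store_checkout": ["commerce"],
    "commerce": ["plan_catalog", "orders"],
    "orders": ["plan_catalog", "provisioning", "partner_integrations"],
    "plan_catalog": [],
    "provisioning": [],
    "partner_integrations": [],
}


def impacted_by(graph: dict[str, list[str]], changed: str) -> list[str]:
    """Return every system that directly or indirectly depends on `changed`."""
    # Reverse the edges so we can walk from a system to its callers.
    callers = defaultdict(list)
    for system, dependencies in graph.items():
        for dependency in dependencies:
            callers[dependency].append(system)

    # Breadth-first search; `seen` also protects against circular dependencies.
    seen = {changed}
    queue = deque([changed])
    while queue:
        for caller in callers[queue.popleft()]:
            if caller not in seen:
                seen.add(caller)
                queue.append(caller)
    return sorted(seen - {changed})


print(impacted_by(DEPENDS_ON, "plan_catalog"))
# ['app_checkout', 'commerce', 'orders', 'store_checkout']
```

In this toy graph, a change to how plans are configured reaches both the digital and the in-store checkout, even though neither one calls the plan catalog directly.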

For T-Mix, Claude helped product and design teams review requirements and shape the experience, and helped engineers write, change, test, and refine the code. Combined with T-Mobile's modernized technology and engineering expertise, these capabilities helped make an ambitious launch possible in months. And the same approach is changing how T-Mobile develops and improves experiences throughout T-Life, the app customers use to manage their wireless service and access benefits.

Building app experiences three times faster with NexCode

With NexCode, T-Mobile's in-house AI development platform, engineers use Claude to move from product requirements and designs to working software more quickly. Claude helps turn those requirements into code that follows T-Mobile's standards, along with unit tests that check each piece works as intended. It also reviews new code as it's written to catch problems before customers see them. That allows teams to spend less time on repetitive tasks and more time solving complex problems and improving customer experiences.
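
As a rough illustration of what "code plus unit tests" can look like for a single requirement, the sketch below assumes an invented rule: a customer may choose up to a fixed number of distinct benefits from those offered. The rule, the benefit names, and the `select_benefits` function are hypothetical; they are not T-Mix rules or NexCode output.

```python
import unittest


def select_benefits(chosen: list[str], offered: set[str], limit: int) -> list[str]:
    """Validate a selection against a hypothetical product requirement."""
    # dict.fromkeys removes duplicates while keeping the customer's order.
    unique = list(dict.fromkeys(chosen))
    unknown = [benefit for benefit in unique if benefit not in offered]
    if unknown:
        raise ValueError(f"not offered: {unknown}")
    if len(unique) > limit:
        raise ValueError(f"choose at most {limit} benefits")
    return unique


class SelectBenefitsTest(unittest.TestCase):
    # Hypothetical benefit names, used only as test data.
    OFFERED = {"streaming", "hotspot", "travel"}

    def test_accepts_valid_selection(self):
        selected = select_benefits(["hotspot", "travel"], self.OFFERED, 2)
        self.assertEqual(selected, ["hotspot", "travel"])

    def test_counts_duplicates_once(self):
        selected = select_benefits(["travel", "travel"], self.OFFERED, 1)
        self.assertEqual(selected, ["travel"])

    def test_rejects_unknown_benefit(self):
        with self.assertRaises(ValueError):
            select_benefits(["gaming"], self.OFFERED, 2)

    def test_rejects_too_many(self):
        with self.assertRaises(ValueError):
            select_benefits(["streaming", "hotspot", "travel"], self.OFFERED, 2)


# Load and run the four tests, keeping the result for inspection.
suite = unittest.defaultTestLoader.loadTestsFromTestCase(SelectBenefitsTest)
result = unittest.TextTestRunner().run(suite)
```

Each test covers one behavior the requirement implies, so a reviewer can check the code against the requirement case by case.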

Since rolling out NexCode, T-Mobile has doubled the speed at which it delivers new features in T-Life, and 70% of critical issues are now caught at the first level of review, before customers see them. With NexCode, engineers have accelerated screen and analytics development by 3x, so work that previously took about three days now takes about one. NexCode has also helped T-Mobile double its app software release cadence, creating more opportunities to bring new features and improvements to customers.
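
A quick back-of-the-envelope calculation shows how those multiples translate into time saved. The symbols are our own shorthand: S is the speedup, R is the share of time removed, and the calculation assumes the same amount of work before and after.

$$
S = \frac{t_{\text{before}}}{t_{\text{after}}}, \qquad R = 1 - \frac{1}{S}
$$

$$
S = \frac{3\ \text{days}}{1\ \text{day}} = 3 \;\Rightarrow\; R = \frac{2}{3} \approx 67\%, \qquad S = 2 \;\Rightarrow\; R = \frac{1}{2} = 50\%
$$

Under that assumption, tripling the speed removes roughly two-thirds of the time per task, and doubling it removes half.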

"At T-Mobile, we keep the customer at the center of absolutely everything we do. We start with their experience and then we work backwards from there," Simon said.

Cutting the time to identify software issues by more than half with MIRA

Delivering a great customer experience doesn't end when new software launches. It's just as important to make sure the technology customers rely on every day works the way it should. With MIRA, T-Mobile's AI-powered system for investigating customer issues, engineers can trace problems across complex applications, identify potential root causes, and propose fixes for review.

Previously, investigating an issue could mean manually searching through logs and tracing a customer's transaction across multiple systems. For complex problems spanning several applications, that process could take hours or even days. Now MIRA agents, powered by Claude, search T-Mobile's systems and code for the root cause, locate the error, and write a proposed fix. They send the fix to the developer who owns that code, and an engineer reviews and approves it before it ships. For straightforward API failures, MIRA has cut the time it takes to find the root cause by more than half.
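
The trace, route, and approve steps can be sketched in a few lines, assuming every log line carries a shared transaction ID and a timestamp. The log format, service names, team names, and the `triage` helper are hypothetical, and a simple "earliest error first" rule stands in for the investigation MIRA's agents actually perform.

```python
from dataclasses import dataclass
from typing import Optional


@dataclass(frozen=True)
class LogEvent:
    # Hypothetical log schema: one record per API response.
    txn_id: str
    ts_ms: int
    service: str
    status: int  # HTTP status code
    message: str


@dataclass
class ReviewTicket:
    service: str
    owner: str
    summary: str
    approved_by: Optional[str] = None

    def can_ship(self) -> bool:
        # Nothing ships until an engineer has signed off.
        return self.approved_by is not None


def triage(
    events: list[LogEvent], txn_id: str, owners: dict[str, str]
) -> Optional[ReviewTicket]:
    """Open a ticket for the owner of the first service that failed."""
    errors = [e for e in events if e.txn_id == txn_id and e.status >= 400]
    if not errors:
        return None
    # Assumption: later errors are callers passing the first failure upstream.
    first = min(errors, key=lambda e: e.ts_ms)
    return ReviewTicket(first.service, owners[first.service], first.message)


# Hypothetical data: two transactions interleaved in the same logs.
LOGS = [
    LogEvent("t1", 130, "commerce", 500, "checkout failed"),
    LogEvent("t2", 105, "orders", 200, "order created"),
    LogEvent("t1", 110, "provisioning", 400, "missing plan code"),
    LogEvent("t1", 120, "orders", 502, "provisioning call failed"),
]
OWNERS = {"commerce": "team-a", "orders": "team-b", "provisioning": "team-c"}

ticket = triage(LOGS, "t1", OWNERS)
print(ticket.service, ticket.owner, ticket.can_ship())
# provisioning team-c False
```

The customer would see the checkout failure, but the ticket goes to the team that owns the earliest error, and it stays blocked until a reviewer approves it. The heuristic depends on reasonably synchronized clocks, so it yields a candidate cause rather than a confirmed one.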

"Before we started working with Claude, tracing issues through a transaction flow would commonly take hours, if not days," Simon said. "They would have to manually go through logs, trace systems, transactions, but now using Claude and AI, we're able to do that in minutes."

Some issues affect only a small number of people and can be particularly hard to track down. By reducing the time and effort required to investigate them, MIRA helps engineers address more issues, including ones that might otherwise be difficult to prioritize.

Transforming how T-Mobile builds technology

As AI becomes more deeply integrated into T-Mobile's engineering processes, human expertise remains central. Engineers review and validate AI-generated code, assess proposed fixes, and decide what moves into production. T-Mobile also completed security and governance reviews before expanding Claude's use across its software engineering teams.

With Claude, engineers can take on work that used to be too slow or too complicated to attempt, and they have more time to build better products and experiences for customers.

By investing in its technology, engineering talent, and AI-powered capabilities, T-Mobile is building the foundation to deliver more choice, greater flexibility, and better customer experiences.

Learn more by reading T-Mobile's customer story.
