How to evaluate new models: four best practices from six teams
Optiver, Rogo, Deloitte, Walleye Capital, Factory, and Box on building evals from real work and finding the right balance between quality and cost.
Public benchmarks are a useful starting point for understanding model capabilities. But as we noted when introducing Claude Opus 5.5, at today’s capability levels, benchmark margins alone can’t tell the whole story. Advanced models are starting to saturate many benchmarks. On a subset of SWE-bench Pro, for example, Claude Opus 5.5 solved 89.9% of tasks and Claude Fable 5.2 solved 93%. Small gaps like these sometimes come from infrastructure noise rather than real differences in performance.
Our guide to evals for AI agents covers the mechanics of graders, trials, and pass rates. To see what evals look like in practice, we studied how six teams (a trading firm, a hedge fund, a consultancy, and three software companies) test new models against the work they actually do.
These teams build evals from real work; run every effort setting; score speed, cost, and consistency alongside accuracy; and keep checking the eval itself. Here's how they do it, and what you can borrow.
1. Build your eval from real work
To understand how a model will perform on your work, build your eval from real-world tasks and grade against the standard your own people are expected to meet. Rogo and Walleye Capital both design their evals this way, creating tasks, reference answers, and rubrics with the domain experts who actually do the work.
Rogo: hold the model to the same bar as analysts
Rogo operates an AI platform for investment banks, private equity firms, and other financial firms.
Public finance benchmarks usually test a sub-skill or a final number with the source text handed to the model. “Finance holds its people to a higher bar,” said Alex Wang, Applied AI at Rogo. “Judgment in finance is exercised even before the core analysis begins, from determining the appropriate sources, whether filings, transcripts or market data, to reconciling the nuances specific to each company or transaction.”
To replicate financial work, Rogo built BigFinance Bench, a set of 928 open-ended research tasks written by finance professionals. The tasks cover valuation, comparables, M&A, earnings quality, and screening. In Rogo’s evals, models work open-book with tools, just as someone in finance would.
Across the benchmark, Rogo developed 15,656 individual grading criteria, authored by 52 finance professionals and independently audited by 12 senior reviewers. Tasks average 17 weighted criteria each, which assess the quality of the underlying research, the application of financial concepts, and the rigor of the analysis, not just the accuracy of the final answer. Scoring each step gives Rogo a clearer picture of how a model actually performs.
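Here's a minimal sketch of how step-level weighted scoring can work. It isn't Rogo's grader: the criteria, the weights, and the rubric_score helper are all hypothetical, and it assumes a grader has already decided which criteria a response met.

```python
from dataclasses import dataclass


@dataclass(frozen=True)
class Criterion:
    name: str
    weight: float


def rubric_score(rubric: list[Criterion], met: set[str]) -> float:
    """Return the share of total weight earned by the criteria that were met."""
    total = sum(c.weight for c in rubric)
    earned = sum(c.weight for c in rubric if c.name in met)
    return earned / total


# Hypothetical criteria and weights, for illustration only.
RUBRIC = [
    Criterion("uses_appropriate_sources", 3),
    Criterion("reconciles_company_specifics", 2),
    Criterion("applies_concept_correctly", 2),
    Criterion("shows_derivation", 2),
    Criterion("final_answer_correct", 1),
]

# Sound process, but a slip in the final number.
clean_but_wrong = {c.name for c in RUBRIC} - {"final_answer_correct"}
# Correct number, but no visible work behind it.
right_but_opaque = {"final_answer_correct"}

print(rubric_score(RUBRIC, clean_but_wrong))   # 0.9
print(rubric_score(RUBRIC, right_but_opaque))  # 0.1
```

A grader that checks only the final answer would rank these two responses in the opposite order.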
"A wrong answer with a clean derivation gets fixed in a minute, while a right answer with no derivation cannot be trusted and so cannot be used," Wang said.
Walleye Capital: test where the work happens
Hedge fund Walleye Capital builds its evals on the same kind of tasks its researchers work on, in the same environment they use. "Public benchmarks can't tell us much here, because they don't run against our data, our code, or our conventions," said Frank Corrao, Head of Central Equity Quant Research Engineering at Walleye Capital.
Tasks range from routine data analysis to alpha modeling and portfolio optimization. The agent works in a real checkout of Walleye's code, with access to real market data.
The evals help Walleye’s team understand where in the workflow they can rely on a model, and where a person still needs to be more closely involved. They also help Walleye determine how the instructions, tools, and harness around the model should improve.
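One simple way to turn eval results into that kind of map is to group outcomes by workflow stage and compare each stage's pass rate to a bar. This is a rough sketch rather than Walleye's method: the results, the 90% threshold, and the triage_by_stage helper are made up for illustration.

```python
from collections import defaultdict


def triage_by_stage(results: list[tuple[str, bool]], threshold: float) -> dict[str, str]:
    """Label each workflow stage by comparing its pass rate to the threshold."""
    outcomes = defaultdict(list)
    for stage, passed in results:
        outcomes[stage].append(passed)
    return {
        stage: "rely on model" if sum(runs) / len(runs) >= threshold else "keep a person involved"
        for stage, runs in outcomes.items()
    }


# Hypothetical (stage, passed) outcomes, not real results.
RESULTS = (
    [("data analysis", True)] * 4
    + [("alpha modeling", True)] * 2
    + [("alpha modeling", False)] * 2
    + [("portfolio optimization", True)] * 3
    + [("portfolio optimization", False)]
)

# The 0.9 threshold is an assumption; set it from the cost of a mistake.
triage = triage_by_stage(RESULTS, threshold=0.9)
for stage, verdict in triage.items():
    print(f"{stage}: {verdict}")
```

A single overall pass rate would blend these stages together. Splitting by stage also points to where better instructions or tools are most likely to pay off.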
2. Re-test every effort level when a new model lands
When a new model lands, revisit your effort settings, which determine how much a model reasons, checks, and explores before it answers. More effort often means more tokens, so finding the right default setting for your work is how you balance quality and cost.
Optiver, Deloitte, and Factory each found that a new model at a lower effort setting matched or beat an earlier model at a higher one. (We’ve written extensively on how to choose model and effort settings.)
Optiver: same accuracy, half the reasoning budget
Among other evals, global trading firm Optiver tests new models on the exam it gives trading interns: 88 questions covering market mechanics, derivatives pricing, and risk and hedging. Optiver gave each model the full exam five times at each effort level, from low to extra-high, without tools.
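A sweep like this is essentially a pair of nested loops. The sketch below isn't Optiver's harness: the ask callable, the exact-match grading, and the stub model are assumptions you'd replace with your own model client and grader.

```python
from statistics import mean
from typing import Callable

# Effort settings from low to extra-high, ordered from least to most effort.
EFFORT_LEVELS = ["low", "medium", "high", "xhigh"]

# Hypothetical interface: (question, effort) -> (answer, output tokens used).
AskModel = Callable[[str, str], tuple[str, int]]


def sweep(ask: AskModel, exam: dict[str, str], runs: int = 5) -> dict[str, dict[str, float]]:
    """Run the full exam `runs` times at each effort level and summarize."""
    summary = {}
    for effort in EFFORT_LEVELS:
        scores, tokens = [], []
        for _ in range(runs):
            replies = {question: ask(question, effort) for question in exam}
            correct = sum(replies[q][0] == expected for q, expected in exam.items())
            scores.append(correct / len(exam))
            tokens.append(sum(reply[1] for reply in replies.values()))
        summary[effort] = {
            "mean_score": mean(scores),
            "worst_score": min(scores),
            "mean_tokens": mean(tokens),
        }
    return summary


def stub_model(question: str, effort: str) -> tuple[str, int]:
    """Hypothetical stand-in: misses the harder question at low effort."""
    level = EFFORT_LEVELS.index(effort)
    if question == "2 + 2":
        answer = "4"
    else:
        answer = "391" if level >= 1 else "unsure"
    return answer, 100 * (level + 1)  # more effort, more tokens


summary = sweep(stub_model, {"2 + 2": "4", "17 * 23": "391"})
for effort, stats in summary.items():
    print(effort, stats)
```

Recording tokens alongside scores in the same loop is what makes it possible to compare one model's medium setting with another model's extra-high.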
Comparing Opus models, Optiver found that Opus 5.5 at medium effort scored 75.7%, against 75.0% for Opus 5 at extra-high effort, while using 53% fewer output tokens. In other words, the new model matched the old model’s extra-high score at a lower effort setting, for about half the reasoning budget.
On Optiver’s agentic coding suite, where results vary more from run to run, Opus 5.5 also did more with less at the same setting. Both models ran at high effort, and Opus 5.5 matched Opus 5’s judged quality with 31% fewer agent turns and 21% fewer output tokens.
Deloitte: find the lowest setting that holds up
Deloitte tests Opus 5.5 on two kinds of work its consultants do regularly. One is reviewing code for bugs. The other is analyzing a business problem and recommending what to do. For each task, Deloitte sets a quality standard and finds the lowest effort setting that consistently meets it. “We look at the average, but we also look at what the model got wrong. One missed bug or one bad calculation can matter,” said Carl Bennett, CIO of Deloitte Consulting LLP.
In code review, Opus 5.5 caught 72% of known bugs at its lowest effort setting, compared with 56% for Opus 5 at high effort. For business analysis, Deloitte asks three questions:
- Are the calculations right?
- Is it clear what the evidence shows and what the model assumed?
- Does the analysis support the recommendation?
Opus 5.5 met that standard at low effort on many of the tasks Deloitte tested. Deloitte runs the evaluation again for each new type of work.
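The "lowest setting that holds up" rule can be sketched in a few lines. This isn't Deloitte's procedure: it assumes "consistently" means every run clears the bar, and the scores, the 0.85 standard, and the lowest_passing_effort helper are hypothetical.

```python
from typing import Optional

# Effort settings from low to extra-high, ordered from least to most effort.
EFFORT_LEVELS = ["low", "medium", "high", "xhigh"]


def lowest_passing_effort(scores: dict[str, list[float]], standard: float) -> Optional[str]:
    """Return the first effort level whose worst run meets the standard."""
    for effort in EFFORT_LEVELS:
        runs = scores.get(effort, [])
        if runs and min(runs) >= standard:
            return effort
    return None  # no tested setting holds up


# Hypothetical per-run scores for one type of work.
SCORES = {
    "low": [0.95, 0.92, 0.70],  # average clears 0.85, but one run falls short
    "medium": [0.90, 0.88, 0.91],
    "high": [0.93, 0.94, 0.92],
}

print(lowest_passing_effort(SCORES, standard=0.85))  # medium
```

Gating on the worst run instead of the average keeps a single bad result from hiding behind two good ones.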
Deloitte also counts the time people spend reviewing and correcting the work. “If we pay less for an answer but have to run it again or spend more time fixing it, the job can still cost us more,” Bennett said.
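To see how a cheaper answer can become a more expensive job, here's a simplified cost model. It's an illustration, not Deloitte's accounting: it assumes each attempt is reviewed, attempts succeed independently at a fixed rate, and all prices, times, and rates are made up.

```python
def cost_per_accepted_job(
    model_cost: float,
    review_minutes: float,
    cost_per_minute: float,
    accept_rate: float,
) -> float:
    """Expected cost to get one accepted result, counting reruns and review.

    Assumption: independent attempts, so the expected number of attempts
    is 1 / accept_rate, and every attempt is reviewed.
    """
    per_attempt = model_cost + review_minutes * cost_per_minute
    return per_attempt / accept_rate


# Hypothetical numbers, in dollars and minutes.
cheap = cost_per_accepted_job(0.50, review_minutes=20, cost_per_minute=2.0, accept_rate=0.7)
pricier = cost_per_accepted_job(2.00, review_minutes=10, cost_per_minute=2.0, accept_rate=0.9)

print(f"{cheap:.2f}")    # 57.86
print(f"{pricier:.2f}")  # 24.44
```

With these inputs, the answer that costs a quarter as much per attempt more than doubles the cost of the finished job, because review time dominates.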
Factory: the payoff is a new default
For Factory, which builds AI coding agents for the enterprise, the effort setting affects what customers pay and how long they wait. "We default to the reasoning level that best balances cost and results," said Zimu Li, Member of Technical Staff at Factory.
Historically, that has meant a high effort setting. But Factory found that Opus 5.5 at medium matched Opus 5 at high on internal evals while using 20 to 25% fewer output tokens, making it the first Anthropic model Factory would default to at medium effort.
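One way to narrow the candidates for a default is to drop any configuration that another one matches or beats on both quality and tokens, leaving what's often called the Pareto frontier. This sketch isn't Factory's selection process, and the configuration names and numbers are invented.

```python
from dataclasses import dataclass


@dataclass(frozen=True)
class Config:
    name: str
    quality: float  # higher is better
    tokens: int     # lower is better


def dominates(a: Config, b: Config) -> bool:
    """True if a is no worse than b on both axes and strictly better on one."""
    no_worse = a.quality >= b.quality and a.tokens <= b.tokens
    return no_worse and (a.quality > b.quality or a.tokens < b.tokens)


def frontier(configs: list[Config]) -> list[str]:
    """Keep only the configurations that no other configuration dominates."""
    return [c.name for c in configs if not any(dominates(o, c) for o in configs)]


# Hypothetical eval results, not Factory's data.
CONFIGS = [
    Config("old-high", quality=0.80, tokens=1000),
    Config("new-low", quality=0.70, tokens=500),
    Config("new-medium", quality=0.80, tokens=780),
    Config("new-high", quality=0.84, tokens=1100),
]

print(frontier(CONFIGS))  # ['new-low', 'new-medium', 'new-high']
```

The old default drops out because the new medium setting matches it for fewer tokens. Choosing among the settings that remain is still a product decision about price and wait time.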
3. Score more than pass or fail
Choosing an effort level means balancing quality against cost, so scoring has to go beyond simple pass or fail rates. Box and Deloitte also measure how long models take, what their work costs, how repeatable their results are, and what went wrong along the way.
Box: repeated runs reveal consistency
Box, an Intelligent Content Management platform, evaluates models by grading the deliverables AI agents produce on expert-built test cases rather than actual customer content.
An expert writes a rubric of weighted criteria for each task, including traps that penalize a model for confidently stating something the documents don’t support. On the same run, Box tracks tokens, cost, time to finish, and tools called. Box also measures consistency across repeated runs, because customers tend to run the same task across every contract or invoice.
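Here's a minimal sketch of a rubric with traps, stored in the same record as the operational metrics. It isn't Box's grader: the criteria, weights, penalty rule, and RunRecord fields are assumptions, and the run values are invented.

```python
from dataclasses import dataclass

# Hypothetical criteria for a contract-review task.
WEIGHTS = {"extracts_renewal_date": 4, "extracts_payment_terms": 4, "cites_source_clause": 2}
# Hypothetical trap: a confident claim the documents don't support.
TRAPS = {"states_unsupported_penalty_fee": 3}


def quality(met: set[str], triggered: set[str]) -> float:
    """Earned weight minus trap penalties, scaled to 0..1 and floored at 0."""
    earned = sum(WEIGHTS[name] for name in met)
    penalty = sum(TRAPS[name] for name in triggered)
    return max(0.0, (earned - penalty) / sum(WEIGHTS.values()))


@dataclass(frozen=True)
class RunRecord:
    quality: float
    tokens: int
    cost_usd: float
    seconds: float
    tools_called: tuple[str, ...]


# Hits every criterion, but also invents a fee.
overconfident = RunRecord(quality(set(WEIGHTS), set(TRAPS)), 9000, 0.18, 41.0, ("search", "read"))
# Skips the citation, but claims nothing unsupported.
cautious = RunRecord(
    quality({"extracts_renewal_date", "extracts_payment_terms"}, set()), 6000, 0.12, 28.0, ("read",)
)

print(overconfident.quality, cautious.quality)  # 0.7 0.8
```

Without the trap, the overconfident run would have earned a perfect score.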
"One run tells you what a model can do, repeated runs tell you what it will do," said Yashodha Bhavnani, VP of AI Products at Box. "Inconsistency doesn't just cost you the bad deliverable; it costs you the ability to trust the good ones."
In Box's evaluations, Opus 5.5 used a third of the tokens Opus 5 did to achieve the same level of quality.
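The gap between what a model can do and what it will do is easy to measure once you have repeated runs. This sketch assumes each run has been graded pass or fail; the task names, outcomes, and consistency helper are hypothetical, not Box's metric.

```python
def consistency(results: dict[str, list[bool]]) -> dict[str, float]:
    """Summarize repeated pass/fail runs per task in three ways."""
    tasks = len(results)
    all_runs = [passed for runs in results.values() for passed in runs]
    return {
        # What the model can do: at least one run passed.
        "passed_at_least_once": sum(any(runs) for runs in results.values()) / tasks,
        "mean_pass_rate": sum(all_runs) / len(all_runs),
        # What the model will do: every run passed.
        "passed_every_run": sum(all(runs) for runs in results.values()) / tasks,
    }


# Hypothetical outcomes: four tasks, three runs each.
RESULTS = {
    "contract_a": [True, True, True],
    "contract_b": [True, False, True],
    "invoice_a": [False, False, True],
    "invoice_b": [True, True, True],
}

print(consistency(RESULTS))
# {'passed_at_least_once': 1.0, 'mean_pass_rate': 0.75, 'passed_every_run': 0.5}
```

The same runs support a 100% headline or a 50% one. For a task customers repeat across every document, the stricter number is usually the one to watch.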
Deloitte: count misses and false alarms together
When evaluating code review, Deloitte builds cases with known defects so it can see which bugs a model catches, which it misses, and how often it flags an issue that doesn’t really exist.
"If you measure only bugs caught, you can reward a model for raising every possible concern. If you measure only false alarms, a model that says very little can look good while missing important defects," Bennett said.
Deloitte found that Opus 5.5 caught more of the known bugs while giving reviewers less noise to work through.
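The two failure modes Bennett describes correspond to recall (the share of known bugs caught) and precision (the share of flags that are real). This sketch assumes each finding can be matched to a known defect by ID; the IDs, reviewers, and review_metrics helper are hypothetical rather than Deloitte's tooling.

```python
def review_metrics(known: set[str], flagged: set[str]) -> dict[str, float]:
    """Compare flagged findings with the known defects planted in a case."""
    caught = len(known & flagged)
    return {
        "recall": caught / len(known),
        # Assumption: flagging nothing scores 0 precision.
        "precision": caught / len(flagged) if flagged else 0.0,
        "missed": len(known - flagged),
        "false_alarms": len(flagged - known),
    }


# Hypothetical case with four known defects.
KNOWN = {"bug1", "bug2", "bug3", "bug4"}

noisy = KNOWN | {f"nit{i}" for i in range(6)}  # raises every possible concern
quiet = {"bug1"}                               # says very little

print(review_metrics(KNOWN, noisy))
# {'recall': 1.0, 'precision': 0.4, 'missed': 0, 'false_alarms': 6}
print(review_metrics(KNOWN, quiet))
# {'recall': 0.25, 'precision': 1.0, 'missed': 3, 'false_alarms': 0}
```

Each reviewer looks perfect on one metric. Reporting both together exposes the weakness in each.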
4. Check the eval, not just the model
An eval needs upkeep like any other tool. Reading how models handle your hardest tasks shows whether the eval still measures what you built it to measure, and when it’s time to raise the bar.
Optiver: a pitfall no earlier model caught
Optiver’s market-data evaluation gives models trade messages from several data feeds and asks which are worth combining. The messages carry nanosecond timestamps that must be analyzed without losing precision. Humans and models alike often convert those timestamps to standard floating-point data types, which rounds them and distorts the downstream analysis with a timing pattern that isn’t real.
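The pitfall is easy to reproduce. This sketch assumes timestamps are nanoseconds since the Unix epoch and that they get converted to 64-bit floats; the feeds and delays are invented, not Optiver's data. At this magnitude, adjacent 64-bit floats are 256 nanoseconds apart.

```python
import math

BASE = 1_700_000_000_000_000_000  # assumed: nanoseconds since the Unix epoch

# Hypothetical feeds: feed B sees each message a little after feed A.
# The 1_024_000 ns spacing keeps feed A exactly representable as a float.
TRUE_DELAYS = [37, 100, 190, 310, 401]
feed_a = [BASE + i * 1_024_000 for i in range(len(TRUE_DELAYS))]
feed_b = [t + delay for t, delay in zip(feed_a, TRUE_DELAYS)]

# Integer arithmetic keeps every nanosecond.
exact = [b - a for a, b in zip(feed_a, feed_b)]
# Converting first snaps each timestamp to the nearest representable float.
rounded = [float(b) - float(a) for a, b in zip(feed_a, feed_b)]

print(math.ulp(float(BASE)))  # 256.0
print(exact)                  # [37, 100, 190, 310, 401]
print(rounded)                # [0.0, 0.0, 256.0, 256.0, 512.0]
```

After conversion, every delay lands on a multiple of 256, which looks like structure in the data but comes from the number format. Subtracting the timestamps as integers first, and converting only the small differences, avoids the problem.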
Opus 5.5 noticed that its first calculation produced an unusually regular pattern. It checked the original timestamps, found the rounding, and reran the comparison at full precision. It earned 96.3% of available marks against 93.2% for Opus 5, using 39% fewer output tokens, and ranked first of the eight models Optiver tested.
“We knew that it was a specific item that no prior model had picked up on during any eval, so it was interesting and exciting to see a model find it and handle it correctly,” said Rohan Mirchandani, Senior AI Engineer at Optiver.
That pitfall was one of the last things models consistently missed in Optiver’s analysis eval, so the benchmark is now near saturation. Optiver plans to build a harder eval in the same domain.
Rogo: retire what every model passes
Rogo works the same way, adding tasks that test each new capability its product gains and retiring the ones every model now passes. "Treat the eval as a product, not a one-time report," Wang said.
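That upkeep step can be partly automated. Here's a small sketch, assuming you store a pass or fail result for each task and model; the task names, model names, and audit_tasks helper are hypothetical and don't reflect Rogo's process.

```python
def audit_tasks(results: dict[str, dict[str, bool]]) -> tuple[list[str], list[str], float]:
    """Split tasks into retirement candidates and keepers, plus a saturation share."""
    retire = sorted(task for task, by_model in results.items() if all(by_model.values()))
    keep = sorted(set(results) - set(retire))
    return retire, keep, len(retire) / len(results)


# Hypothetical results: task -> model -> passed.
RESULTS = {
    "screening_01": {"model_a": True, "model_b": True},
    "valuation_07": {"model_a": True, "model_b": False},
    "comps_03": {"model_a": True, "model_b": True},
    "earnings_12": {"model_a": False, "model_b": False},
}

retire, keep, saturation = audit_tasks(RESULTS)
print(retire)      # ['comps_03', 'screening_01']
print(keep)        # ['earnings_12', 'valuation_07']
print(saturation)  # 0.5
```

A rising saturation share is a signal to write harder tasks. Tasks that every model fails are worth a read too, since the cause could be a real capability gap or a flaw in the task.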
A checklist for your next model eval
Across these teams, the same best practices keep showing up:
- Start from the inputs and standards of the real work.
- Sweep every effort level, set a default, and revisit with each new model.
- Score more than the task pass rate, including latency, cost, and variance.
- Retire tasks and build harder ones as your eval nears saturation.
"Evals should be an obsession for any company that builds AI," said Rogo’s Alex Wang.
To build your first eval suite, watch our on-demand session, Evals for AI agents.