How the Claude Code team uses Artifacts

Some artifacts serve a purpose for a short time; others become lasting tools a team comes back to. This is how the Claude Code team tells them apart and keeps the lasting ones up to date.

  • Author: Kevin Martin
  • Date: December 16, 2026
  • Reading time: 9 min

In October, the Claude Code team created and shared a "Project Tracker" artifact that held the team's overarching goals, milestones, owners, and rules. That same day, we asked Claude for another artifact, a meeting brief to help us prepare for the first phase of the project. We haven't opened the meeting brief since the meeting, but we continue to update and reference the tracker. It's a living source of truth.

A screenshot of a project tracker artifact
A Project Tracker artifact showing the team's goals, milestones, owners, and rules.

Before Claude builds an artifact for us, we ask how long it will stay relevant. A living artifact, one a team depends on, needs an owner and upkeep, which we often delegate to Claude through a routine (a task Claude runs on a schedule). An ephemeral artifact, which nobody will open next week, doesn't need that level of attention.

A screenshot of a meeting brief artifact
A meeting brief artifact for preparing a project's first phase.

This post covers the two kinds of artifacts our teams make, examples of each, how routines and live data keep living artifacts current, and what to save from ephemeral ones before you discard them.

Ask how long an artifact will stay relevant

An artifact is anything Claude makes for you. It can be a document, a dashboard, a prototype, or a small interactive tool. You can create many types of artifacts, but we find that they typically fall into two buckets:

  1. Ephemeral artifacts are useful for a short time, are not maintained, and are set aside once their moment passes.
  2. Living artifacts provide value over long periods, are frequently maintained or connected to live data, and are referenced or viewed often.

To identify which bucket an artifact falls into, ask: "How long will this artifact remain relevant?"

We make plenty of both kinds of artifacts, and sometimes they start as one kind and drift into the other. The table below shows where they differ:

Comparing ephemeral vs. living artifacts

|              | Ephemeral | Living |
|--------------|-----------|--------|
| Job          | Supports one moment, like a meeting or review | Supports ongoing work, like a project or a product launch |
| Who opens it | You and a few others, at that point in time | Someone who keeps coming back, even if only you |
| Data         | A snapshot | Live through Claude Data or refreshed by a routine, with the last refresh time shown |
| Upkeep       | None | A named owner, or a routine |
| Ends when    | Someone has acted on it | The initiative the artifact was supporting ends |
| Examples     | Meeting brief or page, rollout timeline, review brief, mockup | Program or project tracker, standing dashboard, reference page |
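
The table's Job, Data, and Upkeep rows can be read as a short checklist. Here is a minimal sketch of that checklist in Python. The `Artifact` class, its fields, and the `kind` and `upkeep_gaps` helpers are hypothetical names made up for illustration; they are not a Claude API or the team's tooling.

```python
from dataclasses import dataclass
from typing import Optional


@dataclass
class Artifact:
    # Hypothetical fields that mirror the table rows.
    name: str
    supports_ongoing_work: bool       # Job row
    owner: Optional[str] = None       # Upkeep row
    has_routine: bool = False         # Data and Upkeep rows
    has_live_data: bool = False       # Data row
    shows_last_refresh: bool = False  # Data row


def kind(artifact: Artifact) -> str:
    """Assumption: the Job row alone decides the bucket."""
    return "living" if artifact.supports_ongoing_work else "ephemeral"


def upkeep_gaps(artifact: Artifact) -> list[str]:
    """List what a living artifact still lacks; ephemeral ones need nothing."""
    if kind(artifact) == "ephemeral":
        return []
    gaps = []
    if artifact.owner is None and not artifact.has_routine:
        gaps.append("needs a named owner or a routine")
    if not (artifact.has_live_data or artifact.has_routine):
        gaps.append("needs live data or a refreshing routine")
    if not artifact.shows_last_refresh:
        gaps.append("needs a visible last refresh time")
    return gaps


brief = Artifact("Meeting brief", supports_ongoing_work=False)
tracker = Artifact("Project Tracker", supports_ongoing_work=True, has_routine=True)
print(upkeep_gaps(brief))    # []
print(upkeep_gaps(tracker))  # ['needs a visible last refresh time']
```

Rerunning a check like this is most useful when an artifact drifts from one kind to the other, because that is when missing upkeep tends to go unnoticed.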

Ephemeral artifacts serve a short-term purpose

We create ephemeral artifacts for a single, typically short-lived purpose, like testing a hypothesis or briefing a reviewer. Here are a few examples:

Testing a hypothesis

One engineer on our team wanted to see where time goes during product rollouts, so Claude built a timeline artifact to visualize it. Some bars ran much longer than others, which led the engineer to form a hypothesis about why. When they asked Claude to check it, the hypothesis turned out to be false.

The artifact got one refresh, when Claude checked the hypothesis, and that was it.

A screenshot of a timeline artifact
A timeline artifact showing how time is allocated during product rollouts.

A temporary catch-all

In October, we hosted some members of the Claude Code community at our office. We wanted to hear directly from our users about how they were using Claude Code and how the product could improve. As guests gave feedback, we had Claude add it to one artifact. By the end of the night, it was all in one place, organized by category, so we could identify the common themes and start acting on them.

A screenshot of an event feedback artifact
An artifact collecting community event feedback.
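
To show how organizing feedback by category surfaces common themes, here is a small sketch that groups comments and ranks the categories by size. It assumes each comment already carries a category label. The `group_by_category` helper and the sample comments are hypothetical and are not real event feedback.

```python
from collections import defaultdict


def group_by_category(feedback: list[tuple[str, str]]) -> list[tuple[str, list[str]]]:
    """Hypothetical helper: group (category, comment) pairs, biggest theme first."""
    groups: dict[str, list[str]] = defaultdict(list)
    for category, comment in feedback:
        # Normalize labels so "Docs" and " docs" land in the same group.
        groups[category.strip().lower()].append(comment)
    # Sort by descending comment count, then alphabetically to break ties.
    return sorted(groups.items(), key=lambda item: (-len(item[1]), item[0]))


# Made-up sample comments, for illustration only.
sample = [
    ("Docs", "More examples, please"),
    ("Speed", "Faster startup"),
    (" docs", "Clearer setup guide"),
]
for category, comments in group_by_category(sample):
    print(category, len(comments))
# docs 2
# speed 1
```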

We do the same with whiteboards in Claude Meetings (beta). When we join a call with Claude, we ask it to start a whiteboard so that we can visualize the discussion we're having and track our collective thoughts. Often the whiteboard becomes raw input for another working session, and we discard it once it's been processed.

A screenshot of an artifact visualizing a meeting discussion
A Claude Meetings (beta) whiteboard visualizing the discussion during a call.

Review briefs

Sometimes we have Claude build an artifact that explains a batch of changes posted for review. It introduces those changes from first principles, for a reviewer who often has little or no context. Once that batch merges, the artifact is discarded.

A screenshot of a review brief artifact
A review brief visualizing a batch of changes.

Midputs, between input and output

Our user research (UXR) team calls the half-finished work Claude makes between the inputs and the outputs "midputs."

In software development, the input is often an idea or hypothesis, the midput is a prototype artifact, and the output is a formal CR, assuming the prototype holds up.

A screenshot of a prototype artifact
A prototype midput that helps teams test ideas.

Before building something with a lot of open design choices, an engineer on our team asked Claude to put every design decision on one artifact. Each had a description, a diagram, an example, and Claude's recommendation with supporting evidence.

The next morning, the engineer submitted their picks, overruling Claude on a couple, and Claude started building in the repo. The midput had done its job, and the engineer liked the format enough to have Claude save it as a skill they could rerun later.

A screenshot of a design-decisions artifact
A design-decisions artifact with Claude's recommendation for each choice, later saved as a skill.
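
One way to picture the reusable part of that format is a list of decisions, each with a recommendation the reviewer can accept or overrule. This is a minimal sketch, not the engineer's actual skill: the `Decision` class, the `resolve` function, and the sample decisions are hypothetical, the diagram and example fields are left out, and falling back to the recommendation when there is no pick is an assumption.

```python
from dataclasses import dataclass


@dataclass(frozen=True)
class Decision:
    # Hypothetical shape for one entry in a design-decisions artifact.
    key: str
    description: str
    options: tuple[str, ...]
    recommendation: str
    evidence: str


def resolve(decisions: list[Decision], picks: dict[str, str]) -> tuple[dict[str, str], list[str]]:
    """Return the final choice per decision and the keys that were overruled."""
    final: dict[str, str] = {}
    overruled: list[str] = []
    for decision in decisions:
        # Assumption: an unanswered decision keeps the recommendation.
        choice = picks.get(decision.key, decision.recommendation)
        if choice not in decision.options:
            raise ValueError(f"{choice!r} is not an option for {decision.key!r}")
        final[decision.key] = choice
        if choice != decision.recommendation:
            overruled.append(decision.key)
    return final, overruled


# Made-up decisions, for illustration only.
decisions = [
    Decision("storage", "Where state lives", ("file", "database"), "database", "concurrent writes"),
    Decision("retries", "How failures retry", ("none", "backoff"), "backoff", "flaky network"),
]
print(resolve(decisions, {"storage": "file"}))
# ({'storage': 'file', 'retries': 'backoff'}, ['storage'])
```

Keeping the overruled keys separate makes it easy to see where the reviewer's judgment differed before the build starts.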

Living artifacts give people a reason to come back

Some artifacts remain useful for as long as the work they support. Each example below stays current through a routine or live data from connectors.

An up-to-date document

When the team discusses where a project or program stands, people point to its tracker. They refer to action items by number and link back to the tracker in every weekly recap. Routines in Claude Tag keep it up to date, and we log each change, so we have a history of how things shift over time.
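
Numbered action items paired with a change log can be sketched in a few lines. The `Tracker` and `Change` classes and their methods are hypothetical and do not describe how Claude Tag works; the sketch assumes each item is just a number and a status, and that a scheduled update which changes nothing should not be logged.

```python
from dataclasses import dataclass, field
from datetime import datetime, timezone
from typing import Optional


@dataclass(frozen=True)
class Change:
    # Hypothetical log entry: when an item moved from one status to another.
    when: datetime
    number: int
    old: Optional[str]  # None means the item was newly added
    new: str


@dataclass
class Tracker:
    items: dict[int, str] = field(default_factory=dict)  # item number -> status
    log: list[Change] = field(default_factory=list)      # append-only history

    def set_status(self, number: int, status: str, when: datetime) -> bool:
        """Update an item and log it; return False if nothing changed."""
        old = self.items.get(number)
        if old == status:
            return False  # assumption: no-op refreshes stay out of the log
        self.items[number] = status
        self.log.append(Change(when, number, old, status))
        return True

    def history(self, number: int) -> list[str]:
        """Statuses one item has had, in the order they were logged."""
        return [change.new for change in self.log if change.number == number]


tracker = Tracker()
for day, status in [(1, "open"), (2, "open"), (3, "done")]:
    tracker.set_status(7, status, datetime(2026, 10, day, tzinfo=timezone.utc))
print(tracker.history(7))  # ['open', 'done']
```

Stable item numbers are what let older recaps keep pointing at the right entry as statuses change.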

A standing dashboard

When we launch a product, our Data Science team creates a dashboard artifact with Claude Data. The dashboard pulls live data through connectors, so we can track KPIs and trend lines. It becomes the team's reference for what we know about the product, and we keep coming back to it. When we want to track another metric, we ask Claude to add it.

A screenshot of a standing dashboard artifact
A standing dashboard artifact pulls live data through connectors.

A personal review queue

One of our engineers who reviews a lot of critical changes keeps an artifact that lists every change waiting for their review. The artifact shows each change's before-and-after states, including small videos of the UX flows. Claude keeps it current with scheduled tasks (formerly routines, in research preview).

A screenshot of a personal review artifact
A personal review queue with each change's before-and-after states.

Keeping a living artifact current

Most of the options for keeping an artifact current work in both Claude Code and the Claude app on web and desktop, on paid plans.

Before you discard an ephemeral artifact, save the prompt or layout

In several of the examples above, the artifacts had a limited shelf life, but we kept parts of them to reuse.

The engineer who had Claude put every design decision on one artifact (see "Midputs") kept the format as a skill they can rerun. Similarly, a user researcher built an artifact to explore free-text survey answers. It started as a snapshot, but the topic list and filters were worth keeping, so the next day both moved into the team's permanent research tool.

A screenshot of a survey explorer artifact
An artifact for exploring free-text survey answers by topic.

Before you let an ephemeral artifact go, check whether the prompt or the layout is worth keeping.

Getting started

To make an artifact, ask Claude for one and describe what you want to see. Once you get the first version, you can ask for changes in plain language.

If you've never made one, start here:

Make an artifact that shows [what you want to see].

Living artifacts also need upkeep. You can set that up in two ways: have a routine refresh the artifact on a schedule, or pull in live data through connectors.

Asking for a living artifact looks like this:

Make an artifact my team can use daily. Pull live data from [connector], and show when the data was last refreshed.
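
The "last refreshed" part of that prompt lets readers judge whether to trust what they see. As a rough sketch of the logic such a label might follow, the hypothetical `refresh_label` function formats the refresh time and flags old data. The 24-hour `max_age` default and the "(stale)" flag are assumptions, chosen to suit an artifact that is used daily.

```python
from datetime import datetime, timedelta, timezone


def refresh_label(
    last_refreshed: datetime,
    now: datetime,
    max_age: timedelta = timedelta(hours=24),  # assumption: daily use
) -> str:
    """Hypothetical helper; both datetimes should be timezone-aware."""
    # Show UTC so teammates in different time zones read the same stamp.
    stamp = last_refreshed.astimezone(timezone.utc).strftime("%Y-%m-%d %H:%M UTC")
    label = f"Last refreshed {stamp}"
    if now - last_refreshed > max_age:
        label += " (stale)"  # data is older than the allowed age
    return label


last = datetime(2026, 12, 15, 8, 0, tzinfo=timezone.utc)
now = datetime(2026, 12, 16, 9, 30, tzinfo=timezone.utc)
print(refresh_label(last, now))
# Last refreshed 2026-12-15 08:00 UTC (stale)
```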

If your team makes artifacts, tell us which ones you kept or threw away, and what we can do to make artifacts better for you and your team.

With thanks to Erik Olesund, Jane Leibrock, Celeste Ridlen, JB Lau, Euan Lau, and Lily Zhao for letting me describe their work, and to Aleksandra Todorova, Addy Osmani, and Lydia Hallie for their reviews.

All images in this blog are illustrative only and do not contain real data or information.
