How the product designer who built Claude Design uses it to explore ideas before building them

Nate Parrott, a product designer at Anthropic, shares how he uses Claude Design (in beta) to explore, iterate on, and share visual ideas early, from product prototypes to slide decks and animations.

  • Product: Claude Design
  • Date: July 24, 2026
  • Reading time: 11 min

In the fall of 2025, I was the only product designer on Claude Code for VS Code, working with two engineers to reimagine everything Claude Code does as a friendly interface outside the terminal. We shipped the beta at the end of September, Opus 4.5 arrived in November, and the Claude Code team started moving fast and aggressively. The engineers were shipping far more than before, while I was still delivering at the pace I always had. I needed to find a way to catch up.

Claude Code runs in the terminal, where everything is text-based, and my first attempt treated it that way: I copied output into Claude, added screenshots, and asked, "Here's a feature we want to add. Why don't you design it?" The results weren't good. For a month or so, as a side project, I kept looking for ways to improve Claude’s design output.

Giving Claude an HTML playground

Eventually I stumbled onto the answer: Claude is really good with HTML. We think of HTML as the format for websites, but it's also a rich, interactive visual medium: anything you can make in a slide deck, a video file, or a PDF, you can make in a web page. So I prompted Claude to make HTML, and gave it a split-view interface where you could chat on the left and see the output on the right.
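
The split view itself needs very little code. Here is a minimal sketch of one way to lay it out, not the internal prototype's implementation: the names escapeHtml and renderSplitView, the one-third/two-thirds grid, and the use of a sandboxed iframe for the preview are all assumptions made for illustration.

```typescript
// Hypothetical sketch: chat on the left, generated HTML on the right.

/** Escapes text for use in element content or a double-quoted attribute. */
function escapeHtml(text: string): string {
  return text
    .replace(/&/g, "&amp;") // must run first so later entities are not re-escaped
    .replace(/</g, "&lt;")
    .replace(/>/g, "&gt;")
    .replace(/"/g, "&quot;");
}

/** Builds a page with the chat transcript beside a preview of the model's HTML. */
function renderSplitView(messages: string[], generatedHtml: string): string {
  const chat = messages.map((m) => `<p>${escapeHtml(m)}</p>`).join("");
  return [
    "<!doctype html>",
    '<body style="margin:0;display:grid;grid-template-columns:1fr 2fr;height:100vh">',
    `<section style="overflow:auto;padding:16px">${chat}</section>`,
    // Assumption: the preview lives in an iframe. srcdoc holds the markup inline,
    // and sandbox="allow-scripts" lets it run scripts without the host's origin.
    `<iframe title="Preview" sandbox="allow-scripts" style="border:0;width:100%;height:100%" srcdoc="${escapeHtml(generatedHtml)}"></iframe>`,
    "</body>",
  ].join("\n");
}

const page = renderSplitView(["Make a title slide"], "<h1>Hello</h1>");
```

The iframe keeps the generated styles and scripts from leaking into the chat pane, so a broken draft only breaks the preview.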

That was useful, but product design depends on knowing the product and brand you work on. So as a next step, I spent a while distilling the essence of Anthropic's brand (the fonts, colors, assets, and principles our products use) into prompts. That way, whatever I type into the tool, the output follows the Anthropic brand guide.
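
One plausible shape for this is to keep the brand as structured data and prepend it to every request. The sketch below assumes that approach; BrandSpec, buildPrompt, the instruction wording, and every font, color, and file name in it are hypothetical placeholders, not Anthropic's actual brand values or prompts.

```typescript
// Hypothetical structure for the four things being distilled.
interface BrandSpec {
  fonts: Record<string, string>; // role -> font family
  colors: Record<string, string>; // role -> hex value
  assets: string[];
  principles: string[];
}

/** Prepends the brand rules to a request so every prompt carries them. */
function buildPrompt(brand: BrandSpec, request: string): string {
  const pairs = (roles: Record<string, string>) =>
    Object.entries(roles).map(([role, value]) => `- ${role}: ${value}`);
  const bullets = (items: string[]) => items.map((item) => `- ${item}`);

  return [
    "Respond with a single self-contained HTML file.",
    "Use only these fonts:",
    ...pairs(brand.fonts),
    "Use only these colors:",
    ...pairs(brand.colors),
    "Available assets:",
    ...bullets(brand.assets),
    "Design principles:",
    ...bullets(brand.principles),
    `Request: ${request}`,
  ].join("\n");
}

// Placeholder values for illustration only.
const exampleBrand: BrandSpec = {
  fonts: { heading: "Georgia", body: "Helvetica" },
  colors: { text: "#1a1a1a", accent: "#d9480f" },
  assets: ["logo.svg"],
  principles: ["One primary action per screen"],
};

const fullPrompt = buildPrompt(exampleBrand, "A settings page for notifications");
```

Keeping the rules in one place means the person prompting only has to describe the idea, and a brand change is a single edit.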

I put all that into a small internal prototype and shared it with the team. Product designers picked it up immediately for interactive prototypes. Making a click-through prototype in traditional design tools means mocking up every state of every screen and wiring them together by hand. Here, you hand Claude your assets and say: make it work. Every artifact it delivers has a link you can share the way you'd share a doc.
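
The saving comes from how states multiply. As a rough illustration, assume a made-up inbox screen with three loading states, a dismissible banner, and a light or dark theme: that is 3 × 2 × 2 = 12 frames to mock up and wire by hand. In code it can be one render function and one update function. Every name here (InboxState, renderInbox, update, the actions) is hypothetical.

```typescript
// Hypothetical prototype screen with three independent pieces of state.
type LoadState = "empty" | "loading" | "loaded";
type Action = "refresh" | "finishLoading" | "dismissBanner" | "toggleTheme";

interface InboxState {
  load: LoadState;
  banner: boolean;
  dark: boolean;
}

/** Draws any combination of state, replacing one mockup per combination. */
function renderInbox(state: InboxState): string {
  const content: Record<LoadState, string> = {
    empty: "<p>No messages</p>",
    loading: "<p>Loading...</p>",
    loaded: "<ul><li>Welcome!</li></ul>",
  };
  const banner = state.banner ? "<aside>New feature</aside>" : "";
  const theme = state.dark ? "dark" : "light";
  return `<main class="${theme}">${banner}${content[state.load]}</main>`;
}

/** Returns the next state, replacing hand-wired links between frames. */
function update(state: InboxState, action: Action): InboxState {
  switch (action) {
    case "refresh":
      return { ...state, load: "loading" };
    case "finishLoading":
      return { ...state, load: "loaded" };
    case "dismissBanner":
      return { ...state, banner: false };
    case "toggleTheme":
      return { ...state, dark: !state.dark };
  }
}

// Render every combination to count the distinct frames the code covers.
const uniqueFrames = new Set<string>();
const loadStates: LoadState[] = ["empty", "loading", "loaded"];
for (const load of loadStates) {
  for (const banner of [true, false]) {
    for (const dark of [true, false]) {
      uniqueFrames.add(renderInbox({ load, banner, dark }));
    }
  }
}
```

Adding one more on/off toggle would double the hand-drawn frames to 24, but here it adds one field, one case, and a line of rendering.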

How Claude Design became a medium for visual work

I first realized how compelling Claude Design was at an idea pitch session during an Anthropic Labs team offsite: every person there threw together slides using it, often in the middle of the meeting before their turn to present. That session convinced the Labs team to staff it, and Claude Design went from a side project to a real project.

We stopped describing it as a tool for product mockups. Claude Design became a tool for producing any kind of visual communication: slide decks, landing pages, one-pagers you print as a PDF, emails, animations, visuals to share on social media. Decks became one of the most common things people made with Claude Design, so they now have their own starting point, Claude Slides, which you can ask for in any conversation with Claude or start from the Artifacts tab. I think of it as one click above product design: you collaborate with Claude on visuals whose main job is communication and ideation.

As models get better at vision, the range and quality of work Claude Design can do grow with them. Our latest Opus-class model, Claude Opus 5, is better than previous Opus models at reading charts, diagrams, and screenshots, which makes it a strong match for Claude Design when you're creating presentation-worthy decks and memos.

What Claude Design is not meant to do

Claude Design doesn't have an image model and isn't built for image generation, so it's a poor fit for logo design, though that hasn't stopped people from trying. The better approach is to bring in the logo and assets you already have. The rest of the product works the same way: Claude creates options and starting points so you don't have to stare at a blank canvas, and you choose what's good, whether that's a single version or a combination of several.

And if you're shipping production software, stick with Claude Code. Claude Code is for coding; Claude Design is for the other parts of the design work: early ideation, collaboration, or getting buy-in on a direction before anyone commits to building it. Claude Design now works inside Claude Code, so you can ask for a design from the session you already have open, on desktop or in the terminal, or use /design to create, edit, and sync design projects. When a design is ready to become software, hand it to Claude Code, which continues from your existing work instead of starting over from a screenshot. As models get better at building production software, the work that matters most moves earlier in the process: having good ideas, getting everyone aligned, and collecting feedback while an idea is still early.

How I use Claude Design in my daily work

I use Claude Design every day for what you’d call bread-and-butter design work: wireframing early ideas, or generating 15 versions of a flow to collect feedback from colleagues. Some recent examples from my own work:

  • The Claude Design intro animation. The animation that plays when you sign up for Claude Design was made in the tool itself, but not directly: I'm not an animator, so I first had Claude Design build me a bespoke video editor, then used that editor to make the animation.
  • A subway-times app with adjustable animation controls for dialing in the physics of the motion.
  • Instagram-style color controls. I asked Claude to let me tweak an app's color scheme with sliders and presets rather than describing colors in words.
  • A redesign of Claude Design itself. Two teammates, Helen and Andrew, and I have been riffing on a new design for the editor, inside the tool. We won't ship it as-is, but it's how we explore what the product could become.
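
Adjustable controls like the ones in the subway-times app work because the feel of a motion can come down to a couple of numbers. As a sketch, assume the motion is a damped spring with unit mass, stepped once per frame with semi-implicit Euler integration. That model, the names SpringParams and simulateSpring, and the sample values are assumptions, not how that app was built.

```typescript
// Assumption: two sliders map directly onto these two parameters.
interface SpringParams {
  stiffness: number; // pull toward the target
  damping: number; // resistance proportional to velocity
}

/** Returns the position at each frame of a spring moving from 0 toward 1. */
function simulateSpring(params: SpringParams, steps = 120, dt = 1 / 60): number[] {
  const target = 1;
  let position = 0;
  let velocity = 0;
  const positions: number[] = [];

  for (let i = 0; i < steps; i++) {
    // Unit mass, so force equals acceleration.
    const acceleration =
      -params.stiffness * (position - target) - params.damping * velocity;
    // Semi-implicit Euler: update velocity first, then move with the new velocity.
    velocity += acceleration * dt;
    position += velocity * dt;
    positions.push(position);
  }
  return positions;
}

// Hypothetical presets: same stiffness, different damping.
const bouncy = simulateSpring({ stiffness: 170, damping: 10 });
const calm = simulateSpring({ stiffness: 170, damping: 30 });
```

For a unit-mass spring, damping below about twice the square root of the stiffness (roughly 26 here) overshoots and bounces, while damping above it settles without overshooting. That difference is hard to describe in a prompt and easy to feel on a slider.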

Best practices for using Claude Design

  1. Do the thinking before you prompt. The most efficient way to get output that matches your vision is to tell Claude what you need up front. I spend a lot of time writing prompts before I design. Sometimes I dictate them in Claude Design with the voice button. Other times I type them in the Notes app on my phone from the couch, or record a voice note on a walk and paste the transcript later. Whichever method you prefer, figure out what you want while you're away from the computer, so Claude can execute your exact vision when you sit down.
  2. Tell Claude what it should look like. Left undirected, Claude picks one of its favorite aesthetics. You'd probably recognize them. Head that off by specifying fonts and colors, or providing a moodboard of images for inspiration, or asking Claude to brainstorm font-and-color pairings and going back and forth until a pairing feels right.
  3. Turn recurring work into a design system. Bring in your brand files and assets (logos, slide decks, screenshots, typography specs, anything else you reuse) as raw uploads, design files, or a GitHub repo, and Claude will analyze them and generate a design system. You can keep more than one. From then on, Claude builds with your components, checks its output against the system, and corrects it before you see it, so each artifact starts from your choices rather than a blank slate. For larger teams, an admin can approve one standard system and lock down edits.
  4. Ask for ten options, then remix. Most of them won't be good, and that's fine; one or two will be. Then say, "I like option B and a little of option D. Give me five riffs that smoosh those together."
  5. Sketch what you can't describe. If you have a layout in your head and no words for it, draw it on paper and upload a photo.
  6. Point and talk. Instead of writing a paragraph identifying which element you mean, click on it and speak. With dictation enabled on your device, select “comment” and click into the comment box; your words will appear there as if you were typing.
  7. Wireframe first when fidelity doesn't matter. Asking for wireframes is much faster, and it keeps Claude focused on the higher-level structure of a design instead of the visuals. This is a great way to try many different ideas quickly.
  8. Make the last mile manual. Use the direct editing tools (rearrange, delete, edit text, resize, change colors) for final touches instead of prompting for them. Direct edits use no tokens, and small calls like sizing and alignment are better eyeballed anyway.
  9. Give Claude your real context. If you're designing a feature for an existing app or website, connect GitHub or work from your local codebase in Claude Code. Claude will fetch your components and screens and use them as a starting point, and with a few tries it can recreate your current designs with pretty high fidelity. If you ask for a design in the middle of a conversation, Claude builds from the files and analysis already in it and references your memory, projects, and skills. Connectors and web search work too, whenever the design depends on outside information.
  10. Keep working alongside Claude. You don’t have to wait for Claude to deliver a finished result before prompting new changes or tasks. You can queue up multiple messages at once, or keep talking while Claude is still working on the previous turn.
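
The check-and-correct step in tip 3 is easier to picture with a toy version. This sketch only illustrates the idea and is not how Claude Design performs its check: it assumes the system is just a color palette, finds six-digit hex colors that aren't in it, and snaps each to the nearest allowed color by RGB distance. The palette values and all function names are hypothetical.

```typescript
// Hypothetical design-system palette (lowercase six-digit hex values).
const palette = ["#1a1a1a", "#ffffff", "#d9480f"];

/** Splits "#rrggbb" into its red, green, and blue channels. */
function toRgb(hex: string): [number, number, number] {
  const n = parseInt(hex.slice(1), 16);
  return [(n >> 16) & 255, (n >> 8) & 255, n & 255];
}

/** Squared Euclidean distance between two colors in RGB space. */
function distance(a: string, b: string): number {
  const [r1, g1, b1] = toRgb(a);
  const [r2, g2, b2] = toRgb(b);
  return (r1 - r2) ** 2 + (g1 - g2) ** 2 + (b1 - b2) ** 2;
}

/** Replaces off-palette colors and reports which ones were changed. */
function snapToPalette(html: string): { fixed: string; changed: string[] } {
  const changed: string[] = [];
  const fixed = html.replace(/#[0-9a-fA-F]{6}\b/g, (match) => {
    const hex = match.toLowerCase();
    if (palette.includes(hex)) return match; // already compliant
    changed.push(match);
    return palette.reduce((best, candidate) =>
      distance(hex, candidate) < distance(hex, best) ? candidate : best,
    );
  });
  return { fixed, changed };
}

const draft = '<h1 style="color:#e0500f;background:#FFFFFF">Launch plan</h1>';
const checked = snapToPalette(draft);
```

A real check would need to cover far more (fonts, spacing, components, other color formats) and parse the styles instead of pattern-matching, since this regex would also match a link fragment that happens to look like a hex color.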

Make it alive

There's a Bret Victor talk every designer should watch at some point, called Stop Drawing Dead Fish. From the blurb: "Everything we draw should be alive by default."

I'd encourage designers, in Claude Design or any other tool, to think about how to make their creations alive. My favorite Claude Design creations are the ones that don't fit into existing boxes: docs with interactive simulations, slide decks that talk to you, diagrams that are also videos, designs that are also their own editors. Code, specifically HTML, is an amazing medium for creativity, and it's finally somewhat easy for designers to create with.

Claude Design took its current shape because people at Anthropic kept finding uses I hadn't planned for. It now works inside any conversation with Claude, including Claude Code and the Artifacts tab, and is available in beta on Claude Pro, Max, Ultra, Team, and Enterprise plans. If you already work at claude.ai/design, nothing changes for you. Try it and take it somewhere we haven't thought of yet.

This article was written by Nate Parrott, a product designer at Anthropic, and expresses his opinions, usage patterns, and advice on Claude Design.
