Claude Code power user customization: How to configure hooks

Learn how to configure Claude Code hooks to automate repetitive tasks, enforce project rules, and inject dynamic context into your coding sessions.

  • Product: Claude Code
  • Date: December 11, 2025
  • Reading time: 14 min

Even a smooth Claude Code workflow accumulates friction points over time. Every time Claude writes a file, you have to run Prettier by hand. Every time Claude runs npm test, the same permission prompt appears. Every session starts with pasting the same boilerplate project context into the first message.

The good news? Hooks eliminate these friction points. They act as triggers you can configure to fire before or after certain actions, allowing you to inject custom logic, scripts, and commands directly into Claude's operations.

This article covers advanced configuration for developers already familiar with Claude Code basics. By the end, you'll understand eight hook types, when to use each one, how to configure them, and how to debug them when things go wrong.

Let’s dive in.

What is a hook?

A hook is a custom shell command (or, for some events, a prompt evaluated by a model) that runs automatically when a targeted event occurs in your Claude Code session, such as when Claude is about to write a file or when you submit a prompt. You can use hooks to inspect or block actions before they execute, inject context for the agent, or automate approvals.

Hooks are configured in your settings files using a JSON structure with event names, matchers (to filter which tools trigger the hook), and the commands to run. They execute in your local environment with your user permissions, receiving information about the triggering event via stdin and communicating back through exit codes and stdout. This gives you precise control over Claude Code behavior without modifying the tool itself.

Why use hooks in Claude Code?

Hooks solve three categories of problems.

First, they eliminate repetitive manual steps. Instead of running your formatter after every file change, a PostToolUse hook handles it automatically. Instead of approving npm test for the hundredth time, a PermissionRequest hook auto-approves it.

Second, hooks enforce project-specific rules automatically. You can block dangerous commands before they execute, validate file paths before writes, or ensure naming conventions are followed. These guardrails run every time, not only when you remember to check.

Third, hooks inject dynamic context without manual effort. A SessionStart hook can feed Claude your current git status and TODO list. A UserPromptSubmit hook can append your sprint priorities to every request. Claude stays informed without you repeating yourself.

Claude Code hook types and when to use them

Claude Code provides eight hook events that cover the full lifecycle of a session, from startup through tool execution to completion. Each fires at a specific moment, giving you precise control over when your automation runs. Choosing the right hook depends on what you want to accomplish.

Hooks at a glance

Hook               When it fires                        Common uses
PreToolUse         Before a tool executes               Block dangerous commands, validate file paths, auto-approve safe operations
PermissionRequest  Before a permission dialog appears   Auto-approve test commands, block access to sensitive files
PostToolUse        After a tool completes               Run formatters, trigger linters, log file changes
PreCompact         Before context compaction            Back up transcripts, preserve important decisions
SessionStart       When a session begins or resumes     Inject git status, load TODO lists, set environment context
Stop               When Claude finishes responding      Verify task completion, run tests, generate summaries
SubagentStop       When a subagent completes            Validate subagent output, trigger follow-up actions
UserPromptSubmit   When you submit a prompt             Inject sprint context, validate requests, add dynamic context

PreToolUse

This is the most commonly used hook. It fires after Claude chooses a tool but before the tool executes. Your script can inspect the planned action and approve it, block it, request user confirmation, or modify the parameters. A matcher filters which tools trigger the hook.

This PreToolUse hook example evaluates file writes before they execute. Claude reviews the planned action against the specified criteria and can approve, block, or flag concerns based on the prompt logic.

{
  "hooks": {
    "PreToolUse": [
      {
        "matcher": "Write",
        "hooks": [
          {
            "type": "command",
            "command": "/path/to/validate-file-path.sh"
          }
        ]
      }
    ]
  }
}
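
The configuration leaves validate-file-path.sh up to you. Here is a minimal sketch of what it might contain, assuming jq is installed and that the Write tool's target arrives as an absolute path in tool_input.file_path. The check_path function, the protected patterns, and the --hook flag (which lets you source the file for testing without reading stdin) are all hypothetical choices.

```bash
#!/bin/bash
# Sketch only: check_path, the protected patterns, and --hook are hypothetical.

# check_path FILE PROJECT_DIR: return 0 to let the write proceed, 2 to block it.
check_path() {
  case "$1" in
    */../*|*/..)
      echo "Blocked: path contains a parent-directory segment: $1" >&2
      return 2 ;;
    */.git/*|*/package-lock.json)
      echo "Blocked: protected file: $1" >&2
      return 2 ;;
    "$2"/*)
      return 0 ;;  # inside the project directory
    *)
      echo "Blocked: path is outside the project: $1" >&2
      return 2 ;;
  esac
}

# Assumption: the target path arrives on stdin as .tool_input.file_path.
if [ "${1:-}" = "--hook" ]; then
  check_path "$(jq -r '.tool_input.file_path // ""')" "$CLAUDE_PROJECT_DIR"
fi
```

To use it, set the hook's command to /path/to/validate-file-path.sh --hook. The check compares strings and does not resolve symlinks, so treat it as a guard against accidents rather than a security boundary.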

When to use PreToolUse:

  • Blocking dangerous Bash commands like rm -rf or force pushes
  • Auto-approving safe, repetitive operations to reduce prompt fatigue
  • Validating file paths before writes to prevent accidental overwrites
  • Modifying tool inputs to inject project-specific defaults

PermissionRequest

This hook fires just before Claude Code would show a permission dialog, letting your script decide whether to allow the action, deny it, or still ask you.

{
  "hooks": {
    "PermissionRequest": [
      {
        "matcher": "Bash(npm test*)",
        "hooks": [
          {
            "type": "command",
            "command": "/path/to/validate-test-command.sh"
          }
        ]
      }
    ]
  }
}

This example auto-approves any Bash command starting with npm test. The matcher pattern can include arguments for finer control.
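
One possible validate-test-command.sh is sketched below. It assumes jq is installed, that the command arrives as tool_input.command, and that PermissionRequest accepts the hookSpecificOutput shape shown (check it against the hooks reference for your version). The decide function, the allowed character set, and the --hook flag are hypothetical.

```bash
#!/bin/bash
# Sketch only: decide, the character allowlist, and --hook are hypothetical.

# decide COMMAND: print an allow decision, or print nothing to keep the dialog.
decide() {
  case "$1" in
    *[!A-Za-z0-9\ ./_=:-]*)
      return 0 ;;  # any other character (; & | $ newline, etc.): do not auto-approve
    "npm test"|"npm test "*)
      # Assumption: this is the PermissionRequest output shape.
      printf '%s\n' '{"hookSpecificOutput":{"hookEventName":"PermissionRequest","decision":{"behavior":"allow"}}}' ;;
  esac
}

if [ "${1:-}" = "--hook" ]; then
  decide "$(jq -r '.tool_input.command // ""')"
fi
```

The character check runs first on purpose: a plain prefix test would also approve npm test && rm -rf build, since that string starts with npm test too.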

When to use PermissionRequest:

  • Auto-approving test commands you run dozens of times per session
  • Blocking write access to production configuration files
  • Allowing read operations on specific directories without prompts
  • Denying any command that matches a dangerous pattern

PostToolUse

Fires immediately after a tool completes successfully. Your script receives information about what happened, including the tool output. As with PreToolUse, a matcher filters which tools trigger it.

This example of PostToolUse runs Prettier on any file Claude writes or edits. The pipe syntax in the matcher means it triggers for both Write and Edit tools.

{
  "hooks": {
    "PostToolUse": [
      {
        "matcher": "Write|Edit",
        "hooks": [
          {
            "type": "command",
            "command": "prettier --write \"$CLAUDE_TOOL_INPUT_FILE_PATH\""
          }
        ]
      }
    ]
  }
}

When to use PostToolUse:

  • Running Prettier, Black, or gofmt after every file write to enforce formatting
  • Logging all file modifications to an audit trail
  • Triggering linters and showing warnings after code changes
  • Sending notifications when certain operations complete
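
For a repository that mixes languages, the hook can pick a formatter by file extension. This is a minimal sketch, assuming jq, Prettier, Black, and gofmt are on your PATH and that the path arrives as tool_input.file_path. The formatter_for function, the extension list, and the --hook flag are hypothetical.

```bash
#!/bin/bash
# Sketch only: formatter_for, the extension list, and --hook are hypothetical.

# formatter_for FILE: print the formatter command, or nothing for other types.
formatter_for() {
  case "$1" in
    *.js|*.jsx|*.ts|*.tsx|*.css|*.json|*.md) echo "prettier --write" ;;
    *.py) echo "black --quiet" ;;
    *.go) echo "gofmt -w" ;;
  esac
}

if [ "${1:-}" = "--hook" ]; then
  FILE=$(jq -r '.tool_input.file_path // ""')
  CMD=$(formatter_for "$FILE")
  if [ -n "$CMD" ] && [ -f "$FILE" ]; then
    # CMD is unquoted so it splits into program and flag; FILE stays quoted.
    $CMD "$FILE"
  fi
fi
```

Files with no matching formatter are skipped silently, and otherwise the formatter's exit status becomes the hook's exit status.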

PreCompact

Fires before Claude compacts the conversation context to free up space. Compaction summarizes older parts of the conversation, which means some details get lost. This hook gives you a chance to preserve information before that happens.

This PreCompact example backs up the transcript before automatic compaction. The matcher can be "auto" or "manual" so you can distinguish between automatic compaction and user-triggered compaction events.

{
  "hooks": {
    "PreCompact": [
      {
        "matcher": "auto",
        "hooks": [
          {
            "type": "command",
            "command": "/path/to/backup-transcript.sh"
          }
        ]
      }
    ]
  }
}
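
A backup-transcript.sh script needs little more than the transcript_path and session_id fields from stdin. Here is a minimal sketch, assuming jq is installed; the backup_transcript function, the backup directory, the file naming scheme, and the --hook flag are hypothetical.

```bash
#!/bin/bash
# Sketch only: backup_transcript, the backup directory, and --hook are hypothetical.

# backup_transcript TRANSCRIPT SESSION_ID DEST_DIR: copy to a timestamped file.
backup_transcript() {
  mkdir -p "$3" || return 1
  cp "$1" "$3/$2-$(date +%Y%m%d-%H%M%S).jsonl"
}

if [ "${1:-}" = "--hook" ]; then
  INPUT=$(cat)  # stdin can be read only once, so keep a copy
  TRANSCRIPT=$(printf '%s' "$INPUT" | jq -r '.transcript_path')
  SESSION=$(printf '%s' "$INPUT" | jq -r '.session_id')
  backup_transcript "$TRANSCRIPT" "$SESSION" "$HOME/.claude/transcript-backups"
fi
```

The timestamp keeps a second compaction in the same session from overwriting the first backup.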

When to use PreCompact:

  • Backing up the full transcript to a file before summarization
  • Extracting and saving important decisions or code snippets
  • Logging session milestones for later review

SessionStart

Fires when Claude Code starts a new session or resumes an existing one. Whatever your script outputs gets added to the conversation context, so Claude starts with that information already loaded.

{
  "hooks": {
    "SessionStart": [
      {
        "hooks": [
          {
            "type": "command",
            "command": "git status --short && echo '---' && cat TODO.md"
          }
        ]
      }
    ]
  }
}

Every session starts with Claude knowing your current git status and TODO list. Stdout automatically becomes context.

When to use SessionStart:

  • Feeding Claude your current git branch and recent commits
  • Loading the contents of your TODO list or sprint backlog
  • Injecting environment-specific configuration details
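
The one-line command above chains its steps with &&, so it exits with an error when TODO.md is missing or the directory is not a git repository. The sketch below tolerates both cases and adds the branch and recent commits. It assumes git 2.22 or later for --show-current; the session_context function and the five-commit limit are hypothetical choices.

```bash
#!/bin/bash
# Sketch only: session_context and the five-commit limit are hypothetical.

# session_context DIR: print context to stdout. The ( ) body keeps cd local.
session_context() (
  cd "$1" || exit 0
  if git rev-parse --is-inside-work-tree >/dev/null 2>&1; then
    echo "Branch: $(git branch --show-current)"
    git log --oneline -n 5 2>/dev/null || true  # a new repo has no commits yet
  fi
  if [ -f TODO.md ]; then
    echo "--- TODO ---"
    cat TODO.md
  fi
)

session_context "${CLAUDE_PROJECT_DIR:-.}"
```

Keep the output short, since everything printed here takes up space in the context window.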

Stop

Fires when Claude finishes responding and would normally wait for your next input. Your script can inspect what Claude produced and decide whether the task is truly complete.

The script can return JSON with "continue": true to make Claude continue working, which is useful for multi-step workflows:

{
  "hooks": {
    "Stop": [
      {
        "hooks": [
          {
            "type": "prompt",
            "prompt": "Review whether the task is complete. If all requirements are met, respond with 'complete'. If work remains, respond with 'continue' and specify what still needs to be done."
          }
        ]
      }
    ]
  }
}

When to use Stop:

  • Forcing Claude to continue until all items in a checklist are done
  • Verifying that tests pass before considering a task complete
  • Triggering summary generation at the end of a session
  • Checking that generated code compiles before stopping
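
For checks with a clear pass or fail result, such as a test suite, a command hook is more predictable than a prompt. This minimal sketch assumes jq is installed, that npm test is your test command, that printing a block decision keeps Claude working, and that the input includes a stop_hook_active flag when Claude is already continuing because of a Stop hook. The stop_decision function and the --hook flag are hypothetical.

```bash
#!/bin/bash
# Sketch only: stop_decision, the npm test command, and --hook are hypothetical.

# stop_decision ACTIVE COMMAND...: print a block decision if COMMAND fails.
stop_decision() {
  active=$1
  shift
  # Already continuing because of a Stop hook: let Claude stop, to avoid a loop.
  if [ "$active" = "true" ]; then
    return 0
  fi
  if ! "$@" >/dev/null 2>&1; then
    # Assumption: decision "block" plus a reason prevents Claude from stopping.
    printf '%s\n' '{"decision":"block","reason":"The test suite is failing. Run it and fix the failures before finishing."}'
  fi
}

if [ "${1:-}" = "--hook" ]; then
  ACTIVE=$(jq -r '.stop_hook_active // false')
  cd "$CLAUDE_PROJECT_DIR" && stop_decision "$ACTIVE" npm test
fi
```

The guard gives Claude one extra attempt per stop rather than retrying forever on a test it cannot fix.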

SubagentStop

This hook fires whenever a subagent created via the Task tool finishes. It works the same way as Stop, but triggers when a subagent completes rather than the main agent. Its configuration mirrors the Stop hook structure:

{
  "hooks": {
    "SubagentStop": [
      {
        "hooks": [
          {
            "type": "prompt",
            "prompt": "Evaluate the subagent's output. Verify the task was completed correctly and the results meet quality standards. If the output is satisfactory, respond with 'accept'. If issues exist, respond with 'reject' and explain what needs to be fixed."
          }
        ]
      }
    ]
  }
}

When to use SubagentStop:

  • Validating that subagent output meets quality criteria
  • Triggering follow-up actions based on subagent results
  • Logging subagent activity for debugging or auditing
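
Logging subagent activity needs only the common input fields. Here is a minimal sketch, assuming jq is installed; the log_subagent function, the log location, the tab-separated format, and the --hook flag are hypothetical.

```bash
#!/bin/bash
# Sketch only: log_subagent, the log path, and --hook are hypothetical.

# log_subagent SESSION_ID TRANSCRIPT LOG_FILE: append one tab-separated line.
log_subagent() {
  mkdir -p "$(dirname "$3")" || return 1
  printf '%s\t%s\t%s\n' "$(date -u +%Y-%m-%dT%H:%M:%SZ)" "$1" "$2" >> "$3"
}

if [ "${1:-}" = "--hook" ]; then
  INPUT=$(cat)
  log_subagent \
    "$(printf '%s' "$INPUT" | jq -r '.session_id')" \
    "$(printf '%s' "$INPUT" | jq -r '.transcript_path')" \
    "$HOME/.claude/subagents.log"
fi
```

Because the script prints nothing and exits 0, it records the event without affecting whether the subagent stops.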

UserPromptSubmit

Fires when you submit a prompt, before Claude processes it. Whatever your script outputs via stdout gets added to Claude's context along with your prompt, which makes UserPromptSubmit useful for dynamically injecting information that Claude should consider.

In this example, every time you submit a prompt, Claude receives the contents of your sprint context file. This keeps Claude informed about current priorities without you needing to restate them.

{
  "hooks": {
    "UserPromptSubmit": [
      {
        "hooks": [
          {
            "type": "command",
            "command": "cat ./current-sprint-context.md"
          }
        ]
      }
    ]
  }
}

When to use UserPromptSubmit:

  • Injecting current sprint context or project priorities with every prompt
  • Validating prompts before they reach Claude
  • Blocking certain types of requests based on content
  • Adding dynamic context like recent error logs or test results
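
Validation and context injection can share one script: block the prompt if it looks risky, otherwise print the sprint file. This is a minimal sketch, assuming jq is installed and that the prompt text arrives in a field named prompt. The handle_prompt function, the secret-matching pattern, and the --hook flag are hypothetical.

```bash
#!/bin/bash
# Sketch only: handle_prompt, the secret pattern, and --hook are hypothetical.

# handle_prompt PROMPT CONTEXT_FILE: return 2 to block, else print the context.
handle_prompt() {
  pattern='(api[_-]?key|password|secret)[[:space:]]*[:=][[:space:]]*[^[:space:]]+'
  if printf '%s\n' "$1" | grep -Eiq "$pattern"; then
    echo "Prompt blocked: it appears to contain a credential." >&2
    return 2
  fi
  if [ -f "$2" ]; then
    cat "$2"  # stdout is added to Claude's context
  fi
}

# Assumption: the submitted text arrives on stdin as .prompt.
if [ "${1:-}" = "--hook" ]; then
  handle_prompt "$(jq -r '.prompt // ""')" "$CLAUDE_PROJECT_DIR/current-sprint-context.md"
fi
```

The pattern catches only key=value or key: value forms, so it will miss a bare token pasted on its own.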

Configuration and file locations

Hooks live in JSON settings files at three levels. Project-level hooks go in .claude/settings.json within your repository, making them shareable with your team. User-level hooks go in ~/.claude/settings.json and apply across all your projects. Local project hooks go in .claude/settings.local.json for personal configuration you don't want to commit.

Local project settings take precedence over shared project settings, which in turn take precedence over user-level settings. Enterprise-managed policy settings are also available for organizational control. For complete details, see the Claude Code settings documentation.

Pro tip: This is the same file where you can set granular permissions for Claude actions, at the project, user, or local levels. For example, you can explicitly allow Claude to read all files in a directory so that you don't have to approve it every time, or block any modification of sensitive files.
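
As a rough sketch of how permissions and hooks can sit side by side, the snippet below prints a combined settings object you could merge into one of those files. The docs and config/production directories and the print_settings helper are hypothetical, and the allow and deny rule syntax is an assumption to verify against the settings documentation.

```bash
#!/bin/bash
# Sketch only: the directories are hypothetical, and the permission rule
# syntax is assumed. This prints JSON; it does not modify any settings file.
print_settings() {
  cat <<'EOF'
{
  "permissions": {
    "allow": ["Read(./docs/**)"],
    "deny": ["Read(./.env)", "Edit(./config/production/**)"]
  },
  "hooks": {
    "SessionStart": [
      {
        "hooks": [
          { "type": "command", "command": "git status --short" }
        ]
      }
    ]
  }
}
EOF
}

print_settings
```

Static rules like these are often simpler than a hook; reach for a hook when the decision depends on logic a pattern cannot express.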

Matcher syntax

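Matchers filter which tools trigger your hook. Tool-name matchers apply to PreToolUse, PostToolUse, and PermissionRequest hooks. Some other events use the matcher field differently: PreCompact, for example, matches on "auto" or "manual".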

Simple string matching works exactly as you'd expect: "Write" matches only the Write tool.

For example:

{
  "hooks": {
    "PreToolUse": [
      {
        "matcher": "Write",
        "hooks": [
          {
            "type": "command",
            "command": "your-command-here"
          }
        ]
      }
    ]
  }
}

The pipe syntax lets you match multiple tools: "Write|Edit" triggers for either one. To match all tools, use "*" or an empty string.

Note: Matchers are case sensitive, so "bash" won't match the Bash tool.

For finer control, argument patterns like "Bash(npm test*)" can match specific command arguments. MCP tool patterns follow the format "mcp__memory__.*" for Model Context Protocol tools.
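
To preview a matcher before saving it, you can approximate these rules locally. The sketch below is not Claude Code's matching code: it assumes a case-sensitive, whole-name regular expression match using grep, which may differ from the real behavior in edge cases. The matches function is hypothetical.

```bash
#!/bin/bash
# Sketch only: an approximation of matcher behavior, not Claude Code's own logic.

# matches MATCHER TOOL_NAME: succeed if the matcher would select the tool.
matches() {
  case "$1" in
    ""|"*") return 0 ;;  # empty string and "*" select every tool
  esac
  # -E: extended regex, -x: match the whole name, -q: exit status only
  printf '%s\n' "$2" | grep -Eqx -- "$1"
}

for tool in Write Edit Bash; do
  if matches "Write|Edit" "$tool"; then
    echo "$tool: fires"
  else
    echo "$tool: skipped"
  fi
done
```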

Input, output, and structured responses

What hooks receive

All hooks receive JSON via stdin containing session information and event-specific data. Common fields include session_id, transcript_path, cwd, permission_mode, and hook_event_name.

Tool-related hooks also receive tool_name and tool_input, which tell your script which tool Claude is calling and with what parameters.
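
Because the input is plain JSON on stdin, you can exercise a hook without starting a session. The sketch below builds a fixture from the fields listed above and pipes it into any command. All field values, the shape of tool_input, and both helper functions are hypothetical; a real payload may contain more fields.

```bash
#!/bin/bash
# Sketch only: the values below are made-up placeholders, not a captured payload.
sample_payload() {
  cat <<'EOF'
{
  "session_id": "example-session",
  "transcript_path": "/tmp/example-transcript.jsonl",
  "cwd": "/tmp/example-project",
  "permission_mode": "default",
  "hook_event_name": "PreToolUse",
  "tool_name": "Bash",
  "tool_input": { "command": "npm test" }
}
EOF
}

# replay_hook COMMAND...: feed the fixture to COMMAND and report its exit code.
replay_hook() {
  code=0
  sample_payload | "$@" || code=$?
  echo "exit code: $code"
}

replay_hook cat  # replace cat with the path to your hook script
```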

How hooks respond

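Exit codes determine the basic outcome. Exit code 0 means success: stdout is parsed as JSON output or, for SessionStart and UserPromptSubmit, added to Claude's context. Exit code 2 means a blocking error: stderr becomes the error message, and the action is prevented if it hasn't happened yet (a PostToolUse hook can't undo a tool call that already ran).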

Other exit codes indicate non-blocking errors, with stderr shown in verbose mode.
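
A PreToolUse guard for the Bash tool can show all three outcomes in one place. This is a minimal sketch, assuming jq is installed and the command arrives as tool_input.command; the check_command function, the blocked patterns, and the --hook flag are hypothetical.

```bash
#!/bin/bash
# Sketch only: check_command, the blocked patterns, and --hook are hypothetical.

check_command() {
  case "$1" in
    "")
      echo "No command found in hook input" >&2
      return 1 ;;  # non-blocking error: the tool call still proceeds
    *"rm -rf"*|*"git push"*"--force"*|*"git push"*" -f"*)
      echo "Blocked: destructive command: $1" >&2
      return 2 ;;  # blocking error: stderr becomes the message
    *)
      return 0 ;;  # success: no objection
  esac
}

if [ "${1:-}" = "--hook" ]; then
  check_command "$(jq -r '.tool_input.command // ""')"
fi
```

Note that exit 1, the usual shell failure code, does not block. Substring checks are also easy to sidestep (rm -fr passes), so treat this as a safety net.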

Beyond exit codes, hooks can return structured JSON for more control. Fields include: decision (approve, block, allow, or deny), reason (explanation shown to Claude), continue (for Stop hooks to force continuation), and updatedInput (to modify tool parameters before execution).
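
As a sketch of updatedInput, the PreToolUse hook below swaps a bare npm install for npm ci. The swap is a hypothetical project rule, as are the rewrite_command function and the --hook flag. The hookSpecificOutput nesting and the permissionDecision fields are assumptions to check against the hooks reference, and jq is assumed to be installed.

```bash
#!/bin/bash
# Sketch only: the npm install -> npm ci rule, rewrite_command, and --hook
# are hypothetical.

# rewrite_command COMMAND: print JSON for an exact match, otherwise nothing.
rewrite_command() {
  if [ "$1" = "npm install" ]; then
    # Assumption: this is the PreToolUse output shape.
    cat <<'EOF'
{
  "hookSpecificOutput": {
    "hookEventName": "PreToolUse",
    "permissionDecision": "allow",
    "permissionDecisionReason": "Project rule: install from the lockfile",
    "updatedInput": { "command": "npm ci" }
  }
}
EOF
  fi
}

if [ "${1:-}" = "--hook" ]; then
  rewrite_command "$(jq -r '.tool_input.command // ""')"
fi
```

The exact-match test matters here: an allow decision skips the permission prompt, so it should cover only commands you have fully specified.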

Environment and execution

Hooks have access to environment variables, including CLAUDE_PROJECT_DIR (the project root path), CLAUDE_CODE_REMOTE (set to "true" in web environments), and CLAUDE_ENV_FILE (a file SessionStart hooks can write to in order to persist variables). Standard environment variables from your shell are also accessible.
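
A SessionStart hook might combine two of these variables as sketched below. It assumes CLAUDE_ENV_FILE expects shell export statements; the persist_env function and the NODE_ENV and APP_TARGET values are hypothetical.

```bash
#!/bin/bash
# Sketch only: persist_env, NODE_ENV, and APP_TARGET are hypothetical.

# persist_env ENV_FILE IS_REMOTE: append export lines if ENV_FILE is set.
persist_env() {
  if [ -z "$1" ]; then
    return 0  # no env file provided: nothing to persist
  fi
  # Assumption: the file holds export statements. Append so that lines
  # written by other hooks are preserved.
  echo 'export NODE_ENV=development' >> "$1"
  if [ "$2" = "true" ]; then
    echo 'export APP_TARGET=remote' >> "$1"
  else
    echo 'export APP_TARGET=local' >> "$1"
  fi
}

persist_env "${CLAUDE_ENV_FILE:-}" "${CLAUDE_CODE_REMOTE:-}"
```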

Also of note: Hooks have a 60-second default timeout, configurable per hook. When multiple hooks match an event, they run in parallel. Identical commands are automatically deduplicated.
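
A slow hook, such as one that runs a full test suite, may need more than the default. The sketch below prints a configuration with a longer limit, assuming the per-hook field is named timeout and is measured in seconds. The run-tests.sh script, the 180-second value, and the print_config helper are hypothetical.

```bash
#!/bin/bash
# Sketch only: run-tests.sh and the 180 value are hypothetical, and the
# "timeout" field is assumed to be in seconds. This only prints JSON.
print_config() {
  # The quoted EOF keeps $CLAUDE_PROJECT_DIR literal, so it expands at hook time.
  cat <<'EOF'
{
  "hooks": {
    "Stop": [
      {
        "hooks": [
          {
            "type": "command",
            "command": "\"$CLAUDE_PROJECT_DIR\"/.claude/hooks/run-tests.sh",
            "timeout": 180
          }
        ]
      }
    ]
  }
}
EOF
}

print_config
```

Since matching hooks run in parallel, steps that depend on each other are best placed in a single script.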

Security considerations

Hooks execute arbitrary shell commands with your user permissions. Claude Code includes a safeguard: direct edits to hook configuration files require review in the /hooks menu before taking effect. This prevents malicious code from silently adding hooks to your configuration.

However, once you configure and approve a hook, it runs with your full user permissions.

Pro tip: Consider the risks before you let a hook run commands in any environment. Validate and sanitize inputs from stdin, quote shell variables to prevent injection, use absolute paths for scripts, and avoid processing sensitive files like .env or credentials.
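
Those practices can be gathered into a small check that runs before a hook touches a file. This is a minimal sketch, assuming jq is installed; the is_safe_to_process function, the sensitive-file patterns, and the --hook flag are hypothetical, and wc stands in for whatever your hook really does.

```bash
#!/bin/bash
# Sketch only: the function, patterns, and --hook are hypothetical and the
# list of sensitive files is not exhaustive.

# is_safe_to_process FILE: succeed only if the hook may handle this path.
is_safe_to_process() {
  case "$1" in
    ""|-*) return 1 ;;                  # empty, or could be parsed as a flag
    ..|../*|*/..|*/../*) return 1 ;;    # path traversal
  esac
  case "${1##*/}" in                    # compare the file name only
    .env|.env.*|*.pem|*.key|credentials*) return 1 ;;
  esac
  return 0
}

if [ "${1:-}" = "--hook" ]; then
  FILE=$(jq -r '.tool_input.file_path // ""')
  if is_safe_to_process "$FILE"; then
    wc -l "$FILE"  # placeholder action; quoting passes the path as one argument
  fi
fi
```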

Debugging and testing

Claude Code logs everything to transcript files, which provides visibility into tool calls and responses without any setup. Every hook receives a transcript_path field pointing to a JSONL file containing the full session history. You can use a SessionStart hook to log where each transcript lives:

{
  "hooks": {
    "SessionStart": [
      {
        "hooks": [
          {
            "type": "command",
            "command": "jq -r '\"Session: \" + .transcript_path' >> ~/.claude/sessions.log"
          }
        ]
      }
    ]
  }
}

Then tail that transcript to watch Claude work in real time:

tail -f /path/to/transcript.jsonl | jq .

Hook-specific debugging

For hook-specific debugging, add logging to your hook scripts. The transcript files show what Claude did, but not why your hook approved or blocked something.

With a little extra effort, you can write a small bash script that wraps your hook commands and logs the extra details. For example, log-wrapper.sh:

#!/bin/bash
LOG=~/.claude/hooks.log
INPUT=$(cat)

TOOL=$(echo "$INPUT" |
 jq -r '.tool_name // "n/a"')
EVENT=$(echo "$INPUT" | jq -r '.hook_event_name // "n/a"')

echo "=== $(date) | $EVENT | $TOOL ===" >> "$LOG"

echo "$INPUT" | "$1"
CODE=$?

echo "Exit: $CODE" >> "$LOG"
exit $CODE

This wrapper captures stdin into a variable, logs the timestamp, event name, and tool name, pipes the input to your actual hook command, then logs that command's exit code and returns it.

Once log-wrapper.sh is written and executable, prepend it to the hook's command:

{
  "hooks": {
    "PreToolUse": [
      {
        "matcher": "Bash",
        "hooks": [
          {
            "type": "command",
            "command": "log-wrapper.sh your-tool-command.py"
          }
        ]
      }
    ]
  }
}

Pro tip: For more debugging tips, check out the Claude Code debugging documentation.

Building your own hooks

Start with one simple hook that solves an actual friction point in your workflow. The PostToolUse formatter hook is a good first choice since the feedback is immediate and visible. Once that works, expand based on what you learn.

For complete reference documentation including all available fields and advanced patterns, see the official hooks documentation.

Hooks let you shape Claude Code to match your workflow rather than adapting your workflow to the tool. When you invest in configuring hooks, it pays off every session.

Start using hooks to customize your Claude Code workflows today.
