How to create Skills: Key steps, limitations, and examples

Learn how to write tailored skills that deliver stronger, more effective outputs from Claude.

  • Product: Claude apps
  • Date: November 19, 2025
  • Reading time: 14 min

Skills are custom instructions that extend Claude's capabilities for specific tasks or domains.

When you create a skill via a SKILL.md file, you teach Claude how to handle specific scenarios more effectively. Skills encode institutional knowledge, standardize outputs, and handle complex multi-step workflows that would otherwise require repeated explanation or a custom-built agent.

This guide shows how to create skills, either with our skill creator template or manually, that turn Claude from a general-purpose assistant into a specialized expert for your workflows. (Pro tip: we recommend building your SKILL.md file from the template and tailoring it from there.)

Creating a skill in 5 steps

Follow this structured approach to build skills that trigger more reliably.

1. Understand the core requirements

Before writing anything, clarify what problem your skill solves. Strong skills address concrete needs with measurable outcomes. "Extract financial data from PDFs and format as CSV" beats "Help with my finance stuff" because it specifies the input format, the operation, and the expected output.

Start by asking yourself: What specific task does this skill accomplish? What triggers should activate it? What does success look like? What are the edge cases or limitations?

2. Write the name

Your skill needs three core components: name (clear identifier), description (when to activate), and instructions (how to execute). The name and description are the only parts of the SKILL.md file that influence triggering, that is, whether Claude calls the skill for its specialized knowledge or workflow.

The name should be straightforward and descriptive. Use lowercase with hyphens (e.g., pdf-editor, brand-guidelines). Keep it short and clear.
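If you maintain several skills, a small check can keep names consistent. Here is a minimal sketch, assuming "lowercase with hyphens" means groups of letters and digits joined by single hyphens. The helper name is hypothetical and the 64-character cap is an assumption standing in for "keep it short."

```python
import re

# Assumption: groups of lowercase letters/digits joined by single hyphens.
NAME_PATTERN = re.compile(r"[a-z0-9]+(?:-[a-z0-9]+)*")
MAX_NAME_LENGTH = 64  # assumed cap; check the limit for your Claude surface


def is_valid_skill_name(name: str) -> bool:
    """Hypothetical helper: True if the name follows the convention."""
    return len(name) <= MAX_NAME_LENGTH and NAME_PATTERN.fullmatch(name) is not None


for candidate in ["pdf-editor", "brand-guidelines", "PDF Editor", "pdf--editor"]:
    print(candidate, is_valid_skill_name(candidate))
```

The first two candidates pass. The last two fail on uppercase letters with a space and on a doubled hyphen.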

3. Write the description field

The description determines when your skill activates, making it the most critical component. Write it from Claude's perspective, focusing on triggers, capabilities, and use cases.

A strong description balances several elements: specific capabilities, clear triggers, relevant context, and boundaries.

Weak description:

This skill helps with PDFs and documents.

Strong description:

Comprehensive PDF manipulation toolkit for extracting text and tables, creating new PDFs, merging/splitting documents, and handling forms. When Claude needs to fill in a PDF form or programmatically process, generate, or analyze PDF documents at scale. Use for document workflows and batch operations. Not for simple PDF viewing or basic conversions.

The stronger version gives Claude multiple data points: specific verbs (extract, create, merge), concrete use cases (form filling, batch operations), and clear boundaries (not for simple viewing).
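You can approximate this review with a rough lint pass over a draft description. The sketch below looks for cue words that suggest capabilities, triggers, and boundaries. The cue lists and helper name are assumptions for illustration, and this is a drafting aid, not a model of how Claude reads descriptions.

```python
import re

# Assumed cue words; extend them for your own domain.
CUES = {
    "capabilities": r"\b(extract|creat|merg|split|generat|analy[sz]|convert)\w*",
    "triggers": r"\b(when|use for|use this|use it)\b",
    "boundaries": r"\b(not for|do not use|don't use)\b",
}


def missing_elements(description: str) -> list:
    """Hypothetical helper: list the elements with no matching cue word."""
    return [
        element
        for element, pattern in CUES.items()
        if not re.search(pattern, description, re.IGNORECASE)
    ]


weak = "This skill helps with PDFs and documents."
strong = (
    "Comprehensive PDF manipulation toolkit for extracting text and tables. "
    "Use for document workflows and batch operations. "
    "Not for simple PDF viewing or basic conversions."
)

print(missing_elements(weak))    # ['capabilities', 'triggers', 'boundaries']
print(missing_elements(strong))  # []
```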

4. Write the main instructions

Your instructions should be structured, scannable, and actionable. Use markdown headers, bullet points for options, and code blocks for examples.

Structure with clear hierarchy: overview, prerequisites, execution steps, examples, error handling, and limitations. Break complex workflows into discrete phases with clear inputs and outputs.

Include concrete examples showing correct usage. Specify what the skill cannot do, both to prevent misuse and to manage expectations. Your SKILL.md file can also point to additional reference files and assets that give the agent more detailed guidance once the skill is triggered.
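To see how the name, description, and instruction hierarchy fit together in one file, here is a minimal scaffolding sketch. The frontmatter fields follow the real-world examples in this article. The helper name, the sample description, and the TODO placeholders are hypothetical.

```python
import json

# Section order taken from the recommended instruction hierarchy.
SECTIONS = [
    "Overview",
    "Prerequisites",
    "Execution steps",
    "Examples",
    "Error handling",
    "Limitations",
]


def render_skill_md(name: str, description: str) -> str:
    """Hypothetical helper: return starter text for a SKILL.md file."""
    # A JSON string doubles as a YAML double-quoted string, which keeps
    # characters such as ": " from breaking the frontmatter.
    quoted = json.dumps(description, ensure_ascii=False)
    frontmatter = f"---\nname: {name}\ndescription: {quoted}\n---\n"
    body = "\n".join(f"## {section}\n\nTODO\n" for section in SECTIONS)
    return f"{frontmatter}\n# {name}\n\n{body}"


skill_md = render_skill_md(
    "pdf-editor",
    "Extract tables from PDFs. Use for: batch CSV exports.",  # hypothetical
)
print(skill_md)
```

Replace each TODO with concrete steps, inputs, and outputs before testing the skill.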

5. Upload your skill

How you upload your skill depends on which Claude surface you’re building on:

  • Claude.ai (Claude apps): Go to Settings and add your custom skill there. Custom skills require a Pro, Max, Ultra, Team, or Enterprise plan with code execution enabled. Skills uploaded here are individual to each user. They are not shared organization-wide and cannot be centrally managed by admins.
  • Claude Code: Create a skills/ directory in your plugin or project root and add skill folders containing SKILL.md files. Claude discovers and uses them automatically when the plugin is installed. Example structure:
my-project/
├── skills/
│   └── my-skill/
│       └── SKILL.md
  • Claude Developer Platform: Upload skills via the Skills API (/v1/skills endpoints). Use a POST request with the required beta headers:
curl -X POST "https://api.anthropic.com/v1/skills" \
  -H "x-api-key: $ANTHROPIC_API_KEY" \
  -H "anthropic-version: 2023-06-01" \
  -H "anthropic-beta: skills-2025-10-02" \
  -F "display_title=My Skill Name" \
  -F "files[]=@my-skill/SKILL.md;filename=my-skill/SKILL.md"
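If you'd rather script the API upload, the sketch below builds the same multipart request as the curl command using only the standard library. The URL, headers, and form fields come from that command. The helper name is hypothetical.

```python
import os
import urllib.request
import uuid


def build_upload_request(title: str, path: str, content: bytes, api_key: str) -> urllib.request.Request:
    """Hypothetical helper: `path` is the file's relative path, `content` its bytes."""
    boundary = uuid.uuid4().hex
    body = (
        f"--{boundary}\r\n"
        'Content-Disposition: form-data; name="display_title"\r\n\r\n'
        f"{title}\r\n"
    ).encode()
    header = (
        f"--{boundary}\r\n"
        f'Content-Disposition: form-data; name="files[]"; filename="{path}"\r\n'
        "Content-Type: application/octet-stream\r\n\r\n"
    )
    body += header.encode() + content + b"\r\n"
    body += f"--{boundary}--\r\n".encode()

    return urllib.request.Request(
        "https://api.anthropic.com/v1/skills",
        data=body,
        method="POST",
        headers={
            "x-api-key": api_key,
            "anthropic-version": "2023-06-01",
            "anthropic-beta": "skills-2025-10-02",
            "Content-Type": f"multipart/form-data; boundary={boundary}",
        },
    )


# Builds the request only; nothing is sent over the network here.
request = build_upload_request(
    "My Skill Name",
    "my-skill/SKILL.md",
    b"---\nname: my-skill\ndescription: What the skill does and when to use it.\n---\n\n# My skill\n\nInstructions go here.\n",
    os.environ.get("ANTHROPIC_API_KEY", ""),
)
print(request.get_method(), request.full_url)
```

To send it, pass the request to urllib.request.urlopen with a valid API key set.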

4. Testing and validation

Test your skill with realistic scenarios before deploying it. Systematic testing reveals gaps in instructions, ambiguities in descriptions, and unexpected edge cases that only surface during actual use.

Create a test matrix covering three scenarios:

  • Normal operations: Test the skill with typical requests it should handle perfectly. If you built a financial analysis skill, try "analyze Microsoft's latest earnings" or "build a datapack for this 10-K filing." These baseline tests confirm your instructions work as intended.
  • Edge cases: Test with incomplete or unusual inputs. What happens when data is missing? When file formats are unexpected? When users provide ambiguous instructions? Your skill should handle these gracefully, either producing degraded but useful output or explaining what it needs in order to proceed.
  • Out-of-scope requests: Test with tasks that seem related but shouldn't trigger your skill. If you built an NDA review skill, try requesting "review this employment agreement" or "analyze this lease." The skill should stay dormant, letting other skills or general Claude capabilities handle the request.
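One way to keep this matrix repeatable is to store it as data. The sketch below uses the NDA review example. The class, the helper names, and the two in-scope prompts are hypothetical, and the stub stands in for however you observe whether Claude actually invoked the skill.

```python
from dataclasses import dataclass
from typing import Callable


@dataclass(frozen=True)
class Case:
    category: str
    prompt: str
    should_trigger: bool


MATRIX = [
    Case("normal", "review this NDA", True),                       # hypothetical
    Case("edge", "review this NDA, but page 2 is missing", True),  # hypothetical
    Case("out-of-scope", "review this employment agreement", False),
    Case("out-of-scope", "analyze this lease", False),
]


def failing_cases(cases: list, did_trigger: Callable[[str], bool]) -> list:
    """Return the cases where observed triggering differs from expected."""
    return [case for case in cases if did_trigger(case.prompt) != case.should_trigger]


def stub_did_trigger(prompt: str) -> bool:
    """Hypothetical stand-in for a real run; mimics an over-broad skill."""
    return "review" in prompt


for case in failing_cases(MATRIX, stub_did_trigger):
    print(case.category, "->", case.prompt)
# out-of-scope -> review this employment agreement
```

This covers only whether the skill activates. You still need to read the output of the normal and edge cases to judge its quality.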

Consider implementing the following tests for even deeper validation:

  • Triggering tests: Does the skill activate when expected? Test with both explicit requests ("use the financial datapack skill to analyze this company") and natural requests ("help me understand this company's financials"). Does it stay inactive when irrelevant? A well-scoped skill knows when not to activate. Test similar but distinct requests to verify boundaries.
  • Functional tests: These include output consistency (do multiple runs with similar inputs produce comparable results?), usability (can someone unfamiliar with the domain use it successfully?), and documentation accuracy (do your examples match actual behavior?).
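Both kinds of test are easier to track over time as numbers. As a sketch, you could score triggering with precision and recall, and score output consistency with average pairwise text similarity. These metric choices are assumptions, and the sample results are made up for illustration.

```python
from difflib import SequenceMatcher
from itertools import combinations
from statistics import mean


def precision_recall(results: list) -> tuple:
    """`results` holds (expected_to_trigger, actually_triggered) pairs."""
    hits = sum(1 for expected, actual in results if expected and actual)
    fired = sum(1 for _, actual in results if actual)
    wanted = sum(1 for expected, _ in results if expected)
    precision = hits / fired if fired else 0.0
    recall = hits / wanted if wanted else 0.0
    return precision, recall


def consistency(outputs: list) -> float:
    """Mean pairwise similarity (0 to 1) across two or more outputs."""
    return mean(
        SequenceMatcher(None, a, b).ratio() for a, b in combinations(outputs, 2)
    )


# Made-up results: explicit request, natural request, two irrelevant requests.
runs = [(True, True), (True, False), (False, False), (False, False)]
print(precision_recall(runs))  # (1.0, 0.5)
print(consistency(["Revenue rose.", "Revenue rose.", "Revenue rose."]))  # 1.0
```

Low recall suggests missing use cases in the description, while low precision suggests it is too generic. Character-level similarity is a blunt measure, so treat it as a prompt to compare outputs by hand.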

5. Iterate based on usage

Monitor how your skill performs in real-world usage. Refine descriptions if triggering is inconsistent. Clarify instructions if outputs vary unexpectedly. As with prompts, the best skills evolve through practical application.

General best practices for creating skills

These principles help you create skills that are maintainable, reusable, and genuinely useful rather than theoretical.

Start with use cases

Don't write skills speculatively. Build them when you have real, repeated tasks. The best skills solve problems you encounter regularly.

Before creating a skill, ask: Have I done this task at least five times? Will I do it at least ten more times? If yes, a skill makes sense.

Define success criteria and include them in the skill

Tell Claude what a good output looks like. If you're creating financial reports, specify required sections, formatting standards, validation checks, and quality thresholds. Include these criteria in your instructions so Claude can self-check.
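Some criteria are mechanical enough to express as a script bundled with the skill. Here is a minimal sketch for a markdown financial report, assuming level-two headings mark sections. The section names, placeholder words, and helper name are hypothetical.

```python
import re

# Hypothetical success criteria for a financial report.
REQUIRED_SECTIONS = ["Summary", "Revenue", "Expenses", "Risks"]
PLACEHOLDER = re.compile(r"\b(TODO|TBD)\b")


def check_report(markdown: str) -> list:
    """Return a list of unmet criteria; an empty list means the report passes."""
    headings = set(re.findall(r"^## (.+?)\s*$", markdown, flags=re.MULTILINE))
    problems = [
        f"missing section: {section}"
        for section in REQUIRED_SECTIONS
        if section not in headings
    ]
    if PLACEHOLDER.search(markdown):
        problems.append("placeholder text left in report")
    return problems


draft = "## Summary\nFlat quarter.\n\n## Revenue\nTBD\n\n## Expenses\nUnchanged.\n"
print(check_report(draft))
# ['missing section: Risks', 'placeholder text left in report']
```

Your instructions could then ask Claude to run the check and resolve every reported problem before returning the report.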

Use the Skill-Creator skill

The skill-creator skill guides you through creating well-structured skills. It asks clarifying questions, suggests description improvements, and helps format instructions properly. Available in the Skills repository on GitHub and directly via Claude.ai, it's particularly valuable for your first few skills.

Skill limitations and considerations

Understanding how skills work, and where their boundaries lie, helps you design them well and set appropriate expectations.

Skill triggering

Claude evaluates skill descriptions against your request to determine relevance. It matches on meaning rather than keywords, but vague descriptions still reduce triggering accuracy.

Multiple skills can activate simultaneously if they address different aspects of a complex task. Overly generic descriptions cause inappropriate activation, while missing use cases cause missed activations.
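When two descriptions read almost the same, it's worth checking that they trigger on the right requests. The sketch below flags near-duplicates using Jaccard word overlap, a much simpler technique than Claude's semantic matching, so use it only to pick pairs for manual testing. The stopword list, threshold, and sample descriptions are assumptions.

```python
import re
from itertools import combinations

STOPWORDS = {"a", "and", "for", "from", "the", "this", "to", "use", "with"}  # assumed


def content_words(text: str) -> set:
    return set(re.findall(r"[a-z]+", text.lower())) - STOPWORDS


def jaccard(first: str, second: str) -> float:
    """Shared words divided by total distinct words."""
    a, b = content_words(first), content_words(second)
    return len(a & b) / len(a | b) if a | b else 0.0


def overlapping_pairs(descriptions: dict, threshold: float = 0.4) -> list:
    """Hypothetical helper: skill pairs whose overlap meets an assumed threshold."""
    return [
        (x, y)
        for x, y in combinations(descriptions, 2)
        if jaccard(descriptions[x], descriptions[y]) >= threshold
    ]


skills = {  # hypothetical descriptions
    "pdf-tables": "Extract tables from PDF files",
    "pdf-text": "Extract text from PDF files",
    "brand-guidelines": "Apply brand colors and typography",
}
print(overlapping_pairs(skills))  # [('pdf-tables', 'pdf-text')]
```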

Appropriate file sizes

When writing skills, avoid bloating the context window with unnecessary content. Consider whether each piece of information needs to be loaded every time, or only conditionally.

Use a "menu" approach: if your skill covers multiple distinct processes or options, the SKILL.md should describe what's available and use relative paths to reference separate files for each. Claude then reads only the file relevant to the user's task, leaving the others untouched for that conversation.

These separate files don't need to represent mutually exclusive paths. The key principle is breaking content into reasonable chunks and letting Claude select what's needed based on the task at hand.
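The menu only works if every relative path resolves. This sketch builds a tiny two-option menu and reports the line count of each linked file, or None when the file is missing. It assumes the menu uses inline markdown links, and the file names and helper are hypothetical.

```python
import re
from pathlib import Path
from tempfile import TemporaryDirectory

# Assumption: references are inline markdown links such as [label](file.md).
LINK = re.compile(r"\[[^\]]*\]\(([^)\s#]+)")


def referenced_files(skill_dir: Path) -> dict:
    """Map each local link in SKILL.md to its line count, or None if missing."""
    text = (skill_dir / "SKILL.md").read_text(encoding="utf-8")
    report = {}
    for target in LINK.findall(text):
        if "://" in target:
            continue  # skip external URLs
        path = skill_dir / target
        if path.is_file():
            report[target] = len(path.read_text(encoding="utf-8").splitlines())
        else:
            report[target] = None
    return report


with TemporaryDirectory() as tmp:
    root = Path(tmp)
    (root / "SKILL.md").write_text(
        "- New document: read [create.md](create.md)\n"
        "- Existing document: read [edit.md](edit.md)\n",
        encoding="utf-8",
    )
    (root / "create.md").write_text("# Create\nSteps go here.\n", encoding="utf-8")
    menu_report = referenced_files(root)

print(menu_report)  # {'create.md': 2, 'edit.md': None}
```

The line counts also show which chunks have grown large enough to split again.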

Real-world skills examples

Skill example #1: docx creation skill

---
name: docx
description: "Comprehensive document creation, editing, and analysis with support for tracked changes, comments, formatting preservation, and text extraction. When Claude needs to work with professional documents (.docx files) for: (1) Creating new documents, (2) Modifying or editing content, (3) Working with tracked changes, (4) Adding comments, or any other document tasks"
license: Proprietary. LICENSE.txt has complete terms
---

# DOCX creation, editing, and analysis

## Overview

A user may ask you to create, edit, or analyze the contents of a .docx file. A .docx file is essentially a ZIP archive containing XML files and other resources that you can read or edit. You have different tools and workflows available for different tasks.

## Workflow Decision Tree

### Reading/Analyzing Content
Use "Text extraction" or "Raw XML access" sections below

### Creating New Document
Use "Creating a new Word document" workflow

### Editing Existing Document
- **Your own document + simple changes**
  Use "Basic OOXML editing" workflow

- **Someone else's document**
  Use **"Redlining workflow"** (recommended default)

- **Legal, academic, business, or government docs**
  Use **"Redlining workflow"** (required)

## Reading and analyzing content

### Text extraction
If you just need to read the text contents of a document, you should convert the document to markdown using pandoc. Pandoc provides excellent support for preserving document structure and can show tracked changes:

```bash
# Convert document to markdown with tracked changes
pandoc --track-changes=all path-to-file.docx -o output.md
# Options: --track-changes=accept/reject/all
```

### Raw XML access
You need raw XML access for: comments, complex formatting, document structure, embedded media, and metadata. For any of these features, you'll need to unpack a document and read its raw XML contents.

#### Unpacking a file
`python ooxml/scripts/unpack.py <office_file> <output_directory>`

#### Key file structures
* `word/document.xml` - Main document contents
* `word/comments.xml` - Comments referenced in document.xml
* `word/media/` - Embedded images and media files
* Tracked changes use `<w:ins>` (insertions) and `<w:del>` (deletions) tags

## Creating a new Word document

When creating a new Word document from scratch, use **docx-js**, which allows you to create Word documents using JavaScript/TypeScript.

### Workflow
1. **MANDATORY - READ ENTIRE FILE**: Read [`docx-js.md`](docx-js.md) (~500 lines) completely from start to finish. **NEVER set any range limits when reading this file.** Read the full file content for detailed syntax, critical formatting rules, and best practices before proceeding with document creation.
2. Create a JavaScript/TypeScript file using Document, Paragraph, TextRun components (You can assume all dependencies are installed, but if not, refer to the dependencies section below)
3. Export as .docx using Packer.toBuffer()

## Editing an existing Word document

When editing an existing Word document, use the **Document library** (a Python library for OOXML manipulation). The library automatically handles infrastructure setup and provides methods for document manipulation. For complex scenarios, you can access the underlying DOM directly through the library.

### Workflow
1. **MANDATORY - READ ENTIRE FILE**: Read [`ooxml.md`](ooxml.md) (~600 lines) completely from start to finish. **NEVER set any range limits when reading this file.** Read the full file content for the Document library API and XML patterns for directly editing document files.
2. Unpack the document: `python ooxml/scripts/unpack.py <office_file> <output_directory>`
3. Create and run a Python script using the Document library (see "Document Library" section in ooxml.md)
4. Pack the final document: `python ooxml/scripts/pack.py <input_directory> <office_file>`

The Document library provides both high-level methods for common operations and direct DOM access for complex scenarios.

## Redlining workflow for document review

This workflow allows you to plan comprehensive tracked changes using markdown before implementing them in OOXML. **CRITICAL**: For complete tracked changes, you must implement ALL changes systematically.

**Batching Strategy**: Group related changes into batches of 3-10 changes. This makes debugging manageable while maintaining efficiency. Test each batch before moving to the next.

**Principle: Minimal, Precise Edits**
When implementing tracked changes, only mark text that actually changes. Repeating unchanged text makes edits harder to review and appears unprofessional. Break replacements into: [unchanged text] + [deletion] + [insertion] + [unchanged text]. Preserve the original run's RSID for unchanged text by extracting the `<w:r>` element from the original and reusing it.

Example - Changing "30 days" to "60 days" in a sentence:
```python
# BAD - Replaces entire sentence
'<w:del><w:r><w:delText>The term is 30 days.</w:delText></w:r></w:del><w:ins><w:r><w:t>The term is 60 days.</w:t></w:r></w:ins>'

# GOOD - Only marks what changed, preserves original <w:r> for unchanged text
'<w:r w:rsidR="00AB12CD"><w:t>The term is </w:t></w:r><w:del><w:r><w:delText>30</w:delText></w:r></w:del><w:ins><w:r><w:t>60</w:t></w:r></w:ins><w:r w:rsidR="00AB12CD"><w:t> days.</w:t></w:r>'
```

### Tracked changes workflow

1. **Get markdown representation**: Convert document to markdown with tracked changes preserved:
   ```bash
   pandoc --track-changes=all path-to-file.docx -o current.md
   ```

2. **Identify and group changes**: Review the document and identify ALL changes needed, organizing them into logical batches:

   **Location methods** (for finding changes in XML):
   - Section/heading numbers (e.g., "Section 3.2", "Article IV")
   - Paragraph identifiers if numbered
   - Grep patterns with unique surrounding text
   - Document structure (e.g., "first paragraph", "signature block")
   - **DO NOT use markdown line numbers** - they don't map to XML structure

   **Batch organization** (group 3-10 related changes per batch):
   - By section: "Batch 1: Section 2 amendments", "Batch 2: Section 5 updates"
   - By type: "Batch 1: Date corrections", "Batch 2: Party name changes"
   - By complexity: Start with simple text replacements, then tackle complex structural changes
   - Sequential: "Batch 1: Pages 1-3", "Batch 2: Pages 4-6"

3. **Read documentation and unpack**:
   - **MANDATORY - READ ENTIRE FILE**: Read [`ooxml.md`](ooxml.md) (~600 lines) completely from start to finish. **NEVER set any range limits when reading this file.** Pay special attention to the "Document Library" and "Tracked Change Patterns" sections.
   - **Unpack the document**: `python ooxml/scripts/unpack.py <file.docx> <dir>`
   - **Note the suggested RSID**: The unpack script will suggest an RSID to use for your tracked changes. Copy this RSID for use in step 4b.

4. **Implement changes in batches**: Group changes logically (by section, by type, or by proximity) and implement them together in a single script. This approach:
   - Makes debugging easier (smaller batch = easier to isolate errors)
   - Allows incremental progress
   - Maintains efficiency (batch size of 3-10 changes works well)

   **Suggested batch groupings:**
   - By document section (e.g., "Section 3 changes", "Definitions", "Termination clause")
   - By change type (e.g., "Date changes", "Party name updates", "Legal term replacements")
   - By proximity (e.g., "Changes on pages 1-3", "Changes in first half of document")

   For each batch of related changes:

   **a. Map text to XML**: Grep for text in `word/document.xml` to verify how text is split across `<w:r>` elements.

   **b. Create and run script**: Use `get_node` to find nodes, implement changes, then `doc.save()`. See **"Document Library"** section in ooxml.md for patterns.

   **Note**: Always grep `word/document.xml` immediately before writing a script to get current line numbers and verify text content. Line numbers change after each script run.

5. **Pack the document**: After all batches are complete, convert the unpacked directory back to .docx:
   ```bash
   python ooxml/scripts/pack.py unpacked reviewed-document.docx
   ```

6. **Final verification**: Do a comprehensive check of the complete document:
   - Convert final document to markdown:
     ```bash
     pandoc --track-changes=all reviewed-document.docx -o verification.md
     ```
   - Verify ALL changes were applied correctly:
     ```bash
     grep "original phrase" verification.md  # Should NOT find it
     grep "replacement phrase" verification.md  # Should find it
     ```
   - Check that no unintended changes were introduced


## Converting Documents to Images

To visually analyze Word documents, convert them to images using a two-step process:

1. **Convert DOCX to PDF**:
   ```bash
   soffice --headless --convert-to pdf document.docx
   ```

2. **Convert PDF pages to JPEG images**:
   ```bash
   pdftoppm -jpeg -r 150 document.pdf page
   ```
   This creates files like `page-1.jpg`, `page-2.jpg`, etc.

Options:
- `-r 150`: Sets resolution to 150 DPI (adjust for quality/size balance)
- `-jpeg`: Output JPEG format (use `-png` for PNG if preferred)
- `-f N`: First page to convert (e.g., `-f 2` starts from page 2)
- `-l N`: Last page to convert (e.g., `-l 5` stops at page 5)
- `page`: Prefix for output files

Example for specific range:
```bash
pdftoppm -jpeg -r 150 -f 2 -l 5 document.pdf page  # Converts only pages 2-5
```

## Code Style Guidelines
**IMPORTANT**: When generating code for DOCX operations:
- Write concise code
- Avoid verbose variable names and redundant operations
- Avoid unnecessary print statements

## Dependencies

Required dependencies (install if not available):

- **pandoc**: `sudo apt-get install pandoc` (for text extraction)
- **docx**: `npm install -g docx` (for creating new documents)
- **LibreOffice**: `sudo apt-get install libreoffice` (for PDF conversion)
- **Poppler**: `sudo apt-get install poppler-utils` (for pdftoppm to convert PDF to images)
- **defusedxml**: `pip install defusedxml` (for secure XML parsing)

What makes it strong: Provides a clear decision tree that routes Claude to the right workflow based on task type, uses progressive disclosure to keep the main file lean while referencing detailed implementation files only when needed, and includes concrete good/bad examples that show exactly how to implement complex patterns like tracked changes.
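To illustrate the skill's "minimal, precise edits" principle, here is a sketch that derives the unchanged, deleted, and inserted pieces with a word-level diff from Python's difflib. This is our own illustration rather than the skill's Document library, and the helper names are hypothetical. It omits the id and author attributes that real tracked changes carry and does not preserve the original runs or RSIDs.

```python
import re
from difflib import SequenceMatcher
from xml.sax.saxutils import escape


def run(text: str, tag: str = "w:t") -> str:
    """Wrap text in a run; xml:space keeps leading and trailing spaces."""
    return f'<w:r><{tag} xml:space="preserve">{escape(text)}</{tag}></w:r>'


def minimal_redline(old: str, new: str) -> str:
    """Hypothetical helper: mark only the words that differ."""
    # Split into alternating word and whitespace tokens so joins are lossless.
    a, b = re.findall(r"\s+|\S+", old), re.findall(r"\s+|\S+", new)
    pieces = []
    matcher = SequenceMatcher(None, a, b, autojunk=False)
    for op, i1, i2, j1, j2 in matcher.get_opcodes():
        before, after = "".join(a[i1:i2]), "".join(b[j1:j2])
        if op == "equal":
            pieces.append(run(before))
            continue
        if before:
            pieces.append(f"<w:del>{run(before, 'w:delText')}</w:del>")
        if after:
            pieces.append(f"<w:ins>{run(after)}</w:ins>")
    return "".join(pieces)


redline = minimal_redline("The term is 30 days.", "The term is 60 days.")
print(redline)
```

Only "30" is marked as deleted and only "60" as inserted, matching the shape of the skill's GOOD example.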

Skill example #2: Brand guidelines

---
name: brand-guidelines
description: Applies Anthropic's official brand colors and typography to any sort of artifact that may benefit from having Anthropic's look-and-feel. Use it when brand colors or style guidelines, visual formatting, or company design standards apply.
license: Complete terms in LICENSE.txt
---

# Anthropic Brand Styling

## Overview

To access Anthropic's official brand identity and style resources, use this skill.

**Keywords**: branding, corporate identity, visual identity, post-processing, styling, brand colors, typography, Anthropic brand, visual formatting, visual design

## Brand Guidelines

### Colors

**Main Colors:**

- Dark: `#141413` - Primary text and dark backgrounds
- Light: `#faf9f5` - Light backgrounds and text on dark
- Mid Gray: `#b0aea5` - Secondary elements
- Light Gray: `#e8e6dc` - Subtle backgrounds

**Accent Colors:**

- Orange: `#d97757` - Primary accent
- Blue: `#6a9bcc` - Secondary accent
- Green: `#788c5d` - Tertiary accent

### Typography

- **Headings**: Poppins (with Arial fallback)
- **Body Text**: Lora (with Georgia fallback)
- **Note**: Fonts should be pre-installed in your environment for best results

## Features

### Smart Font Application

- Applies Poppins font to headings (24pt and larger)
- Applies Lora font to body text
- Automatically falls back to Arial/Georgia if custom fonts unavailable
- Preserves readability across all systems

### Text Styling

- Headings (24pt+): Poppins font
- Body text: Lora font
- Smart color selection based on background
- Preserves text hierarchy and formatting

### Shape and Accent Colors

- Non-text shapes use accent colors
- Cycles through orange, blue, and green accents
- Maintains visual interest while staying on-brand

## Technical Details

### Font Management

- Uses system-installed Poppins and Lora fonts when available
- Provides automatic fallback to Arial (headings) and Georgia (body)
- No font installation required - works with existing system fonts
- For best results, pre-install Poppins and Lora fonts in your environment

### Color Application

- Uses RGB color values for precise brand matching
- Applied via python-pptx's RGBColor class
- Maintains color fidelity across different systems

What makes it strong: Provides precise, actionable information Claude doesn't inherently have (exact hex codes, font names, size thresholds) with a clear description that tells Claude both what it does and when to trigger it.
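A good sign of precision is that the rules translate directly into code. In this sketch, the hex codes, fonts, fallbacks, and 24pt threshold come from the skill. The helper names are hypothetical.

```python
ACCENTS = ["#d97757", "#6a9bcc", "#788c5d"]  # orange, blue, green


def font_for(size_pt: float, installed: set) -> str:
    """Poppins for headings (24pt+), Lora for body, with fallbacks."""
    preferred, fallback = ("Poppins", "Arial") if size_pt >= 24 else ("Lora", "Georgia")
    return preferred if preferred in installed else fallback


def accent_for(shape_index: int) -> str:
    """Cycle through the accent colors for non-text shapes."""
    return ACCENTS[shape_index % len(ACCENTS)]


print(font_for(28, {"Lora"}))  # Arial
print(accent_for(3))           # #d97757
```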

Skill example #3: frontend design skill

---
name: frontend-design
description: Create distinctive, production-grade frontend interfaces with high design quality. Use this skill when the user asks to build web components, pages, or applications. Generates creative, polished code that avoids generic AI aesthetics.
license: Complete terms in LICENSE.txt
---

This skill guides creation of distinctive, production-grade frontend interfaces that avoid generic "AI slop" aesthetics. Implement real working code with exceptional attention to aesthetic details and creative choices.

The user provides frontend requirements: a component, page, application, or interface to build. They may include context about the purpose, audience, or technical constraints.

## Design Thinking

Before coding, understand the context and commit to a BOLD aesthetic direction:
- **Purpose**: What problem does this interface solve? Who uses it?
- **Tone**: Pick an extreme: brutally minimal, maximalist chaos, retro-futuristic, organic/natural, luxury/refined, playful/toy-like, editorial/magazine, brutalist/raw, art deco/geometric, soft/pastel, industrial/utilitarian, etc. There are so many flavors to choose from. Use these for inspiration but design one that is true to the aesthetic direction.
- **Constraints**: Technical requirements (framework, performance, accessibility).
- **Differentiation**: What makes this UNFORGETTABLE? What's the one thing someone will remember?

**CRITICAL**: Choose a clear conceptual direction and execute it with precision. Bold maximalism and refined minimalism both work - the key is intentionality, not intensity.

Then implement working code (HTML/CSS/JS, React, Vue, etc.) that is:
- Production-grade and functional
- Visually striking and memorable
- Cohesive with a clear aesthetic point-of-view
- Meticulously refined in every detail

## Frontend Aesthetics Guidelines

Focus on:
- **Typography**: Choose fonts that are beautiful, unique, and interesting. Avoid generic fonts like Arial and Inter; opt instead for distinctive choices that elevate the frontend's aesthetics; unexpected, characterful font choices. Pair a distinctive display font with a refined body font.
- **Color & Theme**: Commit to a cohesive aesthetic. Use CSS variables for consistency. Dominant colors with sharp accents outperform timid, evenly-distributed palettes.
- **Motion**: Use animations for effects and micro-interactions. Prioritize CSS-only solutions for HTML. Use Motion library for React when available. Focus on high-impact moments: one well-orchestrated page load with staggered reveals (animation-delay) creates more delight than scattered micro-interactions. Use scroll-triggering and hover states that surprise.
- **Spatial Composition**: Unexpected layouts. Asymmetry. Overlap. Diagonal flow. Grid-breaking elements. Generous negative space OR controlled density.
- **Backgrounds & Visual Details**: Create atmosphere and depth rather than defaulting to solid colors. Add contextual effects and textures that match the overall aesthetic. Apply creative forms like gradient meshes, noise textures, geometric patterns, layered transparencies, dramatic shadows, decorative borders, custom cursors, and grain overlays.

NEVER use generic AI-generated aesthetics like overused font families (Inter, Roboto, Arial, system fonts), cliched color schemes (particularly purple gradients on white backgrounds), predictable layouts and component patterns, and cookie-cutter design that lacks context-specific character.

Interpret creatively and make unexpected choices that feel genuinely designed for the context. No design should be the same. Vary between light and dark themes, different fonts, different aesthetics. NEVER converge on common choices (Space Grotesk, for example) across generations.

**IMPORTANT**: Match implementation complexity to the aesthetic vision. Maximalist designs need elaborate code with extensive animations and effects. Minimalist or refined designs need restraint, precision, and careful attention to spacing, typography, and subtle details. Elegance comes from executing the vision well.

Remember: Claude is capable of extraordinary creative work. Don't hold back, show what can truly be created when thinking outside the box and committing fully to a distinctive vision.

What makes it strong: Creative capability with clear boundaries, copyright protection built in, technical scaffolding for non-musicians, quality standards.

Common questions

How do I write descriptions that actually trigger?

Focus on capabilities and scenarios, not generic keywords. Include action verbs, specific file types, and clear use cases. Instead of "document processing skill," write "extract tables from PDFs and convert to CSV format for data analysis workflows."

How does Claude decide which skills to invoke?

Claude compares your request against skill descriptions and judges contextual relevance by meaning, not by keyword matching. Multiple skills can activate if they address different aspects of your request.

What's the right granularity for my descriptions?

Aim for single-purpose skills. "SEO optimization for blog posts" is focused enough for specific instructions while broad enough for reusability. Too broad: "Content marketing helper." Too narrow: "Add meta descriptions."

How do I share Skills across my organization?

Regardless of your team size, we suggest creating a shared document repository with skill specifications.

For smaller teams, use a template format with name, description, instructions, and version info.

For medium to large teams, establish a skills governance process:

  • Designate skill owners for each domain (finance, legal, marketing)
  • Maintain a central wiki or shared drive as your skill library
  • Include usage examples and common troubleshooting for each skill
  • Version your skills and document changes in a changelog
  • Schedule quarterly reviews to update or retire outdated skills

Best practices for all team sizes:

  • Document the business purpose for each skill
  • Assign clear ownership for maintenance and updates
  • Create onboarding materials showing new team members how to implement shared skills
  • Track which skills deliver the most value to prioritize maintenance efforts
  • Use consistent naming conventions so skills are easy to find
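These practices can be backed by a lightweight registry. Here is a sketch that records ownership, purpose, and version, then lists skills due for their quarterly review. The field names and sample records are hypothetical, and 90 days is an assumed approximation of a quarter.

```python
from dataclasses import dataclass
from datetime import date, timedelta


@dataclass(frozen=True)
class SkillRecord:
    name: str
    owner: str
    purpose: str
    version: str
    last_reviewed: date


def due_for_review(records: list, today: date, interval_days: int = 90) -> list:
    """Return (name, owner) for skills not reviewed within the assumed interval."""
    cutoff = today - timedelta(days=interval_days)
    return [(r.name, r.owner) for r in records if r.last_reviewed <= cutoff]


registry = [  # hypothetical entries
    SkillRecord("nda-review", "legal", "Review NDAs", "1.2.0", date(2025, 6, 1)),
    SkillRecord("blog-seo", "marketing", "SEO for posts", "0.3.1", date(2025, 10, 15)),
]
print(due_for_review(registry, today=date(2025, 11, 19)))
# [('nda-review', 'legal')]
```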

Enterprise customers can work with Anthropic's customer success team to explore additional deployment options and governance frameworks.

How do I debug skills?

Test triggering and execution separately. If skills don't activate, broaden your description and add use cases. If results are inconsistent, add specificity to instructions and include validation steps. Create a test case library covering normal usage, edge cases, and out-of-scope requests.
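Separating the two questions tells you which part of SKILL.md to edit. This sketch turns that triage into a small decision function. The function name, arguments, and message wording are hypothetical.

```python
def diagnose(should_trigger: bool, triggered: bool, output_ok: bool = True) -> str:
    """Hypothetical helper: suggest which part of the skill to revise."""
    # Triggering problems point at the description.
    if should_trigger and not triggered:
        return "description: broaden it and add use cases"
    if triggered and not should_trigger:
        return "description: narrow it and state boundaries"
    # Execution problems point at the instructions.
    if triggered and not output_ok:
        return "instructions: add specificity and validation steps"
    return "no change needed"


print(diagnose(should_trigger=True, triggered=False))
print(diagnose(should_trigger=True, triggered=True, output_ok=False))
```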

Does Claude.ai support organization-wide sharing of Skills?

Not yet. In Claude.ai, Skills are currently individual to each user, though org-wide management and sharing capabilities are coming soon. In the meantime, a shared document repository of skill specifications prepares your organization for those features while establishing good governance practices today.

Get started

Ready to build with Skills? Here's how to start:

Claude.ai users:

  • Enable Skills in Settings → Features
  • Create your first project at claude.ai/projects
  • Try combining project knowledge with Skills for your next analysis task

API developers:

Claude Code users:
