Manage costs and demonstrate ROI for Claude Code on Google Cloud

Best practices for managing costs and measuring return on investment for Claude Code on Google Cloud.

  • Product: Claude Code
  • Date: October 27, 2026
  • Reading time: 17 min

As organizations delegate more work to Claude Code, spend grows with it, and platform teams need a way to both control costs and understand impact. Inspired by a recent webinar with Google Cloud, we share how organizations using Claude Code on Google Cloud can better track and optimize cost and impact through three core levers: control, track, and prove.

Controls for managing Claude Code spend

Claude on Google Cloud has consumption-based pricing, so your bill is a readout of how much your developers are using Claude in your Google Cloud environment. Adoption drives usage; usage is what you pay for, and it’s also where the value shows up.

Your Claude Code bill depends on two things: how many tokens your tasks consume and which models handle them. Token consumption scales with task complexity and conversation length. Chat is a Q&A conversation, while an agentic tool like Claude Code spends more tokens per task because it's doing multistep work: reading files, running tools, and reasoning across a whole task. Each model also has its own price per token, so matching the model to the task is the other major cost control.
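
To make those two factors concrete, here is a minimal sketch that prices a single chat turn and a multistep agentic task on two models. The model names, prices, and token counts are hypothetical placeholders, and the sketch ignores prompt caching.

```python
from dataclasses import dataclass


@dataclass(frozen=True)
class Price:
    """Price in USD per million tokens."""
    input_per_mtok: float
    output_per_mtok: float


# Hypothetical model names and prices, for illustration only.
PRICES = {
    "small-model": Price(input_per_mtok=1.0, output_per_mtok=5.0),
    "large-model": Price(input_per_mtok=5.0, output_per_mtok=25.0),
}


def task_cost(model: str, turns: list[tuple[int, int]]) -> float:
    """Total cost of a task given (input_tokens, output_tokens) per turn."""
    price = PRICES[model]
    input_tokens = sum(tokens_in for tokens_in, _ in turns)
    output_tokens = sum(tokens_out for _, tokens_out in turns)
    return (
        input_tokens * price.input_per_mtok
        + output_tokens * price.output_per_mtok
    ) / 1_000_000


# Made-up token counts: one chat turn vs. three agentic turns whose input
# grows as file contents and tool output accumulate in the conversation.
chat = [(2_000, 500)]
agentic = [(10_000, 1_000), (25_000, 1_500), (40_000, 2_500)]

for model in PRICES:
    print(model, task_cost(model, chat), task_cost(model, agentic))
```

Under these assumed prices, the agentic task costs $0.10 on the small model and $0.50 on the large one, so task shape and model choice multiply together.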

The Claude apps gateway and Google Cloud services show you which tokens and model choices drive your organization’s bill each month. You can govern that spend and manage costs via three independent levers:

  • Control. Create guardrails that guide usage without over-restricting access or unintentionally blocking people.
  • Track. Get granular oversight of where spend is happening, and where it’s headed, before the bill arrives.
  • Prove. Identify the value your org gets from these tokens and attribute exactly where it comes from.

Here’s how to apply this control → track → prove framework to your own Claude Code on Google Cloud deployment.

[Figure: the control, track, and prove categories and the tools used in each]

The governance toolbox

Claude on Google Cloud comes with tools and capabilities for controlling, tracking, and proving the value of your spend.

[Figure: capabilities native to Google Cloud and those added by Claude Code and the Claude apps gateway]

Google Cloud already gives you many native capabilities you can apply to tracking and controlling your Claude spend:

  • Per-project billing. Host Claude Code in a dedicated project to track its costs cleanly.
  • Billing budgets and alerts. Set budgets and get notified as actual spend crosses thresholds you define.
  • Spend caps (Preview). Enforce a service-level Google Cloud spend budget, with the ability to lift the cap manually.
  • BigQuery exports. Analyze Claude spend alongside the rest of your cloud costs.
  • Quotas. Claude models on Google Cloud have per-minute limits on requests, input tokens, and output tokens for each model family and endpoint location.
  • Provisioned throughput. Pay a fixed fee for reserved capacity instead of pay-as-you-go pricing.
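
One way to weigh provisioned throughput against pay-as-you-go is a rough break-even volume. The sketch below uses a hypothetical monthly fee, hypothetical prices, and an assumed input/output mix; it also assumes the reservation is large enough to carry all of the traffic.

```python
def break_even_mtok(
    monthly_fee: float,
    input_price: float,
    output_price: float,
    input_share: float,
) -> float:
    """Monthly volume (millions of tokens) at which both options cost the same.

    Prices are USD per million tokens; input_share is the fraction of tokens
    that are input tokens.
    """
    blended_price = input_share * input_price + (1 - input_share) * output_price
    return monthly_fee / blended_price


# Hypothetical figures: $12,000/month reserved vs. $2 input / $10 output
# per million tokens, with 75% of tokens being input.
threshold = break_even_mtok(12_000, 2.0, 10.0, 0.75)
print(threshold)  # 3000.0 million tokens per month
```

Steady usage above that volume favors the reservation on price alone, while spiky usage also needs a look at peak per-minute demand.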

Claude Code and Claude apps gateway add their own tracking and control capabilities. The gateway is a self-hosted service, shipped in the same claude binary your developers already use, that runs in your Google Cloud project between Claude Code and Claude on Google Cloud. Developers sign in through your identity provider, such as Google Workspace, so every request carries a verified identity. That lets you set model allowlists per IdP group, and spend caps per user, IdP group, or organization, by day, week, or month.
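
A verified identity is what makes per-group policy possible. This minimal sketch models the idea of a server-side allowlist check; it is not the gateway's code or configuration format. The group and model names are hypothetical.

```python
# Hypothetical IdP groups mapped to hypothetical model names.
ALLOWLISTS: dict[str, set[str]] = {
    "engineering": {"small-model", "large-model"},
    "sales": {"small-model"},
}


def authorize(group: str, model: str) -> bool:
    """Check one request, using a group taken from the verified sign-in."""
    return model in ALLOWLISTS[group]


print(authorize("engineering", "large-model"))  # True
print(authorize("sales", "large-model"))  # False
```

Because the groups come from the identity provider rather than from client settings, a developer can't widen their own access by editing local configuration.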

Here's how to choose and combine these capabilities across the three levers to manage the cost and measure the ROI of your organization’s investment in Claude on Google Cloud.

Lever 1: Control

The control lever provides guardrails that guide developers in their Claude Code use instead of restricting them with arbitrary caps.

Guiding rather than restricting matters because high-cost sessions are not necessarily bad. In fact, they're often high value, especially in Claude Code. Those sessions generally come from your power users, who are at the forefront of new workflows and getting a lot of work done with Claude.

Waste tends to sit in the long middle of heavy spenders. For example, they may be using Fable for a daily routine that Sonnet can easily handle, or they may have forgotten a scheduled task they no longer need that keeps running automatically.

Four features give you these guardrails:

  • Spend limits. The Claude apps gateway lets you set spend caps per user, per IdP group, or organization-wide, by day, week, or month. Group and organization caps are per-developer defaults that each member inherits, not a shared pool.
  • Threshold alerts. When used with the Claude apps gateway, Claude Code on Google Cloud warns developers as they approach their cap, first past 75% and again past 95%. These are in-CLI warnings for developers, whereas Google Cloud Billing alerts are meant for admins. At the cap, the gateway returns HTTP 429 until the period resets or an admin raises the cap, and you can script cap increases through the gateway's admin API.
  • Model defaults and allowlists. Specify which models each IdP group can use via the Claude apps gateway, which enforces the allowlist server-side on every request. We have found that setting a default model works well: most people stick with it, and those who switch usually have a reason. You can use model defaults in addition to or instead of model allowlists.
  • Gateway Admin API. The gateway serves an admin API for spend limits, so you can set and change caps programmatically, for example from a ticketing workflow.

[Figure: the phases of a spend-cap lifecycle]
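
The spend limits and thresholds above can be sketched as one small function. The 75% and 95% warnings and the 429 at the cap come from the description above. The names and amounts are hypothetical.

```python
# Hypothetical monthly caps in USD. Each one applies per developer.
GROUP_CAPS = {"engineering": 200.0, "sre": 300.0}


def cap_state(spent: float, cap: float) -> str:
    """Map spend in the current period to a lifecycle phase."""
    if spent >= cap:
        return "blocked_429"  # until the period resets or the cap is raised
    if spent > 0.95 * cap:
        return "warn_95"
    if spent > 0.75 * cap:
        return "warn_75"
    return "ok"


cap = GROUP_CAPS["engineering"]
states = [cap_state(spent, cap) for spent in (100, 160, 195, 200)]
print(states)  # ['ok', 'warn_75', 'warn_95', 'blocked_429']
```

Note that the group cap is compared against one developer's spend, never the group's total, so a heavy user can't exhaust a teammate's budget.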

Combine these capabilities to control your overall bill, but remember that control is only the first lever. Price per token doesn't give you the full picture. The most important metric is cost per task, which you can monitor and analyze by tracking usage.
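
A small sketch shows why cost per task can point the other way from price per token. It assumes cost per task means total spend, including failed attempts, divided by completed tasks; the attempt costs and outcomes are made up for illustration.

```python
def cost_per_task(attempts: list[tuple[float, bool]]) -> float:
    """Total spend across all (cost, completed) attempts per completed task."""
    total_cost = sum(cost for cost, _ in attempts)
    completed = sum(1 for _, done in attempts if done)
    return total_cost / completed if completed else float("inf")


# Hypothetical data: the cheaper model needs retries, the pricier one does not.
cheaper_model = [(0.25, False), (0.25, False), (0.25, False), (0.25, True)]
pricier_model = [(0.75, True), (0.75, True)]

print(cost_per_task(cheaper_model))  # 1.0
print(cost_per_task(pricier_model))  # 0.75
```

On routine work that both models finish on the first try, the same calculation favors the cheaper model, which is the case for matching the model to the task.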

Lever 2: Track

This lever is all about seeing where spend is going and how it’s being used. The good news is that you can track Claude Code usage, costs, and tool activity across your organization. Primary tracking strategies include:

  • Usage and cost observability. Claude Code's OpenTelemetry metrics and events (opens in new tab) report usage and estimated cost, broken down by skill, plugin, agent, and MCP server. Send them over OpenTelemetry Protocol (OTLP) to tools you already run, such as Google Cloud Monitoring, through an OpenTelemetry collector or relayed by the Claude apps gateway (for centralized OpenTelemetry config).
  • End-user usage view. Developers see their own spend and get usage warnings right in Claude Code before they hit a limit.
  • Data export to your existing systems. Google Cloud Billing exports to BigQuery let you filter to Claude SKUs by model and token type, putting Claude spend alongside the rest of your cloud and AI spend. OTel flows to your O11y stack, and the gateway Admin API can feed spend-limit status straight into your ticketing system.

[Figure: Claude Code telemetry on Google Cloud]
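
The billing-export filter might look like the query below. To keep the sketch runnable anywhere, it swaps in an in-memory SQLite table for BigQuery. The flat column names, SKU descriptions, and costs are hypothetical, and it assumes Claude SKUs include "Claude" in their description.

```python
import sqlite3

# SQLite stands in for BigQuery; the schema and rows are hypothetical.
conn = sqlite3.connect(":memory:")
conn.execute(
    "CREATE TABLE billing_export"
    " (invoice_month TEXT, sku_description TEXT, cost REAL)"
)
conn.executemany(
    "INSERT INTO billing_export VALUES (?, ?, ?)",
    [
        ("202610", "Claude model-a input tokens", 120.0),
        ("202610", "Claude model-a input tokens", 80.0),
        ("202610", "Claude model-a output tokens", 300.0),
        ("202610", "Compute Engine vCPU", 500.0),  # filtered out below
    ],
)

# Keep only Claude SKUs and total them per month and SKU, largest first.
QUERY = """
SELECT invoice_month, sku_description, SUM(cost) AS total_cost
FROM billing_export
WHERE LOWER(sku_description) LIKE '%claude%'
GROUP BY invoice_month, sku_description
ORDER BY total_cost DESC
"""

claude_spend = conn.execute(QUERY).fetchall()
for row in claude_spend:
    print(row)
```

In the real Cloud Billing export these fields are nested (invoice.month and sku.description), so adjust the column references and check the SKU names in your own data.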

Once you enable it, Claude Code can export OpenTelemetry data from developer machines or cloud workstations, covering sessions, active time, lines of code, commits, pull requests, tokens, and cost, broken down by user, team, and model. The most recent releases of Claude Code also break usage down by skill, plugin, agent, and MCP server, so you can see not just overall Claude Code usage but also which of your org’s internal skills and plugins get adopted. With the Claude apps gateway, you don't need to configure each machine. Set a telemetry destination on the gateway, and it turns telemetry on for signed-in developers. It also tags every export with the developer's verified email and IdP groups from their sign-in, rather than with values configured on the client side.
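
Without the gateway, telemetry is enabled per machine through environment variables. Here is a minimal sketch of a launcher environment, assuming an OpenTelemetry collector is listening for OTLP over gRPC at a hypothetical local endpoint; check the variable names against the monitoring docs for your Claude Code version.

```python
import os
from typing import Mapping, Optional


def telemetry_env(
    endpoint: str, base: Optional[Mapping[str, str]] = None
) -> dict[str, str]:
    """Copy an environment and add the variables that turn on OTLP export."""
    env = dict(os.environ if base is None else base)
    env.update(
        {
            "CLAUDE_CODE_ENABLE_TELEMETRY": "1",  # opt in to telemetry
            "OTEL_METRICS_EXPORTER": "otlp",  # sessions, tokens, cost, ...
            "OTEL_LOGS_EXPORTER": "otlp",  # events such as tool results
            "OTEL_EXPORTER_OTLP_PROTOCOL": "grpc",
            "OTEL_EXPORTER_OTLP_ENDPOINT": endpoint,
        }
    )
    return env


# Hypothetical collector address; 4317 is the standard OTLP gRPC port.
env = telemetry_env("http://localhost:4317")
print(env["OTEL_EXPORTER_OTLP_ENDPOINT"])
```

A wrapper script could then start the CLI with subprocess.run(["claude"], env=env). Distributing and maintaining these values on every machine is the work the gateway takes off your hands.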

To attribute usage to your own cost centers and departments, set the OTEL_RESOURCE_ATTRIBUTES environment variable (for example, department=engineering,cost_center=eng-123). Claude Code adds these tags to every metric and event, so you can filter and aggregate by them. The metrics land in Google Cloud Monitoring (or other monitoring solutions like Grafana or Splunk) with those custom attributes.
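
If you generate that variable from an HR or directory source, values may contain spaces or commas that would break the comma-separated format. This sketch percent-encodes each value; the helper name and the team tag are hypothetical.

```python
from urllib.parse import quote


def resource_attributes(tags: dict[str, str]) -> str:
    """Hypothetical helper: build an OTEL_RESOURCE_ATTRIBUTES value."""
    # safe="" makes quote() encode every reserved character, including commas.
    return ",".join(
        f"{key}={quote(value, safe='')}" for key, value in tags.items()
    )


simple = resource_attributes(
    {"department": "engineering", "cost_center": "eng-123"}
)
print(simple)  # department=engineering,cost_center=eng-123

encoded = resource_attributes({"team": "platform, core"})
print(encoded)  # team=platform%2C%20core
```

Stick to a small, fixed set of tag values where you can, since each distinct combination adds time series to your monitoring backend.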

[Figure: A Claude Code usage dashboard in Cloud Monitoring, built from Claude Code's OpenTelemetry metrics. Illustrative recreation with sample data.]

A typical adoption view shows active developers, the number of sessions over the last 24 hours, and total tokens consumed. The orange box in the dashboard shows requests blocked when developers hit their gateway-enforced spend caps. That metric pairs well with a workflow in your existing ticketing system that lets developers request an increase.
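
One possible shape for that workflow is sketched below: collapse many blocked requests into a single ticket per developer. The event fields and the create_ticket callback are hypothetical stand-ins for your monitoring and ticketing integrations.

```python
from collections import Counter
from typing import Callable


def file_increase_tickets(
    blocked_events: list[dict[str, str]],
    users_with_open_ticket: set[str],
    create_ticket: Callable[[str, str], None],  # hypothetical integration
) -> list[str]:
    """Open at most one cap-increase ticket per blocked developer."""
    counts = Counter(event["user"] for event in blocked_events)
    filed = []
    for user, count in sorted(counts.items()):
        if user in users_with_open_ticket:
            continue  # avoid duplicate tickets while one is pending
        create_ticket(user, f"Spend cap reached: {count} blocked request(s)")
        users_with_open_ticket.add(user)
        filed.append(user)
    return filed


# Made-up events; an in-memory list plays the role of the ticket queue.
queue: list[tuple[str, str]] = []
events = [{"user": "ana"}, {"user": "ana"}, {"user": "ben"}]
filed = file_increase_tickets(
    events, {"ben"}, lambda user, text: queue.append((user, text))
)
print(filed)  # ['ana']
```

Once a ticket is approved, the same workflow could raise the cap through the gateway's admin API.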

For a ready-made Cloud Monitoring dashboard, refer to the Claude Code Monitoring template. It turns Claude Code’s OpenTelemetry metrics into a single view of adoption, coding activity, token usage, and estimated spend, so you can track usage and costs by user and model as you roll out Claude Code on Google Cloud. You can copy this template directly from the Cloud Monitoring console.

To set up custom Claude Code telemetry on Google Cloud, start with the Claude Code OTel quickstart. Use it to configure Claude Code to export OpenTelemetry data straight to the Google Cloud Observability suite, including Cloud Logging and Cloud Monitoring. The quickstart also routes logs into partitioned BigQuery tables, one per event type (API requests, tool decisions, tool results, assistant responses, and completed hook executions), and ships SQL queries for spend per developer and model, tool success and latency, hook wait time, and per-turn and per-session analytics.
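
To show the kind of question a per-event table answers, here is a rough tool success and latency query. It is not one of the quickstart's queries: SQLite stands in for BigQuery, and the table name, columns, and rows are hypothetical.

```python
import sqlite3

# Hypothetical flattened version of a tool-results event table.
db = sqlite3.connect(":memory:")
db.execute(
    "CREATE TABLE tool_results"
    " (tool_name TEXT, success INTEGER, duration_ms INTEGER)"
)
db.executemany(
    "INSERT INTO tool_results VALUES (?, ?, ?)",
    [("Bash", 1, 400), ("Bash", 0, 1200), ("Edit", 1, 50), ("Edit", 1, 70)],
)

# success is stored as 0/1, so its average is the success rate.
tool_stats = db.execute(
    """
    SELECT tool_name,
           COUNT(*) AS calls,
           AVG(success) AS success_rate,
           AVG(duration_ms) AS avg_duration_ms
    FROM tool_results
    GROUP BY tool_name
    ORDER BY success_rate ASC
    """
).fetchall()

for row in tool_stats:
    print(row)
```

Sorting by success rate puts the least reliable tools first, which is a reasonable place to look for tokens spent on retries.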

Lever 3: Prove

The control lever governs and apportions usage and costs; the track lever lets you visualize that spend. The prove lever is how you map usage to ROI for Claude Code on Google Cloud.

The Claude Code metrics that platform engineers care about most fall into three dimensions: adoption and usage, developer satisfaction, and impact.

Adoption and usage metrics measure how people use Claude in your organization, including how many users have activated and their weekly and daily usage. They reveal depth of use, user retention over time, and who your Claude Code power users are. All of these metrics are derived from Claude Code OTel data.

Satisfaction metrics monitor your engineers’ experience, including their happiness with Claude Code, perceived time savings, confidence in output, and any friction they encounter. These metrics come from a short survey run before and after rollout, followed by ongoing user check-ins.

Impact metrics assess whether Claude is delivering measurable engineering outcomes. They compare throughput, cycle time, and review speed against a baseline and add qualitative assessments of specific bodies of work.
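
Of the three, adoption is the simplest to compute from telemetry. This minimal sketch derives weekly active users and week-over-week retention, assuming you have already reduced session data to (user, date) pairs; the users and dates are made up.

```python
from collections import defaultdict
from datetime import date, timedelta


def weekly_active(sessions: list[tuple[str, date]]) -> dict[date, set[str]]:
    """Group distinct users by the Monday that starts each session's week."""
    weeks: dict[date, set[str]] = defaultdict(set)
    for user, day in sessions:
        weeks[day - timedelta(days=day.weekday())].add(user)
    return dict(weeks)


def retention(weeks: dict[date, set[str]], week: date) -> float:
    """Share of users active in `week` who are active again the next week."""
    current = weeks.get(week, set())
    following = weeks.get(week + timedelta(days=7), set())
    return len(current & following) / len(current) if current else 0.0


# Hypothetical sessions across two weeks.
sessions = [
    ("ana", date(2026, 10, 5)),
    ("ben", date(2026, 10, 7)),
    ("ana", date(2026, 10, 13)),
    ("cy", date(2026, 10, 14)),
]
weeks = weekly_active(sessions)
print(retention(weeks, date(2026, 10, 5)))  # 0.5
```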

A starting set of impact metrics

Here's a starting set of impact metrics, grouped into three areas: time, effort, and volume.

Time measures how quickly work ships: PR cycle time from open to merge, and code review turnaround.

Effort measures how much work each change takes: review iterations, review comments, and rework per PR.

Volume measures what the freed-up capacity delivers: PRs per engineer, deployment frequency, and named bodies of work (the specific backlog items your teams shipped with that capacity). Named bodies of work add a qualitative view alongside the counts.

These are directional reference points, not rules, but a good starting point for measuring Claude Code's impact in your organization. The baseline you need already exists: your delivery history in source control and tickets.
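
As one example of using that baseline, the sketch below compares median PR cycle time before and after rollout. It assumes you can export open and merge timestamps from source control; the rollout date and PRs are synthetic, not measured results.

```python
from datetime import datetime
from statistics import median


def median_cycle_hours(
    prs: list[tuple[datetime, datetime]], rollout: datetime
) -> tuple[float, float]:
    """Median open-to-merge hours for PRs opened before vs. after rollout."""
    before, after = [], []
    for opened, merged in prs:
        hours = (merged - opened).total_seconds() / 3600
        (before if opened < rollout else after).append(hours)
    return median(before), median(after)


# Synthetic (opened, merged) timestamps around a hypothetical rollout date.
prs = [
    (datetime(2026, 8, 3, 9), datetime(2026, 8, 5, 9)),
    (datetime(2026, 8, 10, 9), datetime(2026, 8, 11, 9)),
    (datetime(2026, 8, 17, 9), datetime(2026, 8, 20, 9)),
    (datetime(2026, 9, 7, 9), datetime(2026, 9, 8, 9)),
    (datetime(2026, 9, 14, 9), datetime(2026, 9, 15, 21)),
    (datetime(2026, 9, 21, 9), datetime(2026, 9, 21, 21)),
]
baseline, current = median_cycle_hours(prs, datetime(2026, 9, 1))
print(baseline, current)  # 48.0 24.0
```

The median keeps a few long-lived PRs from dominating the comparison. A before-and-after shift is directional, since team changes and release cycles move cycle time too.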

Define your unit of work

Most of these metrics count PRs, but a typo fix and a feature release are both one PR. Count merged PRs of a defined class instead: Claude opens the PR, and a person decides whether it ships. Labels such as hotfix or feature release, the ticket ID, and whether Claude was involved make those PRs easy to find in the systems you already run. Not every unit of work is a PR; a service cutover and an incident closed at its root cause are two examples. The same rule applies: count one finished thing, where it lands.
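
Here is a minimal sketch of that counting rule. The label names (including claude-assisted), the record fields, and the choice to count each ticket only once are assumptions to adapt to your own conventions.

```python
from collections import Counter

# Hypothetical labels that define a countable class of work.
UNIT_CLASSES = ("feature-release", "hotfix")


def count_units(prs: list[dict]) -> Counter:
    """Count merged, classified PRs by (class, Claude involved)."""
    counts: Counter = Counter()
    seen_tickets: set[str] = set()
    for pr in prs:
        work_class = next((c for c in UNIT_CLASSES if c in pr["labels"]), None)
        if not pr["merged"] or work_class is None:
            continue  # unmerged or unclassified PRs are not units of work
        if pr["ticket"] in seen_tickets:
            continue  # assumption: several PRs on one ticket are one unit
        seen_tickets.add(pr["ticket"])
        counts[(work_class, "claude-assisted" in pr["labels"])] += 1
    return counts


# Made-up PR records.
prs = [
    {"ticket": "T-1", "merged": True, "labels": {"feature-release", "claude-assisted"}},
    {"ticket": "T-1", "merged": True, "labels": {"feature-release", "claude-assisted"}},
    {"ticket": "T-2", "merged": True, "labels": {"hotfix"}},
    {"ticket": "T-3", "merged": True, "labels": {"typo"}},
    {"ticket": "T-4", "merged": False, "labels": {"hotfix", "claude-assisted"}},
]
units = count_units(prs)
print(dict(units))
```

Of these five PRs, only two count: one Claude-assisted feature release and one hotfix.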

Claude Code native telemetry

With cost governance and usage tracking in place, the next step is to map them to ROI. Claude Code’s native telemetry helps you capture contribution and productivity metrics that document the value your organization is getting.

[Figure: Claude Code native telemetry in three columns: Usage, Cost, and Contribution / Productivity]

Claude Code’s OTel metrics let you track or derive code suggestion accept rate, lines of code modified, commits created, PRs created, cost per unit of output, and PRs per user.
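
The derived metrics are simple ratios of the raw counters. This sketch assumes you have already summed the counters for a period; the field names are hypothetical rather than the exported metric names, and the totals are made up.

```python
from dataclasses import dataclass
from typing import Optional


@dataclass
class PeriodTotals:
    """Hypothetical per-period sums of telemetry counters."""
    edits_accepted: int
    edits_rejected: int
    commits: int
    prs_created: int
    active_users: int
    estimated_cost_usd: float


def ratio(numerator: float, denominator: float) -> Optional[float]:
    """Return None instead of dividing by zero for empty periods."""
    return numerator / denominator if denominator else None


def derived_metrics(t: PeriodTotals) -> dict[str, Optional[float]]:
    return {
        "accept_rate": ratio(t.edits_accepted, t.edits_accepted + t.edits_rejected),
        "cost_per_commit": ratio(t.estimated_cost_usd, t.commits),
        "cost_per_pr_created": ratio(t.estimated_cost_usd, t.prs_created),
        "prs_per_user": ratio(t.prs_created, t.active_users),
    }


metrics = derived_metrics(PeriodTotals(90, 10, 200, 50, 10, 500.0))
print(metrics)
```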

These native metrics are useful on their own, and they become more valuable when paired with logged events like user prompts and tool decisions, captured via Claude Code telemetry on Google Cloud. Logging user prompts, for example, is a good way to understand everything your user base is trying to build, because not every unit of work is a PR. Note that user prompts are not logged by default because they may contain sensitive content; you have to opt in explicitly.

For instance, an SRE might use Claude Code to troubleshoot an incident, and a sales engineer might use it to generate sample data for a live demo. Those sessions do not result in a PR, but they do accelerate those teams’ workflows. Keep in mind that Claude Code's PR metric counts the PRs Claude Code creates, not the ones that eventually merge. Your source control and ticketing systems remain the record of what shipped, so correlate Claude Code telemetry with GitHub or GitLab and your ticket tracker for the full picture.
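
One way to do that correlation is a per-developer join over the same time period. The sketch assumes the email in telemetry can be matched to a source control author and that you can count merged PRs where Claude was involved; all names and figures are hypothetical.

```python
# Hypothetical per-developer totals from telemetry for one month.
telemetry = {
    "ana@example.com": {"cost_usd": 120.0, "prs_created": 10},
    "sre@example.com": {"cost_usd": 60.0, "prs_created": 0},
}
# Hypothetical merged, Claude-assisted PR counts from source control.
merged_prs = {"ana@example.com": 8}


def correlate(telemetry: dict, merged_prs: dict) -> dict:
    """Join telemetry with what actually merged, keyed by developer email."""
    report = {}
    for email, totals in telemetry.items():
        merged = merged_prs.get(email, 0)
        created = totals["prs_created"]
        report[email] = {
            "merge_ratio": merged / created if created else None,
            # None marks spend with no merged PR, to review via tickets instead.
            "cost_per_merged_pr": totals["cost_usd"] / merged if merged else None,
        }
    return report


report = correlate(telemetry, merged_prs)
print(report)
```

A row with spend but no merged PRs isn't automatically waste. It's the cue to check the ticket tracker for work like incident response.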

Here’s the measurable impact that some Claude on Google Cloud customers have achieved with Claude Code:

  • Delivery Hero had a team overhaul a design system across 100 UI components. Claude Code did in minutes what would normally take a week of an engineer's time.
  • Shopify engineers build faster with Claude Code, and non-engineers are also building internal tools in minutes instead of days. Claude Code is expanding who can build at Shopify, not just speeding up the people already building.
  • Fifth Dimension engineers all use Claude Code on Google Cloud. Combined, they're writing over 300,000 lines of code a month with a 98% acceptance rate.

Getting started

The goal of this post is to help you feel comfortable with the tools and capabilities available for managing Claude Code costs on Google Cloud and demonstrating ROI. For platform engineers, these tools do more than show how your user base behaves: they give you the information you need to adjust governance and settings as usage changes.

It’s a continuous loop: start with reasonable defaults, such as an org-wide spend cap, a default model, and a model allowlist, then refine by role and team as usage data comes in. By tracking actual use and correlating those metrics with the value you’re getting, you can give stakeholders what they need to analyze the ROI and business impact of Claude Code.

[Figure: the control → track → prove framework as a continuous loop]

How organizations use Claude Code on Google Cloud, and the value they derive from it, will evolve as the work we delegate to Claude grows deeper and more diverse. The control → track → prove framework outlined here is a stable starting point for measuring the cost, usage, and outcomes of your Claude Code deployment.
