How to prepare for AI-driven code modernization projects

How to organize AI-driven modernization projects for critical systems and regulated enterprises.

  • Product: Claude Code
  • Authors: Jonah Ezekiel, Lexie Tonelli
  • Date: September 23, 2026
  • Reading time: 19 min

In our Notes from the Field series, Anthropic forward deployed engineers share best practices inspired by real customer deployments. This article draws on our experience managing large code modernization projects.

Code modernizations once scoped as multi-year, all-hands efforts can now finish in months (or weeks), but the organizational work on either side often remains the same.

For example, every change to a critical banking system must go through change management, review, and approval. These processes are rigorous because regulators, auditors, and the business require them to be.

Those processes are what make critical systems trustworthy, and they were built on the assumption that a human wrote each change and a human would review each diff. Once agents accelerate writing the changes, the bottleneck shifts from producing changes to mobilizing the organization around them.

This article covers the work enterprises must do before the modernization takes place: defining what done means, what evidence a change must carry, how certified changes will reach production, and what has to be staged so the run can start.

We break this process into six steps:

  1. Define the target: the tech stack and behavior the modernized code must have.
  2. Create the certificate: the conditions that the changes must meet to be considered correct in the target state.
  3. Set the promotion policy: the path by which certified changes get into production at the rate they’re produced.
  4. Put the prerequisites in place: environment, CI/CD, review capacity, and approvals.
  5. Build and refine the agentic workflow: the custom Claude Code dynamic workflow that splits the modernization into many smaller, parallel subagent workstreams, each producing changes. It is built around the target, certificate, and promotion policy.
  6. Run the modernization: prove the workflow end to end on a small partition of the codebase, then scale.

Step 1: Define the target

The target is the end state of the modernization. The desired end state determines which of the three kinds of modernization you are doing, detailed in the table below.

Determine the modernization type

| Type | What it is | Choose when | The target is |
| --- | --- | --- | --- |
| Uplift | Same-stack version bump (e.g., C++11 → C++20). | The stack is fine but the version has fallen behind: end-of-life runtimes, unpatched security issues, dependencies you can no longer upgrade. | A runtime version and package set. |
| Transform | Cross-stack rewrite that keeps behavior fixed (e.g., COBOL → Java). | The stack is the problem to resolve and the behavior is trusted. | Everything needed for an uplift, plus the language, frameworks, and architectural conventions the new code must follow. |
| Reimagine | Greenfield rebuild on a new architecture with modified behavior. | The behavior needs to be changed alongside the code. | Everything needed for a transform, plus a written behavioral spec for the new system. |

Which type of modernization to pursue is often debated inside an organization. In our experience, the people closest to production want the stack swapped with behavior held constant to contain risk (transform modernization). On the other side are often the engineers who have lived with the codebase and want the modernization to pay down tech debt, along with business stakeholders who want to use the opportunity to name new requirements (reimagine modernization).

Both positions are reasonable, but if the question is left unresolved, it resurfaces later as an argument over whether a given change is “correct.” Building consensus on which path to take adds initial friction but streamlines the project as a whole.

Map the codebase and create the behavioral spec

Understanding the current system is often a good first step toward defining the target. Extracting what the old code actually does into an inventory of current behavior makes it easier to decide which parts should be changed or dropped, and therefore whether the modernization is a transform or a reimagine. It also often reveals unknown business logic and edge cases.

Claude can do much of that discovery by mapping dependencies and documenting workflows that nobody remembers building. The code modernization plugin’s assess, map, and extract-rules commands mine business rules with source citations that engineers can then review.
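
Source citations are useful partly because they can be checked mechanically before an engineer spends time on them. Here is a minimal sketch of that check. The `ExtractedRule` fields, the file name, and the COBOL snippet are all hypothetical and are not the plugin's actual output format.

```python
from dataclasses import dataclass


@dataclass(frozen=True)
class ExtractedRule:
    """Hypothetical record shape for a mined business rule."""
    statement: str   # the rule in plain language
    path: str        # file the rule was mined from
    first_line: int  # 1-indexed, inclusive
    last_line: int   # 1-indexed, inclusive
    excerpt: str     # text quoted from the cited lines


def citation_holds(rule: ExtractedRule, sources: dict[str, str]) -> bool:
    """Return True if the quoted excerpt appears in the cited line range."""
    text = sources.get(rule.path)
    if text is None or not rule.excerpt:
        return False
    lines = text.splitlines()
    if not 1 <= rule.first_line <= rule.last_line <= len(lines):
        return False
    cited = "\n".join(lines[rule.first_line - 1:rule.last_line])
    return rule.excerpt in cited


# Hypothetical legacy source and two candidate citations for the same rule.
sources = {"FEES.cbl": "IF BALANCE < 100\n    ADD 5 TO FEE\nEND-IF\n"}
good = ExtractedRule("Low balances incur a fee", "FEES.cbl", 1, 2, "ADD 5 TO FEE")
stale = ExtractedRule("Low balances incur a fee", "FEES.cbl", 3, 3, "ADD 5 TO FEE")

print(citation_holds(good, sources))   # True
print(citation_holds(stale, sources))  # False
```

A passing check only shows that the citation points at real code. Whether the plain-language statement describes that code correctly is still for the reviewing engineer to judge.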

However, Claude’s discovery alone may not fully capture how a legacy system behaves. Internal documentation and interviews with business users and developers can fill those gaps. Gathering this context takes time upfront, but its quality shapes every decision the workflow makes later.

For a reimagine, defining the target requires additional work: write down a detailed behavioral spec and agree on it with user groups.

Figure: An interactive dependency map example from the code modernization plugin.

Establish the project’s justification and goals

Alongside defining the target, the organization should consider why the modernization is worth undertaking at all. Modernizing legacy systems can reduce ongoing maintenance and operational costs; however, in our experience, cost reduction has not been the driving goal of most modernization projects.

“Risk reduction is often the most important modernization benefit. Consider the risk of not doing the modernization when debating whether or not to undergo the project.”

For example, a system carrying unpatched vulnerabilities can mean a cyber breach or an outage severe enough to put the business itself at risk. An unsupported runtime or a shrinking pool of engineers who understand the system exacerbates the risk.

Agentic coding tools like Claude Code have shortened modernization timelines, but budgets are still hard to estimate, which leads to inertia. We have published the costs of some of our large-scale modernizations, as have others. These can serve as a rough baseline, and the note on cost near the end of this article offers additional guidance on budget projections.

The main challenge in initiating these projects is usually securing consensus and commitment from the teams that own the system and the teams that depend on it. Building the business case and setting the project’s goals, often at the leadership level, makes this part of the process easier. It also helps anchor the tradeoffs in the certificate and promotion policy that follow. When stakeholders disagree over how much risk a change can carry, the risk of not modernizing is the counterweight.

Step 2: Define the certificate

The certificate is the set of conditions or tests that every modernization change must meet. Pick the conditions that give the strongest cumulative evidence that the change is correct against the target.

Each condition should be checkable without a human in the loop, so the agentic workflow can iterate on a change until it meets the certificate, or flag it for human review if it never does.
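
That iterate-or-flag loop might look like the sketch below. It assumes each condition is a function returning pass or fail, and that `propose` stands in for whatever invokes the agent. The names, the three-attempt limit, and the toy Python 2 to 3 change are hypothetical.

```python
import ast
from collections.abc import Callable
from dataclasses import dataclass


@dataclass
class Outcome:
    status: str        # "certified" or "needs_human_review"
    change: str        # the last change proposed
    failed: list[str]  # conditions still failing, if any
    attempts: int


def certify(
    propose: Callable[[list[str]], str],
    checks: dict[str, Callable[[str], bool]],
    max_attempts: int = 3,  # assumed retry budget
) -> Outcome:
    change, failed = "", []
    for attempt in range(1, max_attempts + 1):
        # The names of the failed conditions are fed back as guidance.
        change = propose(failed)
        failed = [name for name, check in checks.items() if not check(change)]
        if not failed:
            return Outcome("certified", change, [], attempt)
    return Outcome("needs_human_review", change, failed, max_attempts)


def parses(change: str) -> bool:
    """One automated condition: the change is valid Python 3 syntax."""
    try:
        ast.parse(change)
    except SyntaxError:
        return False
    return True


def fake_agent(failed: list[str]) -> str:
    """Hypothetical stand-in for the agent: fixes the syntax once told to."""
    return 'print("hi")' if "parses" in failed else 'print "hi"'


result = certify(fake_agent, {"parses": parses})
print(result.status, result.attempts)  # certified 2
```

Returning the list of failing conditions with a flagged change gives the human reviewer a starting point instead of a bare rejection.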

What goes into the certificate depends on the target, but will usually draw from this list:

  • The original test suite passes
  • Claude-authored tests written during the modernization all pass
  • Test coverage meets an agreed threshold
  • Performance benchmarks stay within an agreed bound
  • Independent adversarial reviews by Claude, each in a fresh context window, find no blocking issues
  • For user interfaces, Claude-driven computer use finds no regressions
  • Current and target versions produce the same output from the same input, which can be live, recorded, or Claude-generated
  • Persisted state and wire formats round-trip between current and target versions
  • Changes run in staging for an agreed period with no regressions in error rates, latency, or alerts
  • Static analysis and security scans show no new findings
  • For compiled targets, the build is clean and type checks pass

“Write the certificate with the people who will review and promote changes into production. Bring in the developers, user groups, and business leads who depend on the codebase now, while the certificate and agentic workflow are still being designed.”

Their expertise shapes what the certificate measures, and their early involvement is what earns their buy-in when changes reach review. A good check on the finished certificate is whether they would be comfortable merging on the certificate's evidence alone. If they see their own bar in it, the promotion policy in Step 3 can be lighter.
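
One way to let reviewers see their own bar in the certificate is to write it as plain data they can read and edit. The sketch below encodes a few of the conditions listed above. The metric names and thresholds are illustrative assumptions, not recommended values.

```python
import operator

OPS = {"<=": operator.le, ">=": operator.ge}

# Hypothetical metric names and bounds, to be agreed with reviewers.
CERTIFICATE = {
    "original_tests_failed": ("<=", 0),
    "coverage_pct": (">=", 85.0),
    "p99_latency_ratio": ("<=", 1.05),  # target latency / current latency
    "output_mismatches": ("<=", 0),
    "new_scan_findings": ("<=", 0),
}


def evaluate(evidence: dict[str, float]) -> dict[str, str]:
    """Report pass, fail, or missing for every condition in the certificate."""
    report = {}
    for metric, (op, bound) in CERTIFICATE.items():
        if metric not in evidence:
            report[metric] = "missing"
        elif OPS[op](evidence[metric], bound):
            report[metric] = "pass"
        else:
            report[metric] = "fail"
    return report


def is_certified(evidence: dict[str, float]) -> bool:
    """Absent evidence never counts as a pass."""
    return all(status == "pass" for status in evaluate(evidence).values())


# Illustrative evidence for one change; the security scan has not run yet.
evidence = {
    "original_tests_failed": 0,
    "coverage_pct": 91.2,
    "p99_latency_ratio": 1.01,
    "output_mismatches": 0,
}
print(evaluate(evidence)["new_scan_findings"])  # missing
print(is_certified(evidence))                   # False
```

Keeping “missing” distinct from “fail” tells a reviewer whether the change is wrong or the evidence pipeline is incomplete.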

What the certificate checks against, and how, depends on the modernization type.

  • For an uplift modernization, parity is against the original codebase, and the original test suite can be the core of the certificate.
  • For a transform modernization, parity is also against the original codebase, but the original test suite rarely runs on the new stack. Replay of production traffic, differential testing between old and new, and a prod-parallel deployment do most of the work instead.
  • For a reimagine modernization, the certificate is anchored in the behavioral spec. This is the hardest case. A spec is less objective than an existing system to diff against, so more model judgment is involved, which can lead to more variable outcomes. Here, the certificate leans on tests written from the spec, independent adversarial reviews by Claude that check each change against the spec, and differential checks where the new system keeps the old one’s behavior. Expect to revise the certificate as the spec is clarified: gaps in the spec show up here first.
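
Differential testing, which the transform and reimagine cases both rely on, feeds the same inputs to both versions and reports any disagreement. The following is a minimal sketch, assuming both versions can be called as functions; in practice they would likely sit behind process or network boundaries. The rounding functions and the `intended_change` hook are hypothetical.

```python
from collections.abc import Callable, Iterable
from decimal import ROUND_HALF_EVEN, ROUND_HALF_UP, Decimal


def observe(fn: Callable[[str], str], value: str) -> tuple[str, str]:
    """Treat errors as behavior too, so both versions must fail alike."""
    try:
        return ("ok", fn(value))
    except Exception as exc:
        return ("error", type(exc).__name__)


def differential_test(
    old: Callable[[str], str],
    new: Callable[[str], str],
    inputs: Iterable[str],
    intended_change: Callable[[str], bool] = lambda value: False,
) -> list[str]:
    """Return the inputs on which old and new disagree unexpectedly."""
    return [
        value
        for value in inputs
        if not intended_change(value) and observe(old, value) != observe(new, value)
    ]


# Hypothetical pair: the rewrite silently changed the rounding mode.
def legacy_round(amount: str) -> str:
    return str(Decimal(amount).quantize(Decimal("0.01"), rounding=ROUND_HALF_UP))


def modern_round(amount: str) -> str:
    return str(Decimal(amount).quantize(Decimal("0.01"), rounding=ROUND_HALF_EVEN))


recorded = ["10.004", "10.005", "10.015", "not-a-number"]
mismatches = differential_test(legacy_round, modern_round, recorded)
print(mismatches)  # ['10.005']
```

For a transform, `intended_change` would stay at its default. For a reimagine, it would exclude the inputs where the spec deliberately departs from the old behavior, leaving those to spec-derived tests.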

Older systems often have thin test coverage, flaky tests, and little telemetry. Part of defining the certificate is identifying these gaps. If it will be difficult to support a strong certificate, one of the most useful things to do at this step is to use Claude to build the missing evidence, whether that’s standing up a prod-parallel setup, building a replay harness, or writing more tests.
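
As one example of finding these gaps, rerunning the existing suite several times against unchanged code shows which tests can serve as evidence. This sketch assumes the pass/fail history has already been collected; the test names and the five-run minimum are hypothetical.

```python
def classify_tests(
    history: dict[str, list[bool]],
    min_runs: int = 5,  # assumed minimum before drawing a conclusion
) -> dict[str, str]:
    """Label each test from repeated runs against the same, unchanged code."""
    labels = {}
    for name, runs in history.items():
        if len(runs) < min_runs:
            labels[name] = "insufficient_data"
        elif all(runs):
            labels[name] = "stable"
        elif not any(runs):
            labels[name] = "broken"
        else:
            labels[name] = "flaky"  # same code, different results
    return labels


# Hypothetical results from rerunning the legacy suite.
history = {
    "test_interest": [True] * 5,
    "test_batch_close": [True, False, True, True, False],
    "test_export": [False] * 5,
}
labels = classify_tests(history)
usable = [name for name, label in labels.items() if label == "stable"]
print(usable)  # ['test_interest']
```

A few clean runs do not prove a test is deterministic, so “stable” here means only that no flakiness was observed. Flaky and broken tests become the backlog for repair.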

Step 3: Set the promotion policy

Agents will produce changes far faster than any human team can review them diff by diff. The promotion policy is a tiered review path, written down and agreed in advance, that sets the depth of human review for each change so the modernization can finish on an acceptable timeline.

As with the certificate, work through this step with the reviewers, and fit it into your organization's existing change-management process wherever you can. The details will differ by organization and the risk tradeoffs it faces, but a few rules hold everywhere:

  • Tier changes by blast radius and agent confidence. Use your organization's own change or risk classification if it has one. Keep full human review for critical paths.
  • Fix recurring flags at the source. Group and analyze the flagged changes over time. When the same kind of flag keeps recurring, fix the cause in the agentic workflow or the certificate rather than reviewing each one.
  • Design the output format with the reviewers. Agree on what information and format make review the fastest, and what signals give more confidence than others. Have them review early sample outputs in Step 5.
  • Allocate subject matter expert (SME) time effectively. SMEs won't read every final diff, but their judgment is still the scarce input. Make it easy for them to go straight to the changes in the highest-risk tiers, and to the flagged agent decisions within each one, without wading through large diffs. A small number of expert hours then covers the changes that carry the most risk.
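
The tiering and SME allocation rules above can be sketched as a small routing function. The three tier names, the use of dependent count as a proxy for blast radius, and the thresholds are all assumptions; your own risk classification should replace them where one exists.

```python
from dataclasses import dataclass
from enum import IntEnum


class Tier(IntEnum):
    """Hypothetical tiers; a higher value means deeper human review."""
    SAMPLED = 1
    FOCUSED = 2
    FULL = 3


@dataclass(frozen=True)
class Change:
    name: str
    certified: bool
    critical_path: bool
    dependents: int      # assumed proxy for blast radius
    confidence: float    # agent confidence, 0.0 to 1.0
    flags: int           # agent decisions flagged for a human


def review_tier(change: Change) -> Tier:
    if change.critical_path or not change.certified:
        return Tier.FULL
    # Assumed thresholds, to be agreed with reviewers in advance.
    if change.dependents > 20 or change.confidence < 0.9 or change.flags > 0:
        return Tier.FOCUSED
    return Tier.SAMPLED


def review_queue(changes: list[Change]) -> list[str]:
    """Order changes so SMEs see the highest tier and widest reach first."""
    ranked = sorted(
        changes, key=lambda c: (review_tier(c), c.dependents), reverse=True
    )
    return [c.name for c in ranked]


changes = [
    Change("log-format", True, False, 2, 0.98, 0),
    Change("settlement", True, True, 5, 0.99, 0),
    Change("date-utils", True, False, 40, 0.95, 0),
]
print(review_queue(changes))  # ['settlement', 'date-utils', 'log-format']
```

Checking the critical path first means high agent confidence can never downgrade the review of a critical change.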

Many of these rules front-load SME hours by engaging them early in the project. Their feedback tunes the certificate and the agentic workflow before the full modernization begins.

Their sign-off on the samples also becomes further justification for a lighter review path where there is high confidence. This is the reverse of the traditional, non-agentic pattern, where review happens at the end.

Figure: The path of a change from generation to production.

The promotion policy should also reflect where the modernization sits on the spectrum between speed and review depth. A modernization racing to a hard deadline, such as a runtime losing support, needs a faster policy with lighter human review and an explicit agreement to accept more risk per change.

A modernization on a longer timeline can afford deeper human review and a slower cutover. Stakeholders will land on different points of this spectrum depending on their risk appetite and constraints, so it is worth locking in a shared position before the work starts.
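
A back-of-the-envelope model can make the tradeoff concrete for that conversation. This sketch assumes human review is the bottleneck, and every number and tier name in it is a made-up placeholder rather than data from a real project.

```python
def review_weeks(
    changes: dict[str, int],            # changes expected in each tier
    hours_each: dict[str, float],       # reviewer hours per reviewed change
    share_reviewed: dict[str, float],   # fraction a human actually reads
    hours_per_week: float,              # total reviewer capacity
) -> float:
    total_hours = sum(
        count * share_reviewed[tier] * hours_each[tier]
        for tier, count in changes.items()
    )
    return total_hours / hours_per_week


# Hypothetical inputs for illustration only.
changes = {"high": 200, "medium": 800, "low": 4000}
hours_each = {"high": 2.0, "medium": 0.5, "low": 0.25}

deep = review_weeks(changes, hours_each, {"high": 1, "medium": 1, "low": 1}, 60)
fast = review_weeks(changes, hours_each, {"high": 1, "medium": 1, "low": 0.1}, 60)
print(f"{deep:.1f} weeks vs {fast:.1f} weeks")  # 30.0 weeks vs 15.0 weeks
```

With these placeholder inputs, sampling only the lowest-risk tier halves the timeline while leaving review of the other tiers untouched.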

In a regulated environment, taking a lighter human review path for any change can cause real discomfort. Individual approvers hesitate to sign off because they carry the risk of a bad change, while leadership carries the larger risk of an aging system.

In our experience, it is best to have the directive for the promotion policy come from the top of the organization. It is also better to agree on it beforehand so responsibility for a bug that reaches production is shared, not pinned on whoever approved the change.

“All of this still depends on a certificate detailed enough to serve as real evidence, and on reviewers who understand how Claude arrived at a change well enough to trust it.”

Step 4: Put the prerequisites in place

Much of this step runs through teams outside the modernization: platform or infrastructure for the host, QA or release engineering for test capacity, security and compliance for approvals. These teams usually have their own backlogs and approval processes, so open the conversations as soon as you have identified the requirements, often while Steps 1 through 3 are still underway.

Environment

  • A dedicated remote host for running the workflow with the codebase and other relevant sources reachable by Claude
  • Test capacity as required by the certificate
  • Anything that strengthens the certificate: production telemetry, a prod-parallel setup, or production data for replay

Codebase and CI/CD

  • A dependency map of the codebase, grounded in build and compile logs, import analysis, or runtime traces. Note: the plugin’s map command is a good starting point, but larger or older codebases may need more extensive upfront work
  • Planned treatment of any dependencies or packages, as part of the target definition
  • A compatibility check ready to add to CI/CD, if needed
  • An agreed code-freeze policy, if you are modernizing in place
  • A communication plan for active developers covering any code freezes and new compatibility requirements
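
To illustrate why the dependency map benefits from more than one source, here is a minimal sketch of import analysis for a Python codebase, merged with edges seen at runtime. It is not how the plugin’s map command works, it ignores relative imports, and the module names are hypothetical.

```python
import ast


def static_imports(sources: dict[str, str]) -> dict[str, set[str]]:
    """Map each module to the in-repo modules it imports with absolute names."""
    graph = {}
    for module, text in sources.items():
        names: set[str] = set()
        for node in ast.walk(ast.parse(text)):
            if isinstance(node, ast.Import):
                names.update(alias.name for alias in node.names)
            elif isinstance(node, ast.ImportFrom) and node.level == 0 and node.module:
                names.add(node.module)
                # "from pkg import mod" may name a submodule.
                names.update(f"{node.module}.{alias.name}" for alias in node.names)
        graph[module] = (names & set(sources)) - {module}
    return graph


def add_runtime_edges(
    graph: dict[str, set[str]], traced: list[tuple[str, str]]
) -> dict[str, set[str]]:
    """Return a copy of the graph with (caller, callee) trace edges added."""
    merged = {module: set(deps) for module, deps in graph.items()}
    for caller, callee in traced:
        merged.setdefault(caller, set()).add(callee)
    return merged


# Hypothetical modules; billing loads "tax" dynamically.
sources = {
    "billing": "import importlib\nimport ledger\nimportlib.import_module('tax')\n",
    "ledger": "from util import cents\n",
    "util": "",
    "tax": "",
}
static = static_imports(sources)
full = add_runtime_edges(static, [("billing", "tax")])
print(sorted(static["billing"]))  # ['ledger']
print(sorted(full["billing"]))    # ['ledger', 'tax']
```

Static analysis misses the dynamic load, while runtime traces miss any path that was never exercised, so the two sources cover different gaps.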

Teams and review

  • Agreement from other teams that depend on the codebase on how they take part, like signing off on the certificate or reviewing under the promotion policy, with reviewer time set aside

Security and compliance

  • A model access path for Claude Code approved for source code
  • Least-privilege access for the agentic workflow: write only to modernization branches and no production credentials
  • Secrets and PII scrubbed or masked from the modernization branch
  • Every change traceable, with each PR linked to its agent transcript and certificate evidence
  • License and vulnerability checks on new dependencies
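
Several of these requirements can also be double-checked on every PR. The sketch below assumes a hypothetical `modernization/` branch prefix and hypothetical PR fields. Its regular expression is a crude tripwire, not a replacement for a dedicated secret scanner, and write restrictions should be enforced by repository permissions rather than by this check alone.

```python
import re
from dataclasses import dataclass

# Assumed pattern: catches only obvious quoted credentials.
SECRET = re.compile(
    r"(password|secret|api[_-]?key)\s*[=:]\s*['\"][^'\"]+['\"]", re.IGNORECASE
)


@dataclass(frozen=True)
class PullRequest:
    """Hypothetical PR metadata."""
    branch: str
    transcript_ref: str  # link or ID of the agent transcript
    evidence_ref: str    # link or ID of the certificate evidence
    diff: str            # unified diff text


def compliance_problems(pr: PullRequest) -> list[str]:
    problems = []
    if not pr.branch.startswith("modernization/"):
        problems.append("not a modernization branch")
    if not pr.transcript_ref:
        problems.append("missing agent transcript")
    if not pr.evidence_ref:
        problems.append("missing certificate evidence")
    # Scan added lines only, skipping the "+++" file header.
    added = (
        line[1:]
        for line in pr.diff.splitlines()
        if line.startswith("+") and not line.startswith("+++")
    )
    if any(SECRET.search(line) for line in added):
        problems.append("possible secret in diff")
    return problems


pr = PullRequest("modernization/ledger", "run-17", "", '+++ b/db.py\n+password = "x"\n')
print(compliance_problems(pr))
# ['missing certificate evidence', 'possible secret in diff']
```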

Step 5: Build and refine the agentic workflow

Use Claude Code to develop a customized dynamic workflow for modernizing the codebase.

We recommend starting with the code modernization plugin and putting everything the workflow may need where Claude can reach it, either on the file system or over MCP. This includes the target, certificate, promotion policy, codebase, documentation, and whatever data sources or tooling the certificate requires. You can give this article to Claude as context too. Together, these form the central knowledge base for the project.

With that in place, building the modernization workflow is the easy part. Have SMEs review Claude’s work as needed, including any codebase-specific skills or extracted rules, before anything downstream relies on it.

Refine what you've built by applying it to small parts of the codebase, with SMEs reviewing the changes it produces, the agents’ process, and the evidence that the certificate was met.

“You should modify the workflow, not each change, when issues surface. The goal is confidence that, once scaled, changes will meet the certificate almost everywhere and reviewers will be comfortable merging under the promotion policy.”
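
One simple way to tell a workflow problem from a one-off is to count how many distinct changes share the same kind of issue. This is a minimal sketch, assuming issues are already labeled by kind; the labels, change IDs, and 10% cutoff are hypothetical.

```python
from collections import defaultdict


def recurring_issues(
    issues: list[tuple[str, str]],  # (change ID, kind of issue)
    total_changes: int,
    min_share: float = 0.10,        # assumed cutoff for "recurring"
) -> list[tuple[str, float]]:
    """Return issue kinds that affect at least min_share of changes."""
    changes_by_kind: defaultdict[str, set[str]] = defaultdict(set)
    for change_id, kind in issues:
        # A set counts each change once, however often it was flagged.
        changes_by_kind[kind].add(change_id)
    shares = [(kind, len(ids) / total_changes) for kind, ids in changes_by_kind.items()]
    frequent = [item for item in shares if item[1] >= min_share]
    return sorted(frequent, key=lambda item: item[1], reverse=True)


# Hypothetical findings from a trial of 20 changes.
issues = [
    ("pr-1", "date-format"),
    ("pr-2", "date-format"),
    ("pr-2", "date-format"),
    ("pr-5", "date-format"),
    ("pr-7", "null-handling"),
]
print(recurring_issues(issues, total_changes=20))  # [('date-format', 0.15)]
```

Here the date-format issue would justify a new skill, rule, or certificate condition rather than three separate fixes.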

Step 6: Run the modernization

First, complete the modernization end to end on a small part of the codebase, including reviewing and landing the changes through the promotion policy. Fix anything that doesn’t work while it’s still cheap, repeat the process until you are confident, then scale to the full codebase.

While transform and reimagine modernizations involve building the target alongside the existing system and cutting over once complete, an uplift has a second option: modernizing in place on the live codebase while development continues.

This is the usual choice when the system cannot be taken down, or when the codebase changes so quickly that it’s difficult to keep a separate modernized copy up to date. What we have seen work in this case is splitting the codebase into logical partitions from the leaves of the dependency graph inward, freezing and modernizing one partition at a time, and gating CI/CD so new commits cannot undo a partition once it has been modernized.
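
The ordering and the gate can be sketched together. This assumes “leaves” means partitions that depend on no other partition and that the partition graph has no cycles. The partition names, states, and `commit_allowed` arguments are hypothetical.

```python
from graphlib import TopologicalSorter

# Hypothetical partitions, each mapped to the partitions it depends on.
DEPENDS_ON = {
    "util": set(),
    "ledger": {"util"},
    "payments": {"ledger", "util"},
    "api": {"payments"},
}

# static_order yields dependencies before dependents and raises
# graphlib.CycleError if the graph contains a cycle.
order = list(TopologicalSorter(DEPENDS_ON).static_order())


def commit_allowed(
    touched: set[str],
    state: dict[str, str],  # "pending", "frozen", or "modernized"
    from_modernization: bool,
    passes_compat_check: bool,
) -> bool:
    """CI gate: respect the freeze and protect finished partitions."""
    for partition in touched:
        if state[partition] == "frozen" and not from_modernization:
            return False
        if state[partition] == "modernized" and not passes_compat_check:
            return False
    return True


state = {"util": "modernized", "ledger": "frozen", "payments": "pending", "api": "pending"}
print(order)  # ['util', 'ledger', 'payments', 'api']
print(commit_allowed({"api"}, state, False, False))     # True
print(commit_allowed({"ledger"}, state, False, True))   # False
print(commit_allowed({"util"}, state, False, False))    # False
```

Partitions that depend on each other in a cycle would need to be merged into one partition, or the cycle broken, before an order like this exists.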

A note on cost

We often get asked what a modernization like this will cost in tokens. Each modernization effort is different, but the main cost drivers include:

  • How much of the codebase has to be read versus changed;
  • How involved the certificate is (verification, not writing the change, is usually the larger share in a regulated environment);
  • How much new test writing and test repair the certificate demands; and
  • How much reconciliation work comes from other teams merging around you while the run is in progress.
“When completing the modernization on a small part of the codebase, measure token-usage and use that to extrapolate for the rest of the run. Treat anything the pilot couldn’t see, such as reconciliation on a live codebase, as an unknown. This way you can get an estimate for the cost floor for the full modernization.”
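
Because the cost drivers scale on different units, it can help to extrapolate each one separately. This sketch assumes linear scaling within each phase, and the phase names and figures are invented placeholders, not measurements.

```python
from dataclasses import dataclass


@dataclass(frozen=True)
class Phase:
    pilot_tokens: int
    pilot_units: int  # e.g., lines read or changes verified in the pilot
    full_units: int   # the same unit, estimated for the full codebase


def token_floor(phases: dict[str, Phase]) -> dict[str, float]:
    """Scale each phase linearly by its own driver (an assumption)."""
    return {
        name: p.pilot_tokens * p.full_units / p.pilot_units
        for name, p in phases.items()
    }


# Placeholder pilot data. Reconciliation is absent because the pilot
# could not observe it, which is why the total is a floor.
pilot = {
    "read": Phase(2_000_000, 50_000, 1_000_000),   # lines read
    "write": Phase(1_000_000, 10_000, 150_000),    # lines changed
    "verify": Phase(5_000_000, 40, 800),           # changes certified
    "tests": Phase(1_500_000, 40, 800),            # changes needing tests
}
estimate = token_floor(pilot)
print(f"{sum(estimate.values()) / 1e6:.0f}M tokens")  # 185M tokens
```

The estimate is only as good as the pilot partition is representative, so a pilot on unusually simple code will understate the floor.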

Measurements from the pilot also show where to optimize your agentic workflow for cost. Find the parts of the workflow that consumed the most tokens and consider how to make them more efficient. Move compute-heavy verification signals behind cheaper gates so they only run once easier checks have passed.
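
Gating amounts to running checks from cheapest to most expensive and stopping at the first failure. Below is a minimal sketch; the gate names, relative costs, and canned results are hypothetical.

```python
from collections.abc import Callable
from dataclasses import dataclass
from typing import Optional


@dataclass(frozen=True)
class Gate:
    name: str
    cost: float                # relative cost, e.g., from pilot measurements
    check: Callable[[], bool]


def run_gates(gates: list[Gate]) -> tuple[Optional[str], float]:
    """Return the first failing gate (or None) and the total cost spent."""
    spent = 0.0
    for gate in sorted(gates, key=lambda g: g.cost):
        spent += gate.cost
        if not gate.check():
            return gate.name, spent  # costlier gates never run
    return None, spent


# Hypothetical gates with canned results: the unit tests fail.
gates = [
    Gate("adversarial_review", 50, lambda: True),
    Gate("build", 1, lambda: True),
    Gate("traffic_replay", 20, lambda: True),
    Gate("unit_tests", 3, lambda: False),
]
print(run_gates(gates))  # ('unit_tests', 4.0)
```

A change that passes still pays for every gate, so the savings come entirely from failed attempts that exit early.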

Consider using models that balance cost and capability, like Sonnet, for the mechanical, high-volume work the certificate fully checks. Reserve more capable models for hard transformations and for the adversarial reviews that verify correctness.

You can also escalate to a more expensive model when a less expensive one fails to meet the certificate, but analyze retry rates carefully while piloting, since several cheap attempts can cost more than one expensive one. If you give Claude access to both the workflow and the pilot data, it can do much of this analysis with you.
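
A simple expected-cost model shows where the crossover sits. It assumes cheap attempts succeed independently with the same probability, that each cost includes verification, and that the expensive path costs the same whether or not cheap attempts came first. The numbers are illustrative, not real pricing.

```python
def expected_cost(
    cheap_cost: float,
    pass_rate: float,       # chance one cheap attempt meets the certificate
    max_cheap_tries: int,
    expensive_cost: float,  # total cost of finishing on the expensive model
) -> float:
    """Expected cost of trying the cheap model first, then escalating."""
    fail_rate = 1 - pass_rate
    # Attempt i + 1 happens only if the previous i attempts all failed.
    cheap = sum(cheap_cost * fail_rate**i for i in range(max_cheap_tries))
    # Escalation happens only if every cheap attempt failed.
    return cheap + fail_rate**max_cheap_tries * expensive_cost


# Hypothetical costs: cheap attempt = 1, expensive path = 4.
easy = expected_cost(1, 0.8, 3, 4)
hard = expected_cost(1, 0.2, 3, 4)
print(f"{easy:.2f} {hard:.2f}")  # 1.27 4.49
```

Under these assumptions, starting cheap wins only when the pass rate exceeds the ratio of cheap cost to expensive cost (0.25 here). Real retries are often correlated, since a change that fails once tends to fail again, which favors escalating sooner.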

Beyond the modernization

The modernized codebase is one output. The others are the workflow that produced it, a written certificate for what counts as correct, a promotion policy your change-management process has already accepted, and an evidence trail for every change that landed. Codify the playbook as a reusable asset, so the pattern is already in place for the next upgrade or rewrite.

Our forward deployed engineers work through these steps with customers on their most critical systems. If you're preparing a modernization, talk to our team.
