How Warp builds self-improving agents on Claude

Learn how Warp devised a simple development pattern that anyone can use to create self-improving agents.

  • Product: Claude Platform
  • Author: Michael Segner
  • Date: August 26, 2026
  • Reading time: 10 min

In our series, we highlight how startups are transforming their industries with AI. In this article, we share how Warp turned stateless user feedback into a self-improvement loop for its agents.

The quick pitch

  • Name: Warp
  • Founded: 2020
  • Founders: Zach Lloyd (CEO)
  • Stack: Rust, Golang, GitHub Actions, internal agent orchestration platform (Oz), Claude Platform
  • Growth: $73M raised. 800K monthly developers build on Warp. 56% of the Fortune 500 uses Warp. 10M Claude Code sessions run inside Warp to date, 400K+ per week. 40M total Warp Agent conversations.

Agents need to handle recurring tasks reliably and effectively. A first-pass prompt that gets 80% of the task right can still create a noisy, annoying experience for the user. Warp learned this the hard way and let the lesson inform its product strategy, improving the experience for nearly 1M developers worldwide.

Warp, the AI-powered terminal and agentic development environment, builds on the Claude Platform. The team ran into this “noisy experience” problem with its internal code review agent: engineers complained that it left unhelpful comments and produced low-quality output.

The team initially tried stopgap solutions, like manually rewriting the prompt based on observed code review failures. This made output more usable but didn’t scale. Improving context files like AGENTS.md also helped, but was far from a complete fix.

Ultimately, they realized the real issue: whatever an agent's purpose, the feedback it receives typically disappears when the session ends, removing critical context from the agentic loop. Their solution was an Agent Skills-based framework for self-improving agents, in which feedback compounds over time to continually refine agent output.

Read on to learn how they built it with skills on top of the Claude Platform.

Agent self-improvement loops built on skills

The central technique is a self-improvement loop built on skills, which are file-based encodings of knowledge that keep instructions out of the raw prompt. Warp arrived at a self-improving agent architecture consisting of two skills, with human feedback in between.

The inner/base skill holds the functional domain knowledge and instructions. For example, when a PR is opened, Warp’s code review agent uses that base skill, along with its context, to produce a review.
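
A minimal sketch of a base-skill run, not Warp's code. It shows why keeping knowledge in a file matters: the skill is read fresh for every task, so an edit changes behavior on the next run. The function names, the file contents, and fake_model are hypothetical, and handing the whole skill to the model is a simplification of the agent looking it up.

```python
from pathlib import Path
from tempfile import TemporaryDirectory
from typing import Callable


def run_base_skill(skill_path: Path, task: str, context: str,
                   model: Callable[[str, str], str]) -> str:
    """Run one task using whatever the skill file says right now."""
    # Read on every run instead of caching, so edits apply to the next task.
    skill = skill_path.read_text(encoding="utf-8")
    # Simplification: the full skill text is passed straight to the model.
    return model(skill, f"Task: {task}\n\nContext:\n{context}")


def fake_model(skill: str, request: str) -> str:
    """Hypothetical stand-in for a model call; echoes the skill's last line."""
    return f"Applied: {skill.splitlines()[-1]}"


with TemporaryDirectory() as tmp:
    path = Path(tmp) / "SKILL.md"
    path.write_text("# Code review\n- Look for repeated code.", encoding="utf-8")
    before = run_base_skill(path, "review PR", "<diff>", fake_model)

    # Simulate an edit to the skill landing between two runs.
    with path.open("a", encoding="utf-8") as f:
        f.write("\n- Follow the naming convention for globals.")
    after = run_base_skill(path, "review PR", "<diff>", fake_model)

print(before)  # Applied: - Look for repeated code.
print(after)   # Applied: - Follow the naming convention for globals.
```

The calling code is identical in both runs; only the file changed.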

Human feedback on agent output is a critical component of the self-improvement loop. For code review, this could be as simple as a thumbs up, but the more explicit the feedback, the better.

“A human could affirm, ‘this was a good, useful comment,’” Warp founder Zach Lloyd explains. “But the human could also give detailed reasons why a code review wasn't good. Specifics like ‘you suggested renaming this variable, but our code base convention is this type of global variable uses this particular naming context’ tell the agent how to do it right next time.”
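
One way to preserve that distinction is to store the reason alongside the verdict, so feedback that says why can be read first. This is a sketch under assumed names: the Feedback record, its fields, and the sample entries are all hypothetical.

```python
from dataclasses import dataclass


@dataclass(frozen=True)
class Feedback:
    """Hypothetical record of one human response to one agent suggestion."""
    suggestion: str   # what the agent said
    positive: bool    # thumbs up or thumbs down
    reason: str = ""  # free-text explanation; empty for a bare reaction

    @property
    def explicit(self) -> bool:
        # Feedback counts as explicit only if it carries a non-blank reason.
        return bool(self.reason.strip())


def explicit_first(items: list[Feedback]) -> list[Feedback]:
    # False sorts before True, and sorted() is stable, so explicit entries
    # come first and each group keeps its original order.
    return sorted(items, key=lambda fb: not fb.explicit)


# Illustrative entries, not real review data.
ranked = explicit_first([
    Feedback("Extract this repeated block", positive=True),
    Feedback("Rename this variable", positive=False,
             reason="Globals of this type follow a different convention."),
])
print(ranked[0].suggestion)  # Rename this variable
```

Bare reactions are kept rather than dropped, since they still indicate which suggestions landed.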

The outer/improver skill functions as an observer agent that runs on a schedule rather than per-task. It pulls the accumulated human feedback, compares what the agent suggested against how humans responded, and proposes a small, focused edit to the base skill.
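
A single improver pass might look roughly like this sketch: pair each suggestion with the human response, ask for a revised skill, and keep the result only if the edit is small. The improve function, the five-line cap, and fake_propose (a stand-in for the model call) are assumptions for illustration.

```python
import difflib
from typing import Callable, Optional


def improve(skill: str, pairs: list[tuple[str, str]],
            propose: Callable[[str, str], str],
            max_changed_lines: int = 5) -> Optional[str]:  # cap is an assumption
    """Return a small unified diff against the base skill, or None."""
    if not pairs:
        return None  # no feedback since the last scheduled run

    # Put what the agent suggested next to how the human responded.
    evidence = "\n".join(f"- Agent: {s}\n  Human: {r}" for s, r in pairs)
    revised = propose(skill, evidence)

    diff = list(difflib.unified_diff(
        skill.splitlines(), revised.splitlines(),
        fromfile="a/SKILL.md", tofile="b/SKILL.md", lineterm=""))
    # Skip the two file-header lines, then count added and removed lines.
    changed = [line for line in diff[2:] if line.startswith(("+", "-"))]
    if not changed or len(changed) > max_changed_lines:
        return None  # nothing to change, or too sweeping to be "focused"
    return "\n".join(diff)


def fake_propose(skill: str, evidence: str) -> str:
    """Hypothetical stand-in for the model; appends one fixed principle."""
    return skill + "\n- Check naming conventions before suggesting renames."


base = "# Code review\n- Look for repeated code."
feedback = [("Rename this variable", "Globals use a different convention.")]
patch = improve(base, feedback, fake_propose)
print(patch)
```

Returning a diff instead of overwriting the file leaves the change as a proposal that a person can inspect.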

Because skills are plain files, agents are extremely good at updating them. These updates, which are reviewable, approvable, and mergeable, can flow through a normal PR/code-review workflow; once merged, the next run of the inner skill inherits the improvement.

Warp now runs this pattern across its entire open-source repo, with separate spec-writing, review, and triage agents, each carrying its own self-improvement loop.

“File-based skills are a way of encoding knowledge for agents without putting that knowledge directly in the prompt, as something the agent can simply look up in the course of doing its job,” says Zach. “The framework is really simple actually: there's the base domain-specific skill and then there's the improver skill that refines that domain-specific skill. This simplicity is the beauty of this approach.”

How to write self-improving skills for agents

Here are some of the Warp team’s tried-and-true tips for writing self-improving skills for agentic loops:

  • Write principles, not rules. “Construct the skill as though you're instructing a smart person, not like you're programming a computer,” Zach says. “Including direction in the skill like ‘Look for repeated code’ provides better direction than exhaustive variable naming rules.”
  • Explain the why. Providing the rationale behind a rule lets the agent reason about the problem instead of following rigid instructions, so it generalizes better.
  • Make feedback effortless to give. Capture it where people already work, such as comments on a PR or issue, and collect it automatically, with no extra submission step. “Low friction is what keeps signal flowing,” Zach notes. “If you make it too hard you're not going to get the feedback and you're not going to be able to improve the skill.”
  • Keep skills small and use progressive disclosure. A good skill file isn't large; it references resource files and scripts rather than dumping everything into context at once.
  • Feedback quality > volume, but volume helps. A small amount of detailed, domain-specific feedback from a senior engineer can be worth more than lots of cursory feedback, because a binary thumbs up/down doesn't say why. “You can get really good signal even from a relatively small sample size if it's very detailed feedback from a person around domain-specific knowledge that the agent otherwise would have no way of getting,” Zach continues. “That said, the bigger the corpus of quality signal, the better. At Warp we're using a loop to manage our whole open source repo. We have hundreds of people contributing and we're doing thousands of code reviews.”
  • Put extra effort into the improver skill. Work on the improver skill (the observer agent) pays off beyond the immediate agent loop, because improver skills are highly reusable across use cases. “Outside of the domain-specific knowledge component, this is a fairly reusable mechanism: the improver skill for a code review agent is not that different from the improver skill for any other agent.”
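
The progressive disclosure tip can be sketched as three levels of loading: a short index up front, the skill body when it is relevant, and resource files only on demand. The sketch assumes each skill is a folder named after the skill, holding a SKILL.md with name and description frontmatter; the helper functions, the naive frontmatter parser, and the file contents are hypothetical.

```python
from pathlib import Path
from tempfile import TemporaryDirectory


def read_frontmatter(skill_md: Path) -> dict[str, str]:
    # Naive parser: assumes flat "key: value" lines between two "---" markers.
    _, header, _ = skill_md.read_text(encoding="utf-8").split("---", 2)
    pairs = (line.split(":", 1) for line in header.strip().splitlines())
    return {key.strip(): value.strip() for key, value in pairs}


def skill_index(root: Path) -> str:
    """Level 1: one line per skill, cheap enough to always keep in context."""
    metas = (read_frontmatter(p) for p in sorted(root.glob("*/SKILL.md")))
    return "\n".join(f"{m['name']}: {m['description']}" for m in metas)


def load_body(root: Path, name: str) -> str:
    """Level 2: the instructions, loaded once the skill is relevant."""
    text = (root / name / "SKILL.md").read_text(encoding="utf-8")
    return text.split("---", 2)[2].strip()


def load_resource(root: Path, name: str, filename: str) -> str:
    """Level 3: a referenced file, loaded only when the task needs it."""
    return (root / name / filename).read_text(encoding="utf-8")


with TemporaryDirectory() as tmp:
    root = Path(tmp)
    folder = root / "code-review"  # hypothetical skill
    folder.mkdir()
    (folder / "SKILL.md").write_text(
        "---\nname: code-review\ndescription: Review pull requests.\n---\n"
        "Look for repeated code, because copies drift apart.\n"
        "For naming questions, read naming.md.\n", encoding="utf-8")
    (folder / "naming.md").write_text("Naming conventions go here.",
                                      encoding="utf-8")

    index = skill_index(root)
    body = load_body(root, "code-review")
    naming = load_resource(root, "code-review", "naming.md")

print(index)  # code-review: Review pull requests.
```

The sample body also follows the first two tips: it states a principle with its reason and points to the naming details rather than inlining them.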

The loop in action: Warp’s issue triage agent

Warp’s issue triage agent demonstrates the self-improving agent skills framework. The pattern is triggered whenever someone files a new GitHub issue: a GitHub Action fires an agent that analyzes the issue for complexity and feasibility, assigns labels, and suggests a direction for the fix. That triage agent runs off an inner skill file holding the domain knowledge about what each label means and how to research the codebase before acting.
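
A rough sketch of that triage step, assuming the agent replies in JSON with complexity, feasibility, label, and direction fields. The triage function, that reply format, the sample issue, and every label other than “ready to spec” are hypothetical; the input follows the shape of GitHub's issues event payload.

```python
import json
from typing import Callable


def triage(event: dict, skill: str, known_labels: set[str],
           agent: Callable[[str, str], str]) -> dict:
    """Turn a new-issue event into a triage verdict."""
    issue = event["issue"]
    # The issue body can be null when the author leaves it empty.
    text = f"{issue['title']}\n\n{issue.get('body') or ''}"
    verdict = json.loads(agent(skill, text))  # reply format is an assumption
    return {
        "number": issue["number"],
        "complexity": verdict["complexity"],
        "feasible": verdict["feasible"],
        # Discard any label the repo does not define.
        "labels": [name for name in verdict["labels"] if name in known_labels],
        "direction": verdict["direction"],
    }


def fake_agent(skill: str, text: str) -> str:
    """Hypothetical stand-in for the triage agent; returns a fixed reply."""
    return json.dumps({"complexity": "low", "feasible": True,
                       "labels": ["bug", "made-up label"],
                       "direction": "Check the settings loader."})


event = {"issue": {"number": 101, "title": "Settings reset", "body": None}}
result = triage(event, "<skill text>", {"bug", "ready to spec"}, fake_agent)
print(result["labels"])  # ['bug']
```

Inside a GitHub Action, the event would be read from the JSON file named by the GITHUB_EVENT_PATH environment variable.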

On a sample issue, the inner skill did a solid job but missed one label, “ready to spec,” which signals that a contributor can start building product and technical specs against the issue. A maintainer on the Warp team caught the gap and left feedback directly on the issue, exactly where the work was happening. Critically, he explained both what he expected and why, which made the feedback actionable and easy for the agent to absorb later.

The outer improver skill runs in Oz, Warp's agent orchestration platform, as a scheduled “update triage” agent. On this run, the agent authenticated to GitHub, ran a Python script bundled with the skill to pull recent issues carrying feedback, summarized them into a JSON file, and read that file back into context. The bundled script is itself a best practice: a skill can reference resource files so the agent doesn't have to write fresh code on every run.
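
The article doesn't show Warp's script, but a bundled helper of this kind could look like the sketch below. It uses GitHub's REST endpoint for repository issue comments; treating any maintainer comment as feedback, the function names, the output shape, and the sample comments are all assumptions.

```python
import json
import urllib.parse
import urllib.request
from collections import defaultdict
from pathlib import Path
from tempfile import TemporaryDirectory

# Assumption: comments from these author associations count as feedback.
MAINTAINERS = {"OWNER", "MEMBER", "COLLABORATOR"}


def fetch_comments(repo: str, since: str, token: str) -> list[dict]:
    """Fetch the first page of comments updated after an ISO 8601 timestamp."""
    query = urllib.parse.urlencode({"since": since, "per_page": 100})
    request = urllib.request.Request(
        f"https://api.github.com/repos/{repo}/issues/comments?{query}",
        headers={"Authorization": f"Bearer {token}",
                 "Accept": "application/vnd.github+json"})
    with urllib.request.urlopen(request) as response:
        return json.load(response)


def summarize(comments: list[dict]) -> list[dict]:
    """Group maintainer comments by issue number."""
    grouped = defaultdict(list)
    for c in comments:
        # The endpoint also returns PR comments; their URLs contain /pull/.
        if "/pull/" in c["html_url"]:
            continue
        if c["author_association"] in MAINTAINERS:
            number = int(c["issue_url"].rsplit("/", 1)[1])
            grouped[number].append(c["body"])
    return [{"issue": n, "feedback": grouped[n]} for n in sorted(grouped)]


# Illustrative comments in place of a fetch_comments() call.
sample = [
    {"issue_url": "https://api.github.com/repos/o/r/issues/7",
     "html_url": "https://github.com/o/r/issues/7#issuecomment-1",
     "author_association": "MEMBER", "body": "Expected: ready to spec."},
    {"issue_url": "https://api.github.com/repos/o/r/issues/7",
     "html_url": "https://github.com/o/r/issues/7#issuecomment-2",
     "author_association": "NONE", "body": "+1"},
]

with TemporaryDirectory() as tmp:
    out = Path(tmp) / "feedback.json"
    out.write_text(json.dumps(summarize(sample), indent=2), encoding="utf-8")
    loaded = json.loads(out.read_text(encoding="utf-8"))  # back into context

print(loaded)  # [{'issue': 7, 'feedback': ['Expected: ready to spec.']}]
```

A busy repo would also need pagination, since a single request returns at most 100 comments.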

From there, the agent identified the concrete feedback signals in the maintainer comments and proposed the smallest edit that captured them. It opened a PR editing the inner skill to apply the “ready to spec” label when an issue describes a real problem, even if the exact UI or UX shape is not yet defined.

Because the whole update is an edit to a skill file, it moves through the normal code-review workflow. The PR arrives with a description explaining which signals prompted the change and what it alters. A human reviews, approves, and merges, and the next run of the triage skill inherits the new knowledge. That final human step closes the loop and keeps a person in control of what actually changes.
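
As a minimal sketch of that hand-off, the agent can build a description from its signals and stop at opening the PR. It assumes git and the GitHub CLI (gh); the helper names, branch name, file path, and issue number are hypothetical.

```python
import subprocess


def pr_description(signals: list[tuple[int, str]], changes: list[str]) -> str:
    """List the feedback that prompted the edit and what the edit alters."""
    lines = ["Signals:"]
    lines += [f"- #{number}: {comment}" for number, comment in signals]
    lines += ["", "Changes:"]
    lines += [f"- {change}" for change in changes]
    return "\n".join(lines)


def open_skill_pr(branch: str, skill_path: str, title: str, body: str,
                  dry_run: bool = True) -> list[list[str]]:
    """Commit an already-edited skill file and open a PR for it."""
    commands = [
        ["git", "checkout", "-b", branch],
        ["git", "add", skill_path],
        ["git", "commit", "-m", title],
        ["git", "push", "-u", "origin", branch],
        # The last step opens the PR; merging is left to a human reviewer.
        ["gh", "pr", "create", "--title", title, "--body", body],
    ]
    if not dry_run:
        for command in commands:
            subprocess.run(command, check=True)
    return commands


# Hypothetical issue number, branch, and path.
body = pr_description(
    [(7, "Real problem, UI undecided; expected ready to spec.")],
    ["Apply 'ready to spec' even if the UI or UX is not yet defined."])
steps = open_skill_pr("skill-update/triage", "skills/triage/SKILL.md",
                      "Update triage skill", body)
print(steps[-1][:3])  # ['gh', 'pr', 'create']
```

Leaving out the merge command is only a convention; requiring a review through branch protection is one way to enforce it.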

This is the same mechanism Warp now runs at scale across its open-source repo, where spec-writing agents, review agents, and triage agents each carry their own self-improvement loop.

Any agent, whatever its task, gets better over time if you build one of these loops into it from the start. By capturing human feedback signals and turning them into skill updates, you expand agents from one-off helpers into capable systems whose gains compound across your org.

Best practices from the Warp team
Are you conflating skills with memory?Skills are procedural and stable—"how to do X," run-agnostic, changed deliberately. Memory is auto-written by the agent at inference time and never stops changing.
Do you need one improver loop, or one per agent?Meet in the middle: a templated base loop captures the overlap across your agents, with domain-specific weights layered on. A handful of improvers can each own one; a hundred should share.
What happens when the feedback is wrong?Assume it will be. Don't let the agent accept feedback blindly — give it context to sanity-check, filter whose input counts, and keep a human in the loop at either the filtering or final-review stage.
Is your domain verifiable?Build the verification harness first, then let the agent tune against it: generate a reference corpus, compare output to reference, fix, repeat.
And if it isn't domain verifiable?Lean on deterministic evals against golden outputs wherever they exist. Where you must use human feedback, restrict it to domain experts — don't open the floodgates.
How do you know the whole system is improving?Track the global metrics humans already eyeball—time to merge, contributor count, cost—and feed them back into the improver agents. Go crawl-walk-run on deployment.
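
For verifiable domains, the harness advice can be sketched as a gate: run the old and new skill against a reference corpus and accept the edit only if it fixes something without breaking anything. The exact-match scoring, the acceptance rule, the toy keyword agent, and the corpus are all assumptions for illustration.

```python
from typing import Callable

Agent = Callable[[str, str], set[str]]


def passing(agent: Agent, skill: str, corpus: dict[str, set[str]]) -> set[str]:
    """Return the inputs whose output exactly matches the golden labels."""
    return {text for text, golden in corpus.items()
            if agent(skill, text) == golden}


def accept_edit(agent: Agent, old: str, new: str,
                corpus: dict[str, set[str]]) -> bool:
    # Strict superset: every earlier pass still passes, plus at least one more.
    return passing(agent, new, corpus) > passing(agent, old, corpus)


def toy_agent(skill: str, text: str) -> set[str]:
    """Hypothetical deterministic agent: skill lines are 'keyword => label'."""
    rules = (line.split(" => ") for line in skill.splitlines())
    return {label for keyword, label in rules if keyword in text.lower()}


# Illustrative reference corpus: issue text mapped to expected labels.
corpus = {
    "App crashes on launch": {"bug"},
    "Settings are hard to find; UI undecided": {"ready to spec"},
}
old = "crashes => bug"
good = old + "\nundecided => ready to spec"  # adds a rule, keeps the old one
bad = "undecided => ready to spec"           # fixes one case, breaks another

print(accept_edit(toy_agent, old, good, corpus))  # True
print(accept_edit(toy_agent, old, bad, corpus))   # False
```

Comparing sets of passing cases rather than a single score catches edits that trade one success for another. A real model's output can vary between runs, so each case may need several samples.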

View the full webinar for a live demo and deeper discussion of how Warp uses Claude to build agents that learn from team feedback and improve themselves over time.

Start building with the Claude Platform today.
