IDC brings Quanta into Claude and adopts Claude across the company

IDC integrated Claude as part of its Quanta platform, and it has rolled Claude out across its own business

  • Category: Enterprise
  • Product: Claude Cowork, Claude Code, Claude Enterprise
  • Date: October 28, 2026
  • Reading time: 6 min

IDC Research (IDC), a global leader in technology intelligence for more than 60 years, worked with Anthropic to bring IDC Quanta into Claude. The integration is available to IDC customers today. IDC Quanta gives customers access to IDC’s trusted and validated forecasts, market data, research, and more. Now they can ask questions in Claude and get answers enriched with IDC’s insights in minutes. IDC has also rolled Claude out across the company, where teams use it every day.

Applying market research has traditionally meant reading through long reports to produce what a customer actually needs, such as a vendor shortlist or a competitive brief. Now, an IDC customer describes the market, strategy, or purchase they're working on, and the IDC Quanta MCP (Model Context Protocol) connector for Claude returns finished analysis built on IDC's trusted forecasts and data.

What customers can do with IDC Quanta in Claude

IDC Quanta is an AI-powered technology intelligence platform that helps customers do better work, faster, with credible, verified intelligence from IDC’s proprietary data and research. In Claude, IDC Quanta enables customers to benchmark performance, size markets, choose vendors, and shape strategy. A customer describes the question they're working on, and Claude answers it using IDC's intelligence.

The questions that users ask vary by role, but they tend to look like this:

  • Competitive briefs: A corporate strategy lead asks Claude for a competitor brief. Claude returns the competitor’s positioning, market share, product capabilities, and recent acquisitions, cited to IDC's research. A job that used to take a day’s worth of research is complete in minutes.
  • Vendor shortlists: A CIO evaluating procurement software asks Claude which vendors are the best fit based on her existing architecture and unique business requirements. Claude returns the top three by IDC's procurement database and MarketScape research as an Excel scorecard, ready for the evaluation team to act on.
  • Analysis of their own numbers: A CFO uploads next year's IT budget, and asks how it compares to IDC's forecast. Claude returns where the two differ, and by how much, while updated data stays private to the customer.
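
To make the budget comparison concrete, here is a minimal sketch of the arithmetic such a question might involve. It assumes the forecast is expressed as a growth rate per spending category. The categories, amounts, growth rates, and function name are all made up for illustration; none of them are IDC data or IDC Quanta's method.

```python
# Hypothetical budget: category -> (this year's spend, next year's plan), in $ thousands.
BUDGET = {"cloud": (1000, 1250), "security": (400, 420), "devices": (500, 470)}

# Hypothetical forecast growth rates per category (placeholders, not IDC figures).
FORECAST_GROWTH = {"cloud": 0.20, "security": 0.10, "devices": 0.00}


def budget_gaps(budget, forecast_growth):
    """Return (category, planned, implied, gap) rows, largest absolute gap first."""
    rows = []
    for category, (current, planned) in budget.items():
        if category not in forecast_growth:
            continue  # no forecast to compare against
        # Spend if this category grew exactly at the forecast rate.
        implied = current * (1 + forecast_growth[category])
        rows.append((category, planned, implied, planned - implied))
    return sorted(rows, key=lambda row: abs(row[3]), reverse=True)


for category, planned, implied, gap in budget_gaps(BUDGET, FORECAST_GROWTH):
    print(f"{category}: plan {planned}, forecast-implied {implied:.0f}, gap {gap:+.0f}")
# cloud: plan 1250, forecast-implied 1200, gap +50
# devices: plan 470, forecast-implied 500, gap -30
# security: plan 420, forecast-implied 440, gap -20
```

Sorting by the size of the gap puts the lines most worth a CFO's attention at the top, whether the plan runs ahead of the forecast or behind it.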

IDC Quanta works wherever the customer already uses Claude, including the Claude app on desktop and mobile, Cowork, and the Microsoft Office add-ins. It gives Claude the same data and definitions an IDC analyst works from, so a market share or growth rate matches what IDC would publish, and each answer cites the IDC document or dataset it came from.
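
Shared definitions matter because the same data can yield different numbers. As a small illustration, the sketch below computes "growth rate" two common ways over an invented three-year revenue series. The figures and function names are assumptions, and the sketch says nothing about which definition IDC uses for a given dataset.

```python
# Hypothetical market revenue for three consecutive years (not IDC data).
REVENUE = [100.0, 150.0, 120.0]


def mean_yoy_growth(series):
    """Arithmetic mean of the year-over-year growth rates."""
    rates = [curr / prev - 1 for prev, curr in zip(series, series[1:])]
    return sum(rates) / len(rates)


def cagr(series):
    """Compound annual growth rate from the first value to the last."""
    periods = len(series) - 1
    return (series[-1] / series[0]) ** (1 / periods) - 1


print(f"Mean year-over-year growth: {mean_yoy_growth(REVENUE):.1%}")  # 15.0%
print(f"Compound annual growth rate: {cagr(REVENUE):.1%}")  # 9.5%
```

Both results are arithmetically correct, so a figure only matches a published one when the definition matches too.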

How IDC uses Claude internally

IDC has also put Claude to work across the company, where its engineering, product, marketing, and sales teams use it daily to build, plan, and sell. Engineering offers a clear example of the difference: IDC's engineers rebuilt the internal data repository its analysts use for research in three weeks instead of an estimated three months. Since they began using Claude Code for testing, bugs in the code they ship have dropped significantly.

Engineering was the first team to adopt Claude, and the rest of the company has followed. Here's how they're using it:

  • Building and testing software: Product managers use Claude Code to build working prototypes before engineering starts, which has cut the time it takes a feature to reach engineering from months to weeks. Engineers use it to run tests in parallel, and a code review that once filled five days is done in about 30 minutes.
  • Planning and strategy: Product teams give Cowork their research and internal files, and it writes the first draft of the plan. Planning sprints that took three weeks now take three days. Writing a new test to check that code works now takes about 20 minutes, down from days.
  • Optimizing sales: IDC's sales team runs a tool built with Claude that reads an export from the company's CRM. In minutes, it tells each rep which of their deals have stalled and which are worth chasing.
  • Producing marketing content: IDC's content marketing team built an assistant in Claude to draft much of its marketing content. The assistant optimizes drafts for search and AI answer engines (SEO/AEO) and checks them against buyer personas and IDC's own research. From there, the team edits, proofs, and publishes the work faster than it could on its own.
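
For a sense of what a sales tool like this could do with a CRM export, here is a simple rule-based sketch. The column names, sample deals, and thresholds (30 days without activity counts as stalled; an expected value of $25,000 or more counts as worth chasing) are assumptions for illustration, not details of IDC's tool.

```python
import csv
import io
from datetime import date

# Hypothetical CRM export: columns and rows are invented for this sketch.
SAMPLE_EXPORT = """rep,deal,amount,probability,last_activity
ana,Acme renewal,80000,0.6,2026-10-20
ana,Globex expansion,50000,0.3,2026-08-15
ben,Initech pilot,20000,0.2,2026-10-25
"""


def triage_deals(export_text, today, stale_days=30, min_expected=25_000):
    """Group deals by rep into 'stalled' and 'chase' lists (assumed thresholds)."""
    report = {}
    for row in csv.DictReader(io.StringIO(export_text)):
        buckets = report.setdefault(row["rep"], {"stalled": [], "chase": []})
        idle_days = (today - date.fromisoformat(row["last_activity"])).days
        expected_value = float(row["amount"]) * float(row["probability"])
        if idle_days >= stale_days:
            buckets["stalled"].append(row["deal"])  # no recent activity
        elif expected_value >= min_expected:
            buckets["chase"].append(row["deal"])  # active and large enough
    return report


for rep, buckets in triage_deals(SAMPLE_EXPORT, today=date(2026, 10, 28)).items():
    print(rep, buckets)
# ana {'stalled': ['Globex expansion'], 'chase': ['Acme renewal']}
# ben {'stalled': [], 'chase': []}
```

Passing the date in as a parameter keeps the results reproducible when the same export is rerun later.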

“Assessing the impact of a competitor’s acquisition used to mean a market intelligence professional spending hours pulling multiple reports, synthesizing the findings, and turning them into an executive-ready brief. Now, they can open Claude, ask what that acquisition means for their business, and get a board-ready analysis in minutes, grounded in IDC’s research and more than 15 billion data points,” said Lorenzo Larini, CEO, IDC. “We brought IDC Quanta into Claude because that’s where many of our customers already work, giving them a faster, more intuitive way to put IDC’s trusted data and research to work.”

“IDC has spent 60 years helping leaders make better technology decisions, and now it’s using Claude to rethink how its teams work and how it delivers value to its customers,” said Paul Smith, Chief Commercial Officer, Anthropic.

Getting started

IDC Quanta customers who use Claude can add the IDC Quanta connector from within Claude. Others can contact IDC or book a demo. To learn more about Claude for Enterprise, visit anthropic.com/enterprise.
