Increase web search accuracy and efficiency with dynamic filtering

Dynamic filtering makes Claude more accurate and efficient on complex web search tasks. Here’s how it works, and how to enable it on the API.

  • Product: Claude Platform
  • Date: February 17, 2026
  • Reading time: 6 min

Alongside Claude Opus 4.6 and Sonnet 4.6, we’re releasing new versions of our web search and web fetch tools. Claude can now natively write and execute code during web searches to filter results before they reach the context window, improving its accuracy and token efficiency.

Web search with dynamic filtering

Web search is a highly token-intensive task. Agents using basic web search tools need to issue a query, pull the search results into context, fetch full HTML files from multiple websites, and reason over all of it before responding. But the content pulled in from search is often irrelevant to the query, which degrades the quality of the response.
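
A minimal sketch of that basic loop shows how little of the context may carry the answer. The `search` and `fetch` stubs, the URLs, the page contents, and the four-characters-per-token estimate are all hypothetical stand-ins, not real tools or measurements.

```python
# Hypothetical pages: mostly markup, with one sentence that answers the query.
ANSWER = "The limit is 50 requests per minute."
PAGES = {
    "https://example.com/a": "<nav>Home | Docs | Blog</nav>" * 40 + f"<p>{ANSWER}</p>",
    "https://example.com/b": "<footer>Cookie notice</footer>" * 40,
}


def search(query: str) -> list[str]:
    """Hypothetical search tool: ignores the query and returns every URL."""
    return list(PAGES)


def fetch(url: str) -> str:
    """Hypothetical fetch tool: returns the full HTML of a page."""
    return PAGES[url]


def estimate_tokens(text: str) -> int:
    """Rough assumption: about four characters per token."""
    return len(text) // 4


def basic_search_context(query: str) -> str:
    """Load the query, the result list, and every full page into context."""
    urls = search(query)
    parts = [query, *urls]
    parts.extend(fetch(url) for url in urls)
    return "\n".join(parts)


context = basic_search_context("What is the rate limit?")
useful_share = estimate_tokens(ANSWER) / estimate_tokens(context)
print(f"Share of context that answers the query: {useful_share:.1%}")
```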

To improve Claude’s performance on web searches, our web search and web fetch tools now automatically write and execute code to post-process query results. Instead of reasoning over full HTML files, Claude can dynamically filter the search results before loading them into context, keeping only what’s relevant and discarding the rest.
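
The post-processing step might look something like the sketch below, which strips a page down to its paragraphs and keeps only those that mention the query’s keywords. Keyword overlap is an assumed, deliberately simple relevance test, and `ParagraphExtractor`, `filter_page`, and the sample page are hypothetical. Claude writes its own filtering code for each task, so real filters will differ.

```python
import re
from html.parser import HTMLParser


class ParagraphExtractor(HTMLParser):
    """Hypothetical helper: collects the text inside <p> elements only."""

    def __init__(self) -> None:
        super().__init__()
        self.paragraphs: list[str] = []
        self._chunks = None  # None means we are outside a <p> element

    def handle_starttag(self, tag, attrs):
        if tag == "p":
            self._chunks = []

    def handle_data(self, data):
        if self._chunks is not None:
            self._chunks.append(data)

    def handle_endtag(self, tag):
        if tag == "p" and self._chunks is not None:
            # Join the text fragments and collapse runs of whitespace.
            self.paragraphs.append(" ".join("".join(self._chunks).split()))
            self._chunks = None


def filter_page(html: str, keywords: set[str], top_k: int = 3) -> list[str]:
    """Return up to top_k paragraphs, ranked by keyword overlap (an assumed heuristic)."""
    parser = ParagraphExtractor()
    parser.feed(html)
    parser.close()
    wanted = {word.lower() for word in keywords}

    def score(paragraph: str) -> int:
        return len(wanted & set(re.findall(r"[a-z0-9]+", paragraph.lower())))

    relevant = [p for p in parser.paragraphs if score(p) > 0]
    return sorted(relevant, key=score, reverse=True)[:top_k]


# Hypothetical fetched page.
page = """
<nav>Home | Docs</nav><script>track()</script>
<p>Sign up for our newsletter.</p>
<p>The <b>rate limit</b> is 50 requests per minute.</p>
"""
print(filter_page(page, {"rate", "limit"}))
# ['The rate limit is 50 requests per minute.']
```

Only the returned paragraphs would enter the context window. The navigation, script, and unrelated text never leave the code execution step.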

We’ve previously found this technique effective in other agentic workflows, and we’ve added tools such as code execution and programmatic tool calling to support it natively on our API. We’re now bringing the same technique to web search and web fetch.

Evaluating Claude’s ability to search the web

We evaluated web search on Sonnet 4.6 and Opus 4.6 with and without dynamic filtering and no other tools enabled. Across two benchmarks, BrowseComp and DeepsearchQA, dynamic filtering improved performance by an average of 11% while using 24% fewer input tokens.

BrowseComp: Searching the web to find one answer

BrowseComp tests whether an agent can navigate many websites to find a specific piece of information that is deliberately hard to locate online. Dynamic filtering raised Claude’s accuracy from 33.3% to 46.6% for Sonnet 4.6 and from 45.3% to 61.6% for Opus 4.6.

DeepsearchQA: Searching the web to find many answers

DeepsearchQA presents agents with research queries that have many correct answers, all of which must be found via web search. It tests whether an agent can systematically plan and execute multi-step searches without missing any answers. Performance is measured by an F1 score, which balances precision (the accuracy of the returned answers) and recall (the completeness of the search).
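
As a sketch of how that balance works, the function below computes F1 (the harmonic mean of precision and recall) for a single query. It assumes answers can be compared as exact-match sets, which may not be how the benchmark grades or aggregates them. The answer sets are hypothetical.

```python
def f1_score(returned: set[str], correct: set[str]) -> float:
    """F1 for one query, assuming exact-match comparison of answers."""
    hits = len(returned & correct)
    if hits == 0:
        return 0.0  # also avoids dividing by zero on empty sets
    precision = hits / len(returned)  # share of returned answers that are right
    recall = hits / len(correct)      # share of correct answers that were found
    return 2 * precision * recall / (precision + recall)


# Hypothetical query: 3 of 5 returned answers are right, 3 of 4 correct ones found.
correct = {"A", "B", "C", "D"}
returned = {"A", "B", "C", "X", "Y"}
print(f"{f1_score(returned, correct):.3f}")  # 0.667
```

Because the harmonic mean is pulled toward the smaller value, an agent can’t score well by returning one safe answer or by returning everything it finds.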

Dynamic filtering improved Claude’s F1 score from 52.6% to 59.4% for Sonnet 4.6 and from 69.8% to 77.3% for Opus 4.6.
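
The unweighted mean of the four absolute score differences comes to about 11 points. The quick check below uses the scores reported above.

```python
from statistics import mean

# (without filtering, with filtering), in percent, as reported in this post.
scores = {
    ("BrowseComp", "Sonnet 4.6"): (33.3, 46.6),
    ("BrowseComp", "Opus 4.6"): (45.3, 61.6),
    ("DeepsearchQA", "Sonnet 4.6"): (52.6, 59.4),
    ("DeepsearchQA", "Opus 4.6"): (69.8, 77.3),
}

# Absolute gain in percentage points for each benchmark and model.
gains = {key: after - before for key, (before, after) in scores.items()}
for (benchmark, model), gain in gains.items():
    print(f"{benchmark}, {model}: +{gain:.1f} points")

# Unweighted mean of the four gains.
average_gain = mean(gains.values())
print(f"Average: +{average_gain:.1f} points")  # Average: +11.0 points
```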

Token costs vary with how much code the model writes to filter context, since generating that code consumes tokens of its own. Price-weighted token usage decreased for Sonnet 4.6 on both benchmarks but increased for Opus 4.6. To understand your own costs, we recommend evaluating these tools against a representative set of web search queries your agent is likely to encounter in production.
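
The sketch below shows how fewer input tokens can still produce a higher price-weighted total. It assumes price weighting means counting each output token as a multiple of an input token. The 5x weight and all token counts are hypothetical; only the 24% input reduction comes from the results above.

```python
OUTPUT_WEIGHT = 5  # assumption: one output token costs as much as five input tokens


def price_weighted(input_tokens: int, output_tokens: int) -> int:
    """Total usage expressed in input-token equivalents."""
    return input_tokens + OUTPUT_WEIGHT * output_tokens


# Hypothetical runs; both filtered runs use 24% fewer input tokens than the baseline.
baseline = price_weighted(100_000, 2_000)     # 110,000
short_filter = price_weighted(76_000, 4_000)  # 96,000: cheaper than baseline
long_filter = price_weighted(76_000, 8_000)   # 116,000: more expensive than baseline

# Extra output tokens that would exactly cancel the input savings.
break_even = (100_000 - 76_000) / OUTPUT_WEIGHT
print(baseline, short_filter, long_filter, break_even)
```

Substituting your model’s actual prices and the token counts from your own queries gives the break-even point for your workload.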

Customer spotlight: Quora

Poe by Quora is one of the largest multi-model AI platforms, giving millions of users access to over 200 models through a single interface. Internal teams at Quora found that Opus 4.6 with dynamic filtering “achieved the highest accuracy on our internal evals when tested against other frontier models,” said Gareth Jones, Product and Research Lead. “The model behaves like an actual researcher, writing Python to parse, filter, and cross-reference results rather than reasoning over raw HTML in context.”

Dynamic filtering in the web search and fetch tools

Dynamic filtering is on by default when you use our new web search and web fetch tools with Sonnet 4.6 and Opus 4.6 on the Claude API. For complex web search tasks, such as sifting through technical documentation or verifying citations, you can expect performance improvements similar to those shown above.

Here’s how to use it in the API:

{
  "model": "claude-opus-4-6",
  "max_tokens": 4096,
  "tools": [
    {
      "type": "web_search_20260209",
      "name": "web_search"
    },
    {
      "type": "web_fetch_20260209",
      "name": "web_fetch"
    }
  ],
  "messages": [
    {
      "role": "user",
      "content": "Search for the current prices of AAPL and GOOGL, then calculate which has a better P/E ratio."
    }
  ]
}
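
A minimal sketch of sending that request body with the Python standard library follows. The endpoint URL, headers, environment variable name, and response shape follow the Messages API, and `build_request` and `extract_text` are hypothetical helpers. Check the API documentation for any additional headers these tool versions need.

```python
import json
import os
import urllib.request

API_URL = "https://api.anthropic.com/v1/messages"

BODY = {
    "model": "claude-opus-4-6",
    "max_tokens": 4096,
    "tools": [
        {"type": "web_search_20260209", "name": "web_search"},
        {"type": "web_fetch_20260209", "name": "web_fetch"},
    ],
    "messages": [
        {
            "role": "user",
            "content": "Search for the current prices of AAPL and GOOGL, "
            "then calculate which has a better P/E ratio.",
        }
    ],
}


def build_request(body: dict, api_key: str) -> urllib.request.Request:
    """Hypothetical helper: wraps the JSON body in a POST request."""
    headers = {
        "x-api-key": api_key,
        "anthropic-version": "2026-10-21",
        "content-type": "application/json",
    }
    data = json.dumps(body).encode("utf-8")
    return urllib.request.Request(API_URL, data=data, headers=headers, method="POST")


def extract_text(message: dict) -> str:
    """Hypothetical helper: joins text blocks and skips all other block types."""
    return "".join(b["text"] for b in message["content"] if b["type"] == "text")


# Send the request only when a key is configured.
api_key = os.environ.get("ANTHROPIC_API_KEY")
if api_key:
    with urllib.request.urlopen(build_request(BODY, api_key), timeout=300) as response:
        message = json.load(response)
    print(extract_text(message))
    print(message["usage"])  # token counts, useful for cost comparisons
```

The request contains no filtering option because dynamic filtering is on by default for these tools. The sketch omits retries, streaming, and error handling.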

Code execution, memory, and more tools are now generally available

We’re also graduating several tools to general availability to help agents perform better across token-intensive tasks:

  • Code execution: Run code in a sandbox during a conversation to filter context, analyze data, or perform calculations.
  • Memory: Store and retrieve information across conversations through a persistent file directory, so agents can retain context without keeping everything in the context window.
  • Programmatic tool calling: Execute complex multi-tool workflows in code, keeping intermediate results out of the context window.
  • Tool search: Dynamically discover tools from large libraries without loading all definitions into the context window.
  • Tool use examples: Provide sample tool calls directly in your tool definitions to demonstrate usage patterns and reduce parameter errors.
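
The ideas behind tool search and programmatic tool calling can be sketched in a few lines: load only the tool definitions that match the task, then chain the calls in code so that only a short result reaches the context. This is a conceptual illustration rather than the platform’s API. The tool names, tickers, numbers, and word-overlap matching are all hypothetical.

```python
# Hypothetical tool library: name -> description.
TOOLS = {
    "get_price": "Return the latest share price for a ticker",
    "get_eps": "Return trailing earnings per share for a ticker",
    "send_email": "Send an email to a recipient",
}


def search_tools(query: str) -> list[str]:
    """Tool search idea: return only tools whose description overlaps the query."""
    words = set(query.lower().split())
    return [name for name, desc in TOOLS.items() if words & set(desc.lower().split())]


def get_price(ticker: str) -> float:
    return {"AAA": 150.0, "BBB": 120.0}[ticker]  # made-up values


def get_eps(ticker: str) -> float:
    return {"AAA": 6.0, "BBB": 8.0}[ticker]  # made-up values


def lowest_pe(tickers: list[str]) -> str:
    """Programmatic tool calling idea: intermediate results stay in local variables."""
    ratios = {t: get_price(t) / get_eps(t) for t in tickers}
    best = min(ratios, key=ratios.get)
    return f"{best} has the lowest P/E ({ratios[best]:.1f})"


print(search_tools("share price earnings"))  # ['get_price', 'get_eps']
print(lowest_pe(["AAA", "BBB"]))             # BBB has the lowest P/E (15.0)
```

Four tool calls run here, but only the one-line summary would need to be returned to the model.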

Getting started

Improved web search and web fetch are available now on the Claude Platform, along with code execution, memory, programmatic tool calling, tool search, and tool use examples. Read our API documentation to get started.
