Improving frontend design through Skills

Best practices for building richer, more customized frontend design with Claude and Skills.

  • Product: Claude apps
  • Date: November 12, 2025
  • Reading time: 13 min

You might notice that when you ask an LLM to build a landing page without guidance, it almost always defaults to the Inter font, purple gradients on white backgrounds, and minimal animation.

The issue? Distributional convergence. During sampling, models predict tokens based on statistical patterns in their training data. Safe design choices (those that work universally and offend no one) dominate web training data. Without direction, Claude samples from this high-probability center.
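To get a feel for how sampling from a high-probability center turns into a strong default, here is a toy sketch. It assumes a softmax over whole font names with invented scores; a real model samples token by token, and none of these numbers come from Claude.

```typescript
// Assumption: hypothetical scores, invented for illustration only.
const fontLogits: Record<string, number> = {
  "Inter": 4,
  "Roboto": 3,
  "Space Grotesk": 2,
  "Newsreader": 0,
};

/** Softmax: turns raw scores into probabilities that sum to 1. */
function softmax(logits: Record<string, number>): Record<string, number> {
  // Subtracting the maximum keeps Math.exp from overflowing.
  const max = Math.max(...Object.values(logits));
  const exps = Object.entries(logits).map(
    ([font, score]) => [font, Math.exp(score - max)] as const,
  );
  const total = exps.reduce((sum, [, e]) => sum + e, 0);
  return Object.fromEntries(exps.map(([font, e]) => [font, e / total]));
}

const probs = softmax(fontLogits);
const safeShare = probs["Inter"] + probs["Roboto"];
console.log(safeShare.toFixed(2)); // prints "0.90"
```

Because the exponential amplifies small gaps in score, the two "safe" fonts in this toy setup take roughly 90% of the probability mass.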

For developers building customer-facing products, this generic aesthetic undermines brand identity and makes AI-generated interfaces immediately recognizable and easy to dismiss.

The steerability challenge

The good news is that Claude is highly steerable with the right prompting. Tell Claude to "avoid Inter and Roboto" or "use atmospheric backgrounds instead of solid colors," and results improve immediately. This sensitivity to guidance is a feature; it means Claude can adapt to different design contexts, constraints, and aesthetic preferences.

But this creates a practical challenge: the more specialized the task, the more context you need to provide. For frontend design, effective guidance spans typography principles, color theory, animation patterns, and background treatment. You need to specify which defaults to avoid and which alternatives to prefer across multiple dimensions.

You could pack all this into a system prompt, but then every request, whether it's debugging Python, analyzing data, or writing emails, carries frontend design context. The question becomes: how do you give Claude domain-specific guidance exactly when it's needed, without permanent context overhead for unrelated tasks?

Skills: dynamic context loading

This is precisely what Skills were designed for: delivering specialized context on demand without permanent overhead. A skill is a document (often markdown) containing instructions, constraints, and domain knowledge, stored in a designated directory that Claude can access through simple file-reading tools. Claude reads a skill at runtime, when it needs the information, building up its context progressively instead of loading everything upfront.

When equipped with skills and the tools to read them, Claude can autonomously identify and load the ones relevant to the task at hand. For instance, when asked to build a landing page or create a React component, Claude can load a frontend design skill and apply its instructions just in time. This is the essential mental model: skills are prompts and contextual resources that activate on demand, providing specialized guidance for specific task types.
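A minimal sketch of this two-stage pattern might look like the following. It assumes each skill is a SKILL.md file with a short name and description header; the file paths, skill contents, and the `listSkills` and `loadSkill` helpers are hypothetical, and an in-memory object stands in for the skills directory. This illustrates the idea rather than how Claude's products implement it.

```typescript
// Assumption: an in-memory stand-in for the skills directory, with made-up skills.
const skillFiles: Record<string, string> = {
  "skills/frontend-design/SKILL.md":
    "---\nname: frontend-design\ndescription: Use for landing pages and React components\n---\nAvoid generic fonts such as Inter.",
  "skills/data-analysis/SKILL.md":
    "---\nname: data-analysis\ndescription: Use for exploring tabular data\n---\nCheck for missing values first.",
};

/** Splits a skill file into its header block and its instruction body. */
function splitSkill(text: string): { header: string; body: string } {
  const match = /^---\n([\s\S]*?)\n---\n([\s\S]*)$/.exec(text);
  if (!match) throw new Error("skill file has no header");
  return { header: match[1], body: match[2] };
}

/** Reads a single "key: value" line from the header. */
function field(header: string, key: string): string {
  const line = header.split("\n").find((l) => l.startsWith(`${key}:`));
  return line ? line.slice(key.length + 1).trim() : "";
}

/** Stage 1 (hypothetical helper): a short index the model can always see. */
function listSkills(): string[] {
  return Object.values(skillFiles).map((text) => {
    const { header } = splitSkill(text);
    return `${field(header, "name")}: ${field(header, "description")}`;
  });
}

/** Stage 2 (hypothetical helper): full instructions, fetched only on request. */
function loadSkill(skillName: string): string {
  for (const text of Object.values(skillFiles)) {
    const { header, body } = splitSkill(text);
    if (field(header, "name") === skillName) return body;
  }
  throw new Error(`unknown skill: ${skillName}`);
}

// The model would pick the name after reading the index; it is hard-coded here.
console.log(loadSkill("frontend-design")); // prints "Avoid generic fonts such as Inter."
```

The selection step is deliberately left to the model: the index tells it what exists, and only the chosen body enters the context window.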

This lets developers reap the benefits of Claude’s steerability without stuffing the system prompt with disparate instructions for many different tasks. As we’ve previously explained, too many tokens in the context window can degrade performance, so keeping its contents lean and focused is essential for getting the best results from the model. Skills solve this by making effective prompts reusable and contextual.

Prompting for better frontend output

By creating a frontend design skill, we can get significantly better UI output from Claude without permanent context overhead. The core insight is to think about frontend design the way a frontend engineer would. The more directly you can map aesthetic improvements to implementable frontend code, the better Claude can execute.

Building on this insight, we identified several areas where targeted prompting works well: typography, animations, background effects, and themes. All of these translate cleanly to code that Claude can write. Your prompts don't need detailed technical instructions; targeted language that gets the model to think more critically about these design axes is enough to elicit stronger outputs. This closely matches the guidance in our context engineering blog article about prompting the model at the right altitude, avoiding two extremes: low-altitude hardcoded logic (like specifying exact hex codes) and vague, high-altitude guidance that assumes shared context.

Typography

To see this in action, let's start with typography, one dimension we can influence through prompting. The prompt below steers Claude toward more interesting fonts:

<use_interesting_fonts>
Typography instantly signals quality. Avoid using boring, generic fonts.

Never use: Inter, Roboto, Open Sans, Lato, default system fonts

Here are some examples of good, impactful choices:
- Code aesthetic: JetBrains Mono, Fira Code, Space Grotesk
- Editorial: Playfair Display, Crimson Pro
- Technical: IBM Plex family, Source Sans 3
- Distinctive: Bricolage Grotesque, Newsreader

Pairing principle: High contrast = interesting. Display + monospace, serif + geometric sans, variable font across weights.

Use extremes: 100/200 weight vs 800/900, not 400 vs 600. Size jumps of 3x+, not 1.5x.

Pick one distinctive font, use it decisively. Load from Google Fonts.
</use_interesting_fonts>

Output generated with base prompt:

Output generated with base prompt and typography section:

Interestingly, the mandate to use more interesting fonts seems to encourage the model to improve other aspects of the design as well.
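The typography rules are concrete enough to express in code. Here is a rough sketch that builds a Google Fonts stylesheet URL and checks a font choice against the prompt's thresholds (banned families, extreme weights, 3x size jumps). The helper names, the font pairing, and the pixel sizes are assumptions for illustration, and you would want to confirm that a family actually ships the weights you request.

```typescript
interface FontChoice {
  family: string;
  weights: number[];
}

// The named families from the prompt's "Never use" list.
const BANNED_FONTS = ["Inter", "Roboto", "Open Sans", "Lato"];

/** Hypothetical helper: builds a Google Fonts css2 URL with weights in ascending order. */
function googleFontsUrl(choices: FontChoice[]): string {
  const families = choices.map((f) => {
    const weights = [...f.weights].sort((a, b) => a - b).join(";");
    return `family=${f.family.replace(/ /g, "+")}:wght@${weights}`;
  });
  return `https://fonts.googleapis.com/css2?${families.join("&")}&display=swap`;
}

/** Hypothetical helper: lists the rules that a display font and size pair violate. */
function typographyIssues(display: FontChoice, headingPx: number, bodyPx: number): string[] {
  const issues: string[] = [];
  if (BANNED_FONTS.includes(display.family)) issues.push("generic font");
  if (Math.min(...display.weights) > 200 || Math.max(...display.weights) < 800) {
    issues.push("weights not extreme");
  }
  if (headingPx / bodyPx < 3) issues.push("size jump under 3x");
  return issues;
}

// Assumption: a display + monospace pairing with a 56px heading over 16px body text.
const displayFont: FontChoice = { family: "Bricolage Grotesque", weights: [200, 800] };
const monoFont: FontChoice = { family: "JetBrains Mono", weights: [400] };
console.log(googleFontsUrl([displayFont, monoFont]));
console.log(typographyIssues(displayFont, 56, 16).length); // prints 0
```

A typical default such as Inter at weights 400 and 600 with a 24px heading would fail all three checks.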

Typography alone leads to significant improvement, but fonts are just one dimension. What about cohesive aesthetics across the entire interface?

Themes

We can also prompt for designs inspired by well-known themes and aesthetics. Claude has a rich understanding of popular themes, so naming one is an efficient way to communicate the look we want our frontend to embody. Here’s an example:

<always_use_rpg_theme>
Always design with RPG aesthetic:
- Fantasy-inspired color palettes with rich, dramatic tones
- Ornate borders and decorative frame elements
- Parchment textures, leather-bound styling, and weathered materials
- Epic, adventurous atmosphere with dramatic lighting
- Medieval-inspired serif typography with embellished headers
</always_use_rpg_theme>

This produces the following RPG-themed UI:

Typography and themes show targeted prompting works. But manually specifying each dimension is tedious. What if we could combine all these improvements into one reusable asset?

A general-purpose prompt

The same principle extends to other design dimensions: prompting for motion (animations and micro-interactions) adds polish that static designs lack, while guiding the model toward more interesting background choices creates depth and visual interest. This is where a comprehensive skill shines.
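Both dimensions map onto a few lines of CSS. As a small sketch, the functions below emit a staggered page-load reveal and a layered gradient background; the `.reveal` class, keyframe name, timings, and colors are all hypothetical choices, not output from Claude.

```typescript
/** Hypothetical helper: CSS-only reveal where each child starts stepMs after the previous one. */
function staggeredRevealCss(count: number, stepMs: number): string {
  const delays = Array.from(
    { length: count },
    (_, i) => `.reveal:nth-child(${i + 1}) { animation-delay: ${i * stepMs}ms; }`,
  );
  return [
    "@keyframes rise { from { opacity: 0; transform: translateY(16px); } }",
    // "backwards" keeps each element in its hidden start state during the delay.
    ".reveal { animation: rise 600ms ease-out backwards; }",
    ...delays,
    // Turn the animation off for users who ask for reduced motion.
    "@media (prefers-reduced-motion: reduce) { .reveal { animation: none; } }",
  ].join("\n");
}

/** Hypothetical helper: stacks glows over a base color; earlier layers paint on top. */
function layeredBackgroundCss(glows: [string, string][], base: string): string {
  const layers = glows.map(
    ([position, color]) => `radial-gradient(circle at ${position}, ${color}, transparent 50%)`,
  );
  // A plain color is only valid in the final background layer.
  return `body { background: ${[...layers, base].join(", ")}; }`;
}

// Assumption: timings and colors are illustrative values.
const motionCss = staggeredRevealCss(3, 120);
const backgroundCss = layeredBackgroundCss(
  [["20% 10%", "#ff6b3533"], ["80% 90%", "#00a6a633"]],
  "#0f1115",
);
console.log(`${motionCss}\n${backgroundCss}`);
```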

Bringing this all together, we developed a ~400-token prompt that dramatically improves frontend output across typography, color, motion, and backgrounds, and is compact enough to load as a skill without bloating context:

<frontend_aesthetics>
You tend to converge toward generic, "on distribution" outputs. In frontend design, this creates what users call the "AI slop" aesthetic. Avoid this: make creative, distinctive frontends that surprise and delight.

Focus on:
- Typography: Choose fonts that are beautiful, unique, and interesting. Avoid generic fonts like Arial and Inter; opt instead for distinctive choices that elevate the frontend's aesthetics.
- Color & Theme: Commit to a cohesive aesthetic. Use CSS variables for consistency. Dominant colors with sharp accents outperform timid, evenly-distributed palettes. Draw from IDE themes and cultural aesthetics for inspiration.
- Motion: Use animations for effects and micro-interactions. Prioritize CSS-only solutions for HTML. Use Motion library for React when available. Focus on high-impact moments: one well-orchestrated page load with staggered reveals (animation-delay) creates more delight than scattered micro-interactions.
- Backgrounds: Create atmosphere and depth rather than defaulting to solid colors. Layer CSS gradients, use geometric patterns, or add contextual effects that match the overall aesthetic.

Avoid generic AI-generated aesthetics:
- Overused font families (Inter, Roboto, Arial, system fonts)
- Clichéd color schemes (particularly purple gradients on white backgrounds)
- Predictable layouts and component patterns
- Cookie-cutter design that lacks context-specific character

Interpret creatively and make unexpected choices that feel genuinely designed for the context. Vary between light and dark themes, different fonts, different aesthetics. You still tend to converge on common choices (Space Grotesk, for example) across generations. Avoid this: it is critical that you think outside the box!
</frontend_aesthetics>

In the example above, we start by giving Claude general context on the problem we're trying to solve. We've found that this type of high-level context helps calibrate the model's outputs. We then name the design dimensions discussed earlier and give targeted advice that encourages the model to think more creatively about each one.
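The color guidance is a good example of advice that maps directly to code. One way it might play out is a small theme object compiled to CSS variables, with one dominant color and one sharp accent. The token names, hex values, and `themeToCss` helper here are assumptions; the prompt itself intentionally leaves such choices to the model.

```typescript
// Assumption: a hypothetical set of design tokens.
interface Theme {
  surface: string;
  textPrimary: string;
  dominant: string;
  accent: string;
}

/** Hypothetical helper: emits each token as a kebab-case CSS custom property. */
function themeToCss(selector: string, theme: Theme): string {
  const declarations = Object.entries(theme).map(([key, value]) => {
    const kebab = key.replace(/[A-Z]/g, (c) => `-${c.toLowerCase()}`);
    return `  --${kebab}: ${value};`;
  });
  return [`${selector} {`, ...declarations, "}"].join("\n");
}

// Illustrative palettes: components reference var(--accent) and friends,
// so switching themes only swaps the variable values.
const lightCss = themeToCss(":root", {
  surface: "#f4ecd8",
  textPrimary: "#2b1d0e",
  dominant: "#5c1a1b",
  accent: "#d4a017",
});
const darkCss = themeToCss('[data-theme="dark"]', {
  surface: "#14110f",
  textPrimary: "#f3f3f4",
  dominant: "#34312d",
  accent: "#e4572e",
});
console.log(`${lightCss}\n${darkCss}`);
```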

We also include additional guidance at the end to prevent Claude from converging to a different local maximum. Even with explicit instructions to avoid certain patterns, the model can default to other common choices (like Space Grotesk for typography). The final reminder to "think outside the box" reinforces creative variation.
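A toy calculation suggests why a ban list alone isn't enough. The sketch below assumes invented counts of fonts across 100 generations and treats "avoid these fonts" as removing options and renormalizing the rest. A prompt doesn't literally mask choices this way, so read it as an analogy.

```typescript
// Assumption: hypothetical counts out of 100 generations, not measured data.
const fontCounts: Record<string, number> = {
  "Inter": 60,
  "Roboto": 20,
  "Space Grotesk": 15,
  "Newsreader": 3,
  "Crimson Pro": 2,
};

/** Drops banned options and rescales the remaining counts into shares that sum to 1. */
function excludeAndRenormalize(
  counts: Record<string, number>,
  banned: string[],
): Record<string, number> {
  const kept = Object.entries(counts).filter(([font]) => !banned.includes(font));
  const total = kept.reduce((sum, [, n]) => sum + n, 0);
  return Object.fromEntries(kept.map(([font, n]) => [font, n / total]));
}

const afterBan = excludeAndRenormalize(fontCounts, ["Inter", "Roboto"]);
console.log(afterBan["Space Grotesk"]); // prints 0.75
```

In this toy setup, the third-ranked font jumps from 15% to 75% and simply becomes the new default, which is why the prompt also asks for variation.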

Impact on frontend design

With this skill active, Claude's output improves across several types of frontend designs, including:

Example 1: SaaS landing page

Caption: AI-generated SaaS landing page with generic Inter font, purple gradient, and standard layout. No skills were used.
Caption: AI-generated SaaS landing page using the same prompt plus the frontend skill, now with distinctive typography, a cohesive color scheme, and layered backgrounds.

Example 2: Blog layout

Caption: AI-generated blog layout with default system fonts and a flat white background. No skills were used.
Caption: AI-generated blog layout using the same prompt plus the frontend skill, featuring an editorial typeface, atmospheric depth, and refined spacing.

Example 3: Admin dashboard

Caption: AI-generated admin dashboard with standard UI components and minimal visual hierarchy. No skills were used.
Caption: AI-generated admin dashboard using the same prompt plus the frontend skill, with bold typography, a cohesive dark theme, and purposeful motion.

Improving artifact quality in claude.ai with Skills

Design taste isn't the only limitation. Claude also faces architectural constraints when building artifacts. Artifacts are interactive, editable content (like code or documents) that Claude creates and displays alongside your chat.

One default behavior in particular limits the quality of the frontend artifacts Claude generates in claude.ai. Currently, when asked to create a frontend, Claude builds a single HTML file with its CSS and JS included. It does this because frontends must be single HTML files to render properly as artifacts.
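To make the constraint concrete, here is a rough check for references that a lone HTML file couldn't satisfy because they point at sibling files. The `localReferences` helper and sample markup are hypothetical, the regex assumes double-quoted attributes rather than parsing HTML properly, and it says nothing about which remote URLs an artifact is allowed to load.

```typescript
/** Hypothetical helper: lists script, link, and img references that point at local files. */
function localReferences(html: string): string[] {
  // Assumption: attributes are double-quoted; a real tool should use an HTML parser.
  const pattern = /<(?:script|link|img)\b[^>]*?\s(?:src|href)="([^"]+)"/g;
  const refs = Array.from(html.matchAll(pattern), (m) => m[1]);
  // Absolute, protocol-relative, and data: URLs do not depend on sibling files.
  return refs.filter((ref) => !/^(?:https?:|data:|\/\/)/.test(ref));
}

const multiFilePage =
  '<link rel="stylesheet" href="styles.css"><script src="app.js"></script>';
const singleFilePage = "<style>body{margin:0}</style><script>let n = 1;</script>";

console.log(localReferences(multiFilePage).join(", ")); // prints "styles.css, app.js"
console.log(localReferences(singleFilePage).length); // prints 0
```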

A human developer restricted to writing HTML/CSS/JS in a single file would likely produce only very basic frontends. By the same logic, we hypothesized that Claude would generate more impressive frontend artifacts if we instructed it to use richer tooling.

This led us to create a web-artifacts-builder skill, which draws on Claude’s ability to use a computer and guides it to build artifacts using multiple files and modern web technologies like React, Tailwind CSS, and shadcn/ui. Under the hood, the skill exposes scripts that (1) help Claude efficiently set up a basic React repo and (2) bundle everything into a single file using Parcel once editing is done, meeting the single-HTML-file requirement. This is one of the core benefits of skills: with scripts that handle boilerplate actions, Claude uses fewer tokens while gaining reliability and performance.
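The last part of that bundling step, folding compiled CSS and JS back into one HTML file, can be sketched in a few lines. This is not the skill's script and doesn't use Parcel: it swaps in plain string replacement, assumes the assets are already compiled and the tags have exactly the shape shown, and uses hypothetical file names.

```typescript
/** Hypothetical helper: replaces stylesheet and script tags with their inline contents. */
function inlineAssets(html: string, assets: Record<string, string>): string {
  const read = (path: string): string => {
    const content = assets[path];
    if (content === undefined) throw new Error(`missing asset: ${path}`);
    return content;
  };
  // Replacer functions avoid "$" sequences in the assets being treated as patterns.
  return html
    .replace(
      /<link rel="stylesheet" href="([^"]+)">/g,
      (_tag, href: string) => `<style>${read(href)}</style>`,
    )
    .replace(/<script src="([^"]+)"><\/script>/g, (_tag, src: string) => {
      // Escape closing script tags inside the JS so they don't end the element early.
      const js = read(src).replace(/<\/script/gi, "<\\/script");
      return `<script>${js}</script>`;
    });
}

// Assumption: illustrative build output, already compiled by a bundler.
const bundledHtml = inlineAssets(
  '<head><link rel="stylesheet" href="app.css"></head><body><script src="app.js"></script></body>',
  { "app.css": "body{margin:0}", "app.js": "let ready = true;" },
);
console.log(bundledHtml);
```

Work like this is deterministic, so running a script for it costs far fewer tokens than having the model rewrite every file into one by hand.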

With the web-artifacts-builder skill, Claude can use shadcn/ui's form components and Tailwind's responsive grid system to create more comprehensive artifacts.

Example 1: Whiteboard app

When prompted to create a whiteboard app without the web-artifacts-builder skill, Claude produced a very basic interface:

With the skill, Claude generated a much cleaner, more full-featured application out of the box, including support for drawing different shapes and text:

Example 2: Task manager app

Similarly, when asked to create a task management app without the skill, Claude generated a functional but very minimal application:

With the skill, Claude generated a more full-featured app out of the box. For example, it included a “Create New Task” form component that lets users set a Category and Due Date for each task:

To try out this new skill in claude.ai, enable it and then ask Claude to “use the web-artifacts-builder skill” when building artifacts.

Optimizing Claude’s frontend design capabilities with Skills

This frontend design skill demonstrates a broader principle about language model capabilities: models can often do more than they express by default. Claude has a strong understanding of design, but without guidance, distributional convergence obscures it. You could add these instructions to your system prompt, but then every request carries frontend design context, even when it isn’t relevant to the task at hand. Skills instead transform Claude from a tool that needs constant guidance into one that brings the relevant domain expertise to each task.

Skills are also highly customizable: you can create your own, tailored to your specific needs. You define the exact primitives to bake into the skill, whether that's your company's design system, specific component patterns, or industry-specific UI conventions. Encoding these decisions in a skill turns parts of an agent’s thinking into a reusable asset for your entire development team. The skill becomes organizational knowledge that persists and scales, keeping quality consistent across projects.
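As one possible approach, a team could generate the skill document from its design system so the two stay in sync. The sketch below assumes a SKILL.md layout with a name and description header; the company, component names, field names, and `toSkillMarkdown` helper are all hypothetical.

```typescript
// Assumption: a hypothetical, simplified description of a design system.
interface DesignSystem {
  company: string;
  headingFont: string;
  bodyFont: string;
  components: string[];
  avoid: string[];
}

/** Hypothetical helper: renders the design system as skill instructions. */
function toSkillMarkdown(ds: DesignSystem): string {
  const slug = ds.company.toLowerCase().replace(/[^a-z0-9]+/g, "-");
  const bullets = (items: string[]): string[] => items.map((item) => `- ${item}`);
  return [
    "---",
    `name: ${slug}-design-system`,
    `description: Use when building UI for ${ds.company} products`,
    "---",
    `Set headings in ${ds.headingFont} and body text in ${ds.bodyFont}.`,
    "",
    "Prefer these existing components:",
    ...bullets(ds.components),
    "",
    "Avoid:",
    ...bullets(ds.avoid),
  ].join("\n");
}

// Made-up company and component names.
const skillMarkdown = toSkillMarkdown({
  company: "Example Co",
  headingFont: "Playfair Display",
  bodyFont: "Source Sans 3",
  components: ["PrimaryButton", "StatCard"],
  avoid: ["Purple gradients on white backgrounds"],
});
console.log(skillMarkdown);
```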

This pattern extends beyond frontend work. Any domain where Claude produces generic outputs despite having a deeper understanding is a candidate for a skill. The method is consistent: identify convergent defaults, provide concrete alternatives, structure guidance at the right altitude, and make it reusable through Skills.
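The first step, identifying convergent defaults, can be approximated by sampling the same prompt several times and tallying a design choice. A minimal sketch for fonts follows; the sample CSS, the 50% threshold, and the `fontShares` helper are assumptions, and the regex only looks at the first `font-family` in each sample.

```typescript
/** Hypothetical helper: share of samples using each leading font family, highest first. */
function fontShares(samples: string[]): [string, number][] {
  const counts = new Map<string, number>();
  for (const css of samples) {
    // Captures the first family in the first font-family declaration.
    const match = /font-family:\s*["']?([^,;"'}]+)/.exec(css);
    if (!match) continue;
    const family = match[1].trim();
    counts.set(family, (counts.get(family) ?? 0) + 1);
  }
  return Array.from(counts, ([family, n]): [string, number] => [family, n / samples.length])
    .sort((a, b) => b[1] - a[1]);
}

// Assumption: made-up snippets standing in for repeated generations of one prompt.
const generatedCss = [
  "body { font-family: Inter, sans-serif; }",
  "body { font-family: 'Inter', system-ui; }",
  'body { font-family: "Newsreader", serif; }',
  "body { font-family: Inter; }",
];

// Assumption: anything above a 50% share counts as a convergent default.
const convergentFonts = fontShares(generatedCss)
  .filter(([, share]) => share > 0.5)
  .map(([family]) => family);
console.log(convergentFonts.join(", ")); // prints "Inter"
```

Whatever crosses the threshold is a candidate for the skill's "avoid" list, and rerunning the tally with the skill active would reveal whether a new default has taken its place.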

For frontend development, this means Claude can generate distinctive interfaces without per-request prompt engineering. To get started, explore our frontend design cookbook or try out our new frontend design plugin in Claude Code.

Feeling inspired? To create your own frontend skills, check out our skill-creator.

Acknowledgements

Written by Anthropic's Applied AI team: Prithvi Rajasekaran, Justin Wei, and Alexander Bricken, alongside our marketing partners Molly Vorwerck and Ryan Whitehead.

Improving frontend design through Skills | Claude by Anthropic