Improving skill-creator: Test, measure, and refine Agent Skills

Skill authors can now verify that their skills work, catch regressions, and improve descriptions.

  • Product: Claude Code
  • Date: March 3, 2026
  • Reading time: 6 min

Skill-creator now helps you write evals, run benchmarks, and keep your skills working as models evolve. These updates are available now in Claude.ai and Cowork, as a plugin for Claude Code, and within our repo.

Since launching Agent Skills last October, we've noticed that most authors are subject matter experts, not engineers. They know their workflows but don't have the tools to tell whether a skill still works with a new model, triggers when it should, or actually improved after an edit.

Today we're announcing skill-creator enhancements that help authors build with more confidence. They bring some of the rigor of software development (testing, benchmarking, iterative improvement) to skill authoring without requiring anyone to write code.

Two kinds of skills

Skills generally fall into two categories:

Capability uplift skills help Claude do something the base model either can't do or can't do consistently. Our document creation skills are good examples. They encode techniques and patterns that produce better output than prompting alone.

Encoded preference skills document workflows where Claude can already do each piece, but the skill sequences those pieces according to your team's process. Examples: a skill that walks through NDA review against set criteria, or one that drafts weekly updates with data from various MCP servers.

The distinction matters because the two types may need testing for different reasons:

  • Capability uplift skills may become less necessary as models improve. Evals tell you when that's happened.
  • Encoded preference skills are more durable, but only as valuable as their fidelity to your actual workflow. Evals verify that fidelity.

Either way, testing turns a skill that seems to work into one you know works.

Using evals to test and improve skills

Skill-creator now helps you write evals: tests that check whether Claude does what you expect for a given prompt. If you've written software tests, this will feel familiar. Define some test prompts (plus files if needed), describe what good looks like, and skill-creator tells you whether the skill holds up.
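
You don't need to write code to use evals, but a minimal sketch can show their shape. Everything named here (EvalCase, run_eval, stub_skill, the nda.pdf file) is hypothetical rather than skill-creator's own format, and it assumes "what good looks like" can be reduced to phrases the output must mention.

```python
from dataclasses import dataclass, field
from typing import Callable


@dataclass
class EvalCase:
    """Hypothetical eval format; not skill-creator's actual schema."""
    prompt: str
    must_include: list[str]  # assumption: "good" means these phrases appear
    files: list[str] = field(default_factory=list)


def run_eval(case: EvalCase, run_skill: Callable[[str, list[str]], str]) -> bool:
    """Pass only if the output mentions every expected phrase, ignoring case."""
    output = run_skill(case.prompt, case.files).lower()
    return all(phrase.lower() in output for phrase in case.must_include)


def stub_skill(prompt: str, files: list[str]) -> str:
    """Hypothetical stand-in for Claude running with the skill loaded."""
    return "Term: 2 years. Governing law: not specified."


case = EvalCase(
    prompt="Review this NDA against our criteria.",
    must_include=["term", "governing law"],
    files=["nda.pdf"],  # hypothetical input file
)
print(run_eval(case, stub_skill))  # True
```

A failing case points to a specific prompt and expectation the skill missed, which makes the problem easier to isolate.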

Our PDF skill, for instance, previously struggled with non-fillable forms. Claude had to place text at exact coordinates with no defined fields to guide it. Evals isolated the failure, and we shipped a fix that anchors positioning to extracted text coordinates.
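
The anchoring idea can be sketched roughly as follows. This is not the PDF skill's actual code: TextBox, fill_position, and the sample coordinates are all hypothetical. It starts from text boxes that have already been extracted, measured in points from the top-left corner of the page.

```python
from dataclasses import dataclass


@dataclass(frozen=True)
class TextBox:
    """Hypothetical extracted text; points, origin at top-left."""
    text: str
    x0: float  # left edge
    y0: float  # top edge
    x1: float  # right edge
    y1: float  # bottom edge


def fill_position(boxes: list[TextBox], label: str, gap: float = 5.0) -> tuple[float, float]:
    """Return a point just right of the label, level with its top edge."""
    for box in boxes:
        if box.text == label:
            return box.x1 + gap, box.y0  # small gap after the label
    raise LookupError(f"label not found: {label}")


# Hypothetical extraction output for a form with no fillable fields.
boxes = [
    TextBox("Name:", 72.0, 700.0, 110.0, 712.0),
    TextBox("Date:", 72.0, 670.0, 104.0, 682.0),
]
print(fill_position(boxes, "Name:"))  # (115.0, 700.0)
```

Because each position is derived from a label found on the page, it moves with the layout instead of depending on guessed absolute coordinates.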

Evals help in many ways, but two uses stand out: catching quality regressions and understanding model progress.

First, catching regressions in quality. As models and the infrastructure around them evolve, a skill that worked well last month might behave differently today. Running evals against a new model gives you an early signal that something has shifted, before it affects your team's work.
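
At its simplest, a regression check compares two runs of the same evals. This sketch assumes results are stored as a mapping from eval name to pass or fail; find_regressions, the eval names, and the results are hypothetical.

```python
def find_regressions(baseline: dict[str, bool], current: dict[str, bool]) -> list[str]:
    """List evals that passed in the baseline run but do not pass now."""
    return sorted(
        name
        for name, passed in baseline.items()
        # Assumption: an eval missing from the new run counts as a failure.
        if passed and not current.get(name, False)
    )


# Hypothetical results for the same skill on two models.
old_model = {"fillable_form": True, "flat_form": True, "scanned_form": False}
new_model = {"fillable_form": True, "flat_form": False, "scanned_form": False}
print(find_regressions(old_model, new_model))  # ['flat_form']
```

The scanned_form case fails in both runs, so it is a known gap rather than a regression.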

Second, knowing when general model capabilities have outgrown your skill. This applies mainly to capability uplift skills. If the base model starts passing your evals without the skill loaded, that's a signal the skill's techniques may have been incorporated into the model's default behavior. The skill isn't broken; it's just no longer necessary.
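
One way to express that signal is to run the same evals with and without the skill and compare pass rates. In this sketch, may_be_outgrown and its target and margin thresholds are assumptions chosen for illustration, not values skill-creator prescribes.

```python
def pass_rate(results: list[bool]) -> float:
    """Fraction of evals that passed; expects a non-empty list."""
    return sum(results) / len(results)


def may_be_outgrown(
    with_skill: list[bool],
    without_skill: list[bool],
    target: float = 0.9,   # assumed bar the base model must clear on its own
    margin: float = 0.05,  # assumed tolerance versus the skill-loaded run
) -> bool:
    """True when the base model passes on its own and nearly matches the skill."""
    base = pass_rate(without_skill)
    return base >= target and base >= pass_rate(with_skill) - margin


# Hypothetical results across ten evals.
print(may_be_outgrown([True] * 10, [True] * 6 + [False] * 4))  # False
print(may_be_outgrown([True] * 10, [True] * 10))  # True
```

The target check matters: if both runs fail most evals, the pass rates match, but the skill needs fixing rather than retiring.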

We've also added a benchmark mode that runs a standardized assessment using your evals. Run it after model updates or as you iterate on the skill itself. It tracks eval pass rate, elapsed time, and token usage.
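
Those three metrics could be rolled up along these lines. RunResult, summarize, and the sample numbers are hypothetical. The sketch reports means; benchmark mode's own report also gives the standard deviation, minimum, and maximum.

```python
from dataclasses import dataclass


@dataclass
class RunResult:
    """Hypothetical record for a single eval run."""
    passed: bool
    seconds: float
    tokens: int


def summarize(runs: list[RunResult]) -> dict[str, float]:
    """Aggregate a non-empty list of runs into means."""
    return {
        "pass_rate": sum(r.passed for r in runs) / len(runs),
        "time_seconds": sum(r.seconds for r in runs) / len(runs),
        "tokens": sum(r.tokens for r in runs) / len(runs),
    }


# Illustrative numbers only, not real benchmark results.
runs = [
    RunResult(True, 12.0, 1500),
    RunResult(True, 8.0, 900),
    RunResult(False, 10.0, 1200),
    RunResult(True, 10.0, 400),
]
print(summarize(runs))
# {'pass_rate': 0.75, 'time_seconds': 10.0, 'tokens': 1000.0}
```

Looking at all three together shows trade-offs, such as an edit that raises the pass rate while also using more tokens.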

Your evals and results stay with you. Store them locally, integrate them with a dashboard, or plug them into a CI system.
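
For the CI case, a small gate might look like this sketch. It reads benchmark mode's benchmark.json, whose "runs" list gives each run a "configuration" and a "result" with a "pass_rate" field; ci_exit_code and the 0.9 threshold are hypothetical.

```python
import json


def ci_exit_code(results_json: str, min_pass_rate: float = 0.9) -> int:
    """Return 0 if enough evals passed, else 1. The threshold is a sample value."""
    runs = json.loads(results_json)["runs"]  # benchmark.json layout
    results = [run for run in runs if run["configuration"] == "with_skill"]
    if not results:
        return 1  # treat an empty run as a failure rather than a silent pass
    rate = sum(item["result"]["pass_rate"] for item in results) / len(results)
    return 0 if rate >= min_pass_rate else 1


# Hypothetical saved results: one pass and one failure.
saved = '{"runs": [{"eval_name": "nda", "configuration": "with_skill", "result": {"pass_rate": 1.0}}, {"eval_name": "update", "configuration": "with_skill", "result": {"pass_rate": 0.0}}]}'
print(ci_exit_code(saved))  # 1
```

Passing the return value to sys.exit would fail the build, since CI systems generally treat a nonzero exit code as a failed step.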

Faster, more consistent evaluation with multi-agent support

Running evals sequentially can be slow, and accumulated context can bleed between test runs. With multi-agent support, skill-creator now spins up independent agents to run evals in parallel, each in a clean context with its own token and timing metrics. Faster results, no cross-contamination.
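
The isolation pattern can be sketched with threads standing in for agents. This is an analogy rather than how skill-creator is built: run_isolated and run_all are hypothetical, the reply is a stub, and a word count stands in for real token counts.

```python
import time
from concurrent.futures import ThreadPoolExecutor


def run_isolated(prompt: str) -> dict:
    """Hypothetical eval run that builds its own context and metrics."""
    start = time.perf_counter()
    context = [prompt]  # created per call, so no run sees another's messages
    context.append(f"reply to: {prompt}")  # stub for the model's response
    return {
        "prompt": prompt,
        "messages": len(context),
        "tokens": sum(len(m.split()) for m in context),  # assumed: words as tokens
        "seconds": time.perf_counter() - start,
    }


def run_all(prompts: list[str], workers: int = 4) -> list[dict]:
    """Run prompts concurrently; map returns results in input order."""
    with ThreadPoolExecutor(max_workers=workers) as pool:
        return list(pool.map(run_isolated, prompts))


results = run_all(["fill form", "review NDA", "draft update"])
print([r["messages"] for r in results])  # [2, 2, 2]
```

Every run ends with the same message count because none of them inherits history from an earlier test.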

We've also added comparator agents for A/B comparisons: two skill versions, or skill vs. no skill. They judge outputs without knowing which is which, so you can tell whether a change actually helped.
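
A minimal sketch of blind comparison, assuming a judge that sees two unlabeled outputs and returns the position it prefers. The names blind_compare and prefer_longer are hypothetical, the shuffle is one assumed way to hide which version is which, and the length-based judge is only a placeholder for a comparator agent.

```python
import random
from typing import Callable


def blind_compare(
    output_a: str,
    output_b: str,
    judge: Callable[[str, str], int],
    rng: random.Random,
) -> str:
    """Return "A" or "B" without ever showing those labels to the judge."""
    entries = [("A", output_a), ("B", output_b)]
    rng.shuffle(entries)  # assumed blinding step: position reveals nothing
    winner = judge(entries[0][1], entries[1][1])  # 0 = first, 1 = second
    return entries[winner][0]  # map the position back to the hidden label


def prefer_longer(first: str, second: str) -> int:
    """Hypothetical placeholder judge; a real one would assess quality."""
    return 0 if len(first) >= len(second) else 1


print(blind_compare("short", "a longer answer", prefer_longer, random.Random()))  # B
```

Shuffling also spreads any preference for the first or second slot across both versions over repeated comparisons.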

Getting skills to trigger at the right time

Evals measure output quality, but that only matters if your skill triggers when it should. As your skill count grows, description precision becomes critical: too broad and you get false triggers, too narrow and the skill never fires. Skill-creator now helps you tune descriptions for more reliable triggering. It analyzes your current description against sample prompts and suggests edits that cut both false positives and false negatives.

We ran it across our document creation skills and saw improved triggering on 5 of 6 public skills.
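
The broad-versus-narrow trade-off is easy to see with a few labeled prompts. This sketch swaps in simple keyword matching for Claude's actual triggering decision; trigger_errors, the keyword sets, and the sample prompts are all hypothetical.

```python
def trigger_errors(keywords: set[str], samples: list[tuple[str, bool]]) -> tuple[int, int]:
    """Return (false positives, false negatives) for a candidate description."""
    false_positives = false_negatives = 0
    for prompt, should_trigger in samples:
        # Assumption: substring matching stands in for the model's decision.
        fired = any(keyword in prompt.lower() for keyword in keywords)
        if fired and not should_trigger:
            false_positives += 1
        elif should_trigger and not fired:
            false_negatives += 1
    return false_positives, false_negatives


# Hypothetical prompts, labeled with whether a PDF skill should fire.
samples = [
    ("Fill in this PDF form", True),
    ("Merge these two PDF files", True),
    ("Format this spreadsheet", False),
    ("Summarize my files", False),
]
print(trigger_errors({"pdf", "form", "files"}, samples))  # too broad: (2, 0)
print(trigger_errors({"pdf form"}, samples))  # too narrow: (0, 1)
print(trigger_errors({"pdf"}, samples))  # tuned: (0, 0)
```

The sample set needs prompts that should not trigger the skill; without them, an overly broad description would look perfect.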

Looking ahead

As models improve, the line between "skill" and "specification" may blur. Today, a SKILL.md file is essentially an implementation plan: detailed instructions that tell Claude how to do something. Over time, a natural-language description of what the skill should do may be enough, with the model figuring out the rest.

The eval framework we're releasing today is a step in that direction. Evals already describe the "what." Eventually, that description may be the skill itself.

Getting started

All skill-creator updates are available now in Claude.ai and Cowork. Ask Claude to use skill-creator to get started.

Claude Code users can install the plugin or download skill-creator from our repo.
