Turn artifacts into Mac and Windows apps

Open the artifacts you use every day like any other app, and let them do more on your computer

  • Product: Claude apps
  • Date: November 24, 2026
  • Reading time: 4 min

Starting today, you can use Claude artifacts to create, run, and share desktop apps. The "Install as app" feature is rolling out in beta in Claude for Mac and Windows.

When an artifact is installed as a Mac or Windows app, it gets its own icon and opens in its own window instead of inside Claude. You can share it with others, and it needs your permission before it can interact with your computer. You choose how much to allow.

Each app can use Claude and your connectors, and it updates automatically when the underlying artifact is edited. That makes apps simpler to build and maintain, for knowledge workers and developers alike. Requests an app makes to Claude count toward your plan’s usage limits.

Artifacts started out as work outputs you’d share, like a chart or a webpage. People now use them as tools for everyday work, like a meeting prep page that regularly pulls from their calendar and email, or a tracker for the orders that need to ship that day.

If you rely on a tool for work, it should open like the rest of your apps and remind you when something needs your attention.

What installed apps can do

Installed apps can send notifications or add items to your menu bar or system tray. You choose permissions for each app, and Team and Enterprise admins can turn app permissions and full access on or off for their organization.

People at Anthropic have used these features to make their own apps.

You can see more demo apps made by one of our engineers here.

[Image: Retro pixel-art desktop of demo apps made as artifacts, with the Library app menu open and four app windows]

Permissions

There are three levels of permissions:

  • Default: Installed apps can only do what they’d be able to do in a browser.
  • App permissions: Apps can ask to use common features that Claude can tightly control, like creating always-on-top windows, listening for global shortcuts, or sending notifications.
  • Full computer access: Apps can ask to run programs and read, change, or delete your files without asking each time.

Your permission covers only the current version of the app, so Claude asks again after every update, including your own edits. If part of an app is loaded from another website, that part can change without Claude asking you again.
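
One way to picture this rule is that each permission is recorded against an app and a version together. Here is a minimal sketch, not Claude’s actual implementation. The names (Level, GrantStore, and its methods) and the integer version numbers are placeholders for illustration.

```python
from enum import Enum


class Level(Enum):
    DEFAULT = "default"                  # only what a browser would allow
    APP_PERMISSIONS = "app_permissions"  # e.g. always-on-top windows, global shortcuts, notifications
    FULL_ACCESS = "full_access"          # run programs; read, change, or delete files


class GrantStore:
    """Hypothetical record of what you allowed, keyed by app and version."""

    def __init__(self) -> None:
        self._grants: dict[tuple[str, int], Level] = {}

    def grant(self, app_id: str, version: int, level: Level) -> None:
        self._grants[(app_id, version)] = level

    def needs_prompt(self, app_id: str, version: int) -> bool:
        # A permission only covers the version it was given for.
        return (app_id, version) not in self._grants


store = GrantStore()
store.grant("order-tracker", 1, Level.APP_PERMISSIONS)  # hypothetical app

print(store.needs_prompt("order-tracker", 1))  # False
print(store.needs_prompt("order-tracker", 2))  # True
```

In this model, editing the artifact produces a new version with no grant, so you’re asked again. Content from another website can change while the version stays the same, so it doesn’t trigger a new prompt.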

You can only give full access to apps you made or, on Team and Enterprise, apps made by people in your organization. Anthropic doesn’t review apps before you install them, so only give full access to apps you trust.
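
The rule for who can receive full access reads like a short check. This is a rough sketch of the rule as described, not a Claude API. The Account type, the function and parameter names, and the plan strings are hypothetical.

```python
from dataclasses import dataclass
from typing import Optional

ORG_PLANS = {"team", "enterprise"}  # hypothetical plan identifiers


@dataclass(frozen=True)
class Account:
    """Hypothetical stand-in for a person and their organization, if any."""
    name: str
    org: Optional[str] = None


def can_give_full_access(
    plan: str, user: Account, author: Account, admin_allows: bool
) -> bool:
    """Return whether `user` may offer full access to an app made by `author`."""
    if plan not in ORG_PLANS:
        # Outside Team and Enterprise, only your own apps qualify.
        return author == user
    if not admin_allows:
        # Team and Enterprise admins can turn full access on or off for their organization.
        return False
    same_org = user.org is not None and author.org == user.org
    return author == user or same_org


you = Account("you", org="acme")
coworker = Account("coworker", org="acme")
stranger = Account("stranger", org="other")

print(can_give_full_access("team", you, coworker, admin_allows=True))  # True
print(can_give_full_access("team", you, stranger, admin_allows=True))  # False
```

Passing this check only means full access is an option. Whether you trust the app enough to allow it is still your call.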

Getting started

Describe your app to Claude, try it as an artifact, and then click "Install as app." You don’t have to package or sign it, and it uses your Claude account, so there’s no API key or separate login.

"Install as app" is rolling out in beta on all plans, but HIPAA-ready organizations and hybrid deployments can’t use it. On Team, it’s on by default, with full access off. On Enterprise, it’s off until an owner turns it on. You need to be online and signed in to Claude to open an app. Some artifacts can’t be installed, including Claude Docs, Slides, and Sheets.
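
These availability rules can be sketched as two small checks, one for installing and one for opening. The function names, parameters, and strings are hypothetical rather than part of any Claude API. The sketch covers only Team and Enterprise and lists only the three artifact types named above as excluded.

```python
from typing import Optional

# Only the types named in the post; other types may also be excluded.
NOT_INSTALLABLE = {"docs", "slides", "sheets"}


def can_install(
    plan: str,
    artifact_type: str,
    hipaa_ready: bool = False,
    hybrid: bool = False,
    org_setting: Optional[bool] = None,  # hypothetical: None means left at the default
) -> bool:
    if hipaa_ready or hybrid:
        return False
    if artifact_type in NOT_INSTALLABLE:
        return False
    if org_setting is not None:
        return org_setting
    # On by default on Team, off by default on Enterprise.
    return {"team": True, "enterprise": False}[plan]


def can_open(online: bool, signed_in: bool) -> bool:
    # Opening an installed app requires both a connection and a signed-in account.
    return online and signed_in


print(can_install("team", "webpage"))                          # True
print(can_install("enterprise", "webpage"))                    # False
print(can_install("enterprise", "webpage", org_setting=True))  # True
```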

Update Claude for Mac or Windows, open an artifact you use every day, and choose "Install as app" from the Share menu.
