How to integrate APIs seamlessly

Build resilient API integrations from the start. Handle authentication, rate limits, and edge cases before they break production.

  • Product: Claude Code
  • Date: October 27, 2025
  • Reading time: 9 min

API integration failures cost hours you can't afford. Authentication tokens expire during critical workflows, triggering 401 errors that cascade through your services. Rate limits silently throttle requests, causing timeout failures downstream. Schema changes in third-party APIs break production integrations without warning.

Most teams debug the same way: code up the implementation, ship to production, then retrofit error handling after failures emerge. By the time you're parsing 429 responses and handling token refresh loops, you're already firefighting instead of building.

Traditional integration approaches work, but they require extensive trial-and-error cycles to discover failure modes that could be anticipated upfront. Here's how to shift from reactive debugging to systematic integration planning.

How most API integration actually happens

Parse documentation and identify edge cases

API integration typically starts with optimistic assumptions based on documentation. You implement authentication flows, handle successful responses, and process expected payloads. Edge cases emerge only after production failures reveal the gaps.

This approach works for simple integrations with forgiving APIs. But production reveals undocumented behaviors: rate limits that vary by endpoint, access tokens that expire mid-request, or webhook retries that arrive out of order. By the time you discover these patterns, users are already experiencing failures.
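
Out-of-order webhooks are a good example of a failure you can design for early. Here is a minimal sketch, assuming the vendor includes a version number that increases with every change to an object. The Event fields and the OrderStore class are hypothetical.

```python
from dataclasses import dataclass


@dataclass
class Event:
    # Hypothetical payload shape. Assumption: `version` increases
    # with every change to the same object.
    object_id: str
    version: int
    status: str


class OrderStore:
    """Keeps the newest known state per object, whatever the arrival order."""

    def __init__(self) -> None:
        self._latest: dict[str, Event] = {}

    def apply(self, event: Event) -> bool:
        current = self._latest.get(event.object_id)
        if current is not None and event.version <= current.version:
            return False  # stale or duplicate delivery: ignore it
        self._latest[event.object_id] = event
        return True

    def status(self, object_id: str) -> str:
        return self._latest[object_id].status


store = OrderStore()
store.apply(Event("order_1", 2, "paid"))
store.apply(Event("order_1", 1, "pending"))  # late retry, ignored
print(store.status("order_1"))  # paid
```

If the vendor provides no ordering field, a common fallback is to treat the webhook as a signal and re-fetch the object's current state from the API.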

Debug through trial and error

You discover each failure mode through production incidents, then implement fixes reactively. Rate limits hit during peak traffic, so you add backoff logic. Tokens expire mid-request, so you implement refresh handling. Each API vendor implements these patterns differently, so reproducing the exact conditions that triggered each problem becomes its own debugging challenge.
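
The reactive fix for an expired token often ends up looking like the sketch below: on a 401, refresh once and retry once. The send and refresh callables are hypothetical stand-ins for your HTTP client and token endpoint, and the sketch assumes a 401 means the token has expired.

```python
from typing import Callable


def call_with_refresh(
    send: Callable[[str], int],   # hypothetical: sends a request, returns status
    token: str,
    refresh: Callable[[], str],   # hypothetical: obtains a new access token
) -> tuple[int, str]:
    """Return (status, token in use), refreshing at most once."""
    status = send(token)
    if status != 401:
        return status, token
    # Assumption: a 401 means the token expired. Retry exactly once so that
    # revoked credentials cannot cause an endless refresh loop.
    token = refresh()
    return send(token), token


def fake_send(token: str) -> int:
    return 200 if token == "fresh" else 401


print(call_with_refresh(fake_send, "stale", lambda: "fresh"))  # (200, 'fresh')
```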

Build error handling manually

Robust error handling comes from painful iteration. The first retry mechanism is too aggressive and causes cascading failures. Then you discover that all clients retry simultaneously during outages, and the backoff strategy needs tuning.

Production experience accumulates slowly across multiple API integrations. Each vendor implements rate limiting differently: some count requests per user, others per IP address or per API key. Teams build this knowledge through months of debugging specific failure patterns rather than through upfront design.
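
One way to absorb those differences is to throttle on the client side with one bucket per counting key. This sketch uses a token bucket, which is a common choice rather than any particular vendor's algorithm. The class name, key format, rate, and capacity are illustrative assumptions.

```python
import time
from typing import Callable


class KeyedRateLimiter:
    """Token bucket per key (hypothetical helper, single-threaded)."""

    def __init__(self, rate: float, capacity: float,
                 clock: Callable[[], float] = time.monotonic) -> None:
        self._rate = rate          # tokens added per second
        self._capacity = capacity  # maximum burst size
        self._clock = clock
        self._buckets: dict[str, tuple[float, float]] = {}

    def allow(self, key: str) -> bool:
        now = self._clock()
        tokens, last = self._buckets.get(key, (self._capacity, now))
        # Refill for the time elapsed since the last check, up to capacity.
        tokens = min(self._capacity, tokens + (now - last) * self._rate)
        allowed = tokens >= 1
        if allowed:
            tokens -= 1
        self._buckets[key] = (tokens, now)
        return allowed


# Assumed key format. A frozen clock keeps the example deterministic.
limiter = KeyedRateLimiter(rate=1, capacity=2, clock=lambda: 0.0)
print([limiter.allow("user:1") for _ in range(3)])  # [True, True, False]
print(limiter.allow("user:2"))                      # True
```

Switching from per-user to per-IP or per-API-key counting only changes the key you pass in.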

Collaborate on API integration with Claude

You can bring AI coding assistants like Claude into your integration workflow to design resilient architectures before writing code. Identify failure modes during planning, validate authentication strategies, and build comprehensive error handling from the start rather than retrofitting it after production incidents.

You can work with Claude in two different ways:

Claude.ai provides a free web interface where you can paste API specifications, explore authentication flows, and receive integration guidance with specific failure scenarios to prevent. It is accessible from any browser, desktop, or mobile device.

Claude Code integrates directly into your development environment as an agentic terminal tool. It autonomously analyzes entire codebases, generates production-ready clients with comprehensive error handling, and implements authentication flows that match your existing patterns.

Start with Claude.ai

Before writing integration code or setting up testing environments, you can validate your understanding of an API's requirements and potential pitfalls. This upfront analysis helps you map authentication flows, error scenarios, and rate limiting strategies, reducing the need for post-implementation debugging. Some common integration questions you might ask Claude:

  • "Here's a Stripe webhook signature error. What validation steps am I missing?"
  • "Why might OAuth tokens expire during multi-step checkout flows?"
  • "Compare webhook vs polling for real-time inventory updates"

This immediate feedback helps you make informed integration decisions during development instead of discovering issues through production incidents.
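
Take the webhook signature question. The usual validation steps are to sign the raw request body, check the timestamp, and compare signatures in constant time. The sketch below assumes a "t=...,v1=..." header and an HMAC-SHA256 over the timestamp, a period, and the body, modeled on Stripe's documented scheme. The function name and the 300-second tolerance are assumptions, and a vendor's official SDK is the safer choice where one exists.

```python
import hashlib
import hmac
import time
from typing import Optional


def verify_signature(raw_body: bytes, header: str, secret: str,
                     tolerance: int = 300,  # assumed replay window, seconds
                     now: Optional[float] = None) -> bool:
    # Assumed header format: "t=<unix time>,v1=<hex digest>[,v1=...]"
    pairs = [item.split("=", 1) for item in header.split(",") if "=" in item]
    timestamps = [value for key, value in pairs if key == "t"]
    signatures = [value for key, value in pairs if key == "v1"]
    if not timestamps or not signatures or not timestamps[0].isdecimal():
        return False

    # Reject deliveries outside the window to limit replay attacks.
    now = time.time() if now is None else now
    if abs(now - int(timestamps[0])) > tolerance:
        return False

    # Sign the raw bytes; re-serialized JSON may not match what was signed.
    signed = timestamps[0].encode() + b"." + raw_body
    expected = hmac.new(secret.encode(), signed, hashlib.sha256).hexdigest()
    # Constant-time comparison against every signature in the header.
    return any(hmac.compare_digest(expected.encode(), s.encode())
               for s in signatures)
```

A frequent cause of signature errors is a web framework that parses the JSON body before your handler sees the original bytes.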

Identify failure modes before implementation

Before you write integration code, Claude helps you think through potential issues systematically. Ask Claude to identify scenarios that trigger specific errors: timeouts, rate limiting, and authentication failures.

Example: "What could break with this payment API during high traffic? Include rate limiting and timeout scenarios."

Claude outlines common culprits like token expiration windows, connection pooling limits, and idempotency requirements. You get a focused set of issues to prevent instead of discovering them through production failures.
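
Idempotency matters most when a timeout hides a request that actually succeeded. A minimal sketch, assuming the payment API deduplicates on an Idempotency-Key header (check your vendor's documentation for the exact name). The post callable and FakePaymentApi are hypothetical.

```python
import uuid
from typing import Callable


def charge_with_retries(post: Callable[[dict, dict], dict],
                        payload: dict, attempts: int = 3) -> dict:
    # One key per logical operation, reused on every retry.
    # Assumption: the API deduplicates requests on this header.
    headers = {"Idempotency-Key": str(uuid.uuid4())}
    for attempt in range(attempts):
        try:
            return post(payload, headers)
        except TimeoutError:
            if attempt == attempts - 1:
                raise
    raise ValueError("attempts must be at least 1")


class FakePaymentApi:
    """Hypothetical server that records a charge, then loses the first response."""

    def __init__(self) -> None:
        self.charges: dict[str, dict] = {}
        self._drop_next = True

    def post(self, payload: dict, headers: dict) -> dict:
        result = self.charges.setdefault(headers["Idempotency-Key"], dict(payload))
        if self._drop_next:
            self._drop_next = False
            raise TimeoutError("response lost after the charge succeeded")
        return result


api = FakePaymentApi()
charge_with_retries(api.post, {"amount": 1999})
print(len(api.charges))  # 1
```

Generating a new key inside the loop would charge the customer twice in this scenario.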

Transform specifications into action items

Use the web search feature or paste API documentation into Claude. Ask for "integration risks ranked by likelihood."

Claude identifies patterns in specifications, highlighting specific issues: rate limit thresholds, required headers, field-level nullability. Instead of "implement error handling," your team gets "add exponential backoff for 429 responses with jitter to prevent thundering herd."
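
That action item is concrete enough to code. Here is a minimal sketch using the "full jitter" variant, where each delay is drawn at random between zero and an exponentially growing ceiling. The Response type, function name, and default values are assumptions, and only the seconds form of the Retry-After header is handled.

```python
import random
import time
from dataclasses import dataclass, field
from typing import Callable


@dataclass
class Response:  # hypothetical stand-in for your HTTP client's response
    status: int
    headers: dict[str, str] = field(default_factory=dict)


def send_with_backoff(send: Callable[[], Response],
                      max_attempts: int = 5,   # assumed defaults
                      base: float = 0.5,
                      cap: float = 30.0,
                      sleep: Callable[[float], None] = time.sleep) -> Response:
    response = send()
    for retry in range(max_attempts - 1):
        if response.status != 429:
            break
        # Full jitter: random delay up to base * 2**retry, limited by cap.
        delay = random.uniform(0, min(cap, base * 2 ** retry))
        # If the server names a wait in seconds, add the jitter on top of it.
        retry_after = response.headers.get("Retry-After", "")
        if retry_after.isdecimal():
            delay += int(retry_after)
        sleep(delay)
        response = send()
    return response


replies = iter([Response(429), Response(429), Response(200)])
delays: list[float] = []
result = send_with_backoff(lambda: next(replies), sleep=delays.append)
print(result.status, len(delays))  # 200 2
```

The random delay spreads clients out so they don't all retry at the same instant.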

Scale up with Claude Code for complex integrations

When integrations span multiple services or require comprehensive error handling throughout a project, Claude Code analyzes your entire codebase, implements authentication flows, and helps you ship production-ready clients.

Install:

npm install -g @anthropic-ai/claude-code

Launch in your project:

claude

Then start integrating APIs with Claude.

Claude Code analyzes API specifications, creates typed clients that match your project patterns, and implements retry mechanisms with your existing utilities. You reduce initial integration time by preventing common failure modes during implementation rather than discovering them in production.

Implement authentication systematically

Some integrations require complex authentication flows. Claude Code handles OAuth2, JWT validation, and API key rotation without hardcoded credentials:

  • "Build OAuth2 flow for Google Calendar with automatic token refresh"
  • "Create rotating API key system for Twilio with monitoring"
  • "Implement JWT validation for microservices"

Claude Code can suggest implementations using environment variables and integration patterns that match your existing secret management approach.
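
As an illustration of JWT validation without hardcoded credentials, the sketch below reads a shared secret from the environment and checks the algorithm, signature, expiry, and audience. It assumes HS256 tokens and a hypothetical JWT_SECRET variable. It shows the checks involved; for production, a maintained JWT library is the better choice.

```python
import base64
import hashlib
import hmac
import json
import os
import time


def _b64decode(segment: str) -> bytes:
    # JWT segments are base64url without padding, so restore the padding.
    return base64.urlsafe_b64decode(segment + "=" * (-len(segment) % 4))


def validate_jwt(token: str, audience: str) -> dict:
    secret = os.environ["JWT_SECRET"].encode()  # hypothetical variable name
    header_b64, payload_b64, signature_b64 = token.split(".")

    # Pin the algorithm instead of trusting whatever the token claims.
    if json.loads(_b64decode(header_b64)).get("alg") != "HS256":
        raise ValueError("unexpected algorithm")

    signed = f"{header_b64}.{payload_b64}".encode()
    expected = hmac.new(secret, signed, hashlib.sha256).digest()
    if not hmac.compare_digest(expected, _b64decode(signature_b64)):
        raise ValueError("bad signature")

    claims = json.loads(_b64decode(payload_b64))
    # A missing exp claim is treated as expired.
    if claims.get("exp", 0) <= time.time():
        raise ValueError("token expired")
    # aud may be a single string or a list of strings.
    aud = claims.get("aud")
    if audience not in (aud if isinstance(aud, list) else [aud]):
        raise ValueError("wrong audience")
    return claims
```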

Validate with comprehensive tests

Once the integration is in place, ask Claude to generate and run tests that verify it handles edge cases properly:

  • "Create tests that reproduce this rate limit scenario"
  • "Generate contract tests for schema validation"
  • "Run tests for authentication refresh during long operations"
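
A contract test for schema validation can be as small as a table of the fields your code depends on. In this sketch, the order fields, ORDER_CONTRACT, and the sample payload are hypothetical; in practice you might run the check against recorded or sandbox responses.

```python
# Hypothetical contract: field name -> (expected type, nullable)
ORDER_CONTRACT = {
    "id": (str, False),
    "amount": (int, False),
    "coupon": (str, True),
}


def contract_violations(payload: dict, contract: dict) -> list[str]:
    """List every way the payload breaks the contract; extra fields are allowed."""
    problems = []
    for name, (expected, nullable) in contract.items():
        if name not in payload:
            problems.append(f"{name}: missing")
        elif payload[name] is None:
            if not nullable:
                problems.append(f"{name}: unexpected null")
        elif type(payload[name]) is not expected:
            # Exact type check, so True is not accepted as an int.
            actual = type(payload[name]).__name__
            problems.append(f"{name}: expected {expected.__name__}, got {actual}")
    return problems


sample = {"id": "o_1", "amount": "1999", "coupon": None}
print(contract_violations(sample, ORDER_CONTRACT))
# ['amount: expected int, got str']
```

Ignoring extra fields keeps the test from failing when the vendor makes an additive, non-breaking change.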

Ship with automated workflows

After tests pass, Claude Code handles the release process:

> Commit these API changes and open a PR

Claude Code generates descriptive commit messages and writes a clear PR description that links the changes to their test coverage.

Choose your integration approach

Claude.ai: Use Claude.ai to evaluate new APIs, understand authentication requirements, or plan error handling strategies before implementation. The browser interface makes it easy to share integration approaches with your team or research vendor-specific API behaviors with web search.

Claude Code: Use Claude Code when you need to generate boilerplate client code, implement complex authentication flows across multiple files, or create comprehensive test suites. The agentic terminal integration is essential for implementations that touch configuration files, environment variables, and CI/CD pipelines.

Describe the integration you're trying to build, and Claude Code generates clients with proper error handling and production-ready authentication flows.

FAQ

Analyzing API documentation upfront helps identify rate limit thresholds, counting methods (per user, per IP, per API key), and reset windows before deployment. AI tools like Claude analyze specifications to suggest appropriate backoff strategies, request queuing patterns, and circuit breaker implementations based on your specific API requirements. This prevents the trial-and-error cycle of discovering rate limits through production failures.
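
A circuit breaker stops calling an API that keeps failing, then lets a trial request through after a cooldown. A minimal, single-threaded sketch; the class names, threshold, and cooldown are illustrative assumptions.

```python
import time
from typing import Callable, TypeVar

T = TypeVar("T")


class CircuitOpenError(RuntimeError):
    """Raised instead of calling the API while the circuit is open."""


class CircuitBreaker:  # hypothetical helper with assumed defaults
    def __init__(self, threshold: int = 5, cooldown: float = 30.0,
                 clock: Callable[[], float] = time.monotonic) -> None:
        self._threshold = threshold
        self._cooldown = cooldown
        self._clock = clock
        self._failures = 0
        self._opened_at = 0.0

    def call(self, fn: Callable[[], T]) -> T:
        tripped = self._failures >= self._threshold
        if tripped and self._clock() - self._opened_at < self._cooldown:
            raise CircuitOpenError("skipping call during cooldown")
        try:
            result = fn()  # normal call, or a trial call after the cooldown
        except Exception:
            self._failures += 1
            if self._failures >= self._threshold:
                self._opened_at = self._clock()  # open, or reopen after a failed trial
            raise
        self._failures = 0  # any success closes the circuit
        return result
```

Backoff slows down an individual request's retries; the breaker protects every caller that shares it from waiting on a dependency that is already down.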

To understand an unfamiliar authentication flow, paste the API documentation into Claude.ai and ask specific questions about its requirements. Claude breaks down OAuth2 flows, token refresh cycles, and header requirements in plain language. You get concrete implementation guidance for handling token expiration, refresh logic, and credential rotation without wading through pages of vendor documentation.
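
One way to handle token expiration is to refresh shortly before the token expires instead of waiting for a 401. This sketch assumes a hypothetical fetch callable that returns the access token and its lifetime in seconds (the expires_in value in an OAuth2 token response). The TokenProvider name and 60-second margin are assumptions.

```python
import threading
import time
from typing import Callable


class TokenProvider:
    """Caches an access token and refreshes it ahead of expiry (hypothetical)."""

    def __init__(self, fetch: Callable[[], tuple[str, float]],
                 margin: float = 60.0,  # assumed safety margin, seconds
                 clock: Callable[[], float] = time.monotonic) -> None:
        self._fetch = fetch
        self._margin = margin
        self._clock = clock
        self._token = ""
        self._expires_at = float("-inf")  # forces a fetch on first use
        self._lock = threading.Lock()

    def get(self) -> str:
        # The lock ensures concurrent callers trigger only one refresh.
        with self._lock:
            now = self._clock()
            if now >= self._expires_at - self._margin:
                self._token, expires_in = self._fetch()
                # Count the lifetime from before the request was sent.
                self._expires_at = now + expires_in
            return self._token
```

The margin should be longer than your slowest request so a token cannot expire while that request is in flight.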

The choice depends on your latency requirements, data volume, and infrastructure constraints. Webhooks provide immediate updates but require webhook validation, idempotency handling, and retry logic for failed deliveries. Polling offers simpler implementation but increases API calls and introduces latency. Claude can analyze your specific use case and API constraints to recommend the approach that fits your requirements, including hybrid strategies that combine both methods.
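
A hybrid strategy might use webhooks for speed and an occasional poll to catch missed deliveries, with both paths deduplicated by event ID. In this sketch, the event shape, the cursor-based list_events callable, and the EventSync class are hypothetical, and the in-memory set stands in for durable storage.

```python
from typing import Callable


class EventSync:
    def __init__(self,
                 list_events: Callable[[int], tuple[list[dict], int]],
                 handle: Callable[[dict], None]) -> None:
        # Hypothetical: list_events(cursor) returns (events, next cursor).
        self._list_events = list_events
        self._handle = handle
        self._seen: set[str] = set()  # stand-in for durable storage
        self._cursor = 0

    def on_webhook(self, event: dict) -> None:
        self._process(event)

    def poll(self) -> None:
        events, next_cursor = self._list_events(self._cursor)
        for event in events:
            self._process(event)
        self._cursor = next_cursor  # advance only after all events succeed

    def _process(self, event: dict) -> None:
        if event["id"] in self._seen:
            return  # already handled through the other path
        self._handle(event)
        self._seen.add(event["id"])


log = [{"id": "e1"}, {"id": "e2"}]
handled: list[str] = []
sync = EventSync(lambda cursor: (log[cursor:], len(log)),
                 lambda event: handled.append(event["id"]))
sync.on_webhook(log[0])  # the webhook for e2 never arrives
sync.poll()
print(handled)  # ['e1', 'e2']
```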

To handle API version and schema changes, implement versioned clients that support multiple API versions simultaneously, use schema validation to catch breaking changes early, and create adapter layers that translate between old and new response formats. Claude Code can analyze schema differences between API versions and generate migration code that maintains backward compatibility during transition periods.
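
An adapter layer maps each API version onto one internal model, so the rest of your code never sees vendor field names. A minimal sketch; the version labels, both response shapes, and the Customer model are invented for illustration.

```python
from dataclasses import dataclass
from typing import Callable


@dataclass(frozen=True)
class Customer:  # hypothetical internal model
    id: str
    name: str


def from_v1(data: dict) -> Customer:
    # Assumed v1 shape: {"customer_id": 7, "full_name": "..."}
    return Customer(str(data["customer_id"]), data["full_name"])


def from_v2(data: dict) -> Customer:
    # Assumed v2 shape: {"id": "7", "name": {"first": "...", "last": "..."}}
    name = data["name"]
    return Customer(data["id"], f"{name['first']} {name['last']}")


ADAPTERS: dict[str, Callable[[dict], Customer]] = {"v1": from_v1, "v2": from_v2}


def parse_customer(version: str, data: dict) -> Customer:
    if version not in ADAPTERS:
        raise ValueError(f"unsupported API version: {version}")
    return ADAPTERS[version](data)


old = parse_customer("v1", {"customer_id": 7, "full_name": "Sam Lee"})
new = parse_customer("v2", {"id": "7", "name": {"first": "Sam", "last": "Lee"}})
print(old == new)  # True
```

Once the transition ends, retiring the old version means deleting one adapter.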
