Claude can now connect to your world

Claude can now connect to your apps and tools through Integrations, while advanced Research searches across the web, Google Workspace, and connected services to quickly deliver comprehensive reports.

  • Product: Claude apps
  • Date: May 1, 2025
  • Reading time: 5 min

Today we're announcing Integrations, a new way to connect your apps and tools to Claude. We're also expanding Claude's Research capabilities with an advanced mode that searches the web, your Google Workspace, and now your Integrations too. Claude can research for up to 45 minutes before delivering a comprehensive report, complete with citations. In addition to these updates, we're making web search available globally for all Claude users on paid plans.

Integrations

Last November, we launched the Model Context Protocol (MCP), an open standard that connects AI apps to tools and data. Until now, MCP support was limited to local servers in Claude Desktop. Today, we're introducing Integrations, which let Claude work with remote MCP servers across the web and desktop apps. Developers can build and host servers that extend Claude’s capabilities, and users can discover and connect any number of them to Claude.
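
To give a rough sense of what "local" versus "remote" means here, the minimal sketch below frames the same MCP request two ways. MCP messages are JSON-RPC 2.0, and `tools/list` asks a server which tools it offers. The helper names, server URL, and token are hypothetical, and nothing is sent over the network. It is not meant to reflect how Claude's own client is written.

```python
import json
import urllib.request


def rpc_request(request_id: int, method: str) -> dict:
    """Build a JSON-RPC 2.0 request with no parameters (hypothetical helper)."""
    return {"jsonrpc": "2.0", "id": request_id, "method": method}


def frame_for_stdio(message: dict) -> bytes:
    """Local server: one newline-terminated JSON message for the process's stdin."""
    return (json.dumps(message) + "\n").encode("utf-8")


def frame_for_http(message: dict, url: str, token: str) -> urllib.request.Request:
    """Remote server: the same message as an HTTP POST body (built, not sent)."""
    return urllib.request.Request(
        url,
        data=json.dumps(message).encode("utf-8"),
        headers={
            "Content-Type": "application/json",
            "Accept": "application/json, text/event-stream",
            # Assumption: the server expects an OAuth bearer token.
            "Authorization": f"Bearer {token}",
        },
        method="POST",
    )


message = rpc_request(1, "tools/list")
local = frame_for_stdio(message)
# Hypothetical endpoint and placeholder token.
remote = frame_for_http(message, "https://mcp.example.com/mcp", "PLACEHOLDER_TOKEN")
```

The payload is identical in both cases. What changes is the transport, plus the token that this example's remote server expects.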

When you connect your tools, Claude gains context about your work, including project histories, task statuses, and organizational knowledge, and can take actions in those tools. Claude becomes a more informed collaborator, helping you execute complex projects in one place with expert assistance at every step.

To start, you can choose from Integrations for 10 popular services: Atlassian’s Jira and Confluence, Zapier, Cloudflare, Intercom, Asana, Square, Sentry, PayPal, Linear, and Plaid. More will follow from companies like Stripe, GitLab, and Box. Developers can also create their own Integrations in as little as 30 minutes using our documentation or platforms like Cloudflare, which provide built-in OAuth authentication, transport handling, and integrated deployment.
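
If a platform takes care of authentication, transport, and deployment, what's left for the developer is mostly describing tools and answering calls to them. Here's a minimal sketch of that core, handling MCP's `tools/list` and `tools/call` methods by hand. The `get_task_status` tool, the `TASKS` data, and the `handle` function are hypothetical, and a real server would typically use an MCP SDK and also handle initialization and notifications.

```python
import json

# Hypothetical stand-in for your service's data.
TASKS = {"T-1": "in review"}

# Hypothetical tool, described with a JSON Schema so a client knows how to call it.
TOOL = {
    "name": "get_task_status",
    "description": "Return the status of a task by ID.",
    "inputSchema": {
        "type": "object",
        "properties": {"task_id": {"type": "string"}},
        "required": ["task_id"],
    },
}


def handle(raw: str) -> str:
    """Answer one JSON-RPC request (assumes it is well-formed and has an id)."""
    request = json.loads(raw)
    method, params = request["method"], request.get("params", {})
    reply = {"jsonrpc": "2.0", "id": request["id"]}

    if method == "tools/list":
        reply["result"] = {"tools": [TOOL]}
    elif method == "tools/call" and params.get("name") == TOOL["name"]:
        task_id = params.get("arguments", {}).get("task_id")
        found = task_id in TASKS
        text = TASKS[task_id] if found else f"No task with ID {task_id}"
        # A failed lookup goes in the result so the model can read it and react.
        reply["result"] = {
            "content": [{"type": "text", "text": text}],
            "isError": not found,
        }
    elif method == "tools/call":
        reply["error"] = {"code": -32602, "message": "Unknown tool"}
    else:
        reply["error"] = {"code": -32601, "message": "Method not found"}
    return json.dumps(reply)


call = {
    "jsonrpc": "2.0",
    "id": 2,
    "method": "tools/call",
    "params": {"name": "get_task_status", "arguments": {"task_id": "T-1"}},
}
response = json.loads(handle(json.dumps(call)))
print(response["result"]["content"][0]["text"])  # prints "in review"
```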

Each Integration expands what Claude can do. Zapier, for example, connects thousands of apps through pre-built workflows that automate processes across your software stack. With the Zapier Integration, Claude can access these apps and your custom workflows through conversation, even automatically pulling sales data from HubSpot and preparing meeting briefs based on your calendar.

With access to Atlassian’s Jira and Confluence, Claude can help you build new products, manage tasks more effectively, and scale your work by summarizing and creating multiple Confluence pages and Jira work items at once.

Connect Intercom to respond faster to user feedback. Intercom's AI agent Fin, now an MCP client, can take actions like filing bugs in Linear when users report issues. Chat with Claude to identify patterns and debug using Intercom's conversation history and user attributes, so you can manage the entire workflow, from user feedback to bug resolution, in one conversation.
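
As a loose sketch of that feedback-to-bug flow, the snippet below spots topics that come up repeatedly in support conversations and turns each one into an MCP `tools/call` request. The conversation fields, the `create_issue` tool name and its arguments, and the threshold are all hypothetical rather than Intercom's or Linear's actual schemas, and a simple count stands in for the pattern-finding a model would do.

```python
from collections import defaultdict

# Placeholder conversations; the "id" and "topic" fields are assumptions.
conversations = [
    {"id": "c1", "topic": "export fails"},
    {"id": "c2", "topic": "billing question"},
    {"id": "c3", "topic": "export fails"},
]


def recurring_topics(items: list, threshold: int = 2) -> dict:
    """Map each topic reported at least `threshold` times to its conversation IDs."""
    by_topic = defaultdict(list)
    for item in items:
        by_topic[item["topic"]].append(item["id"])
    return {topic: ids for topic, ids in by_topic.items() if len(ids) >= threshold}


def bug_request(request_id: int, topic: str, ids: list) -> dict:
    """Build (but do not send) a tools/call request for a hypothetical issue tool."""
    return {
        "jsonrpc": "2.0",
        "id": request_id,
        "method": "tools/call",
        "params": {
            "name": "create_issue",  # hypothetical tool name
            "arguments": {
                "title": topic,
                "description": "Reported in conversations: " + ", ".join(ids),
            },
        },
    }


bug_requests = [
    bug_request(n, topic, ids)
    for n, (topic, ids) in enumerate(recurring_topics(conversations).items(), start=1)
]
```

In practice, a client would look up the real tool name and argument schema through `tools/list` instead of hard-coding them.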

Advanced Research

We're introducing several updates that build on our recently released Research capability. Claude can now conduct deeper investigations across hundreds of internal and external sources, delivering more comprehensive reports in five to 45 minutes.

When you toggle on the Research button, Claude breaks your request into smaller parts and investigates each one in depth before compiling a comprehensive report. Most reports complete in five to 15 minutes, but Claude may take up to 45 minutes for more complex investigations that would typically take hours of manual research.
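
The break-down, investigate, and compile pattern can be sketched in a few lines. This is an illustration of the general shape only, not how Research is built: the function names, the placeholder sources, the semicolon-based planner, and the keyword matching are hypothetical stand-ins for steps a model would perform.

```python
def plan(request: str) -> list:
    """Hypothetical planner: split the request into sub-questions on semicolons."""
    return [part.strip() for part in request.split(";") if part.strip()]


def investigate(question: str, sources: dict) -> list:
    """Hypothetical search: keep documents sharing a word with the question."""
    words = set(question.lower().split())
    return [
        (name, doc)
        for name, docs in sources.items()
        for doc in docs
        if words & set(doc.lower().split())
    ]


def research(request: str, sources: dict) -> str:
    """Investigate each part, then compile what was found."""
    lines = []
    for question in plan(request):
        lines.append(f"{question}:")
        for name, doc in investigate(question, sources):
            lines.append(f"  [{name}] {doc}")
    return "\n".join(lines)


# Placeholder documents standing in for web, Workspace, and Integration results.
sources = {
    "web": ["placeholder note about pricing"],
    "workspace": ["placeholder note about churn", "unrelated placeholder"],
}
report = research("churn drivers; pricing feedback", sources)
```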

We've also expanded Claude's data access. Research launched with support for web search and Google Workspace; with Integrations, Claude can now also search any application you connect.

When Claude incorporates information from a source, it provides a citation that links directly to the original material, so you can see where each finding came from and check it yourself.
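
One simple way to picture this is to keep every claim paired with the link it came from and number the links when rendering. The sketch below assumes a hypothetical `Finding` type, placeholder claims and URLs, and a bracketed-number format; it is not the citation format Claude uses.

```python
from dataclasses import dataclass


@dataclass(frozen=True)
class Finding:
    """Hypothetical record pairing a claim with the URL that supports it."""
    claim: str
    url: str


def render(findings: list) -> str:
    """Append a numbered marker to each claim and list each source once."""
    numbers = {}
    body = []
    for finding in findings:
        # Reuse the number for a URL already seen; otherwise assign the next one.
        n = numbers.setdefault(finding.url, len(numbers) + 1)
        body.append(f"{finding.claim} [{n}]")
    references = [f"[{n}] {url}" for url, n in numbers.items()]
    return " ".join(body) + "\n\n" + "\n".join(references)


# Placeholder claims and URLs.
text = render([
    Finding("Claim A.", "https://example.com/one"),
    Finding("Claim B.", "https://example.com/two"),
    Finding("Claim C.", "https://example.com/one"),
])
```

Because the URL travels with the claim, a finding in this sketch can't reach the report without a source attached.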

Getting started

Integrations and advanced Research are now available in beta on the Max, Team, and Enterprise plans, and will soon be available on Pro. Web search is now available globally on all paid Claude.ai plans. For more information on getting started with Integrations, on MCP servers, and on security and privacy practices when connecting data sources to Claude, visit our Help Center.

Update: Expanded availability (June 3, 2025)

Integrations and Research are now available on the Pro, Max, Ultra, Team, and Enterprise plans. Web search is available globally on all Claude plans.

‍
