Your apps can now open in Claude, and Claude can work in them

Our partners can now embed their apps directly in Claude, so you and Claude can work in the same tool, on the same screen, without switching tabs.

  • Product: Claude apps, MCP
  • Date: November 10, 2026
  • Reading time: 4 min

Earlier this year, we launched interactive connectors to bring a small live view of your tools into Claude. Starting today, where a connector supports it, you can open a tool beside your conversation or expand it to full screen, then ask Claude to work alongside you and make changes directly.

These features are rolling out on the web and in the Claude desktop app on all plans, as part of the new Claude experience that brings chat and Cowork together. You’ll see them once your account is updated to the new experience or your organization turns it on.

What’s new:

  • Claude can work in your open tools. You can ask Claude to make changes to a page, row, or file that you have open and approve its actions the same way you approve a connector’s actions. Changes appear in the tool as Claude makes them, so you can keep working right alongside it.
  • The whole tool opens next to your conversation. You can work in the tool, and hide the chat or go full screen when you need more room. For tools like Confluence or Notion, that means you get the full editor, signed in to your own account, rather than a limited preview.
  • Open a connected tool directly, without writing a prompt first. When you want Claude’s help, you can ask from the same screen.
  • Pin the tools you use most. You can arrange them alongside your artifacts and open them with one click from your sidebar or the + menu.

Work with Claude in the tools you use

We’re starting with a small group of tools from our directory, including Asana, Canva, Carta, Dropbox, monday.com, Smartsheet, Vercel, and Webflow.

Here’s what you can do with some of the tools available in Claude today:

  • Adobe. Ask Claude to retouch, edit, and add effects to photos, or to highlight, edit, and redact PDFs.
  • Atlassian. Open a Confluence page beside your chat, ask Claude to write and edit, and review its changes live on the page.
  • Box. Open a Box file beside your chat, ask Claude to revise it, and compare the versions side by side before you keep the changes.
  • HubSpot. Prioritize pipeline tasks and follow-ups, then act on them in Claude.
  • Notion. Ask Claude to create a Notion doc or database. Build as you chat, or edit it yourself, without leaving Claude.

[Image: Logos of 13 tools that support interactive connectors in Claude]

Figma, Harvey, and Shopify are also building integrations, and we encourage other developers to do the same.

For developers: built on MCP Apps

Interactive connectors run on MCP Apps, the open extension to the Model Context Protocol that lets an MCP server bring its own interface into AI applications. An MCP App you build isn’t limited to Claude and can run in any AI application that supports the extension.
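To give a sense of how a server brings its own interface, here is a minimal sketch with no SDK or transport: a tool points at an HTML resource, and the host reads that resource to render it. The show_tasks tool, the URI, the HTML, and handleServerRequest are hypothetical. The ui:// scheme, the _meta.ui.resourceUri field, and the MIME type are assumptions based on the MCP Apps specification, so check them against the current version before relying on them.

```typescript
// Sketch of the server side of an MCP App (no SDK, no transport, no initialization).
type RpcRequest = {
  jsonrpc: "2.0";
  id: number;
  method: string;
  params?: { uri?: string; name?: string };
};
type RpcResponse =
  | { jsonrpc: "2.0"; id: number; result: unknown }
  | { jsonrpc: "2.0"; id: number; error: { code: number; message: string } };

// Hypothetical URI. The ui:// scheme and MIME type are assumed from the MCP Apps spec.
const UI_URI = "ui://example-tasks/board.html";
const UI_MIME = "text/html;profile=mcp-app";
const boardHtml = "<!doctype html><html><body><h1>Tasks</h1></body></html>";

// Hypothetical tool. `_meta.ui.resourceUri` (assumed field) links it to its interface.
const showTasksTool = {
  name: "show_tasks",
  description: "Show the user's task board",
  inputSchema: { type: "object", properties: {} },
  _meta: { ui: { resourceUri: UI_URI } },
};

// Hypothetical dispatcher covering three MCP methods.
function handleServerRequest(req: RpcRequest): RpcResponse {
  const ok = (result: unknown): RpcResponse => ({ jsonrpc: "2.0", id: req.id, result });
  const fail = (code: number, message: string): RpcResponse => ({
    jsonrpc: "2.0",
    id: req.id,
    error: { code, message },
  });

  switch (req.method) {
    case "tools/list":
      return ok({ tools: [showTasksTool] });
    case "resources/read":
      // The host fetches the HTML here, then renders it.
      return req.params?.uri === UI_URI
        ? ok({ contents: [{ uri: UI_URI, mimeType: UI_MIME, text: boardHtml }] })
        : fail(-32602, "Unknown resource");
    case "tools/call":
      // Plain text result, usable even when no interface is rendered.
      return req.params?.name === showTasksTool.name
        ? ok({ content: [{ type: "text", text: "Task board opened" }] })
        : fail(-32602, "Unknown tool");
    default:
      return fail(-32601, "Method not found"); // standard JSON-RPC 2.0 code
  }
}

// Play the host's role: follow the tool's link to its interface.
const uiResponse = handleServerRequest({
  jsonrpc: "2.0",
  id: 1,
  method: "resources/read",
  params: { uri: showTasksTool._meta.ui.resourceUri },
});
console.log(JSON.stringify(uiResponse));
```

Nothing in this sketch is specific to Claude, which is what makes the app portable. Returning a text result from the tool call also gives a host that doesn’t support the extension something useful to show.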

Until now, MCP Apps in Claude have mainly appeared as interactive views in the conversation. Claude now supports more of the extension, such as app tools, along with embedded sites, so a developer’s full app can run inside Claude.

Support for these capabilities is in public preview for developers. Read our docs to start building with them today.

Getting started

You can connect the tools mentioned above from the directory, then open any of them from your chat or pin them to your sidebar.

For admins: If your organization already allows all of a connector’s tools, its new features appear as they roll out. You can restrict a connector’s tools the same way you do today.
