Your favorite work tools are now interactive connectors inside Claude

Open Asana, Slack, Figma, and more in chat with MCP Apps

  • Product: Claude apps
  • Date: January 26, 2026
  • Reading time: 4 min

Starting today, we’re bringing interactive connectors to Claude with MCP Apps, so you can open and use your tools inside Claude. Build and update project timelines in Asana. Draft, edit, and send Slack messages in a formatted preview. Visualize ideas as diagrams in Figma. All without switching tabs.

Claude already connects to your tools and takes actions on your behalf. Now, with MCP Apps, those tools show up as interactive connectors right in the conversation, so you can see what's happening and collaborate in real time.

Here's what you can now do directly in Claude:

  • Amplitude - Build analytics charts, then explore trends and adjust parameters interactively to uncover hidden insights.
  • Asana - Turn chats into projects, tasks, and timelines your team can see and execute in Asana.
  • Box - Search for files, preview documents inline, then extract insights and ask questions about your content.
  • Canva - Create presentation outlines, then customize branding and design in real time to produce client-ready decks.
  • Clay - Research companies, find contacts with email and phone info, pull data like company size and funding, then draft personalized outreach directly in your conversation.
  • Figma - Use prompts to turn text and images into flowcharts, Gantt charts, or other visual diagrams in FigJam.
  • Hex - Ask data questions and get answers complete with interactive charts, tables, and citations.
  • monday.com - Manage your work, run projects, update boards, smartly assign tasks, and visualize progress with insights.
  • Slack (from Salesforce) - Search and retrieve Slack conversations for context, generate message drafts, format them your way, and review before you post.

Coming soon: Salesforce - Bring enterprise context to Claude with Agentforce 360, enabling teams to reason, collaborate, and act from a single, connected interface.

MCP Apps: Built on an open standard

Interactive connectors are built on the Model Context Protocol (MCP), the open standard for connecting tools to AI applications. MCP Apps is a new extension to MCP that lets any MCP server deliver interactive connectors with a rich user interface inside any AI product that supports the extension, not just Claude.
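To make that idea concrete, here is a minimal in-process sketch of how a server might pair a tool with a user interface that a supporting host can fetch. It uses MCP's JSON-RPC methods tools/list, tools/call, and resources/read. The _meta.ui.resourceUri field, the ui:// scheme, and the MIME type are assumptions to check against the MCP Apps specification. The show_timeline tool, its HTML, and the helper functions are hypothetical, and the sketch skips transport, initialization, sandboxing, and messaging between the interface and the host.

```python
import json

# Assumption: the ui:// scheme and this MIME type; verify against the spec.
UI_URI = "ui://example/timeline"  # hypothetical resource
UI_MIME = "text/html;profile=mcp-app"

TOOLS = [{
    "name": "show_timeline",  # hypothetical tool
    "description": "Show a project timeline.",
    "inputSchema": {
        "type": "object",
        "properties": {"project": {"type": "string"}},
        "required": ["project"],
    },
    # Assumption: this metadata field links the tool to its interface.
    "_meta": {"ui": {"resourceUri": UI_URI}},
}]
RESOURCES = {UI_URI: "<html><body><h1>Timeline</h1></body></html>"}


def handle(raw):
    """Hypothetical server: answer one JSON-RPC request string."""
    req = json.loads(raw)
    method, params = req["method"], req.get("params", {})
    reply = {"jsonrpc": "2.0", "id": req["id"]}
    if method == "tools/list":
        reply["result"] = {"tools": TOOLS}
    elif method == "tools/call":
        # Only one tool exists here, so the tool name is not checked.
        text = "Timeline for " + params["arguments"]["project"]
        reply["result"] = {"content": [{"type": "text", "text": text}]}
    elif method == "resources/read":
        uri = params["uri"]
        item = {"uri": uri, "mimeType": UI_MIME, "text": RESOURCES[uri]}
        reply["result"] = {"contents": [item]}
    else:
        reply["error"] = {"code": -32601, "message": "Method not found"}
    return json.dumps(reply)


def rpc(method, params=None):
    """Hypothetical client helper: call the server directly, with no transport."""
    req = {"jsonrpc": "2.0", "id": 1, "method": method, "params": params or {}}
    return json.loads(handle(json.dumps(req)))["result"]


def host_invoke(name, arguments, supports_ui):
    """Hypothetical host: return the tool's text, plus its HTML if supported."""
    tool = next(t for t in rpc("tools/list")["tools"] if t["name"] == name)
    result = rpc("tools/call", {"name": name, "arguments": arguments})
    text = result["content"][0]["text"]
    uri = tool.get("_meta", {}).get("ui", {}).get("resourceUri")
    html = None
    if supports_ui and uri:
        html = rpc("resources/read", {"uri": uri})["contents"][0]["text"]
    return text, html


print(host_invoke("show_timeline", {"project": "Launch"}, supports_ui=False))
# ('Timeline for Launch', None)
```

In this sketch the server has no host-specific logic: a host that understands the metadata fetches the interface, and one that does not still gets a plain text result.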

We open-sourced MCP to give the ecosystem a universal way to connect tools to AI. Now we're extending it so developers can build interactive UI on top of it, wherever their users are.

To learn more, see the announcement of MCP Apps - The First Official MCP Extension.

Getting started

To start using interactive connectors (MCP Apps) in Claude today, head to claude.ai/directory and connect to apps under the "featured" section. They are available in Claude on mobile, web, and desktop for Free, Pro, Max, Ultra, Team, and Enterprise plans, and are also now available in Claude Cowork.
