Introducing artifacts for legal work

Claude for Legal now includes ready-to-use artifacts for legal work that teams can adapt with their own data and connectors, and share across the business.

  • Product: Claude Enterprise
  • Date: October 28, 2026
  • Reading time: 5 min

Today, we’re introducing ready-to-use artifacts that legal professionals can adapt to how their teams work and share with colleagues across the business. Since we launched Claude for Legal in May, the most common requests from legal teams have been for simpler setup and easier ways to work with colleagues.

Artifacts are interactive tools, such as trackers and dashboards, that teams can use and share in Claude. Our new legal gallery includes artifacts for specific tasks, such as reviewing a stack of contracts, tracking regulatory changes, and taking in legal requests from the business. Each artifact opens with an example, so legal professionals can see how the work comes together before adding their own data and connectors. Each answer or output links to its source.

We are also funding public interest groups that build artifacts for access-to-justice work, as well as legal education programs that teach tomorrow’s lawyers to build with Claude. In addition, we are starting a Legal Ambassadors Program so legal professionals can learn from each other.

With these artifacts, a legal professional brings their own documents and sources, Claude completes the first pass, and a lawyer applies their judgment to the results. The artifacts cover the work legal teams raised with us most often:

  • Cite check compares a legal document with its sources and flags quotes that don’t match, wrong page numbers, and sources that don’t support the claim.
  • Jurisdiction survey matrix compares a legal topic, such as data breach notice rules, across states or countries in one table, with links to the underlying law.
  • Matter board turns engagement letters, emails, or spreadsheets into one board of open matters, showing the owner, next step, and next deadline.
  • Playbook deviation board compares contracts with your company’s standard terms, flags each clause that differs, and sends it to the person who approves exceptions.
  • Regulatory horizon scan maps upcoming regulations on a timeline, based on your company’s business and where it operates, and ranks them by impact with links to the sources.
  • Tabular review builds a table from a set of contracts, showing the terms you ask about, such as severance or non-competes, with links to the exact language.
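
For a sense of the mechanical part of a cite check, here is a minimal sketch of two of its three flags: quotes that don’t match and wrong page numbers. It is an illustration, not how the Cite check artifact is built. The names (Citation, normalize, check_citation), the page-to-text layout of the sources, and the sample case are all hypothetical, and plain substring matching stands in for whatever comparison the artifact uses.

```python
import re
from dataclasses import dataclass


@dataclass
class Citation:
    """Hypothetical record of one quotation in the document under review."""
    source: str
    page: int
    quote: str


def normalize(text: str) -> str:
    """Straighten curly quotes and collapse whitespace so layout is ignored."""
    for curly, straight in (("\u201c", '"'), ("\u201d", '"'),
                            ("\u2018", "'"), ("\u2019", "'")):
        text = text.replace(curly, straight)
    return re.sub(r"\s+", " ", text).strip()


def check_citation(cite: Citation, sources: dict[str, dict[int, str]]) -> str:
    """Assumes sources maps a source name to {page number: page text}."""
    pages = sources.get(cite.source)
    if pages is None:
        return "source not found"
    quote = normalize(cite.quote)
    # Collect every page whose text contains the quote verbatim.
    found = [n for n, text in sorted(pages.items()) if quote in normalize(text)]
    if cite.page in found:
        return "ok"
    if found:
        return f"wrong page: quote appears on page {found[0]}"
    return "quote does not match source"


# Invented sample data, for illustration only.
sources = {
    "Example v. Sample": {
        4: "The notice was timely.",
        5: "The tenant had no duty\nto mitigate.",
    }
}
print(check_citation(Citation("Example v. Sample", 4, "no duty to mitigate"), sources))
# wrong page: quote appears on page 5
```

The third flag, whether a source supports the claim, turns on meaning rather than matching text, so a string comparison like this one can’t decide it.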

Tailored to how teams work and shared with guardrails

Every legal team works differently, and artifacts are most useful when they’re connected to the systems a team already uses. Legal professionals can ask Claude to tailor artifacts to their team and use connectors to bring in their playbooks or research sources, so nobody has to upload documents manually.

Since we launched Claude for Legal, we’ve added more than 60 legal connectors, including Bloomberg Law, Filevine, Ivo, Legora, and Patlytics. See our legal directory for the complete list.

Artifacts enable collaboration inside and outside the organization. A legal team can work on an artifact with colleagues across the business or with clients and partners, with sharing settings that ensure privacy and support ethical walls between teams.
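
One way to picture an ethical wall is as a rule checked before each share. The sketch below assumes a wall is simply a pair of teams that must never see the same artifact. The function can_share, the WALLS set, and the team names are hypothetical and do not describe Claude’s actual sharing settings.

```python
# Hypothetical walls: each entry is an unordered pair of teams kept apart.
WALLS: set[frozenset[str]] = {frozenset({"buyer-counsel", "seller-counsel"})}


def can_share(teams_with_access: set[str], new_team: str,
              walls: set[frozenset[str]]) -> bool:
    """Allow the share only if no team that already has access is walled off from new_team."""
    return not any(frozenset({team, new_team}) in walls
                   for team in teams_with_access)


print(can_share({"buyer-counsel"}, "finance", WALLS))                    # True
print(can_share({"buyer-counsel", "finance"}, "seller-counsel", WALLS))  # False
```

Storing each wall as an unordered pair means it blocks sharing in both directions, and checking every team with access, not just the owner, keeps a third team from passing the artifact across the wall.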

We partnered with legal tech companies and law firms to build artifacts for legal professionals. Each one is in the gallery for teams to discover, test, and adapt to their work:

  • AI Governance Benchmark, built by Goodwin, benchmarks a company’s approach to AI governance to surface potential gaps.
  • Harvey Intake, built by Harvey, gives business users one place in Claude to send legal questions and requests. It answers routine ones from Legal’s own guidance in Harvey and routes the rest to a lawyer, whose reply comes back in Claude.
  • Obligations Checker, built by Foley & Lardner, reviews agreements for the obligations of both parties and helps validate expectations pre-closing and track them post-closing.
  • Subpoena Response Tool, built by PwC, turns your team’s precedents, standard objections, and templates into automated, audit-ready first drafts so lawyers can focus on the complex issues while responding faster.

We are excited to see legal tech companies, law firms, and legal aid organizations create and share their own artifacts, and more artifacts are coming from Legora and Orrick.

The gallery includes nine access-to-justice artifacts, five of which were built by nonprofit and public interest organizations we supported with Claude credits:

  • Criminal Charge Reality Check, built by Zealous, takes a criminal charge and shows defense teams the sentencing range, public data on how those cases usually end, and standard playbooks for release. New York only.
  • Immigration Papers Reader, built by Mobile Pathways, turns a client’s immigration paperwork into a plain-language first read of key dates and missing documents.
  • Rent Ledger Reviewer, built by Rising for Justice, helps attorneys find errors in a landlord’s rent ledger when preparing an eviction case. Based on D.C. law.
  • Record-Sealing Screener, built by Rising for Justice, helps attorneys assess whether a client’s criminal record is eligible for sealing. Based on D.C. law.
  • Record Clearance, built by The Access Project, helps legal aid teams work out whether a client’s record can be cleared under their state’s rules.

This work builds on the Oxford Justice Innovators Programme, our 12-month program with the Oxford Institute of Technology and Justice and with Microsoft, which supports up to 10 innovators expanding access to justice.

We are also launching the Legal Ambassadors Program, a community where legal professionals who build with Claude can share their work and learn from each other. Join the waitlist.

Getting started

Legal teams can browse the gallery in Claude or start from our Claude for Legal page.

To plan a rollout for your organization, talk to our sales team or work with one of our implementation partners, including Accenture, AnswerRocket, Caylent, Deloitte, KPMG, Lazer, Perficient, phData, Protiviti, Provectus, PwC, Sia Partners, and Tenex. For more information on each of these partners, see our partner directory.
