Introducing Citations on the Anthropic API

Claude can now cite specific passages from your documents, delivering verifiable responses with built-in source tracking.

  • Product: Claude apps
  • Date: June 23, 2025
  • Reading time: 5 min

Update: Now available in Amazon Bedrock. (June 30, 2025)

Today, we're launching Citations, a new API feature that lets Claude ground its answers in source documents. Claude can now provide detailed references to the exact sentences and passages it uses to generate responses, leading to more verifiable, trustworthy outputs.

Citations is generally available on the Anthropic API and Google Cloud’s Vertex AI.

Trust by verification

All Claude models are trained to be trustworthy and steerable by design. Citations builds upon this foundation, addressing a specific need in AI applications: verifying the sources behind AI-generated responses.

Previously, developers relied on complex prompts that instructed Claude to include source information, which often produced inconsistent results and required significant time for prompt engineering and testing. With Citations, users add source documents to the context window, and Claude automatically cites the claims in its output that it infers from those sources.
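
To make the contrast concrete, here is a minimal sketch of a request body that attaches a plain text document and turns citations on. The field names (document, source, title, citations) are assumptions to confirm against the documentation. The helper build_cited_request, the MODEL_ID placeholder, and the sample text are hypothetical. The sketch only builds the payload and does not send it.

```python
import json


def build_cited_request(model, title, text, question):
    """Hypothetical helper: build a request body with citations enabled."""
    # Assumption: this block shape matches the API; check the documentation.
    document = {
        "type": "document",
        "source": {"type": "text", "media_type": "text/plain", "data": text},
        "title": title,
        "citations": {"enabled": True},
    }
    # The document and the question travel together in one user message.
    return {
        "model": model,
        "max_tokens": 1024,
        "messages": [
            {
                "role": "user",
                "content": [document, {"type": "text", "text": question}],
            }
        ],
    }


# Hypothetical inputs; MODEL_ID is a placeholder for a supported model.
request = build_cited_request(
    model="MODEL_ID",
    title="Refund policy",
    text="Refunds take five days. Returns need a receipt.",
    question="How long do refunds take?",
)
print(json.dumps(request, indent=2))
```

The question itself carries no citation instructions; under these assumptions, the flag on the document does that job.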

Our internal evaluations show that Claude's built-in citation capabilities outperform most custom implementations, increasing recall accuracy by up to 15%.1
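
If you want to compare against your own implementation, one simple option is the standard definition of recall: the share of passages that should have been cited that actually were. This sketch assumes that definition, which may differ from the metric used in the internal evaluations. The function citation_recall and the passage IDs are hypothetical.

```python
def citation_recall(expected, cited):
    """Hypothetical helper: fraction of expected passages that were cited."""
    # Assumption: standard set-based recall, not the internal evaluation metric.
    expected, cited = set(expected), set(cited)
    if not expected:
        return 1.0  # nothing needed citing, so nothing was missed
    return len(expected & cited) / len(expected)


# Hypothetical passage IDs: four are relevant, three of those were cited.
expected_ids = {"s1", "s2", "s3", "s4"}
cited_ids = {"s1", "s2", "s4", "s9"}
print(citation_recall(expected_ids, cited_ids))  # 0.75
```

Recall ignores extra citations such as s9, so it is worth tracking precision alongside it.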

Use cases

With Citations, developers can build AI solutions whose answers can be traced to their sources, in use cases such as:

  • Document summarization: Generate concise summaries of long documents, like case files, with each key point linked back to its original source.
  • Complex Q&A: Provide detailed answers to user queries across a large corpus of documents, like financial statements, with each response element traced back to specific sections of relevant texts.
  • Customer support: Create support systems that can answer complex queries by referencing multiple product manuals, FAQs, and support tickets, always citing the exact source of information.

How it works

When Citations is enabled, the API splits user-provided source documents (PDFs and plain text files) into sentence-level chunks. It then passes these chunks to the model, along with any user-provided context and the user's query. Alternatively, users can supply their own chunks for the source documents.
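
The sketch below contrasts the two chunking options. The regex splitter is a naive stand-in that only illustrates sentence-level chunks; it is not the API's chunker. The block shape for custom chunks (a source of type content, plus a context field) is an assumption to confirm against the documentation, and both helpers and the sample text are hypothetical.

```python
import re


def split_sentences(text):
    """Hypothetical, naive splitter: break on whitespace after . ! or ?"""
    # Illustration only; abbreviations such as "Inc." would be split wrongly.
    return [s for s in re.split(r"(?<=[.!?])\s+", text.strip()) if s]


def custom_chunk_document(title, chunks, context):
    """Hypothetical helper: wrap caller-defined chunks in a document block."""
    # Assumption: this block shape matches the API; check the documentation.
    return {
        "type": "document",
        "source": {
            "type": "content",
            "content": [{"type": "text", "text": chunk} for chunk in chunks],
        },
        "title": title,
        "context": context,
        "citations": {"enabled": True},
    }


faq_entries = [
    "How long do refunds take? Refunds take five days.",
    "What do returns need? Returns need a receipt.",
]

# Sentence-level chunking separates each question from its answer.
sentences = split_sentences(" ".join(faq_entries))
print(len(sentences))  # 4

# Custom chunking keeps each FAQ entry together as one unit.
document = custom_chunk_document("Store FAQ", faq_entries, "Customer-facing FAQ")
print(len(document["source"]["content"]))  # 2
```

Custom chunks can be a better fit when the natural unit of a document is not a sentence, as with FAQ entries, list items, or transcript turns.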

Claude analyzes the query and generates a response from the provided chunks and context, attaching precise citations to any claims derived from the source material. Cited text refers back to the source documents, which helps minimize hallucinations.
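
An application might then render those citations as footnotes and check each one against the original text. This is a minimal sketch, assuming the response holds text blocks with an optional citations list whose entries carry cited_text, document_index, start_char_index, and an exclusive end_char_index. The helper render_with_footnotes is hypothetical, and the response content is hand-written for illustration, not real model output.

```python
def render_with_footnotes(content, sources):
    """Hypothetical helper: return (answer with markers, quoted passages)."""
    parts, notes = [], []
    for block in content:
        if block.get("type") != "text":
            continue
        parts.append(block["text"])
        # Assumption: citation field names; check the documentation.
        for cite in block.get("citations") or []:
            source = sources[cite["document_index"]]
            span = source[cite["start_char_index"]:cite["end_char_index"]]
            # Confirm the quoted text really appears at the stated offsets.
            if span.strip() != cite["cited_text"].strip():
                raise ValueError("citation does not match the source text")
            notes.append(span.strip())
            parts.append(f"[{len(notes)}]")
    return "".join(parts), notes


sources = ["Refunds take five days. Returns need a receipt."]

# Hand-written example content, not real model output.
content = [
    {"type": "text", "text": "According to the policy, "},
    {
        "type": "text",
        "text": "refunds take five days",
        "citations": [
            {
                "cited_text": "Refunds take five days.",
                "document_index": 0,
                "start_char_index": 0,
                "end_char_index": 23,
            }
        ],
    },
    {"type": "text", "text": "."},
]

answer, notes = render_with_footnotes(content, sources)
print(answer)  # According to the policy, refunds take five days[1].
print(notes)   # ['Refunds take five days.']
```

The check confirms that the quote exists in the source; whether the passage actually supports the claim is still a judgment for the reader.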

This approach is flexible and easy to adopt: it doesn't require file storage, and it integrates directly with the Messages API.
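
As a sketch of what working without file storage can look like, a PDF could be base64-encoded and sent inline with the request. The block shape is an assumption to confirm against the documentation, the helper pdf_document_block is hypothetical, and the bytes are a placeholder rather than a valid PDF.

```python
import base64


def pdf_document_block(pdf_bytes, title):
    """Hypothetical helper: embed a PDF directly in a document block."""
    # JSON cannot hold raw bytes, so encode them as base64 text.
    encoded = base64.standard_b64encode(pdf_bytes).decode("ascii")
    # Assumption: this block shape matches the API; check the documentation.
    return {
        "type": "document",
        "source": {
            "type": "base64",
            "media_type": "application/pdf",
            "data": encoded,
        },
        "title": title,
        "citations": {"enabled": True},
    }


# Placeholder bytes; in practice, read the file in binary mode.
placeholder_pdf = b"%PDF-1.4 placeholder"
block = pdf_document_block(placeholder_pdf, "Product manual")
print(block["source"]["media_type"])  # application/pdf
```

The trade-off is payload size: base64 grows the data by roughly a third, and the document travels with every request that uses it.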

Pricing

Citations uses our standard token-based pricing model. It may consume additional input tokens to process documents, but users do not pay for the output tokens that return the quoted text itself.
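
A rough way to reason about this trade-off is to compare a prompt-based approach, where quotes are billed as ordinary output, with Citations, where they are not. Every rate and token count in this sketch is a hypothetical placeholder, not actual pricing or measured usage, and the helper estimate_cost is hypothetical too.

```python
def estimate_cost(input_tokens, output_tokens, input_rate, output_rate):
    """Hypothetical helper: cost, with rates given per million tokens."""
    return (input_tokens * input_rate + output_tokens * output_rate) / 1_000_000


# Hypothetical rates and token counts, for illustration only.
INPUT_RATE, OUTPUT_RATE = 2.0, 10.0
prompt_tokens, answer_tokens = 10_000, 500
quoted_tokens = 300       # source text quoted back in the response
extra_input_tokens = 400  # assumed document-processing overhead

# Prompt-based quoting: quotes are billed as regular output tokens.
prompt_based = estimate_cost(
    prompt_tokens, answer_tokens + quoted_tokens, INPUT_RATE, OUTPUT_RATE
)

# Citations: extra input tokens, but quoted text is not billed as output.
with_citations = estimate_cost(
    prompt_tokens + extra_input_tokens, answer_tokens, INPUT_RATE, OUTPUT_RATE
)

print(f"{prompt_based:.4f}")    # 0.0280
print(f"{with_citations:.4f}")  # 0.0258
```

In this simplified model, Citations costs less whenever the extra input tokens cost less than the quoted text would have cost as output.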

Customer spotlight: Thomson Reuters

Thomson Reuters uses Claude to power its AI platform, CoCounsel, helping legal and tax professionals synthesize expert knowledge and deliver comprehensive advice to clients.

“For CoCounsel to be trustworthy and immediately useful for practicing attorneys, it needs to cite its work. We first built this ourselves, but it was really hard to build and maintain. That's why we were excited to test out Anthropic’s Citations functionality. It makes citing and linking to primary sources much easier to build, maintain, and deploy to our users. This capability not only helps minimize hallucination risk but also strengthens trust in AI-generated content. The Citations feature will enable us to build an even more accurate and thorough AI assistant for lawyers,” said Jake Heller, Head of Product, CoCounsel, Thomson Reuters.

Customer spotlight: Endex

Endex uses Claude to power an Autonomous Agent for financial firms.

“With Anthropic's Citations, we reduced source hallucinations and formatting issues from 10% to 0% and saw a 20% increase in references per response. This removed the need for elaborate prompt engineering around references and improved our accuracy when conducting complex, multi-stage financial research,” said Tarun Amasa, CEO, Endex.

Get started

Citations is now available for the new Claude 3.5 Sonnet and Claude 3.5 Haiku. To start using Citations, explore our documentation.
