Introducing Claude Ship

Open a pull request and get back to building. Claude can now review pull requests, fix them, and approve the ones that a team's policy allows.

  • Date: November 23, 2026
  • Reading time: 6 min

Anyone who has opened a pull request knows how this goes. They start on the next task, and then the review comes back. So they stop, dig back into the earlier change, push a fix, and wait for the review to run again. Then they go find someone to approve it.

There's a good reason it works this way. Most teams want a person to approve every change, and that's easy to keep up with when people write every line. But a lot of developers build with agents now. On the Claude Code team, Claude writes most of our code, and we wanted everything after the PR to move that fast too.

That's why we built Claude Ship, available today in beta. It can review PRs, fix them, and decide what's ready to merge based on policies each team sets. Teams stay in control of where it runs and which changes need a person. The goal: ship code as fast as teams write it.

Eligible Claude Enterprise organizations can claim at least $10,000 in Claude Ship credits to use within 30 days of claiming. Claim by January 15, 2027. Terms apply.

How Claude Ship works: review, fix, and approve

Claude Ship is made up of Code Review, which is already generally available, and two new agents in beta: PR Steward and Claude Approvals. Together, they take a pull request through review, fixes, and an approval decision so teams don't have to manage each step manually.

Claude Ship helps teams review PRs, fix them, and decide what's ready to merge. Claude Ship uses AI and may miss bugs, security vulnerabilities, or other issues.

Code Review examines each pull request in depth, checking it against the codebase through multiple lenses. It collects findings, adversarially verifies them, categorizes them, and posts them to the PR. On the Claude Code team, where Claude's review is one layer of a broader process, merged PRs more than doubled from June to September while the share that were reverted fell by more than 40%. Code Review gives teams fast reviews, clear findings, and a choice of Quick, Standard, or Deep review levels for each repository.

[Figure: Code Review posting findings on a pull request.]
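
The collect, verify, categorize, and post stages can be pictured with a toy pipeline. This is a minimal sketch, not Code Review's implementation: the `Finding` type, both lenses, the verification rule, and the rule that assigns a category are all hypothetical, and simple string checks stand in for the real analysis. Code Review ranks findings Important, Nit, or Pre-existing; the sketch uses the first two.

```python
from dataclasses import dataclass

# The helper names and rules here are hypothetical and for illustration only.


@dataclass(frozen=True)
class Finding:
    lens: str
    line: int
    message: str


def security_lens(diff):
    """Flag any line that mentions a password."""
    return [Finding("security", n, "possible hard-coded password")
            for n, text in enumerate(diff, 1) if "password" in text]


def maintenance_lens(diff):
    """Flag any line that contains a TODO."""
    return [Finding("maintenance", n, "unresolved TODO")
            for n, text in enumerate(diff, 1) if "TODO" in text]


def survives_challenge(finding, diff):
    """Try to disprove a finding: a comment-only line assigns no password."""
    text = diff[finding.line - 1].strip()
    return not (finding.lens == "security" and text.startswith("#"))


def categorize(finding):
    return "Important" if finding.lens == "security" else "Nit"


def review(diff, lenses):
    # Collect candidates from every lens, then keep only verified ones.
    candidates = [f for lens in lenses for f in lens(diff)]
    verified = [f for f in candidates if survives_challenge(f, diff)]
    # Format the survivors as comments that could be posted to the PR.
    return [f"[{categorize(f)}] line {f.line}: {f.message}" for f in verified]


diff = [
    'password = "hunter2"',
    "# never log the password",
    "retry()  # TODO: add backoff",
]
comments = review(diff, [security_lens, maintenance_lens])
print("\n".join(comments))
```

In this sketch the verification step drops the false alarm on the comment line, so only two of the three candidate findings reach the PR.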

PR Steward works to keep a PR's checks green but is designed not to approve or merge pull requests. It jumps in on failing CI checks, merge conflicts, and review feedback from Code Review, other review tools, or team members. After every push, it comments with what it changed and how to undo it. Developers can comment @claude with an instruction to steer the work, or @claude stop to have it step back.

[Figure: PR Steward working on fixes on a pull request.]
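
One way to picture PR Steward's behavior is as a small event handler. The @claude and @claude stop comments come from the description above; the `Steward` class and the event and action names are this sketch's own.

```python
# Hypothetical model of the described behavior, not PR Steward's API.
TRIGGERS = {"ci_failed", "merge_conflict", "review_feedback"}  # placeholder names


class Steward:
    def __init__(self):
        self.stopped = False
        self.instructions = []

    def on_comment(self, body):
        """Handle '@claude stop' and '@claude <instruction>' comments."""
        parts = body.strip().split(maxsplit=1)
        if len(parts) < 2 or parts[0].lower() != "@claude":
            return
        if parts[1].strip().lower() == "stop":
            self.stopped = True
        else:
            self.instructions.append(parts[1].strip())

    def on_event(self, event):
        """Return the actions to take; approving and merging are never options."""
        if self.stopped or event not in TRIGGERS:
            return []
        # Each push is paired with a comment on what changed and how to undo it.
        return ["push_fix", "comment_changes_and_undo"]


steward = Steward()
steward.on_comment("@claude keep the public function names unchanged")
before_stop = steward.on_event("ci_failed")
steward.on_comment("@claude stop")
after_stop = steward.on_event("merge_conflict")
print(before_stop, after_stop)
```

Leaving approve and merge out of the action list entirely mirrors the split described here, where fixing and approving belong to different agents.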

From there, Claude Approvals applies an approval policy that the team writes as a file in the repository. It works like a smarter CODEOWNERS file: the policy can let Claude approve routine changes on its own and require human sign-off in specific scenarios. Teams can have Claude Approvals weigh a variety of signals, including Code Review findings and their own classifiers written in natural language. For most customers, we recommend starting in observe mode to build confidence before configuring branch protection to require Claude Approvals' green light.

[Figure: A Claude Approvals policy file.]
[Figure: A pull request that met its approval policy.]

Two ways to get started

For developers: /ship it from Claude Code

Developers can try Claude Ship on their own pull requests with the new /ship command in Claude Code. When a change is ready, they run /ship. Claude pushes it, opens the PR, reviews the change, and works on feedback and failing checks to help get it ready to merge. What can merge depends on the developer's permissions and the repository's branch rules.

[Figure: Running /ship in Claude Code.]
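
The /ship sequence can be sketched as a short simulation. The `ship` function and its parameters are hypothetical; the point is only that clearing feedback is separate from being allowed to merge.

```python
# Hypothetical simulation of the described flow, not Claude Code's implementation.
def ship(issues, try_fix, has_merge_permission, branch_rules_met):
    steps = ["push", "open PR", "review"]
    remaining = [issue for issue in issues if not try_fix(issue)]
    steps.append("work on feedback and checks")
    # Merging also depends on permissions and branch rules.
    mergeable = not remaining and has_merge_permission and branch_rules_met
    return steps, mergeable


steps, mergeable = ship(
    ["failing test", "review comment"],
    try_fix=lambda issue: True,  # stand-in: every fix succeeds
    has_merge_permission=True,
    branch_rules_met=False,  # for example, a required approval is missing
)
print(steps, mergeable)
```

Here every issue is fixed, yet the PR still cannot merge because the branch rules are not met.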

For admins and engineering leaders: set the rules, one repository at a time

Turning Claude Ship on for an entire repository puts it to work across a team's pull requests automatically, under settings and an approval policy the team controls. Developers don't need to run /ship themselves.

  • Admins choose where it runs. An admin turns on Code Review and PR Steward for each repository. Claude Approvals starts when a connected repository has a policy file on its default branch, and an admin can turn it off.
  • Each repository gets the settings it needs. Admins choose the review level (Quick, Standard, or Deep), choose when reviews run, and configure spend limits.
  • Teams keep the tools they have. Claude Ship works with existing branch protection and required checks.
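
The activation rules above differ by component, and a minimal sketch shows how. The `RepoSettings` fields, their defaults, and the `active_components` helper are hypothetical names for illustration, not the real admin settings.

```python
from dataclasses import dataclass

# Hypothetical settings model; field names and defaults are placeholders.


@dataclass
class RepoSettings:
    connected: bool = True
    code_review_on: bool = False
    pr_steward_on: bool = False
    policy_on_default_branch: bool = False
    approvals_turned_off: bool = False


def active_components(repo):
    active = []
    # These two are opt-in: an admin turns them on per repository.
    if repo.code_review_on:
        active.append("Code Review")
    if repo.pr_steward_on:
        active.append("PR Steward")
    # This one starts when a connected repository has a policy file on its
    # default branch, unless an admin turns it off.
    if repo.connected and repo.policy_on_default_branch and not repo.approvals_turned_off:
        active.append("Claude Approvals")
    return active


pilot = RepoSettings(code_review_on=True, policy_on_default_branch=True)
print(active_components(pilot))
```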

Teams set the pace. They can start with one repository, choose a review level and when reviews run, set a monthly spend limit, and run their approval policy in observe mode until they trust it.

How the Claude Code team ships

We run Claude Ship on many of our own pull requests. One of the biggest changes is who can act on customer feedback. For example, a product manager on the Claude Code team can now read a piece of feedback, talk through ideas and tradeoffs with Claude Tag, have it open a PR, and move on to the next thing while Claude Ship takes it through review, fixes, and an approval decision.

Recently, a customer was confused because our Analytics API documentation implied an Admin key could pull Pro and Team usage. The PM asked Claude Tag whether a fix was in flight, and it opened a PR with one. Code Review found nothing blocking, a docs reviewer signed off, Claude Approvals passed, and the fix merged that same evening.

Availability

Claude Ship is available on Claude Team and Enterprise plans for repositories on GitHub. Code Review is generally available, and PR Steward and Claude Approvals are in beta.

Claude Ship usage is billed on tokens, so turning it on can add to an organization’s costs. The amount depends on the number and size of pull requests covered, the review level, how often reviews run, and how much work PR Steward does. Admins can set spend limits for Code Review and PR Steward. Claude Approvals has no base charge, but classifiers in a policy are billed on the tokens they use, and a policy that uses Claude's review triggers a billed Code Review, even in observe mode. Running /ship counts as regular Claude Code usage.
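
The Claude Approvals billing rule is easy to misread, so here is a small sketch of which charges a policy can trigger. The policy fields and item labels are hypothetical, no rates are modeled, and it assumes classifiers are billed in observe mode just as the triggered review is.

```python
# Hypothetical policy fields; this lists charge types and computes no prices.
def billed_items(policy):
    items = []  # Claude Approvals itself has no base charge.
    if policy.get("classifiers"):
        items.append("classifier tokens")
    if policy.get("uses_claude_review"):
        items.append("Code Review tokens")
    # policy["mode"] is never read: observe mode does not waive these charges.
    return items


simple = {"mode": "observe"}
full = {
    "mode": "observe",
    "classifiers": ["touches customer data"],  # made-up classifier
    "uses_claude_review": True,
}
print(billed_items(simple), billed_items(full))
```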

Claude Ship is not available to organizations with Zero Data Retention, the HIPAA configuration, or customer-managed encryption keys.
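
Taken together, the plan, host, and configuration requirements amount to a short check. This sketch only restates them; the `is_available` helper and its string labels are hypothetical.

```python
# Hypothetical labels for the plans and configurations named in this section.
SUPPORTED_PLANS = {"team", "enterprise"}
EXCLUDED_CONFIGS = {"zero_data_retention", "hipaa", "customer_managed_keys"}


def is_available(plan, repo_host, org_configs):
    """True only for a supported plan on GitHub with no excluded configuration."""
    return (
        plan in SUPPORTED_PLANS
        and repo_host == "github"
        and EXCLUDED_CONFIGS.isdisjoint(org_configs)
    )


print(is_available("team", "github", set()))
print(is_available("enterprise", "github", {"hipaa"}))
```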

Get started

Developers can update Claude Code and run /ship on their next change. /ship is rolling out in Claude Code and the desktop app starting today.

Teams already using Code Review can add PR Steward to a repository, along with an approval policy in observe mode.

Teams new to Code Review can read the setup guide to connect GitHub and turn on their first repository.

Learn more in the documentation.
