Introducing dynamic workflows in Claude Code

  • Product: Claude Code
  • Date: May 28, 2026
  • Reading time: 3 min

Update: Dynamic workflows are now generally available.

Today we're introducing dynamic workflows in Claude Code, helping Claude take on the most challenging tasks end-to-end. Work you'd normally plan in quarters now finishes in days. Claude dynamically writes orchestration scripts that run tens to hundreds of parallel subagents in a single session, checking its work before anything reaches you.

Some problems are too big for one pass by a single agent, especially in complex, legacy codebases: a bug hunt across an entire service, a migration that touches hundreds of files, a plan you want stress-tested from every angle before you commit to it. Dynamic workflows can handle all of these end-to-end.

Dynamic workflows are generally available in the Claude Code CLI, Desktop, and the VS Code extension for Pro, Max, Ultra, Team, and Enterprise plans, as well as on the Claude API, Amazon Bedrock, Vertex AI, and Microsoft Foundry.

Note: Dynamic workflows can consume substantially more tokens than a typical Claude Code session, so we recommend starting on a scoped task to get a feel for usage in your work.

For the best experience, turn on auto mode when using dynamic workflows. From there, you have two ways to start a workflow:

  1. Ask Claude to create a dynamic workflow directly (e.g., “Create a workflow”), or
  2. Switch on ultracode, a new Claude Code-specific setting in the effort menu. It sets the effort level to xhigh and lets Claude decide automatically when to use a workflow for your task.

Dynamic workflows in action

Early access users and teams inside Anthropic have been using dynamic workflows for a wide range of use cases, including:

  • Codebase-wide bug hunts, profiler-guided optimization audits, and security audits: Claude searches a service or repo in parallel, then runs independent verification on every finding so the report surfaces real issues. The same shape works for hardening passes: auth checks, input validation, and unsafe patterns across an entire codebase.
  • Large migrations and modernization efforts: Claude can handle framework swaps, API deprecations, and language ports that span thousands of files end-to-end.
  • Critical work you need checked twice: When the cost of a wrong answer is high, a workflow gives Claude independent attempts at the problem and adversarial agents working to break the result before you see it.
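
The search-then-verify shape behind the audit use case can be sketched in a few lines. This is a toy illustration, not the script Claude would write: REPO, search, verify, and audit are hypothetical names, and plain functions (a text match and an AST check) stand in for subagents.

```python
import ast
from concurrent.futures import ThreadPoolExecutor

# Assumption: a hypothetical in-memory repo mapping path -> source text.
REPO = {
    "api.py": "result = eval(user_input)\n",
    "notes.py": "# never call eval( on untrusted input\n",
    "util.py": "total = sum(values)\n",
}


def search(item):
    """Stand-in search agent: flag every line that contains 'eval('."""
    path, source = item
    lines = enumerate(source.splitlines(), start=1)
    return [(path, n) for n, line in lines if "eval(" in line]


def verify(repo, finding):
    """Stand-in verifier: parse the file and confirm a real eval() call."""
    path, lineno = finding
    return any(
        isinstance(node, ast.Call)
        and isinstance(node.func, ast.Name)
        and node.func.id == "eval"
        and node.lineno == lineno
        for node in ast.walk(ast.parse(repo[path]))
    )


def audit(repo):
    """Search files in parallel, then keep only the verified findings."""
    with ThreadPoolExecutor() as pool:
        per_file = pool.map(search, repo.items())
        candidates = [f for found in per_file for f in found]
        verdicts = list(pool.map(lambda f: verify(repo, f), candidates))
    return [f for f, ok in zip(candidates, verdicts) if ok]


print(audit(REPO))  # [('api.py', 1)]
```

Because the verifier uses a different method from the search, it drops the match in notes.py, which is only a comment.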

Rewriting Bun with dynamic workflows

An example of what dynamic workflows can unlock at scale is the recent rewrite of Bun. Jarred Sumner used dynamic workflows to port Bun from Zig to Rust with 99.8% of the existing test suite passing, roughly 750,000 lines of Rust, and eleven days from first commit to merge. One workflow mapped the right Rust lifetime for every struct field in the Zig codebase. The next wrote every .rs file as a behavior-identical port of its .zig counterpart, hundreds of agents working in parallel with two reviewers on each file. A fix loop then drove the build and test suite until both ran clean. After the port landed, an overnight workflow addressed unnecessary data copies and opened a PR for each for final review. While not yet in production, all of this was handled by dynamic workflows. Jarred will be writing about this more in the future.
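
The per-file port with two reviewers and the fix loop can be sketched as control flow. This is a minimal sketch, not the workflow used on Bun: every function name, file name, and round limit is hypothetical, and string checks stand in for the agents, the build, and the test suite.

```python
from concurrent.futures import ThreadPoolExecutor
from pathlib import PurePosixPath


def port_file(path, write, reviewers, max_rounds=3):
    """Redraft one file until no reviewer has notes (limit is assumed)."""
    feedback = []
    for _ in range(max_rounds):
        draft = write(path, feedback)
        feedback = [n for review in reviewers for n in review(draft)]
        if not feedback:
            return draft
    raise RuntimeError(f"{path} was not approved: {feedback}")


def port_all(paths, write, reviewers):
    """Port all files in parallel, mapping each .zig path to a .rs path."""
    with ThreadPoolExecutor() as pool:
        drafts = list(pool.map(lambda p: port_file(p, write, reviewers), paths))
    names = [str(PurePosixPath(p).with_suffix(".rs")) for p in paths]
    return dict(zip(names, drafts))


def fix_loop(files, check, fix, max_rounds=10):
    """Alternate fixing and checking until the check reports no failures."""
    failures = check(files)
    for _ in range(max_rounds):
        if not failures:
            break
        files = fix(files, failures)
        failures = check(files)
    if failures:
        raise RuntimeError(f"still failing: {failures}")
    return files


# Hypothetical stand-ins for the writer, two reviewers, checks, and fixer.
def write(path, feedback):
    return "fn run() {}" if feedback else "fn run() { todo!() }"


def no_todo(draft):
    return ["replace todo!()"] if "todo!" in draft else []


def has_fn(draft):
    return [] if "fn " in draft else ["missing function"]


def check(files):
    return [p for p, src in files.items() if not src.startswith("pub ")]


def fix(files, failures):
    return {p: "pub " + s if p in failures else s for p, s in files.items()}


ported = port_all(["a.zig", "b.zig"], write, [no_todo, has_fn])
final = fix_loop(ported, check, fix)
print(final)  # {'a.rs': 'pub fn run() {}', 'b.rs': 'pub fn run() {}'}
```

Reviewers catch problems that are visible in a single file, while the fix loop catches those that only appear once the files are checked together as a project.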

How it works

When a workflow kicks off, Claude plans dynamically from your prompt, breaks the task into subtasks, and fans the work out across subagents running in parallel. Results are checked before they're folded in, and you come back to a single, coordinated answer. Some agents address the problem from independent angles, others try to refute what they found, and the run keeps iterating until the answers converge. That loop is how a workflow reaches results a single pass can't.
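
One way to picture the propose, refute, and iterate loop is the sketch below. It assumes a simple stopping rule (every solver agrees and no refuter objects), which may differ from what Claude Code does. The names converge and make_solver, the round limit, and the toy task of naming a prime between 90 and 100 are all hypothetical.

```python
from concurrent.futures import ThreadPoolExecutor


def converge(solvers, refuters, max_rounds=5):
    """Iterate until all solvers agree on an unrefuted answer, else None."""
    rejected = set()

    def is_refuted(answer):
        return any(refute(answer) for refute in refuters)

    with ThreadPoolExecutor() as pool:
        for _ in range(max_rounds):
            known_bad = frozenset(rejected)
            # Fan out: each solver proposes without seeing the others.
            answers = list(set(pool.map(lambda s: s(known_bad), solvers)))
            # Adversarial pass: try to break each distinct answer.
            verdicts = pool.map(is_refuted, answers)
            refuted = {a for a, bad in zip(answers, verdicts) if bad}
            # Assumed stopping rule: one answer, and it survived.
            if len(answers) == 1 and not refuted:
                return answers[0]
            rejected |= refuted
    return None


def make_solver(guesses):
    """Hypothetical agent: offer the first guess not yet rejected."""
    return lambda bad: next((g for g in guesses if g not in bad), guesses[-1])


solvers = [make_solver([91, 97]), make_solver([93, 97]), make_solver([97])]
refuters = [
    lambda n: any(n % d == 0 for d in range(2, n)),  # n is composite
    lambda n: not 90 < n < 100,  # n is out of range
]
print(converge(solvers, refuters))  # 97
```

In the first round, 91 and 93 are refuted as composite; in the second, all three solvers land on 97. Returning None at the round limit keeps an unresolved disagreement from being reported as an answer.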

Dynamic workflows are built for parallel, long-running work that can extend over hours or days, including complex engineering tasks that previously would have taken weeks. Progress is saved as the run goes, so an interrupted job picks up where it left off instead of starting over. Because the coordination happens outside the conversation, the plan stays on track no matter how big the task gets.
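
Resuming after an interruption is commonly done with checkpoints, as in this minimal sketch. The JSON state file, the run and worker functions, and the task names are assumptions for illustration rather than Claude Code's actual storage format, and tasks run sequentially to keep the idea visible.

```python
import json
import os
import tempfile
from pathlib import Path


def run(tasks, worker, state_path):
    """Run tasks, checkpointing results to an assumed JSON state file."""
    done = json.loads(state_path.read_text()) if state_path.exists() else {}
    for task in tasks:
        if task in done:
            continue  # Finished in an earlier run, so skip it.
        done[task] = worker(task)
        # Write a temp file, then swap it in, so a partial write never
        # replaces the previous checkpoint.
        tmp = state_path.with_suffix(".tmp")
        tmp.write_text(json.dumps(done))
        os.replace(tmp, state_path)
    return done


calls = []


def worker(task):
    """Hypothetical subagent that is interrupted on its first try at 'c'."""
    calls.append(task)
    if task == "c" and calls.count("c") == 1:
        raise RuntimeError("interrupted")
    return task.upper()


with tempfile.TemporaryDirectory() as folder:
    state = Path(folder) / "state.json"
    try:
        run(["a", "b", "c"], worker, state)
    except RuntimeError:
        pass  # The first run stops after saving 'a' and 'b'.
    results = run(["a", "b", "c"], worker, state)

print(calls)  # ['a', 'b', 'c', 'c']
print(results)  # {'a': 'A', 'b': 'B', 'c': 'C'}
```

The second run repeats only the task that was in flight when the first one stopped.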

It’s important to note that dynamic workflows consume meaningfully more usage than a typical Claude Code session. The first time a workflow triggers, Claude Code shows what's about to run and asks you to confirm. Organization admins can also optionally disable workflows through managed settings.
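
A back-of-the-envelope estimate suggests why usage grows quickly: it multiplies across subtasks, reviewers, and rounds. This is a rough sketch that assumes every agent run costs about the same; estimate_tokens and all of the numbers are hypothetical placeholders, not measured figures.

```python
def estimate_tokens(subtasks, reviewers, rounds, tokens_per_run):
    """Rough total, assuming a uniform token cost per agent run."""
    # Each subtask needs one worker run plus one run per reviewer.
    runs_per_round = subtasks * (1 + reviewers)
    return runs_per_round * rounds * tokens_per_run


# Hypothetical inputs; substitute numbers from your own scoped trial run.
single_pass = estimate_tokens(1, 0, 1, 20_000)
workflow = estimate_tokens(50, 2, 2, 20_000)
print(single_pass, workflow)  # 20000 6000000
```

Under this model, halving the number of subtasks halves the total, which is why a narrowly scoped first task is a cheap way to calibrate.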

Getting started

Dynamic workflows are on by default for Max, Ultra, Team, and Enterprise plans, and when using Claude Code via the API. Pro plan users can enable them in /config. Ask Claude to create a workflow or turn on the Claude Code-specific setting ultracode to get started. Admins can manage availability in settings.

Read the documentation to learn more.
