Introducing Personal Finance in Claude

Ask Claude about your money and get straight answers from the accounts you connect.

  • Date: November 5, 2026
  • Reading time: 5 min

Getting answers about your money no longer means opening every banking app and doing the math yourself. With Personal Finance in Claude, you can securely connect your bank and card accounts and ask in your own words. Access is read-only, and Personal Finance can’t move, manage, or invest your money.

Claude answers in everyday language, based on your balances and transactions, and explains any term that's new to you. Like the rest of Claude, Personal Finance has no ads or sponsored recommendations, and it doesn't offer credit cards, loans, or savings accounts of its own, so your money questions get a straight answer.

Personal Finance starts rolling out in beta this week, on the Pro, Max, and Ultra plans in the US.

What it looks like

Say it's late in the month and payday is still 10 days away. When you ask Claude, "Where did my money go this month?" it adds up your spending across the accounts you connected and sorts it by category. In this example, that comes to $4,309.37, with more than half going to rent and utilities and $1,024.51 to food and drink.
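If you're curious about the math behind an answer like this, here is a minimal sketch of one way to total spending by category across accounts. It isn't how Claude does it internally: the transactions, category names, and the spending_by_category helper are all hypothetical, and it assumes each transaction already has a category.

```python
from collections import defaultdict
from decimal import Decimal

# Hypothetical data: (account, category, amount leaving the account).
transactions = [
    ("checking", "Rent and utilities", Decimal("1800.00")),
    ("checking", "Rent and utilities", Decimal("140.25")),
    ("card", "Food and drink", Decimal("86.40")),
    ("card", "Food and drink", Decimal("52.10")),
    ("checking", "Card payment", Decimal("500.00")),
]

# Assumption: payments between your own connected accounts aren't spending.
TRANSFERS = {"Card payment"}


def spending_by_category(rows):
    """Hypothetical helper: return (category, total) pairs, largest first."""
    totals = defaultdict(Decimal)
    for _account, category, amount in rows:
        if category not in TRANSFERS:
            totals[category] += amount
    return sorted(totals.items(), key=lambda item: item[1], reverse=True)


breakdown = spending_by_category(transactions)
total_spent = sum(amount for _category, amount in breakdown)

for category, amount in breakdown:
    print(f"{category}: ${amount:,.2f}")
print(f"Total: ${total_spent:,.2f}")  # Total: $2,078.75
```

The sketch skips the card payment because the purchases on that card are already counted, so including it would count the same money twice.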

From there, you can dig deeper: "Is that more than usual?" "Anything else I'm missing?" "So what's left before payday?" Claude compares this month with previous ones and points to a membership renewal. Then it lists four payments that will come out of your checking account before payday and tells you what you'll have left: $1,393.22.
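A "what's left before payday" figure can be sketched as today's checking balance minus the payments due before payday. The balance, dates, bills, and left_before_payday helper here are hypothetical and aren't the numbers behind the $1,393.22 example. The sketch also assumes no other deposits or purchases happen in between.

```python
from datetime import date
from decimal import Decimal

# Hypothetical inputs, chosen only for illustration.
today = date(2026, 11, 21)
payday = date(2026, 12, 1)  # 10 days away
checking_balance = Decimal("2500.00")
scheduled = [
    ("Electric bill", date(2026, 11, 23), Decimal("120.00")),
    ("Phone plan", date(2026, 11, 25), Decimal("65.50")),
    ("Car payment", date(2026, 11, 28), Decimal("300.00")),
    ("Streaming", date(2026, 11, 30), Decimal("14.99")),
    ("Rent", date(2026, 12, 2), Decimal("1800.00")),  # after payday
]


def left_before_payday(balance, payments, start, payday):
    """Hypothetical helper: return (payments due before payday, balance left).

    Assumption: a payment due on payday itself is covered by the paycheck.
    """
    due = [p for p in payments if start <= p[1] < payday]
    return due, balance - sum((p[2] for p in due), Decimal("0"))


due, remaining = left_before_payday(checking_balance, scheduled, today, payday)
print(f"{len(due)} payments due, ${remaining:,.2f} left")
# 4 payments due, $1,999.51 left
```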

If you ask whether anything looks off, Claude reads across every account you've connected and can point to what's easy to miss, like charges that hit twice, unexpected fees, or a bill that’s crept up all year. You can also ask bigger questions, like "Am I spending more than I make?" or "What's an APR, and what has mine cost me this year?" Claude explains the term, then adds up the interest you've been charged.
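Two of these checks can be sketched with simple rules: flag repeat charges that post close together, and add up this year's interest charges. This is an illustration, not Claude's method. The Charge record, both helpers, the two-day window, the "Interest" label, and the sample charges are all assumptions.

```python
from dataclasses import dataclass
from datetime import date
from decimal import Decimal


@dataclass(frozen=True)
class Charge:
    """Hypothetical record for one posted charge."""
    posted: date
    merchant: str
    category: str
    amount: Decimal


def possible_duplicates(charges, window_days=2):
    """Pair charges with the same merchant and amount posted close together.

    Assumption: two days is a reasonable window for a double charge.
    """
    last_seen = {}
    flagged = []
    for charge in sorted(charges, key=lambda c: c.posted):
        key = (charge.merchant, charge.amount)
        previous = last_seen.get(key)
        if previous is not None and (charge.posted - previous.posted).days <= window_days:
            flagged.append((previous, charge))
        last_seen[key] = charge
    return flagged


def interest_charged(charges, year):
    """Sum charges labeled "Interest" (an assumed category) in the given year."""
    return sum(
        (c.amount for c in charges if c.category == "Interest" and c.posted.year == year),
        Decimal("0"),
    )


# Hypothetical sample data.
charges = [
    Charge(date(2025, 12, 15), "Card issuer", "Interest", Decimal("20.00")),
    Charge(date(2026, 9, 15), "Card issuer", "Interest", Decimal("18.25")),
    Charge(date(2026, 10, 15), "Card issuer", "Interest", Decimal("21.10")),
    Charge(date(2026, 10, 3), "Bike shop", "Shopping", Decimal("75.00")),
    Charge(date(2026, 10, 4), "Bike shop", "Shopping", Decimal("75.00")),
]

duplicates = possible_duplicates(charges)
interest = interest_charged(charges, 2026)
print(len(duplicates), interest)  # 1 39.35
```

A rule like this finds only possible duplicates: two identical coffees on consecutive days would match as well, so each flagged pair is worth checking against your statement.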

Ask for a weekly spending chart, a calendar of what's due, or a dashboard of the numbers you choose, and Claude builds one you can keep adjusting.

Security and privacy

Claude's access is read-only. Personal Finance helps you understand your money, but it isn't designed to give investment advice. Claude can make mistakes in its answers, so ask which transactions are behind a number, and check important figures with your bank.

Your accounts are connected only after you sign in to your bank yourself through Plaid, a service that connects apps to banks. That's where you agree to its terms and approve Claude's read-only access, so Claude doesn't ask for or see your bank password.

For the accounts you choose to connect (and only those), Claude sees the bank's name; each account's name, type, and last four digits; balances and credit limits; and up to two years of transactions. Conversations you have with Claude in the Personal Finance hub aren't used to train our models. For anything you share with Claude outside the hub, your privacy settings apply. You can unlink an account anytime, and Claude can then no longer see its data. You'll find more details in our Privacy Center.
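To picture that scope, here is a rough sketch of the visible account data as a record. The class names, field names, and sample values are hypothetical rather than Claude's or Plaid's actual format, and two years is approximated as 730 days.

```python
from dataclasses import dataclass
from datetime import date, timedelta
from decimal import Decimal
from typing import Optional


@dataclass(frozen=True)
class Transaction:
    """Hypothetical transaction record."""
    posted: date
    description: str
    amount: Decimal


@dataclass(frozen=True)  # frozen: fields can be read but not reassigned
class ConnectedAccount:
    """Hypothetical view of one linked account. Note: no password field."""
    bank_name: str
    account_name: str
    account_type: str
    last_four: str
    balance: Decimal
    credit_limit: Optional[Decimal]  # assumed None when there is no credit line
    transactions: tuple


def within_two_years(history, today):
    """Keep transactions from the last 730 days (assumed two-year window)."""
    cutoff = today - timedelta(days=730)
    return tuple(t for t in history if t.posted >= cutoff)


# Hypothetical sample data.
history = [
    Transaction(date(2024, 1, 10), "Older purchase", Decimal("40.00")),
    Transaction(date(2026, 10, 30), "Groceries", Decimal("62.80")),
]
account = ConnectedAccount(
    bank_name="Example Bank",
    account_name="Everyday Checking",
    account_type="checking",
    last_four="1234",
    balance=Decimal("2500.00"),
    credit_limit=None,
    transactions=within_two_years(history, date(2026, 11, 5)),
)
print([t.description for t in account.transactions])  # ['Groceries']
```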

Getting started

When you see Personal Finance in Claude's sidebar, open it, connect one account, and ask a single question, like "Can I afford a trip this spring?" or "How much could I save each month?" You'll find the setup steps, and how your data is used and kept, in the Help Center.

What’s next

Personal Finance is a first step. For life’s bigger money decisions, we think people are best served by Claude working alongside the licensed professionals and regulated firms they trust. We’re exploring how to make that possible in Claude, and we’d like to hear from banks, wealth managers, and financial services companies who want to help shape it.
