Introducing the reseller program for the Claude Partner Network
Businesses have long relied on trusted local partners to help them adopt new technologies. As more businesses move AI into production, they need partners who bring deep technical expertise, with strong support behind them.
Today, we’re announcing a reseller program for the Claude Partner Network. We’re launching in Japan and Korea with nine initial partners: Classmethod, KDDI iret, NEC Corporation, Nomura Research Institute, and Serverworks in Japan; and Samsung SDS, LG CNS, Megazone Cloud, and SK AX in Korea.
Resellers sell Claude to their customers and hold the commercial relationship, while services partners help customers deploy and build with Claude. Many partners do both. With a dedicated reseller program, Anthropic will help businesses buy Claude in their local languages and currencies, through existing contracts with the authorized partners they already work with.
In Japan alone, the number of enterprises using Claude has increased tenfold since October 2025, and partners in Japan and Korea have delivered some of the most sophisticated Claude deployments. For example, one of our launch partners rebuilt a 20-year-old project management system for a construction company in seven months.
“Companies in Japan have long grown alongside local partners they trust,” said Hidetoshi Tojo, Executive Officer, Head of Japan, Anthropic. “With this reseller program, our partners can bring Claude to customers in their own language and currency, through the contracts they already have. We look forward to working with them to help more organizations in Japan put Claude to work safely.”
“Companies in Korea are moving quickly from testing AI to putting it to work across their businesses,” said KiYoung Choi, Representative Director of Korea, Anthropic. “Our reseller partners know their industries and customers well, and this program gives them the training and support to help more organizations in Korea adopt Claude with confidence.”
What this means for partners and businesses
The new reseller program will help local partners scale faster through dedicated support and training from the Claude Partner Network. Businesses can find and work with partners who are trained, certified, and supported by Anthropic.
- Certification: A partner’s employees can build real expertise with Claude and earn certification through Anthropic Partner Academy. Certification gives customers confidence in a partner’s ability to make Claude work for them.
- Structured support: Partners provide technical support to their customers, backed by Anthropic.
- Simple invoicing: Partners sell Claude directly to their customers through one contract and one invoice, in their local currency.
- Unified architecture: Partners can resell Claude on Amazon Bedrock. They can build with the architecture that works best for them, and their customers can draw on their committed cloud spend.
Expanding the Claude Partner Network offers more choice for businesses and partners. Businesses can still buy Claude directly from Anthropic, or through Amazon Bedrock, Google Cloud, and Microsoft Foundry. For partners, reselling adds another way to serve their customers.

“With over 500 Claude-certified employees, we use Claude every day in our own work. We look forward to helping more Japanese enterprises adopt Claude safely and achieve real results.”
“We will empower customers to scale Claude in-house through AI-driven development and AI agents by combining our multi-cloud AI expertise with proven insights from our own internal adoption of Claude.”
“Together with Anthropic, NEC is helping Japanese enterprises and public sector customers move AI into production with Claude. We combine our systems integration and security expertise with lessons from using Claude company-wide as part of Client Zero, our practice of being our own first customer.”
“Valuing Claude’s safety and performance since 2023, NRI has halved document review time, boosted development productivity with company-wide Claude Code adoption, and supported many clients. We will accelerate clients’ business expansion through this program.”
“We have helped customers modernize their IT infrastructure since the early days of the cloud, and we believe AI is bringing an even greater turning point. As an authorized reseller in the Claude Partner Network, we now take customers from procurement to secure deployment and everyday use.”
“Joining Anthropic’s Claude Partner Network Reseller Program reflects the hands-on experience we have gained deploying Claude and our deep expertise with cloud technologies. We are committed to helping enterprises adopt and get the most out of Claude, tailored to each customer’s environment and needs.”
“Becoming a reseller in the Claude Partner Network marks a new phase in our work with Anthropic. By combining Claude with Samsung SDS’s industry expertise, we will help grow AI adoption in Korea.”
“Joining the Claude Partner Network reseller program strengthens how LG CNS supports our customers in their AI transformation. We will continue to bring Claude to customers across industries and businesses, with a focus on agentic AI and agentic coding.”
“Real value from AI comes from matching the right AI to the right business needs. Together with Anthropic, we help customers use Claude effectively and provide end-to-end support for their AI environments.”
What’s next
In the coming months, we’ll add more partners and countries to the reseller program.
We built the Claude Partner Network to help any partner build a Claude practice and to help customers find qualified partners who can bring Claude into their businesses.
Anthropic has committed $100 million to partner training, dedicated technical support, and shared marketing.