Introducing routines in Claude Code

Define repeatable routines that work your backlog, review your PRs, and respond to events in the cloud.

  • Product: Claude Code
  • Date: April 14, 2026
  • Reading time: 5 min

Today, we're introducing routines in Claude Code in research preview. A routine is a Claude Code automation you configure once (a prompt, a repo, and connectors) and then run on a schedule, from an API call, or in response to an event. Routines run on Claude Code’s web infrastructure, so nothing depends on your laptop being open.

Developers already use Claude Code to automate the software development cycle, but until now they've had to manage cron jobs, infrastructure, and additional tooling like MCP servers themselves. Routines ship with access to your repos and your connectors, so you can package up an automation and set it to run on a schedule or a trigger.

How it works

Scheduled routines

Give Claude Code a prompt and a cadence (hourly, nightly, or weekly) and it runs on that schedule:

Every night at 2am: pull the top bug from Linear, attempt a fix, and open a draft PR.

If you're using /schedule in the CLI, those tasks are now scheduled routines.
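
To make the "every night at 2am" cadence concrete: it corresponds to the cron expression 0 2 * * *, the kind of job you would otherwise maintain yourself. Here is a minimal sketch of when such a schedule fires next, assuming naive wall-clock times with no time zone or daylight saving handling. The helper next_nightly_run is hypothetical and is not part of Claude Code.

```python
from datetime import datetime, timedelta


def next_nightly_run(now: datetime, hour: int = 2) -> datetime:
    """Hypothetical helper: return the next `hour`:00 strictly after `now`."""
    # Assumption: naive datetimes, so time zones and DST are ignored.
    candidate = now.replace(hour=hour, minute=0, second=0, microsecond=0)
    if candidate <= now:
        # Today's slot has already passed, so roll over to tomorrow.
        candidate += timedelta(days=1)
    return candidate


print(next_nightly_run(datetime(2026, 4, 14, 9, 30)))  # 2026-04-15 02:00:00
print(next_nightly_run(datetime(2026, 4, 14, 1, 0)))   # 2026-04-14 02:00:00
```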

API routines

You can also trigger routines with API calls. Every routine gets its own endpoint and auth token: POST a message, get back a session URL. Wire Claude Code into your alerting, your deploy hooks, your internal tools, or anywhere else you can make an HTTP request. A routine wired to your alerts might use a prompt like this:

Read the alert payload, find the owning service, and post a triage summary to #oncall with a proposed first step.
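
The calling side is a single authenticated POST. Below is a minimal sketch, using a bearer token, the anthropic-version header, a JSON body with a "text" field, and a JSON response with a "claude_code_session_url" field. The ROUTINE_URL and ROUTINE_TOKEN variables and both helper functions are this example's own names.

```python
import json
import os
import urllib.request


def build_trigger_request(url: str, token: str, message: str) -> urllib.request.Request:
    """Hypothetical helper: wrap a message in an authenticated JSON POST."""
    # The body field is named "text" and auth is a bearer token.
    body = json.dumps({"text": message}).encode("utf-8")
    headers = {
        "Authorization": f"Bearer {token}",
        "anthropic-version": "2026-10-21",
        "Content-Type": "application/json",
    }
    return urllib.request.Request(url, data=body, headers=headers, method="POST")


def trigger_routine(url: str, token: str, message: str) -> str:
    """Hypothetical helper: send the request and return the session URL."""
    request = build_trigger_request(url, token, message)
    with urllib.request.urlopen(request, timeout=30) as response:
        # The response field is named "claude_code_session_url".
        return json.load(response)["claude_code_session_url"]


# Example variable names; nothing is sent unless both are set.
if os.environ.get("ROUTINE_URL") and os.environ.get("ROUTINE_TOKEN"):
    alert = json.dumps({"service": "checkout", "error": "5xx rate above threshold"})
    print(trigger_routine(os.environ["ROUTINE_URL"], os.environ["ROUTINE_TOKEN"], alert))
```

Reading the token from the environment keeps it out of your repo, and logging the returned URL next to the alert lets whoever is on call jump straight to the session.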

If you're building cloud-hosted agents on the Claude Platform rather than automating Claude Code, scheduled deployments in Claude Managed Agents give your own agents the same run-on-a-schedule behavior.

Webhook routines, starting with GitHub

Subscribe a routine to GitHub repository events and it kicks off automatically. Claude creates a new session for every PR matching your filters and runs your routine's prompt, for example:

Please flag PRs that touch the /auth-provider module. Any changes to this module need to be summarized and posted to #auth-changes.

Each PR gets one session, and Claude keeps feeding updates from that PR into it, so it can address follow-ups like comments and CI failures.
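
One way to picture the session-per-PR behavior is a map keyed by repo and PR number: the first matching event creates a session, and later events for that PR land in the same one. This is a toy model of the idea, not how Claude Code implements it. The event shape, the PrSessions class, the path filter, and the sample repo name are all hypothetical.

```python
from typing import Callable


class PrSessions:
    """Hypothetical model: one session (here, a list of updates) per PR."""

    def __init__(self, matches: Callable[[dict], bool]) -> None:
        self.matches = matches
        self.sessions: dict = {}

    def deliver(self, event: dict) -> bool:
        """Route an event to its PR's session; return False if it is ignored."""
        key = (event["repo"], event["pr"])
        if key not in self.sessions:
            # Assumption: the filter only decides whether a session is created.
            if not self.matches(event):
                return False
            self.sessions[key] = []
        self.sessions[key].append(event["text"])
        return True


def touches_auth(event: dict) -> bool:
    """Hypothetical filter: True if any changed path is under auth-provider/."""
    return any(p.startswith("auth-provider/") for p in event.get("paths", []))


router = PrSessions(touches_auth)
router.deliver({"repo": "acme/api", "pr": 7, "text": "opened", "paths": ["auth-provider/jwt.py"]})
router.deliver({"repo": "acme/api", "pr": 8, "text": "opened", "paths": ["README.md"]})
router.deliver({"repo": "acme/api", "pr": 7, "text": "review comment"})
router.deliver({"repo": "acme/api", "pr": 7, "text": "CI failed"})

print(len(router.sessions))              # 1
print(router.sessions[("acme/api", 7)])  # ['opened', 'review comment', 'CI failed']
```

Because follow-ups reuse the existing session, the CI failure arrives alongside the earlier context instead of starting from scratch.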

We plan to add more event sources for webhook routines in the future.

What teams are building

A few common patterns have emerged among early users:

Scheduled routines

  • Backlog management: triage new issues nightly, label, assign, and post a summary to Slack
  • Docs drift: scan merged PRs weekly, flag docs that reference changed APIs, and open update PRs
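
In a routine you would describe the docs drift check in the prompt, but its core step is easy to sketch: match the names of changed APIs against each doc. This is a rough stand-in using whole-word text matching, assuming the changed names were already collected from the week's merged PRs. The function, file paths, and API names are hypothetical.

```python
import re


def stale_docs(docs: dict, changed_apis: set) -> dict:
    """Hypothetical helper: map each doc path to the changed APIs it mentions."""
    flagged = {}
    for path, text in docs.items():
        # \b matches whole identifiers, so create_token skips create_token_v2.
        hits = sorted(
            name for name in changed_apis
            if re.search(rf"\b{re.escape(name)}\b", text)
        )
        if hits:
            flagged[path] = hits
    return flagged


# Hypothetical sample docs.
docs = {
    "docs/auth.md": "Call create_token() first.",
    "docs/intro.md": "Call create_token_v2() instead.",
}
print(stale_docs(docs, {"create_token"}))  # {'docs/auth.md': ['create_token']}
```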

API routines

  • Deploy verification: your CD pipeline posts after each deploy, then Claude runs smoke checks against the new build, scans error logs for regressions, and posts a go/no-go to the release channel
  • Alert triage: point Datadog at the routine's endpoint, and Claude pulls the trace, correlates it with recent deployments, and has a draft fix waiting before on-call opens the page
  • Feedback resolution: a docs feedback widget or internal dashboard posts the report, then Claude opens a session against the repo with the issue in context and drafts the change
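
For deploy verification, it helps to decide what "go" means before you write the prompt. Here is one possible rule as a minimal sketch, assuming a regression is any error signature seen after the deploy but not before it. The rule, the function name, and the sample data are hypothetical; your team's criteria may differ.

```python
def go_no_go(smoke: dict, errors_before: set, errors_after: set) -> str:
    """Hypothetical rule: GO only if every check passes and no new errors appear."""
    reasons = []
    if not smoke:
        # No evidence is not a pass.
        reasons.append("no smoke checks ran")
    failed = sorted(name for name, passed in smoke.items() if not passed)
    if failed:
        reasons.append("failed checks: " + ", ".join(failed))
    # Assumption: errors that predate the deploy do not count as regressions.
    new_errors = sorted(errors_after - errors_before)
    if new_errors:
        reasons.append("new errors: " + ", ".join(new_errors))
    return "NO-GO: " + "; ".join(reasons) if reasons else "GO"


print(go_no_go({"login": True}, {"Timeout"}, {"Timeout"}))              # GO
print(go_no_go({"login": True}, {"Timeout"}, {"Timeout", "KeyError"}))  # NO-GO: new errors: KeyError
```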

GitHub routines

  • Library port: every PR merged to a Python SDK triggers a routine that ports the change to the parallel Go SDK and opens a matching PR
  • Bespoke code review: when a PR opens, run your team's own security and performance checklist and leave inline comments before a human reviewer looks
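
These two patterns react to different moments in a PR's life. In GitHub's pull_request webhook payload, a new PR arrives with the action "opened", while a merge arrives as "closed" with pull_request.merged set to true. The sketch below illustrates that distinction only; it is not the routine filter syntax, and the function and routine names are hypothetical.

```python
from typing import Optional


def pick_routine(event_name: str, payload: dict) -> Optional[str]:
    """Hypothetical helper: name the routine a GitHub event should start, if any."""
    if event_name != "pull_request":
        return None
    action = payload.get("action")
    if action == "opened":
        return "code-review"  # hypothetical routine name
    # A PR closed without merging also sends "closed", so check the merged flag.
    if action == "closed" and payload["pull_request"]["merged"]:
        return "library-port"  # hypothetical routine name
    return None


print(pick_routine("pull_request", {"action": "closed", "pull_request": {"merged": True}}))   # library-port
print(pick_routine("pull_request", {"action": "closed", "pull_request": {"merged": False}}))  # None
```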

Getting started

Routines are available today for Claude Code users on Pro, Max, Ultra, Team, and Enterprise plans with Claude Code on the web enabled. Head to claude.ai/code to create your first routine, or type /schedule in the CLI.

Routines draw down subscription usage limits in the same way as interactive sessions. They also have daily limits: Pro users can run up to 5 routines per day, Max users up to 15, and Team and Enterprise users up to 25. You can go beyond these limits with extra usage. See the docs for more information.
