Introducing the Claude apps gateway for Amazon Bedrock and Google Cloud

  • Product: Claude Code
  • Date: June 29, 2026
  • Reading time: 4 min

Today, we're introducing the Claude apps gateway for Amazon Bedrock and Google Cloud. Until now, running Claude Code on these platforms has meant provisioning a cloud credential per developer, manually pushing settings to every laptop, and standing up separate tooling to see per-developer spend. The gateway is a self-hosted control plane that gives you corporate single sign-on (SSO), centrally enforced policy, role-based access, and per-user cost attribution for Claude Code.

Deploying the gateway

The gateway runs as a single stateless container on Linux, backed by a PostgreSQL database. It holds your upstream credential, authenticates developers against your identity provider (IdP), distributes and enforces managed settings, and reports per-user usage to a collector you operate. Onboarding a developer means adding them to your IdP. Offboarding means removing them.
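
To see why removing someone from the IdP can be enough, here is a minimal sketch, assuming sessions are short-lived and every new session requires a fresh IdP check. Directory, Session, sign_in, is_valid, the user name, and the one-hour lifetime are all hypothetical and are not part of the gateway's actual interface.

```python
from dataclasses import dataclass

# Assumption: an illustrative lifetime, not a documented gateway default.
SESSION_TTL_SECONDS = 3600


@dataclass(frozen=True)
class Session:
    """Hypothetical short-lived session issued after a successful sign-in."""
    user: str
    expires_at: float


class Directory:
    """Hypothetical in-memory stand-in for the IdP's list of active users."""

    def __init__(self, users: set[str]) -> None:
        self._users = set(users)

    def remove(self, user: str) -> None:
        self._users.discard(user)

    def is_active(self, user: str) -> bool:
        return user in self._users


def sign_in(idp: Directory, user: str, now: float) -> Session:
    """Issue a session only if the IdP still lists the user."""
    if not idp.is_active(user):
        raise PermissionError(f"{user} is not active in the IdP")
    return Session(user=user, expires_at=now + SESSION_TTL_SECONDS)


def is_valid(session: Session, now: float) -> bool:
    """A session is usable until its expiry time."""
    return now < session.expires_at


idp = Directory({"ana"})
session = sign_in(idp, "ana", now=0.0)
idp.remove("ana")  # Offboarding: the only change happens in the IdP.
```

In this sketch, an offboarded developer cannot obtain a new session, and any session they already hold stops working once it expires, so the session lifetime bounds how long access can linger.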

Anthropic builds and ships the gateway inside the same claude binary your developers already install, and you run it on your own infrastructure. Because the gateway and the client are built together, the /login flow is gateway-aware, the client applies managed settings automatically at sign-in, and policy is enforced consistently on every request.

How the gateway works

The gateway handles:

  • Identity. It acts as an OpenID Connect (OIDC) relying party against Google Workspace, Microsoft Entra ID, Okta, or any standards-compliant OIDC provider, and issues a short-lived session. No long-lived secrets sit on developer machines.
  • Policy. You define managed settings once on the server. Clients receive the policy at sign-in, and the gateway enforces it on every request. You can adjust allowed models and default settings centrally.
  • Telemetry. The client emits a usage metric for every request, and the gateway relays it over the OpenTelemetry Protocol (OTLP) to a collector you configure, in your network and on your retention schedule.
  • Routing. The gateway holds your upstream credential and routes inference to the Claude API, Amazon Bedrock, or Google Cloud, with optional failover between providers.
  • Spend caps. You can set daily, weekly, and monthly spend limits and apply them per organization, group, or user.
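
One way to picture how policy, spend caps, and routing might combine on a single request is the minimal sketch below. It assumes the user is already authenticated, leaves out telemetry, period resets, and organization and group limits, and keeps counters in memory. Every class, function, model name, and amount is hypothetical, as is the order of the checks; this is not the gateway's implementation.

```python
from dataclasses import dataclass, field
from typing import Callable

PERIODS = ("daily", "weekly", "monthly")

# Hypothetical upstream shape: (model, prompt) -> (reply, cost in cents).
Upstream = Callable[[str, str], tuple[str, int]]


class UpstreamError(Exception):
    """Raised when a provider cannot serve the request."""


@dataclass(frozen=True)
class User:
    name: str


@dataclass
class Gateway:
    """Hypothetical model of the per-request checks."""
    allowed_models: set[str]
    caps: dict[tuple[str, str], int]  # (user, period) -> limit in cents
    upstreams: list[Upstream]  # Tried in order, which provides failover.
    spent: dict[tuple[str, str], int] = field(default_factory=dict)

    def handle(self, user: User, model: str, prompt: str) -> str:
        # Policy: reject models that are not on the central allow list.
        if model not in self.allowed_models:
            raise PermissionError(f"model not allowed: {model}")

        # Spend caps: any exhausted period blocks the request.
        keys = [(user.name, period) for period in PERIODS]
        for key in keys:
            if key in self.caps and self.spent.get(key, 0) >= self.caps[key]:
                raise PermissionError(f"spend cap reached: {key}")

        # Routing: use the first provider that answers.
        for upstream in self.upstreams:
            try:
                reply, cost = upstream(model, prompt)
                break
            except UpstreamError:
                continue
        else:
            raise UpstreamError("all providers failed")

        # Attribution: charge the cost to the user.
        for key in keys:
            self.spent[key] = self.spent.get(key, 0) + cost
        return reply


def primary(model: str, prompt: str) -> tuple[str, int]:
    raise UpstreamError("unavailable")  # Simulated outage.


def secondary(model: str, prompt: str) -> tuple[str, int]:
    return "ok", 60  # Fixed reply and cost, for illustration.


gateway = Gateway(
    allowed_models={"model-a"},
    caps={("ana", "daily"): 100},
    upstreams=[primary, secondary],
)
ana = User(name="ana")
first_reply = gateway.handle(ana, "model-a", "hello")
```

Because this sketch only learns a request's cost after the provider responds, the last request admitted can push spend past the cap; the next one is then refused.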

The gateway does not send inference traffic or usage data to Anthropic unless you configure it to use the Claude API. We're also publishing the protocol the gateway uses, so other gateway developers can implement the same features.

Getting started

The gateway is available now. To get started:

  • Deploy the gateway: Download the Claude Code CLI binary, point gateway.yaml at your OIDC issuer and upstream credential, and register one OIDC app in your IdP.
  • Roll it out: Configure the forceLoginMethod and forceLoginGatewayUrl parameters in managed-settings.json on client machines. Clients connect to your gateway on first launch.
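
For the rollout step, a small script could generate the contents of managed-settings.json for distribution. This is a minimal sketch: the two parameter names come from the steps above and "gateway" is the forceLoginMethod value for gateway sign-in, while the URL is a placeholder and the helper function and the HTTPS check are this sketch's own.

```python
import json
from urllib.parse import urlparse


def render_managed_settings(login_method: str, gateway_url: str) -> str:
    """Hypothetical helper: return the JSON text for managed-settings.json."""
    parsed = urlparse(gateway_url)
    # This sketch accepts only absolute HTTPS URLs.
    if parsed.scheme != "https" or not parsed.netloc:
        raise ValueError(f"expected an absolute https URL, got {gateway_url!r}")
    settings = {
        "forceLoginMethod": login_method,
        "forceLoginGatewayUrl": gateway_url,
    }
    return json.dumps(settings, indent=2)


# The URL is a placeholder.
rendered = render_managed_settings("gateway", "https://gateway.example.com")
print(rendered)
```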

See the documentation to learn more.
