Bringing QuickBooks Financial Platform into Claude

Intuit’s QuickBooks and Accountant Suite plugins let businesses and accountants manage their books in Claude and review changes before they're saved.

  • Product: Claude
  • Date: December 8, 2026
  • Reading time: 4 min

Today we're launching the QuickBooks in Claude and Intuit Accountant Suite plugins, built in partnership with Intuit for small business owners and the accountants who serve them. With the QuickBooks plugin, business owners can ask Claude to categorize transactions, reconcile accounts, manage bills, and draft reminders for overdue invoices, then review and approve changes before they're saved. The Intuit Accountant Suite plugin (beta) lets accountants manage all of their clients' books in one place and apply their firm's own standards of practice.

The existing QuickBooks connector covers reports, invoicing, and payroll lookups. The new plugin adds read and write access to your general ledger, the master record of your business transactions. This is the first time Intuit has let its customers work directly in their general ledger through an AI partner. Actions you take with the QuickBooks in Claude plugin are recorded in QuickBooks, so everything stays in one place.

What you can do with QuickBooks in Claude

Set up your account. If you're new to QuickBooks, the plugin can walk you through creating an account in minutes. Then it helps you connect your bank accounts and cards, and bring in sales from systems like Shopify, PayPal, Stripe, and Square. Among customers new to QuickBooks who start in Claude, 62% connect a bank account in their first week.

Catch up on your books. If you've fallen a few months behind, you can ask Claude to use the QuickBooks in Claude plugin to categorize the backlog in your bank feed, match transactions to invoices and bills, and reconcile your accounts against your bank statements.
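
To show what matching involves, here is a minimal sketch that pairs bank lines with invoices and bills. It assumes a simple greedy rule: same amount, nearest date, within three days. The Txn record, the match function, the date window, and the sample data are all hypothetical, and the plugin's own matching logic may work differently.

```python
from dataclasses import dataclass
from datetime import date


@dataclass(frozen=True)
class Txn:
    """Hypothetical record, not a QuickBooks type. Money out is negative."""
    ref: str
    day: date
    cents: int


def match(bank, books, window_days=3):
    """Greedily pair each bank line with an equal-amount book entry.

    The 3-day window is an assumption made for this illustration.
    """
    open_books = list(books)
    pairs, open_bank = [], []
    for line in bank:
        candidates = [
            entry for entry in open_books
            if entry.cents == line.cents
            and abs((entry.day - line.day).days) <= window_days
        ]
        if candidates:
            # Prefer the entry dated closest to the bank line.
            best = min(candidates, key=lambda e: abs((e.day - line.day).days))
            open_books.remove(best)  # each entry can be matched only once
            pairs.append((line.ref, best.ref))
        else:
            open_bank.append(line.ref)
    return pairs, open_bank, [entry.ref for entry in open_books]


# Made-up sample data.
bank = [
    Txn("bank-1", date(2026, 11, 3), 50_000),
    Txn("bank-2", date(2026, 11, 10), -12_000),
    Txn("bank-3", date(2026, 11, 28), -1_500),
]
books = [
    Txn("invoice-1", date(2026, 11, 1), 50_000),
    Txn("bill-1", date(2026, 11, 10), -12_000),
    Txn("bill-2", date(2026, 11, 30), -8_000),
]
pairs, open_bank, open_books = match(bank, books)
print(pairs)       # [('bank-1', 'invoice-1'), ('bank-2', 'bill-1')]
print(open_bank)   # ['bank-3']
print(open_books)  # ['bill-2']
```

The leftovers on each side are what need a closer look: a bank line that isn't in the books yet, and a bill that hasn't cleared the bank.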

Teach it how your business works. If a vendor always goes in the same category, tell Claude to remember that as a rule. You approve each rule before it's used.
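
As a rough illustration of approve-before-use, the sketch below keeps proposed rules apart from approved ones and only categorizes with the approved set. RuleBook, its methods, the case-insensitive vendor lookup, and the vendor name are hypothetical, not part of the plugin.

```python
class RuleBook:
    """Hypothetical store of vendor-to-category rules."""

    def __init__(self):
        self._pending = {}   # proposed, waiting for your approval
        self._approved = {}  # the only rules used to categorize

    def propose(self, vendor, category):
        # Assumption: vendor names are compared case-insensitively.
        self._pending[vendor.casefold()] = category

    def approve(self, vendor):
        key = vendor.casefold()
        self._approved[key] = self._pending.pop(key)

    def categorize(self, vendor):
        """Return the approved category, or None if no approved rule exists."""
        return self._approved.get(vendor.casefold())


rules = RuleBook()
rules.propose("Acme Paper", "Office supplies")  # made-up vendor
before = rules.categorize("ACME PAPER")
rules.approve("Acme Paper")
after = rules.categorize("ACME PAPER")
print(before, after)  # None Office supplies
```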

Get paid. Ask which customers are late on an invoice, and Claude can draft a reminder email. You can also check whether you have enough cash to cover payroll and bills.
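
Both questions come down to comparing dates and amounts. This minimal sketch assumes an invoice is late once its due date has passed with a balance still owed, and it counts only cash on hand, not expected payments. The function names and figures are hypothetical.

```python
from datetime import date


def overdue(invoices, today):
    """Hypothetical helper: customers with a balance past its due date."""
    return [name for name, due, cents in invoices if cents > 0 and due < today]


def cash_left(cash_cents, obligations, through):
    """Hypothetical helper: cash remaining after everything due by `through`.

    Assumption: expected customer payments are ignored.
    """
    return cash_cents - sum(cents for due, cents in obligations if due <= through)


# Made-up figures, in cents.
invoices = [
    ("Customer A", date(2026, 11, 15), 200_000),
    ("Customer B", date(2026, 12, 20), 75_000),   # not due yet
    ("Customer C", date(2026, 11, 1), 0),         # already paid
]
obligations = [
    (date(2026, 12, 15), 600_000),  # payroll
    (date(2026, 12, 28), 150_000),  # bill
    (date(2027, 1, 5), 90_000),     # bill due next month, excluded
]
late = overdue(invoices, date(2026, 12, 8))
left = cash_left(900_000, obligations, date(2026, 12, 31))
print(late)  # ['Customer A']
print(left)  # 150000
```

A result of zero or more means the month's payroll and bills are covered; a negative result is the size of the shortfall.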

See how your business is doing. Ask for your profit and loss or cash flow, then dig into anything that looks off. "Why did my expenses go up this month?" is a good place to start.
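
One plausible first step toward answering that question is to compare expense totals by category across two months and rank the changes. This is a sketch under that assumption; the expense_changes helper, the categories, and the amounts are hypothetical.

```python
def expense_changes(previous, current):
    """Hypothetical helper: nonzero changes per category, largest rise first."""
    categories = previous.keys() | current.keys()
    deltas = {c: current.get(c, 0) - previous.get(c, 0) for c in categories}
    changed = [(c, d) for c, d in deltas.items() if d != 0]
    # Sort by descending change, then by name so ties are stable.
    return sorted(changed, key=lambda item: (-item[1], item[0]))


# Made-up monthly totals, in whole dollars.
october = {"Rent": 2000, "Software": 300, "Travel": 400}
november = {"Rent": 2000, "Software": 450, "Travel": 100, "Repairs": 900}
changes = expense_changes(october, november)
print(changes)  # [('Repairs', 900), ('Software', 150), ('Travel', -300)]
```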

Manage your clients' books. With the Intuit Accountant Suite plugin, accountants can manage all of their clients in one place, using their firm's own standards. Claude can help with routine work like categorizing transactions and reconciling statements, and accountants approve changes before they're saved. The plugin is available today in beta in the U.S.

You stay in control of your books and your data

Claude does the work, and you review and approve changes before they're saved. A traceable ID links each change to the conversation behind it, so you can see what Claude proposed and what you approved. Your books stay in QuickBooks. You choose what to share with Claude and can disconnect the plugin at any time.
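
The review flow can be pictured as a queue of proposals that reach the books only after approval, each carrying an ID back to its conversation. The sketch below is one way to model that idea. ReviewQueue, its fields, and the ID format are assumptions, not the plugin's actual design.

```python
from dataclasses import dataclass
from itertools import count


@dataclass
class Proposal:
    """Hypothetical proposed change and the conversation it came from."""
    trace_id: str
    conversation_id: str
    change: str
    approved: bool = False


class ReviewQueue:
    """Hypothetical queue: nothing is saved until it is approved."""

    def __init__(self):
        self._ids = count(1)
        self.proposals = {}  # everything proposed, keyed by trace ID
        self.saved = []      # stand-in for the books: (trace ID, change)

    def propose(self, conversation_id, change):
        trace_id = f"chg-{next(self._ids)}"  # assumed ID format
        self.proposals[trace_id] = Proposal(trace_id, conversation_id, change)
        return trace_id

    def approve(self, trace_id):
        proposal = self.proposals[trace_id]
        if not proposal.approved:  # approving twice saves only once
            proposal.approved = True
            self.saved.append((trace_id, proposal.change))


queue = ReviewQueue()
first = queue.propose("conv-7", "Categorize a deposit as Sales")
second = queue.propose("conv-7", "Categorize a payment as Travel")
queue.approve(first)
print(queue.saved)  # [('chg-1', 'Categorize a deposit as Sales')]
print(queue.proposals[first].conversation_id)  # conv-7
```

The traceable ID that links each change to the conversation behind it is what lets you see what was proposed and what was approved.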

How businesses use QuickBooks in Claude

More than 85,000 businesses have used QuickBooks in Claude through organic discovery alone, and 80% of them are repeat users. Many use it to manage their business finances: customers have completed more than 120,000 reconciliations, the monthly task of matching books to bank activity, where accuracy is essential.

Getting started

Intuit QuickBooks in Claude is available today in the U.S. on all Claude plans. Install it from the Claude Marketplace, then connect your QuickBooks account or create a new one. Some features depend on your QuickBooks plan. Our setup guide walks you through it.

Try asking:

  • "Catch me up on my books for November."
  • "Can I cover payroll this month?"
  • "Which customers owe me money?"
