J.Crew brings its signature approach to styling to life with Claude

J.Crew's new Style Advisor uses Claude to offer a more personalized way to shop online, with complete looks instead of individual products.

  • Category: Enterprise
  • Product: Claude Code
  • Date: November 12, 2026
  • Reading time: 5 min

Online, shopping usually happens one product at a time, so a customer who finds a sweater has to search again for the pants and shoes that go with it. To change that, J.Crew today launched Style Advisor, an AI stylist on JCrew.com that helps customers shop by complete outfit. J.Crew’s team built it with Claude Code using multiple Claude models, from Fable to Haiku, each matched to the work it does best. It is available now for women’s and men’s styles in the U.S.

For more than 40 years, J.Crew’s own stylists have built complete looks by balancing proportion, color, and layering and by pairing pieces in unexpected ways. Style Advisor brings that expertise online. Customers describe what they need, such as an outfit for a beach wedding or a first job interview, and it answers with complete looks drawn from J.Crew’s own photo shoots. They can keep refining from there, so shopping becomes a visual conversation.

How it's built

J.Crew’s product team used Claude Fable 5.1, Anthropic’s model for complex, open-ended work, to plan how Style Advisor should reason like a stylist, then built a working prototype with Claude Opus 5.5 in Claude Code. J.Crew’s engineers took that prototype to production. In each conversation, Claude Sonnet 5.5 acts as the stylist and decides each step of the response, while Claude Haiku 5.5 handles small, focused tasks so Style Advisor answers quickly. Because every look comes from J.Crew’s stylists, the recommendations stay consistent with the brand’s point of view.
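
To make that division of labor concrete, here is a minimal sketch of one way such a loop could be shaped: a stylist role picks each step, a fast helper handles a narrow task, and recommendations come only from a fixed set of stylist-made looks. This is not J.Crew’s implementation. The step names, functions, and catalog data are all hypothetical, and simple rules stand in for both model calls so the example runs on its own.

```python
from dataclasses import dataclass
from typing import Optional

# Hypothetical catalog of stylist-created looks, the only source of recommendations.
LOOKS = [
    {"id": "look-1", "occasion": "beach wedding"},
    {"id": "look-2", "occasion": "job interview"},
]


@dataclass
class State:
    """Hypothetical per-turn state shared by the stylist and the helper."""
    message: str
    parsed: bool = False
    occasion: Optional[str] = None
    looks: Optional[list] = None


def fast_extract_occasion(message):
    """Stand-in for the fast model: a substring match replaces the model call."""
    text = message.lower()
    return next((l["occasion"] for l in LOOKS if l["occasion"] in text), None)


def stylist_next_step(state):
    """Stand-in for the stylist model: fixed rules choose the next step."""
    if not state.parsed:
        return "extract_occasion"
    if state.occasion is None:
        return "ask_question"
    if state.looks is None:
        return "find_looks"
    return "answer"


def respond(message):
    """Run the steps the stylist chooses until it asks or answers."""
    state = State(message)
    while True:
        step = stylist_next_step(state)
        if step == "extract_occasion":
            state.occasion = fast_extract_occasion(state.message)
            state.parsed = True
        elif step == "find_looks":
            # Looks are selected from the catalog, never generated.
            state.looks = [l["id"] for l in LOOKS if l["occasion"] == state.occasion]
        elif step == "ask_question":
            return {"question": "Where are you headed?", "looks": []}
        else:
            return {"question": None, "looks": state.looks}


print(respond("I need an outfit for a beach wedding"))
```

In this sketch only the find_looks step can add a recommendation, and it reads from the catalog, so no output can contain a look a stylist did not create.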

How customers use Style Advisor

  • Shop complete outfits. Every recommendation starts from looks J.Crew stylists created for the brand's catalog shoots, and Style Advisor shows them in photos so customers see the full outfit.
  • Build from a single piece. A customer can start with one item and get suggestions for the pieces that complete the look.
  • Dress for the occasion. Customers can say where they're going, whether that's a vacation, a holiday party, or a wedding, and get recommendations for it.
  • Get J.Crew's point of view. Style Advisor applies the same styling principles a J.Crew stylist would use in a store.
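
Building from a single piece and dressing for an occasion can both be pictured as lookups over the stylists' looks. The sketch below assumes each look is stored as a list of pieces with one occasion tag. That data shape, the sample looks, and the complete_the_look function are hypothetical illustrations, not Style Advisor's actual logic.

```python
# Hypothetical stylist-created looks, each tagged with one occasion.
LOOKS = [
    {"id": "look-1", "occasion": "vacation",
     "pieces": ["cotton sweater", "linen pants", "sandals"]},
    {"id": "look-2", "occasion": "holiday party",
     "pieces": ["cotton sweater", "velvet pants", "loafers"]},
    {"id": "look-3", "occasion": "wedding",
     "pieces": ["linen suit", "oxford shirt", "loafers"]},
]


def complete_the_look(piece, occasion=None):
    """Hypothetical helper: map each matching look to the pieces still needed."""
    return {
        look["id"]: [p for p in look["pieces"] if p != piece]
        for look in LOOKS
        # Keep looks that include the starting piece...
        if piece in look["pieces"]
        # ...and, when an occasion is given, that are tagged for it.
        and (occasion is None or look["occasion"] == occasion)
    }


print(complete_the_look("cotton sweater", occasion="holiday party"))
# → {'look-2': ['velvet pants', 'loafers']}
```

Grouping the results by look, rather than pooling every companion piece into one list, keeps each outfit together as the stylist assembled it.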

What's next

At launch, Style Advisor helps customers find new outfit ideas and shop with more confidence. Over time, J.Crew plans to make it more personal by tailoring suggestions to each customer's preferences and past purchases, and to bring it to more markets and product lines.

“As consumer expectations evolve and AI opens up new possibilities for retail, J.Crew is challenging the traditional model of online shopping, moving beyond individual product searches toward a more connected and inspiration-led experience,” said Libby Wadle, Chief Executive Officer of J.Crew Group. “For a long time, we’ve been thinking about how customers will want to shop in the future, and how we can lead that evolution rather than react to it. We see an opportunity to fundamentally rethink the shopping experience. Through our work with Anthropic, we're bringing decades of J.Crew styling, merchandising and creative expertise together to help shape what’s next for customer behavior.”

“J.Crew has one of the most recognizable points of view in fashion, and its team used Claude to bring that expertise to customers in a new way,” said Paul Smith, Chief Commercial Officer, Anthropic. “They used a frontier model to build the experience and faster, more efficient models to run it, so customers get quick answers that stay true to the brand’s styling.”

Start building with Claude Code today.
