JPMorganChase expands Claude Code to more employees across the firm

  • Category: Enterprise
  • Product: Claude Code
  • Date: November 9, 2026
  • Reading time: 4 min

JPMorganChase is rolling out Claude to more employees across the firm, beyond its engineers. In the Commercial and Investment Bank, work moves into production faster, and the firm redeploys the freed capacity against its business priorities.

Teams are modernizing legacy systems, and engineers are building their own agents, including pull request review agents and self-healing agents, and sharing what works.

Infrastructure and operations teams use Claude Code for monitoring, alerting and root cause analysis. The firm's security team uses our frontier models to find and fix vulnerabilities faster, work we first described in Project Glasswing.

Reaching product teams and advisors

The people closest to the business are building with Claude too. Product teams turn requirements directly into engineering backlogs, and other teams use Claude Code for risk and controls assessments and program planning.

The expansion into knowledge work is already underway. Much of the product development lifecycle happens outside the code: research, requirements, design and planning.

In its Asset & Wealth Management business, JPMorganChase is forming small, empowered teams that put the people with the deepest business insight and the boldest ideas alongside its technology and product experts. This makes it easier for those teams to build and deliver customized client investment solutions at scale. Claude Code is now part of their engineering workflow, and teams are moving faster while putting every change through more rigorous testing before it reaches clients.

Last month, J.P. Morgan Asset Management announced a connector that brings 55ip's ActiveTax Technology® into Claude for Financial Advisors, putting tax-aware portfolio transition analysis into advisors' daily work.

Built for a regulated firm

Claude Code runs in controlled environments on the firm’s own infrastructure, including Devspace, its containerized development platform. The intent is to keep agents from gaining direct access to employee credentials or internal systems. Access widens in stages, and new Claude models go through the firm’s own approval process before anyone there can use them.
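One way to picture staged access combined with model approval is as two conditions that must both hold. The sketch below is only an illustration: the stage names, the `AccessPolicy` class and the model names are all hypothetical, and none of it describes how JPMorganChase or Devspace actually implements these controls.

```python
from dataclasses import dataclass
from enum import IntEnum


class Stage(IntEnum):
    """Hypothetical rollout stages, ordered from narrowest to widest."""
    PILOT = 1
    ENGINEERING = 2
    FIRMWIDE = 3


@dataclass(frozen=True)
class AccessPolicy:
    """Hypothetical policy object, for illustration only."""
    open_stage: Stage                # widest stage opened so far
    approved_models: frozenset[str]  # models that cleared internal approval

    def allows(self, user_stage: Stage, model: str) -> bool:
        # Deny by default: the model must be approved AND the user's
        # stage must already be open.
        return model in self.approved_models and user_stage <= self.open_stage


# "model-a" and "model-b" are placeholder names, not real model identifiers.
policy = AccessPolicy(Stage.ENGINEERING, frozenset({"model-a"}))
print(policy.allows(Stage.PILOT, "model-a"))     # True
print(policy.allows(Stage.FIRMWIDE, "model-a"))  # False: stage not open yet
print(policy.allows(Stage.PILOT, "model-b"))     # False: model not approved
```

Because the two conditions are independent, opening a wider stage never approves a new model, and approving a model never widens who can use it.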

Code ships under the same discipline. Thousands of automated tests and approval gates check every change, and an automated gate returns a hard pass or halt that the pipeline enforces, so Claude can't sign off on its own work. People stay accountable for every production change.
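A hard pass-or-halt gate might look something like the minimal sketch below. It assumes the gate needs every required test to pass plus one sign-off from a human reviewer who is not the author. That rule, along with `Change`, `gate`, `exit_code` and all test and reviewer names, is a hypothetical stand-in rather than the firm's actual pipeline.

```python
from dataclasses import dataclass
from enum import Enum


class Verdict(Enum):
    """Only two outcomes: there is no advisory middle ground."""
    PASS = "pass"
    HALT = "halt"


@dataclass(frozen=True)
class Change:
    """Hypothetical record of a proposed change."""
    author: str
    test_results: dict[str, bool]  # test name -> passed
    approvers: frozenset[str]


def gate(change: Change, required_tests: set[str], humans: set[str]) -> Verdict:
    # Fail closed: an empty test list, or a missing or failing test, halts.
    if not required_tests:
        return Verdict.HALT
    if not all(change.test_results.get(name, False) for name in required_tests):
        return Verdict.HALT
    # Assumed rule: only human approvers other than the author count.
    independent = (change.approvers & humans) - {change.author}
    return Verdict.PASS if independent else Verdict.HALT


def exit_code(verdict: Verdict) -> int:
    # Assumes the pipeline stops on any nonzero exit status.
    return 0 if verdict is Verdict.PASS else 1


# Placeholder test and reviewer names.
REQUIRED = {"unit", "security"}
HUMANS = {"reviewer-1", "reviewer-2"}
green = {"unit": True, "security": True}

self_approved = Change("agent", green, frozenset({"agent"}))
reviewed = Change("agent", green, frozenset({"reviewer-1"}))
print(gate(self_approved, REQUIRED, HUMANS).value)  # halt
print(gate(reviewed, REQUIRED, HUMANS).value)       # pass
```

The verdict in this sketch depends only on test results and independent approvals, so an agent approving its own change has no effect on the outcome.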

Over the past year, JPMorganChase’s use of Claude has grown from software engineering to cyber defense to tools for financial advisors, and what the firm asks of us is shaping what we build for other regulated institutions. We are building toward Claude working inside the controls of one of the world’s largest financial institutions.
