What are the key benefits of transitioning to agentic coding for software development?

Agentic coding transforms how developers work: instead of suggesting code snippets, AI agents like Claude Code execute entire tasks autonomously. Discover the key benefits driving this shift and how to get started with Claude Code.

The shift from AI-assisted to agentic coding fundamentally changes how you work with code. Traditional AI tools complete syntax and answer documentation questions. Agentic systems execute entire development tasks autonomously: they navigate codebases, trace dependencies, modify multiple files, and verify that their changes work.

Think of the difference this way: autocomplete reduces keystrokes and chat assistants explain concepts, but agentic systems actually implement features. When you describe a requirement like "add pagination to the user listing API," an agent doesn't just suggest code snippets. It finds the relevant endpoint, analyzes the current implementation, adds pagination logic following your project's patterns, updates related tests, and ensures the changes integrate properly with your existing database queries.
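To make the pagination request concrete, here is a minimal sketch of the kind of change an agent might produce, assuming offset-based pagination over a SQLite table. The users schema, the list_users function, and the page size limit of 100 are hypothetical; a real agent would follow whatever conventions your project already uses.

```python
import sqlite3


def list_users(conn, page=1, page_size=20):
    """Hypothetical handler: return one page of users plus paging metadata."""
    # Assumed bounds: pages start at 1 and hold at most 100 rows.
    if page < 1 or not 1 <= page_size <= 100:
        raise ValueError("page must be >= 1 and page_size between 1 and 100")
    total = conn.execute("SELECT COUNT(*) FROM users").fetchone()[0]
    # ORDER BY gives the pages a deterministic order between requests.
    rows = conn.execute(
        "SELECT id, name FROM users ORDER BY id LIMIT ? OFFSET ?",
        (page_size, (page - 1) * page_size),
    ).fetchall()
    return {
        "items": [{"id": uid, "name": name} for uid, name in rows],
        "page": page,
        "total": total,
        "has_next": page * page_size < total,
    }


# Hypothetical schema with five sample users.
conn = sqlite3.connect(":memory:")
conn.execute("CREATE TABLE users (id INTEGER PRIMARY KEY, name TEXT)")
conn.executemany(
    "INSERT INTO users (name) VALUES (?)", [(f"user{i}",) for i in range(1, 6)]
)

result = list_users(conn, page=2, page_size=2)
print([user["id"] for user in result["items"]])  # [3, 4]
```

Even this small change touches input validation, the query, and the response shape, which is why the related tests need updating too.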

This autonomy spans your entire development workflow. Agents handle the implementation details while you focus on architecture, user experience, and business logic. The technology has matured from an experimental concept into production-ready tooling you can rely on daily.

Dramatic acceleration of development timelines

The speed gains from agentic coding extend far beyond typing assistance.

Augment Code, which uses Claude on Google Cloud's Vertex AI, documented an enterprise customer that finished a project in two weeks. The customer's CTO had estimated the same project would take four to eight months with traditional development.

“Tasks that would take weeks for a developer to learn can now be completed in a day or two.”

– Chief Scientist Guy Gur-Ari, Augment Code

This acceleration comes from cutting the cognitive overhead of working in complex codebases. Large applications can contain millions of interdependent lines spread across hundreds of files. Before making a change, you can spend hours tracing function calls, following data flow, and mapping dependencies. Even a simple feature might touch dozens of files: the API endpoint, data models, validation logic, database queries, frontend components, and tests.

Agentic systems navigate this complexity for you. They trace how a user action flows from the frontend through API layers to database queries and back, find the places a data structure change must propagate to, and work out which tests need updating when an API contract changes. Investigation that takes you hours often takes an agent minutes.
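One way to picture this tracing is as a walk over a reverse dependency graph: start from the changed file and collect everything that depends on it, directly or indirectly. The sketch below assumes a hand-written import map with hypothetical file names; it illustrates the idea and is not how any particular agent is implemented.

```python
from collections import defaultdict, deque

# Hypothetical project: each file maps to the files it imports.
IMPORTS = {
    "api/users.py": ["models/user.py", "validation/user.py"],
    "validation/user.py": ["models/user.py"],
    "tests/test_users_api.py": ["api/users.py"],
    "api/orders.py": ["models/order.py"],
}


def impacted_files(imports, changed):
    """Return every file that depends on `changed`, directly or transitively."""
    # Invert the edges so each file maps to the files that import it.
    dependents = defaultdict(set)
    for source, targets in imports.items():
        for target in targets:
            dependents[target].add(source)

    # Breadth-first search outward from the changed file.
    seen, queue = set(), deque([changed])
    while queue:
        for dependent in dependents[queue.popleft()]:
            if dependent != changed and dependent not in seen:
                seen.add(dependent)
                queue.append(dependent)
    return sorted(seen)


impacted = impacted_files(IMPORTS, "models/user.py")
print(impacted)
# ['api/users.py', 'tests/test_users_api.py', 'validation/user.py']
```

The test file never imports the model directly, yet it appears in the result because it depends on the API layer that does.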

These savings compound and change project economics. Tasks that seemed too expensive become feasible. Technical debt that would take months to address in one effort gets paid down incrementally. You can iterate faster, experiment more, and respond to user feedback quickly rather than planning sprints around implementation capacity.

Much faster developer onboarding

Developer onboarding traditionally consumes weeks or months as you build mental models of complex systems. If you're a senior developer, you lose productive time explaining architectural decisions, walking through code organization, and reviewing pull requests that miss important context. Documentation only partly fills the gap, because it goes stale as systems evolve.

With agentic coding, onboarding can drop from weeks to one or two days. When you're new to a codebase, you can ask an agent to explain the system architecture, trace how a feature is implemented, or clarify a design pattern. The agent serves as a thinking partner that can search and read any part of the codebase on demand, so you get answers without interrupting senior team members.

This fundamentally changes team dynamics. You can tackle tasks previously reserved for senior engineers because agents bridge knowledge gaps in real time. When you need to modify the authentication system, you don't need months of context: you describe the requirement, and the agent handles the implementation while explaining what it's doing.

Your team can confidently assign work across broader areas of the codebase. The traditional bottleneck, where only a few senior engineers understand critical systems, eases, and new team members gain enough context to contribute meaningfully from day one.

Autonomous problem-solving across complex systems

Traditional development automation requires predetermined scripts where every step is mapped in advance. These scripts break when assumptions change. Agentic systems work differently. They assess tasks dynamically, choose appropriate tools based on context, evaluate results, and adjust strategies when initial approaches fail.
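That assess, act, evaluate, and adjust cycle can be sketched as a loop in which a failed tool call becomes input to the next decision instead of ending the run. In this minimal sketch, the tools, the file layout, and the choose_action policy are all hypothetical; a few hard-coded rules stand in for the model that would normally pick the next step.

```python
# Hypothetical in-memory project files.
FILES = {"config/settings.toml": "debug = false"}


def read_file(path):
    if path not in FILES:
        raise FileNotFoundError(path)
    return FILES[path]


def search(term):
    return [path for path in FILES if term in path]


TOOLS = {"read_file": read_file, "search": search}


def choose_action(history):
    """Hypothetical policy standing in for a model; None means the task is done."""
    if not history:
        return "read_file", "settings.toml"  # First guess at the location.
    tool, ok, result = history[-1]
    if not ok:
        return "search", "settings"  # The guess failed, so change strategy.
    if tool == "search" and result:
        return "read_file", result[0]  # Follow up on what the search found.
    return None


def run_agent(max_steps=10):
    history = []
    for _ in range(max_steps):  # The step budget prevents an endless loop.
        action = choose_action(history)
        if action is None:
            break
        tool, arg = action
        try:
            history.append((tool, True, TOOLS[tool](arg)))
        except OSError as error:
            # Record the failure as an observation instead of aborting.
            history.append((tool, False, str(error)))
    return history


trace = run_agent()
print([(tool, ok) for tool, ok, _ in trace])
# [('read_file', False), ('search', True), ('read_file', True)]
```

A fixed script would have stopped at the first missing file; the loop recovers because the error feeds back into the next choice.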

[Figure: Claude Code identifying a production bug]

Consider debugging a production issue. An agentic system like Claude Code can analyze the error report, search the relevant log files, trace the issue across multiple services, and identify the root cause in a shared library. It then writes a fix that accounts for dependent systems, adds tests for the edge case, and prepares a documented pull request. If the first hypothesis proves wrong, it moves on to alternative explanations rather than stopping.
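The cross-service tracing step often amounts to merging logs by request ID and ranking errors by time, since the earliest error is a reasonable first hypothesis. The sketch below assumes a made-up log format (time, request ID, level, message) and hypothetical service names and messages, along with synchronized clocks across services.

```python
# Hypothetical logs in an assumed "time request_id level message" format.
LOGS = {
    "gateway": [
        "12:00:01 req-42 INFO POST /checkout",
        "12:00:04 req-42 ERROR upstream returned 500",
    ],
    "orders": [
        "12:00:02 req-42 INFO building invoice",
        "12:00:02 req-7 ERROR unrelated failure",
        "12:00:03 req-42 ERROR shared price parser rejected '1,299.00'",
    ],
}


def timeline(logs, request_id):
    """Merge one request's events from every service in time order."""
    events = []
    for service, lines in logs.items():
        for line in lines:
            time, rid, level, message = line.split(" ", 3)
            if rid == request_id:
                events.append((time, service, level, message))
    return sorted(events)


def hypotheses(events):
    """Return the errors, earliest first, as candidate root causes."""
    return [event for event in events if event[2] == "ERROR"]


candidates = hypotheses(timeline(LOGS, "req-42"))
print([service for _, service, _, _ in candidates])  # ['orders', 'gateway']
```

Keeping the full ranked list, rather than only the first entry, leaves a next candidate to investigate if the first one is ruled out.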

Claude Code excels at multi-file operations that traditionally require deep system knowledge. It explores your project structure, reads build configurations, recognizes framework conventions, and keeps changes consistent. When you refactor a data model that affects dozens of components, Claude Code tracks down the references, aligns the type definitions, and accounts for edge cases in database migrations.
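A refactor like this starts by finding every use of the field being changed. As a rough sketch, Python's ast module can list attribute accesses and keyword arguments with a given name. The source files and the email field are hypothetical, and this is only one possible technique, not a description of how Claude Code searches code.

```python
import ast

# Hypothetical source files, held as strings to keep the example self-contained.
SOURCES = {
    "models.py": "class User:\n    def __init__(self, email):\n        self.email = email\n",
    "api.py": "def show(user):\n    return user.email\n",
    "seed.py": "from models import User\nadmin = User(email='a@example.com')\n",
}


def find_references(sources, field):
    """Return (file, line) pairs where `field` is an attribute or keyword name."""
    hits = []
    for path, code in sources.items():
        for node in ast.walk(ast.parse(code, filename=path)):
            if isinstance(node, ast.Attribute) and node.attr == field:
                hits.append((path, node.lineno))  # e.g. user.email
            elif isinstance(node, ast.keyword) and node.arg == field:
                hits.append((path, node.value.lineno))  # e.g. User(email=...)
    return sorted(hits)


references = find_references(SOURCES, "email")
print(references)  # [('api.py', 2), ('models.py', 3), ('seed.py', 2)]
```

Matching by name ignores types, so it can flag unrelated objects and miss parameter names or references inside SQL strings; type checks and tests still have to confirm the result.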

Together, this adaptability and breadth let you tackle problems where the solution path isn't obvious. Tasks that typically require senior expertise, such as complex refactoring, performance optimization, and security audits, can be delegated to agents while you review and guide the approach.

Scaling development without linear headcount growth

The most strategic benefit emerges at the organizational level: breaking the linear relationship between system complexity and team size.

As software grows more complex, traditional approaches demand proportional increases in engineering headcount, because a larger codebase needs more people to understand and maintain it. As the team grows, communication overhead rises, coordination gets harder, and quality suffers.

Agentic systems change this equation. A single agent can work across multiple areas of a large codebase while carrying context from one area to the next. Agents don't add the person-to-person communication overhead that limits team scaling, don't require a management hierarchy, and can work for long stretches without fatigue.

This multiplies your effectiveness rather than replacing you. A team of ten engineers supported by agentic systems can take on workloads that traditionally require twenty or thirty. You can run more projects at once, maintain velocity on legacy systems while building new products, and compete with larger companies despite having a smaller team.
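A back-of-the-envelope calculation shows why staying at ten engineers matters. Assuming, as a simplification, that every pair of engineers is a potential communication channel, a team of n people has n(n - 1)/2 channels. The helper below is hypothetical, and real teams reduce the count by splitting into subteams.

```python
from math import comb


def channels(team_size):
    """Hypothetical model: one channel per pair of engineers, n(n - 1)/2."""
    return comb(team_size, 2)


counts = {size: channels(size) for size in (10, 20, 30)}
print(counts)  # {10: 45, 20: 190, 30: 435}
```

Under this model, tripling headcount from ten to thirty multiplies the potential channels by nearly ten.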

Enhanced code quality through systematic analysis

Code quality often degrades under deadline pressure. You might take shortcuts, miss edge cases, or skip documentation, and code review is only as thorough as the reviewer's expertise and available time allow. Agentic systems approach quality systematically, checking changes against established patterns and best practices.

They can flag issues you might overlook: race conditions in concurrent code, memory leaks in long-running processes, security vulnerabilities in input handling, and N+1 query patterns (one query for a list plus one more per item) that degrade database performance. They also help keep code style consistent across your team, apply security best practices, and document code as they write it.
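The N+1 pattern is easy to see once you count queries. This minimal sketch uses a hypothetical users and orders schema in SQLite to compare a per-row lookup with a single join; the function names are illustrative.

```python
import sqlite3

# Hypothetical schema and sample rows.
conn = sqlite3.connect(":memory:")
conn.executescript("""
    CREATE TABLE users (id INTEGER PRIMARY KEY, name TEXT);
    CREATE TABLE orders (id INTEGER PRIMARY KEY, user_id INTEGER);
    INSERT INTO users VALUES (1, 'ada'), (2, 'bob'), (3, 'cy');
    INSERT INTO orders VALUES (1, 1), (2, 1), (3, 2);
""")


def order_counts_n_plus_one(conn):
    # One query for the users, then one more query for each user.
    users = conn.execute("SELECT id, name FROM users").fetchall()
    sql = "SELECT COUNT(*) FROM orders WHERE user_id = ?"
    return {name: conn.execute(sql, (uid,)).fetchone()[0] for uid, name in users}


def order_counts_joined(conn):
    # A single query; LEFT JOIN keeps users who have no orders.
    rows = conn.execute(
        "SELECT u.name, COUNT(o.id) FROM users u "
        "LEFT JOIN orders o ON o.user_id = u.id GROUP BY u.id, u.name"
    )
    return dict(rows.fetchall())


def count_queries(conn, fn):
    """Run fn and return its result with the number of SQL statements executed."""
    statements = []
    conn.set_trace_callback(statements.append)
    try:
        result = fn(conn)
    finally:
        conn.set_trace_callback(None)
    return result, len(statements)


slow, slow_queries = count_queries(conn, order_counts_n_plus_one)
fast, fast_queries = count_queries(conn, order_counts_joined)
print(slow == fast, slow_queries, fast_queries)  # True 4 1
```

Both versions return the same data, so an ordinary correctness test passes either way; only the query count reveals that the first version grows with the number of users.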

[Figure: Claude Code refactoring a file and adding comments to track changes]

Claude Code is especially useful for keeping large changes consistent. When a data model refactor touches dozens of files, it updates references, type definitions, and database migrations together and extends the tests to cover the new structure. This systematic approach catches subtle issues that might escape initial review but cause production problems later.
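Migration edge cases are a typical source of those subtle issues. As a sketch, suppose a hypothetical full_name column is being split into first_name and last_name: a naive split fails on missing values and single-word names. The schema, sample rows, and splitting rule are all assumptions made for illustration.

```python
import sqlite3


def split_name(full_name):
    """Assumed rule: first word is the first name, the rest is the last name."""
    parts = (full_name or "").strip().split(maxsplit=1)
    if not parts:
        return None, None  # NULL or blank input.
    return parts[0], (parts[1] if len(parts) > 1 else None)  # Single-word names.


def migrate(conn):
    # Add the new columns and keep full_name so the change can be rolled back.
    conn.execute("ALTER TABLE users ADD COLUMN first_name TEXT")
    conn.execute("ALTER TABLE users ADD COLUMN last_name TEXT")
    rows = conn.execute("SELECT id, full_name FROM users").fetchall()
    with conn:  # Commit the backfill on success, roll it back on error.
        conn.executemany(
            "UPDATE users SET first_name = ?, last_name = ? WHERE id = ?",
            [(*split_name(name), uid) for uid, name in rows],
        )


# Hypothetical table that includes the awkward rows.
conn = sqlite3.connect(":memory:")
conn.execute("CREATE TABLE users (id INTEGER PRIMARY KEY, full_name TEXT)")
conn.executemany(
    "INSERT INTO users (full_name) VALUES (?)",
    [("Ada Lovelace",), ("Plato",), (None,)],
)
conn.commit()

migrate(conn)
migrated = conn.execute(
    "SELECT first_name, last_name FROM users ORDER BY id"
).fetchall()
print(migrated)  # [('Ada', 'Lovelace'), ('Plato', None), (None, None)]
```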

When you adopt agentic coding, you can expect fewer production incidents, slower accumulation of technical debt, faster debugging, and a more maintainable codebase. Agents act as an additional quality gate, applying the same standards regardless of deadline pressure or individual experience level.

Democratized access to complex development capabilities

Agentic coding makes sophisticated development accessible regardless of your specialization. Tasks that require deep expertise become achievable when you work with Claude as your thinking partner, and the practical impact is immediate.

Grafana's implementation is a clear example. Its Claude-powered assistant lets you extract insights from observability data using natural language. You ask a question like "What's causing latency spikes in the checkout service?" and Claude identifies the relevant metrics, constructs the appropriate PromQL and LogQL queries, correlates data across systems, and presents actionable insights. Previously, this kind of analysis required expertise in specialized query languages.
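To show the expertise that question hides, the sketch below builds the kind of queries it might translate into: a PromQL query for 95th percentile latency per route and a LogQL query counting timeout log lines. The metric name, the service and route labels, and the helper functions are assumptions, not output from Grafana's assistant.

```python
def latency_query(service, quantile=0.95, window="5m"):
    """PromQL latency quantile per route (metric and label names are assumed)."""
    # The "le" label must survive aggregation for histogram_quantile to work.
    return (
        f"histogram_quantile({quantile}, sum by (le, route) ("
        f'rate(http_request_duration_seconds_bucket{{service="{service}"}}[{window}])))'
    )


def log_count_query(service, text, window="5m"):
    """LogQL count of log lines containing `text` (label name is assumed)."""
    return f'sum(count_over_time({{service="{service}"}} |= "{text}" [{window}]))'


promql = latency_query("checkout")
logql = log_count_query("checkout", "timeout")
print(promql)
print(logql)
```

Plotting both over the same time range is one way to check whether latency spikes line up with timeouts.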

This pattern extends across domains. You can optimize database queries even if you're primarily a frontend developer, improve UI performance even if you're a backend specialist, and tackle infrastructure automation even if you're junior. The barrier to contributing across the full stack drops significantly.

For your organization, this changes hiring strategy. Instead of searching for rare combinations of expertise, you can hire people with strong fundamentals and let agents bridge specialized knowledge gaps. Your team can then take on diverse projects without a specialist for every technology stack.

Making the transition with Claude Code

When you're ready to adopt agentic coding, Claude Code gives you a complete agentic workflow. Unlike web-based chatbots that analyze snippets you paste into a browser, Claude Code operates directly in your terminal or IDE, where it can read and modify your codebase.

Installation takes only a few minutes.

Once installed, navigate to your project directory and run claude to start a session. Claude Code analyzes your project structure, identifies your framework and language patterns, and prepares to work with your specific development environment. You maintain full control: Claude Code asks for your approval before making any file changes.
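The approval step follows a simple pattern: show the proposed change as a diff, and write to disk only after a yes. The sketch below illustrates that pattern with a hypothetical propose_edit helper and approve callback; it is not Claude Code's internal permission system.

```python
import difflib
import tempfile
from pathlib import Path


def propose_edit(path, new_text, approve):
    """Hypothetical gate: write new_text only if approve(diff) returns True."""
    old_text = path.read_text()
    diff = "".join(
        difflib.unified_diff(
            old_text.splitlines(keepends=True),
            new_text.splitlines(keepends=True),
            fromfile=path.name,
            tofile=path.name,
        )
    )
    if not diff or not approve(diff):
        return False  # Nothing to change, or the reviewer declined.
    path.write_text(new_text)
    return True


with tempfile.TemporaryDirectory() as tmp:
    target = Path(tmp) / "app.py"
    target.write_text("DEBUG = True\n")
    # The lambdas stand in for a person reading the diff and answering.
    declined = propose_edit(target, "DEBUG = False\n", lambda diff: False)
    after_decline = target.read_text()
    accepted = propose_edit(target, "DEBUG = False\n", lambda diff: True)
    after_accept = target.read_text()

print(declined, accepted)  # False True
```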

Start with smaller tasks to build confidence: ask Claude Code to add error handling to an API endpoint, refactor a complex component, or write tests for uncovered code. As you learn what it handles well, expand to larger operations like cross-cutting refactors and architectural improvements.
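A good first task produces a result small enough to review at a glance. As a sketch, asking for error handling and tests on a user lookup endpoint might yield something like the following; the framework-free get_user handler, its data, and its status codes are assumptions rather than actual Claude Code output.

```python
# Hypothetical data store.
USERS = {1: {"id": 1, "name": "Ada"}}


def get_user(raw_id):
    """Hypothetical endpoint returning an (HTTP status, body) pair."""
    try:
        user_id = int(raw_id)
    except (TypeError, ValueError):
        return 400, {"error": "id must be an integer"}  # Malformed input.
    user = USERS.get(user_id)
    if user is None:
        return 404, {"error": "user not found"}  # Valid id, no matching record.
    return 200, user


def test_get_user():
    # Cover the success path and each failure branch.
    assert get_user("1") == (200, {"id": 1, "name": "Ada"})
    assert get_user("abc")[0] == 400
    assert get_user(None)[0] == 400
    assert get_user("99")[0] == 404


test_get_user()
```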

FAQ

How does agentic coding differ from traditional AI coding tools?

Traditional AI coding tools suggest individual functions or code snippets based on immediate context. You handle integration and testing, and you make sure the code follows your project conventions.

Agentic coding tools work across your entire project, plan an implementation approach, and execute complete workflows autonomously. They deliver tested, integrated features that follow your established patterns.

How long can agentic coding tools work autonomously?

Agentic coding tools like Claude Code can work for extended periods, maintaining context and building on previous work. Rakuten's seven-hour autonomous refactoring session demonstrates sustained technical work without human intervention. The duration depends on task complexity and project requirements.

How does Claude Code fit into existing workflows?

Claude Code fits into your existing development workflow through the terminal. You can adopt it gradually, starting with specific tasks like testing or documentation before expanding to complete feature development.
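Because it runs in the terminal, Claude Code can also be called from scripts. A minimal sketch, assuming the claude command is on your PATH and using its -p flag for a non-interactive response; the ask_claude wrapper, the fake_run stand-in, and the prompt are hypothetical.

```python
import subprocess


def ask_claude(prompt, run=subprocess.run):
    """Hypothetical wrapper: run one non-interactive prompt and return stdout."""
    # Assumes `claude` is installed; check=True raises on a nonzero exit code.
    completed = run(
        ["claude", "-p", prompt], capture_output=True, text=True, check=True
    )
    return completed.stdout


def fake_run(args, **kwargs):
    """Stand-in for subprocess.run so the example works without the CLI."""
    return subprocess.CompletedProcess(args, 0, stdout=" ".join(args[:2]))


reply = ask_claude("List public functions that lack tests", run=fake_run)
print(reply)  # claude -p
```

Omit the run argument to call the real CLI. Read-only prompts like this one are a low-risk place to begin before you script tasks that edit files.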
