KPMG's Todd Lohr on AI when your data is also your clients' data

Todd Lohr, KPMG US Vice Chair and Head of Client Technology & Innovation, on adopting frontier AI and building safeguards at the same time, and what that means for a firm that holds its clients' most sensitive data.


  • Category: Perspectives
  • Product: Claude Enterprise
  • Date: November 23, 2026
  • Reading time: 9 min

KPMG is one of the world's largest professional services firms, with more than 276,000 employees providing audit, tax, and advisory services across 138 countries and territories. Todd Lohr, KPMG US Vice Chair and Head of Client Technology & Innovation, focuses on bringing AI to clients through products and platforms. He has worked on KPMG's AI capabilities for more than a decade.

Much of the data KPMG handles belongs to its clients, often in highly regulated industries. Lohr spoke with us about what that means for adopting frontier AI, how embedding enterprise safeguards can unlock AI capabilities and accelerate responsible deployment, and where Enterprise Frontier Safeguards will fit.

Why did KPMG decide to work with Anthropic?

We’ve followed Anthropic very closely since its founding, and its mission was intriguing from a partnership perspective because we share a lot of the same values.

At KPMG, trust is foundational. It's what clients expect from us across our core business of audit, tax, and advisory, and it's what underpins confidence in the capital markets.

What are frontier models changing about your business right now?

Ten years ago we were focused on using predictive analytics, machine learning, and bringing very bespoke applications of LLMs to our clients. The last three years have been marked by bringing general intelligence to both our clients and KPMG workforce. Now we're at another pivot point, where our strategy is to embed our industry and domain knowledge, like tax and legal, into AI platforms and products. We’re working with partners like Anthropic not only on how we help our clients disrupt their industries but also how we disrupt professional services more broadly.

Our tax business runs on Digital Gateway, which we see as a market-leading platform for how we deliver services. With Claude now integrated into the platform, we’ve introduced Digital Gateway Powered by Claude, bringing frontier AI directly into how we work and deliver for clients with greater intelligence, speed, and scale.

More capability means more value, but also more potential for misuse. How do you weigh the two?

I’m optimistic about what AI can bring to humanity and to businesses, from healthcare and longevity to agriculture. We’re already seeing AI create entirely new ways to serve our clients in all industries.

Healthcare is a good example. Emerging capabilities like ambient listening can generate clinician notes directly from patient conversations, and physicians tell us this type of tool could give them back hours each day. Clinicians remain firmly in the loop, and every hour they spend with patients rather than with systems is an hour that can improve care.

With that said, the same technology can create security and safety challenges. There are going to be people who use it for nefarious reasons. It’s critically important that as an industry we understand that, take an honest look at how it’s being used, and create a responsible, safe, and secure framework for how we deploy these technologies.

That’s why our Trusted AI framework is foundational to how we innovate at KPMG. As a professional services firm, we take seriously our responsibility to help organizations realize the value of AI safely and securely while preparing for what’s next. That includes rigorous testing, ongoing monitoring, human oversight, and independent assurance to help ensure AI systems remain transparent, reliable, and aligned to their intended purpose.

Additionally, we're using Claude Mythos to identify system vulnerabilities, and cyber AI more broadly to defend against them. This is an area where we’re investing heavily alongside partners like Anthropic.

KPMG had an early look at Enterprise Frontier Safeguards. What was your reaction?

It was positive to see how much thought and intention Anthropic put into the safeguards and working with partners on the program. Specifically, what stood out was data retention: how we will be able to keep the data within our organization and still have access to frontier models.

That's critically important for a firm like KPMG because we are the trustee of our clients' data in some of the most sensitive, regulated environments. We want our clients and firm to have the benefit of the powerful combination of that data and AI, but we need to do it at all times in view of how our clients want us to use their data, and what we can use it for.

What will Enterprise Frontier Safeguards let you do that you couldn't before?

Enterprise Frontier Safeguards will allow us to move faster, with confidence, in how we're able to use AI and where we can use it. One of the key tenets of the safeguards architecture will be the ability for us to retain data in cloud infrastructure we control.

Where we have regulated or highly sensitive data, having these safeguards built-in will allow us to confidently accelerate our AI deployment across those highly regulated and sensitive client engagements.
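
One way to picture the two conditions Lohr describes (use data only for what the client allows, and keep sensitive data in infrastructure the firm controls) is as a simple gate in front of each AI workload. The sketch below is illustrative only: `Engagement`, `may_use_ai`, and their fields are hypothetical names, not part of Enterprise Frontier Safeguards or KPMG's systems.

```python
from dataclasses import dataclass


# Hypothetical record of what a client has agreed to for one engagement.
@dataclass(frozen=True)
class Engagement:
    permitted_purposes: frozenset  # uses of the data the client has approved
    sensitive: bool                # regulated or highly sensitive data


def may_use_ai(engagement, purpose, retained_in_firm_cloud):
    """Hypothetical policy check run before client data reaches a model."""
    # The client's approved purposes apply to every engagement.
    if purpose not in engagement.permitted_purposes:
        return False
    # Assumption: sensitive data also requires firm-controlled retention.
    if engagement.sensitive and not retained_in_firm_cloud:
        return False
    return True


tax_work = Engagement(frozenset({"tax_analysis"}), sensitive=True)
print(may_use_ai(tax_work, "tax_analysis", retained_in_firm_cloud=True))   # True
print(may_use_ai(tax_work, "tax_analysis", retained_in_firm_cloud=False))  # False
```

In this sketch, firm-controlled retention widens where AI can be used without loosening the client's own limits on purpose.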

How will the automated misuse review in Enterprise Frontier Safeguards fit with KPMG's own Trusted AI program and risk processes?

As AI capabilities become more powerful and autonomous, organizations need the ability to identify potential misuse, emerging risks, and unintended outcomes at a scale that manual processes simply can't support. Automated misuse review helps provide that additional layer of oversight by continuously evaluating how AI systems are being used and flagging signs of serious misuse for our team to review.

We see automated misuse review as a natural extension of our Trusted AI approach and an enhancement to our existing risk management processes. Combining automated monitoring, KPMG human oversight, governance controls, and independent assurance creates a stronger and more resilient framework than any one approach alone.
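
The layering Lohr describes can be sketched as a triage step: automation evaluates everything, people review what gets flagged, and a log is kept for later assurance. This is a minimal sketch that assumes each interaction already carries a misuse score between 0 and 1; the score, the threshold, and all names are hypothetical and do not reflect how Enterprise Frontier Safeguards detects misuse.

```python
from dataclasses import dataclass

# Hypothetical cutoff; in practice governance controls would set this.
REVIEW_THRESHOLD = 0.8


@dataclass(frozen=True)
class Interaction:
    interaction_id: str
    misuse_score: float  # assumed output of an automated monitor, 0 to 1


def triage(interactions, threshold=REVIEW_THRESHOLD):
    """Return (queue for human review, audit log of every decision)."""
    queue, audit_log = [], []
    for item in interactions:
        flagged = item.misuse_score >= threshold
        # Log flagged and unflagged items alike so both can be audited.
        audit_log.append((item.interaction_id, flagged))
        if flagged:
            queue.append(item)
    # Reviewers see the highest-scoring items first.
    queue.sort(key=lambda item: item.misuse_score, reverse=True)
    return queue, audit_log


# Made-up scores for illustration.
batch = [Interaction("a", 0.10), Interaction("b", 0.85), Interaction("c", 0.97)]
queue, audit_log = triage(batch)
print([item.interaction_id for item in queue])  # ['c', 'b']
```

Here the automation only flags and orders items; the judgment call stays with the reviewer, and the log lets an independent party check what was not flagged as well.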

What do you expect from AI vendors when it comes to safeguards?

Trust is paramount to our brand. It's literally our business model. We’re not going to make a trade-off between AI capability and trust. We expect both.

The more capable AI models become, the more important those safeguards become, and strong guardrails are what give organizations the confidence to put powerful AI to work at scale. We have an expectation with all of our vendors that safety, security, the safeguards around the use of AI, and alignment to our Trusted AI beliefs and programs are central to how we work together.

We have to strongly prioritize safeguards in every aspect of our business, and certainly in our use of AI.

What would you tell other leaders weighing frontier models right now?

You need to use these models. I can't think of a business or an industry that is not going to have some level of disruption from AI. "Wait and see" is not likely a sustainable answer for most organizations.

So, you have to adopt and secure at the same time. Think through the safety and security aspects, define the guardrails, and put them in place so you can move faster through the enterprise. Most organizations aren't going to have the luxury of not deploying these models. But they're going to have to do it in a way that's aligned to their business strategy and goals and done in a safe and secure manner.

What are you building with Claude next?

We've already started to put Claude to work to build AI-native ways of working in our business, specifically in tax and private equity. We've also built frontier AI cybersecurity services, and we’re using Claude Mythos to look at vulnerabilities across the enterprise, and then using AI to quickly patch and secure the enterprise against them.

What you're going to see in the next several months is an acceleration effect. As AI enables organizations to identify vulnerabilities and risks faster, AI will also become increasingly important to responding at that same speed.
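
A rough backlog model shows why response speed has to track discovery speed. It assumes constant weekly rates of finding and fixing vulnerabilities; the function name and all numbers are hypothetical, not KPMG figures.

```python
def open_backlog(weeks, found_per_week, fixed_per_week, start=0):
    """Hypothetical model: known, unpatched vulnerabilities after `weeks`."""
    backlog = start
    for _ in range(weeks):
        # The backlog cannot go below zero, even with spare fixing capacity.
        backlog = max(0, backlog + found_per_week - fixed_per_week)
    return backlog


# Made-up rates over four weeks.
print(open_backlog(4, found_per_week=10, fixed_per_week=10))  # 0
print(open_backlog(4, found_per_week=50, fixed_per_week=10))  # 160
print(open_backlog(4, found_per_week=50, fixed_per_week=50))  # 0
```

Under these assumptions, speeding up discovery alone just grows the list of known, unpatched issues.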

Learn more about Anthropic’s Enterprise Frontier Safeguards (EFS), now in public beta. EFS provides state-of-the-art detection of sophisticated misuse while remaining compatible with zero data retention (ZDR): neither Anthropic nor any cloud provider retains enterprises’ data.
