Linked billing on the Claude Platform

  • Product: Claude Platform
  • Date: November 17, 2026
  • Reading time: 4 min

Today we're introducing linked billing on the Claude Platform in beta. Third-party platforms, such as coding agents and workflow automation tools, can let their end customers pay for Claude API usage without sharing an API key. End customers keep their existing Anthropic billing and set their own spend limits, and platforms get a simpler, more secure way to offer Claude.

A more secure alternative to sharing API keys

Paying for Claude API usage on a third-party platform usually means sharing an API key, which works like a password: anyone who has the key can make requests billed to the customer, so the platform has to keep it safe.

With linked billing, customers link their Claude Platform organization instead, and usage is billed directly to that organization. No API key changes hands, so platforms have no customer keys to store, encrypt, or rotate, and customers’ API keys never leave their organization.

Platforms can see usage for each linked customer. Customers approve each linked platform, set a spend limit, and can unlink at any time.
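
To make the difference concrete, here is a minimal sketch of what a platform might track per customer once there is no key to hold. The `CustomerLink` class, its states, and its methods are hypothetical names for illustration and are not part of any Anthropic SDK. How a platform learns about an approval or an unlink is left out.

```python
from dataclasses import dataclass
from enum import Enum


class LinkState(Enum):
    # Hypothetical states, inferred from the approve and unlink steps.
    PENDING = "pending"
    LINKED = "linked"
    UNLINKED = "unlinked"


@dataclass
class CustomerLink:
    """Hypothetical platform-side record. It has no customer API key field."""

    customer_id: str  # Assumption: the platform's own ID for this customer.
    state: LinkState = LinkState.PENDING

    def on_approved(self) -> None:
        self.state = LinkState.LINKED

    def on_unlinked(self) -> None:
        # Customers can unlink at any time, so no state check is made here.
        self.state = LinkState.UNLINKED

    @property
    def billable(self) -> bool:
        return self.state is LinkState.LINKED


link = CustomerLink("customer-1")
link.on_approved()
print(link.billable)  # True
link.on_unlinked()
print(link.billable)  # False
```

In this model the customer drives both transitions, and the platform only records the result.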

Platforms can offer Claude to customers without building billing

Linked billing gives platforms a new way to offer Claude: the platform sends the requests, and Anthropic bills the end customer directly. With linked billing, platforms can:

  • Launch faster. Anthropic hosts the approval flow and the billing, so there’s no metering or invoicing to build.
  • Understand usage by customer. See each linked customer’s request count, token usage, and models used in Console, or retrieve them programmatically with the Usage and Cost Analytics API (beta).
  • Choose who pays. Decide on each request whether the platform or the end customer pays, so platforms can pass Claude API costs on to customers or cover some features themselves, choosing by product or by instance.
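
The last two capabilities above can be sketched as plain platform-side logic: a per-request rule for who pays, and a roll-up of usage by customer. The feature names, the record fields, and both functions are assumptions for illustration. They don't reflect the request parameters or the response schema of the Usage and Cost Analytics API.

```python
from collections import defaultdict
from dataclasses import dataclass, field

# Hypothetical policy: features the platform pays for itself.
PLATFORM_COVERED = {"onboarding", "search"}


def choose_payer(feature: str, linked: bool) -> str:
    """Return who should pay for one request (hypothetical helper)."""
    if feature in PLATFORM_COVERED:
        return "platform"
    if not linked:
        # Assumption: refuse rather than silently absorb the cost.
        raise PermissionError("customer has not linked an organization")
    return "customer"


@dataclass
class Usage:
    requests: int = 0
    tokens: int = 0
    models: set[str] = field(default_factory=set)


def usage_by_customer(records: list[dict]) -> dict[str, Usage]:
    """Total requests, tokens, and models per customer, one record per request."""
    totals: dict[str, Usage] = defaultdict(Usage)
    for record in records:
        usage = totals[record["customer"]]
        usage.requests += 1
        usage.tokens += record["tokens"]
        usage.models.add(record["model"])
    return dict(totals)


# Made-up records in an assumed shape, with placeholder model names.
records = [
    {"customer": "c1", "tokens": 1200, "model": "model-a"},
    {"customer": "c1", "tokens": 800, "model": "model-b"},
    {"customer": "c2", "tokens": 500, "model": "model-a"},
]

print(choose_payer("search", linked=False))  # platform
print(choose_payer("agent-run", linked=True))  # customer
print(usage_by_customer(records)["c1"].tokens)  # 2000
```

Keeping the rule in one function makes it easy to extend later, for example to key on product or instance as well as feature.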

Customers get more visibility and control

Customers link to a platform through Anthropic’s hosted flow, then either draw down their existing Anthropic commitment or pay as they go. With linked billing, customers can also:

  • Link once for the whole organization. A Console user with an Owner, Admin, or Billing role approves the link, so it works the same for individual developers and large teams.
  • Set limits for each platform. Customers can set a monthly spend limit per platform, or a default limit that applies to each platform separately.
  • See where API spend goes. Console shows spend for each linked platform.
  • Unlink at any time. Customers can unlink directly from Console.
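
As a rough model of the approval and limit rules above, the sketch below checks a role and works out how much monthly budget each platform has left under a default limit. The three roles come from the list. The function names and the amounts are made up for illustration, not a description of how Console enforces limits.

```python
# Console roles that can approve a link.
APPROVER_ROLES = {"Owner", "Admin", "Billing"}


def can_approve_link(role: str) -> bool:
    """Hypothetical helper: True if this role may approve a link."""
    return role in APPROVER_ROLES


def remaining_cents(
    platform: str,
    default_limit: int,
    spend: dict[str, int],
) -> int:
    """Monthly budget left for one platform, in integer cents."""
    # The default is compared against this platform's spend only, not a pooled total.
    return max(default_limit - spend.get(platform, 0), 0)


# Made-up amounts: a $100 default for each platform.
default_limit = 10_000
spend = {"platform-a": 2_500, "platform-b": 10_000}

for name in ("platform-a", "platform-b", "platform-c"):
    print(name, remaining_cents(name, default_limit, spend))
# platform-a 7500
# platform-b 0
# platform-c 10000
```

Because the default applies to each platform, `platform-b` using up its budget leaves the budget for `platform-c` untouched.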

Requests run in the platform’s organization, even when the customer pays. Settings in the customer’s organization, such as IP allowlists, encryption keys, and data retention, don’t apply to them.
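
One way to picture this is that the organization that pays and the organization where the request runs are resolved separately. The following is a simplified sketch: `Org`, `resolve_request`, and the retention values are hypothetical and stand in for real organization settings.

```python
from dataclasses import dataclass


@dataclass(frozen=True)
class Org:
    name: str
    retention_days: int  # Hypothetical stand-in for an organization setting.


def resolve_request(platform: Org, customer: Org, customer_pays: bool) -> dict:
    """Hypothetical helper: separate who is billed from where the request runs."""
    return {
        # Billing follows the per-request choice.
        "billed_to": customer.name if customer_pays else platform.name,
        # The request runs in the platform's organization either way.
        "runs_in": platform.name,
        # Assumption: the setting in effect is that of the organization it runs in.
        "retention_days": platform.retention_days,
    }


# Made-up values.
platform = Org("platform-org", retention_days=30)
customer = Org("customer-org", retention_days=7)

result = resolve_request(platform, customer, customer_pays=True)
print(result["billed_to"], result["runs_in"], result["retention_days"])
# customer-org platform-org 30
```

Flipping `customer_pays` changes only `billed_to`; the customer's own setting is never read.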

Platforms that support linked billing today include Asana, ClickHouse, Factory, Gumloop, Harness, Higgsfield AI, Kilo Code, Linear, Major, Mintlify, Omni, OpenArt, Niteshift, Railway, Ramp, Runlayer, Tessera, Tines, and Warp.

Getting started

Linked billing is available today in beta on the Claude Platform. Third-party platforms can add support by creating an app in Console and following the steps in the docs. Claude Platform customers can link their organization from any supported platform, and find platforms that offer linked billing on Claude Marketplace.
