Make your own phone widgets with Claude

You can now ask Claude to build custom widgets for your iPhone, iPad, or Android Home Screen. Widgets are available in beta on Pro, Max, and Ultra plans. Update the Claude app to get started.

  • Product: Claude apps
  • Date: December 14, 2026
  • Reading time: 4 min

You can now build personal widgets for the things you want to check quickly on your phone, like notes for your next meeting or tasks left before a launch. Tell Claude what you want to see and how it should look. Claude can pull in details from an app you connect, and if you want to change something, just ask. When you’re happy with your widget, add it to your Home Screen alongside the apps you already use.

Widgets made with Claude

Here are a few examples and the prompts we used. You can start with the same prompts, though your widgets may look different.

Meeting prep. See what you need to know before your next meeting, with a button to join.

Prompt: “Make me a Home Screen widget with my next meeting, what I need to know for it, and a button to join.”
[Image: Next meeting widget showing Budget review in 24:56, with a Join button, two notes, and the location Cedar + video.]

Launch countdown. Count down to your team’s next launch and see what’s left to do.

Prompt: “Make me a Home Screen widget that counts down to our January 14 launch and lists what’s left: QA, the pricing page, and the press kit.”
[Image: Launch countdown widget showing 31 days left and three remaining tasks.]
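
The number on a countdown like this is just date arithmetic. Here is a small sketch, assuming the widget is viewed on this post’s date (December 14, 2026) and that “January 14” means January 14, 2027. The function name is hypothetical, and this isn’t the code Claude writes for a widget.

```python
from datetime import date


def days_left(today: date, launch: date) -> int:
    """Hypothetical helper: whole days until launch, never below zero."""
    return max((launch - today).days, 0)


# Assumption: viewed on the post's date, with the launch in the following year.
today = date(2026, 12, 14)
launch = date(2027, 1, 14)
print(days_left(today, launch))  # 31
```

Under those assumptions, the result matches the 31 days shown in the example.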

Store orders. On Android, you can scroll through your store’s orders and ask Claude questions about them.

Prompt: “Make me a Home Screen widget with the orders in my store’s spreadsheet where I can ask questions about them.”
[Image: Store orders widget on Android. The list scrolls, then a typed “What sold best today” gets an answer in the widget.]

Pickleball scoreboard. Keep track of your wins and losses on a retro scoreboard.

Prompt: “Make me a Home Screen widget with a retro scoreboard to track my pickleball wins and losses.”
[Image: Pickleball scoreboard widget showing 4 wins and 2 losses.]

How widgets work

Some widgets need access to your apps or other information, so Claude usually asks for your permission first. Each widget can use one app you’ve connected to Claude, or websites you approve. Widgets can also use Claude, for example to pull out what you need to know for a meeting.
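
One way to picture that access rule is the sketch below. The class, its fields, and the app and site names are all hypothetical and don’t reflect how the Claude app is built.

```python
from dataclasses import dataclass
from typing import FrozenSet, Optional


@dataclass(frozen=True)
class WidgetAccess:
    """Hypothetical model of what a single widget may read from."""

    app: Optional[str] = None  # at most one connected app
    approved_sites: FrozenSet[str] = frozenset()  # websites you approved

    def allows_app(self, name: str) -> bool:
        return self.app == name

    def allows_site(self, host: str) -> bool:
        return host in self.approved_sites


# Hypothetical app and site names, for illustration only.
meeting_prep = WidgetAccess(app="calendar")
print(meeting_prep.allows_app("calendar"))  # True
print(meeting_prep.allows_site("example.com"))  # False
```

In this model, anything you haven’t granted is denied by default.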

Widgets continue to update when the Claude app is closed, usually refreshing every 15 to 60 minutes. If you don’t open the app for seven days, updates from Claude and your connected app pause until you open it again. Creating widgets counts toward your plan’s usage limits, and so do the widgets’ requests to Claude, even when the app is closed. Once you pass your limit, that usage draws on your usage credits if you’ve turned them on.
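
These rules can be sketched as a simple decision for each background request a widget makes to Claude. The function names and return labels are hypothetical.

```python
from datetime import datetime, timedelta

PAUSE_AFTER = timedelta(days=7)


def request_outcome(now: datetime, last_opened: datetime,
                    within_limit: bool, credits_on: bool) -> str:
    """Hypothetical helper: what happens to one background request."""
    # Updates pause if you don't open the app for seven days.
    if now - last_opened >= PAUSE_AFTER:
        return "paused"
    if within_limit:
        return "plan usage"
    if credits_on:
        return "usage credits"
    # This post doesn't say what happens past the limit with credits off.
    return "not specified"


def refreshes_per_day(interval_minutes: int) -> int:
    """Hypothetical helper: refreshes in 24 hours at a fixed interval."""
    return 24 * 60 // interval_minutes


opened = datetime(2026, 12, 14, 9, 0)
print(request_outcome(opened + timedelta(days=8), opened, True, False))  # paused
print(refreshes_per_day(60), refreshes_per_day(15))  # 24 96
```

At a steady 15 to 60 minute interval, that works out to about 24 to 96 refreshes a day. How much of your plan that uses would depend on how many of those refreshes involve a request to Claude.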

On Android, you can also scroll through lists, type directly into a widget, and match it to your wallpaper.

Widgets are in beta, so Claude may not get one right on the first try. You can’t share widgets yet, and most health and finance connectors aren’t supported.

Getting started

Update the Claude app, then ask Claude to make a Home Screen widget. Widgets require iOS 26.4 or later, or Android 12 or later. For more information, see our Help Center articles for iOS and Android.

To add a widget on iPhone, touch and hold your Home Screen, then tap Edit > Add Widget > Claude. Swipe to Widgets and tap Add Widget. Then tap Choose and pick your widget.
