Making Claude a better electrical engineer

How collaboration with domain experts, like custom circuit board manufacturers, helps us train Claude to handle specialized tasks more effectively.

  • Product: Claude Enterprise
  • Date: December 12, 2025
  • Reading time: 6 min

Diode Computers designs and manufactures custom circuit boards with AI. Diode’s toolchain turns circuit board design into a software problem: just as tools like Claude Code make software engineers more efficient, Diode applies the same techniques to help electrical engineers design boards that are ready to fab in hours.

Diode develops and maintains Zener, a domain-specific language built on top of Starlark for describing printed circuit board (PCB) schematics, and pcb, a tool that uses Zener to provide automations on top of KiCad.

An important task for electrical engineers is building reference designs: when a designer wants to use a certain chip, they rely on hundreds of pages of documentation to understand which components the chip needs in order to operate. A typical chip might require up to a dozen ancillary parts (resistors, capacitors, inductors, and the like), and well-structured information on how to wire them up can be sparse.
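
To make "a chip plus its ancillary parts" concrete, here is a minimal sketch of a reference design as data. It is plain Python rather than Zener, and the regulator, its pin names, the part values, and the `Part`, `nets`, and `dangling_nets` helpers are all hypothetical.

```python
from collections import defaultdict
from dataclasses import dataclass


@dataclass
class Part:
    """Hypothetical component model (not Zener's)."""
    ref: str    # reference designator, e.g. "C1"
    value: str  # part description or value
    pins: dict  # pin name -> name of the net it connects to


# Assumption: an invented voltage regulator with invented support parts.
design = [
    Part("U1", "regulator", {"IN": "VIN", "EN": "EN", "OUT": "VOUT", "GND": "GND"}),
    Part("C1", "10uF", {"1": "VIN", "2": "GND"}),   # input capacitor
    Part("C2", "22uF", {"1": "VOUT", "2": "GND"}),  # output capacitor
    Part("R1", "100k", {"1": "VIN", "2": "EN"}),    # pulls the enable pin high
]


def nets(parts):
    """Group pins by the net they connect to."""
    result = defaultdict(list)
    for part in parts:
        for pin, net in part.pins.items():
            result[net].append(f"{part.ref}.{pin}")
    return dict(result)


def dangling_nets(parts):
    """Return the nets that touch only one pin."""
    return sorted(net for net, pins in nets(parts).items() if len(pins) < 2)


print(dangling_nets(design))                                # []
print(dangling_nets([p for p in design if p.ref != "R1"]))  # ['EN']
```

Overlooking one part, here the resistor on the enable pin, leaves that pin floating. Once the schematic is code, an omission like this can be caught by a short check.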

Electrical engineers already use Claude Code to auto-generate reference designs in Zener from unstructured documentation, and those designs are then reviewed. But the environment is novel: it involves domain-specific tooling and requires deep subject matter expertise. That leaves room to improve both Claude’s agentic performance at generating reference designs and its general understanding of this electrical engineering task. Common failure modes include:

  • Missing nuances from the datasheet about how circuits should be configured
  • Misinterpreting reference schematic images
  • Misunderstanding or misusing Zener

When we uncover gaps in Claude’s capabilities on domain-specific tasks that require deep subject matter expertise, we can partner with experts in the field to teach Claude to do those tasks better. This knowledge is encoded in publicly released Claude models, so all users benefit, whether in Claude Code, claude.ai, or their own Claude-powered systems and applications.

Close-up of an engineer working with a printed circuit board designed with Claude’s help. Attribution: Diode Computers.

Scoping the problem

We partnered with Diode to understand and improve Claude’s ability to auto-generate reference designs. In this agentic task, Claude takes the documentation for a chip as input and produces a full reference design for it in Zener. To do this correctly, Claude must read through many pages of documentation, understand dense technical writing and figures, and write a configurable schematic that expresses all of the chip’s configurations and operating modes. Claude is given tools to read and write files and execute bash commands, along with access to the Zener compiler, the language documentation, and a few examples, but nothing else.
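
One way to picture a configurable schematic is as a function from operating mode to the parts that mode needs. This rough sketch is plain Python, not Zener, and assumes a hypothetical sensor with a selectable I2C or SPI interface and an optional interrupt line; the pin names, strapping rule, and part values are invented for illustration.

```python
from itertools import product

# Assumption: the hypothetical chip supports exactly these two interfaces.
INTERFACES = ("i2c", "spi")


def reference_design(interface, use_interrupt):
    """Return ancillary parts as {ref: (value, net_a, net_b)} for one configuration."""
    if interface not in INTERFACES:
        raise ValueError(f"unsupported interface: {interface}")

    # Decoupling capacitor, present in every configuration (illustrative value).
    parts = {"C1": ("100nF", "VDD", "GND")}

    if interface == "i2c":
        # I2C lines are open-drain, so they need pull-up resistors.
        parts["R1"] = ("4.7k", "VDD", "SDA")
        parts["R2"] = ("4.7k", "VDD", "SCL")
        # Hypothetical strapping rule: MODE high selects I2C.
        parts["R3"] = ("0R", "VDD", "MODE")
    else:
        # Hypothetical strapping rule: MODE low selects SPI.
        parts["R3"] = ("0R", "GND", "MODE")

    if use_interrupt:
        # Assumption: the interrupt output is open-drain and needs a pull-up.
        parts["R4"] = ("10k", "VDD", "INT")
    return parts


# Enumerate every configuration and list the parts each one uses.
for interface, use_interrupt in product(INTERFACES, (False, True)):
    print(interface, use_interrupt, sorted(reference_design(interface, use_interrupt)))
```

Two binary options already yield four distinct circuits, and each one has to agree with the datasheet.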

Determining whether a reference design is correct isn’t trivial either. Documentation often leaves the exact components and parameters required for operation underspecified, so more than one design can be valid. To handle this, each reference design is graded using a custom testbench: instead of making absolute assertions about the presence of individual components (e.g., “a 20uF capacitor between power and ground”), the testbench encodes higher-level requirements (e.g., “at least 22uF of capacitance between power and ground”). This keeps the signal the model gets accurate without being overly restrictive.
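
The difference between the two styles of check can be sketched in a few lines. This is an illustration rather than Diode’s testbench: the `Capacitor` type, net names, and candidate designs are hypothetical, both checks target 22uF so they can be compared directly, and only capacitors placed directly across the two nets are counted.

```python
from dataclasses import dataclass


@dataclass(frozen=True)
class Capacitor:
    """Hypothetical capacitor model; integer nF avoids float rounding."""
    nanofarads: int
    nets: frozenset


RAILS = frozenset({"VDD", "GND"})  # assumed names for power and ground


def has_exact_part(caps, nanofarads, nets):
    """Absolute assertion: one capacitor of exactly this value must exist."""
    return any(c.nanofarads == nanofarads and c.nets == nets for c in caps)


def meets_minimum(caps, nanofarads, nets):
    """Higher-level requirement: capacitors across the same nets are in
    parallel, so their values add, and the sum must reach the minimum."""
    return sum(c.nanofarads for c in caps if c.nets == nets) >= nanofarads


# Invented candidate designs.
designs = {
    "single": [Capacitor(22_000, RAILS)],
    "split": [Capacitor(10_000, RAILS), Capacitor(10_000, RAILS), Capacitor(4_700, RAILS)],
    "too_small": [Capacitor(10_000, RAILS)],
}

for name, caps in designs.items():
    print(name, has_exact_part(caps, 22_000, RAILS), meets_minimum(caps, 22_000, RAILS))
# single True True
# split False True
# too_small False False
```

The "split" design totals 24.7uF, so it satisfies the requirement even though the exact-part check rejects it. The sketch uses nominal values and ignores effects such as tolerance and DC bias derating.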

With a well-defined task and clear criteria for success and failure, we worked with Diode to improve the training of Sonnet 4.5 and subsequent Claude models so that they are better at auto-generating reference designs for circuit boards.

Benchmarking the outcome

To benchmark Claude’s performance on this task, we used a test set of generated reference designs in a blind head-to-head evaluation using Claude Opus 4.1, Claude Sonnet 4, and Claude Sonnet 4.5. We found that Claude Sonnet 4.5’s reference designs were preferred by Diode’s electrical engineers 8 out of 10 times. Compared to other models, Claude Sonnet 4.5 was more likely to pick up on small nuances in the documentation material and was better at following the conventions and semantics of their toolchain.

In blind head-to-head evaluations, Diode's electrical engineers preferred Sonnet 4.5's reference designs over those from Opus 4 (60% vs 40%) and Sonnet 4 (82% vs 18%).
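
A blind head-to-head comparison is commonly run by hiding which model produced which design and randomizing their order. Here is a minimal sketch, assuming a forced choice with no ties; the `preference_rate` helper, the stand-in judge, and the numbers are hypothetical and are not the procedure or data behind the results reported here.

```python
import random


def preference_rate(pairs, judge, rng):
    """Hypothetical helper: fraction of pairs where the candidate design wins.

    pairs: list of (candidate_design, baseline_design)
    judge: sees two unlabeled designs and returns "left" or "right"
    """
    wins = 0
    for candidate, baseline in pairs:
        # Randomize the order so position does not reveal the model.
        swapped = rng.random() < 0.5
        left, right = (baseline, candidate) if swapped else (candidate, baseline)
        # Map the judge's choice back to the model that produced the design.
        candidate_side = "right" if swapped else "left"
        if judge(left, right) == candidate_side:
            wins += 1
    return wins / len(pairs)


def toy_judge(left, right):
    """Stand-in for a human reviewer: picks the larger number."""
    return "left" if left > right else "right"


# Synthetic scores standing in for designs; not real evaluation data.
toy_pairs = [(9, 5), (4, 7), (6, 2), (8, 3)]
print(preference_rate(toy_pairs, toy_judge, random.Random(0)))  # 0.75
```

Under a forced choice, the two models’ rates sum to 100%, and a judge who picks by position alone would average 50%.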

Future directions

The partnership with Diode can be replicated with companies in any domain or industry where Claude is deployed agentically on tasks with clear success and failure criteria. Anthropic is constantly improving Claude to make it the best virtual collaborator across the broadest set of domains and industries. Tasks that require deep subject matter expertise and domain-specific processes, tools, and workflows are great candidates for closer collaboration with Anthropic.

If you are interested in partnering with Anthropic to improve future versions of Claude, please fill out this form and we’ll be in touch.

Acknowledgements

This article was written in collaboration between Davide Asnaghi and Lenny Khazan of Diode Computers, and Connor Jennings, David Hershey and Nicholas Marwell of Anthropic.
