Maximizing the value of your Claude Code sessions

How to run efficient sessions that get the most value from every token.

  • Product: Claude Code
  • Author: Lydia Hallie
  • Date: August 14, 2026
  • Reading time: 4 min

TL;DR

  • Run /clear between tasks. This keeps irrelevant context from earlier tasks from being sent back to the model, which can reduce token usage.
  • Set your model and effort level before you start. Changing either one mid-conversation can bust your prompt cache, which can increase token cost.
  • @-mention files instead of naming them. The file gets attached to your message directly, which saves a Read call, or a search if Claude has to go find it.
  • Add quiet flags to noisy commands, or run them in a subagent. Command output is added to the conversation just like a file, and stays there for the rest of the session.
  • Run /context once in a fresh session. It shows what's loaded (CLAUDE.md, MCP tool definitions), so you can cut out anything unnecessary.
  • Run /compact before you take a break from your keyboard. The prompt cache expires after an hour on a subscription (five minutes on an API key), and summarizing a conversation is much cheaper while it's still cached.

Maximizing value

Until pretty recently, the tools you wrote code with were a flat fee (or free). Your editor cost the same whether you fixed one test or fifty that afternoon, so an individual task didn't really have a price of its own.

With agentic coding tools like Claude Code, it does. The same completed task can also cost different amounts depending on how you use the tool.

In one session, Claude reads the test and the file it covers, makes the edit, and is done in a handful of turns. In another, it greps around the repo first, reads a dozen files on its way to the same two, and every one of those turns also drags along everything else that's been read into the conversation since this morning.

It's the same fix, but you spent a different number of tokens on it, and in the second session the model also had to think about ten files it didn't need.

Being efficient with tokens doesn't mean using fewer of them overall. It means making sure the ones you do use go towards the thing you actually asked for.

So let's look at what decides the price of a token, then what decides how many of them a session sends, and along the way, what that means for how you run a session.

What decides the price of a token

You're billed per token, but what you're actually paying for is inference: the time it takes a GPU (or a TPU, or whatever the model happens to be running on) to run the model over your tokens.

Three things decide how much of that time a token takes: which model you're running, whether it's an input token (going in) or an output token (coming out), and whether it was cached.

Model

A bigger model does more work on both input and output tokens. Which model is worth it for which kind of work is a topic on its own, and we covered it in Choosing a Claude model and effort level in Claude Code.

For this post, all you need to know is that everything else we're about to cover gets multiplied by the model's price: use a larger model when the problem is genuinely hard or ambiguous, and a smaller one when the work is routine.

[Figure: curves are for illustration purposes only. They do not represent real benchmark data.]

Input and output tokens

A request goes through the GPU in two phases, and they cost different amounts.

First, during prefill, the model reads your request and context: the system prompt, your CLAUDE.md, your message, and everything that's been added to the conversation since (the files Claude has read and the output of the commands it ran). Those are your input tokens.

Then, during decode, it writes output tokens: its thinking, the tool calls it makes, and the text you see. This happens one token at a time; a 200-token response is 200 runs of the model, one after the other. Per token, decode keeps the GPU busy for a lot longer, which is why output is priced at roughly 5x input.
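To get a feel for that ratio, here's a minimal sketch of the price of an uncached request. It assumes the multiplier is exactly 5x and counts everything in units of one input token rather than dollars; the function name is made up for illustration.

```python
# Assumed units: 1.0 is the price of one uncached input token.
INPUT_PRICE = 1.0
OUTPUT_PRICE = 5.0 * INPUT_PRICE  # assumption: "roughly 5x" taken as exactly 5x


def uncached_cost(input_tokens: int, output_tokens: int) -> float:
    """Hypothetical helper: prefill cost plus decode cost, with no caching."""
    return input_tokens * INPUT_PRICE + output_tokens * OUTPUT_PRICE


print(uncached_cost(1_000, 0))  # 1000.0
print(uncached_cost(0, 200))    # 1000.0
```

Under those assumptions, a 200-token response costs as much as reading 1,000 fresh tokens.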

A lot of the output tokens in a session are thinking tokens, and how much thinking the model does per turn is what the effort level controls. Like the model, the level you pick with /effort sticks around as your default for the next session too.

“Tip: run /model and /effort once in a fresh session to see what you're actually on. Both remember whatever you picked last time, and you want that decision to be deliberate.”

“Tip: if you already know a session is going to be grunt work, MAX_THINKING_TOKENS=0 claude turns thinking off for that one session (except on Fable 5), which is the step below /effort low.”

Prompt caching

If a request starts with exactly the same tokens as a request the server just saw, the state for that shared beginning comes out the same, so the server can keep it around from last time and only prefill whatever comes after it. This is called prompt caching.
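One way to picture it is as a longest-common-prefix check. This is a toy model, not how the server is actually built: each string stands in for a chunk of tokens, and the function name and chunk labels are hypothetical.

```python
def split_request(cached: list[str], request: list[str]) -> tuple[int, int]:
    """Hypothetical helper: return (chunks read from cache, chunks to prefill)."""
    shared = 0
    for old, new in zip(cached, request):
        if old != new:
            break  # the first difference ends the match, even if later chunks agree
        shared += 1
    return shared, len(request) - shared


# Made-up labels; each one stands in for a chunk of tokens.
first = ["tools", "system", "CLAUDE.md", "message"]
appended = first + ["read-call", "file"]
edited = ["tools", "system-v2", "CLAUDE.md", "message", "read-call", "file"]

print(split_request(first, appended))  # (4, 2)
print(split_request(first, edited))    # (1, 5)
```

Adding to the end reuses everything that was there before. Changing something near the front means even the unchanged chunks behind it get prefilled again.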

Reading from the cache costs 0.1x the input price, because the server loads the state instead of computing it. Writing tokens into the cache costs more than normal input, up to 2x, since the server also has to hold on to the state afterwards. But the write happens once per token, and the 0.1x reads happen on every turn after it.
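A quick back-of-the-envelope sketch shows how soon the write pays for itself. It assumes the worst-case 2x write price and a cache that never expires between turns; the function names are invented for the example.

```python
# Prices per token, relative to normal input (1.0).
WRITE = 2.0  # assumption: the worst case, "up to 2x"
READ = 0.1


def cost_with_cache(turns: int) -> float:
    """Hypothetical helper: one write, then a read on every later turn."""
    return WRITE + READ * (turns - 1)


def cost_without_cache(turns: int) -> float:
    """Hypothetical helper: full input price on every turn."""
    return float(turns)


# First turn count at which caching comes out cheaper.
break_even = next(
    n for n in range(1, 100) if cost_with_cache(n) < cost_without_cache(n)
)
print(break_even)                     # 3
print(round(cost_with_cache(40), 1))  # 5.9
```

So even at 2x, a token that gets sent three times is already cheaper cached, and over 40 turns it costs about 5.9 instead of 40.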

Claude Code manages the prompt cache on every request, so there's nothing to turn on. You can break it, though, so it's worth knowing what causes those cost spikes and how to avoid them.

Say we type "fix the failing test in utils.test.ts". Here's what Claude Code sends for it:

  1. Claude Code assembles the first request out of the system prompt (tool definitions included), your CLAUDE.md, and your message, and sends it off (input tokens). Nothing is in the cache yet, so all of it gets prefilled and written into the cache.
  2. The model can't fix a test it hasn't seen, so it thinks for a moment and responds with a Read call for utils.test.ts (output tokens). Claude Code reads the file, appends it to the conversation, and sends the whole thing again (input tokens). This time everything from request 1 is read back out of the cache at a tenth of the price, and the only thing prefilled at full price is what's new: the Read call and the file.
  3. Now the model wants the file under test (output). Another Read, another append, and everything goes out again: requests 1 and 2 from the cache, the second file at full price (input).
  4. The model responds with an Edit (output). Claude Code applies it, appends the result, and sends everything again. Same story: the Edit and its result are new, everything in front of them is a cache read (input).
  5. The model runs npm test (output). Claude Code appends the test output and sends everything again, with the test output as the only new part (input).
  6. The tests pass, and the model responds with a short summary (output). No tool call means nothing to append and no request 6, so we're done.

That's five requests for one small fix, and every one of them contained the entire conversation up to that point. A typical turn is lopsided: tens of thousands of tokens going in, a few hundred coming out. But only what's new in that turn gets prefilled at full price.

That's the whole per-turn bill: cache reads on the history, full input price on whatever's new, and the output price on the response.
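Here's that bill sketched for the five requests in the example. The token counts are made up, costs are in units of one input token, and new input is charged at 1x, which leaves out the cache write premium to keep the arithmetic simple.

```python
READ, NEW, OUTPUT = 0.1, 1.0, 5.0  # assumption: no cache write premium on NEW

# Made-up (new input tokens, output tokens) for each of the five requests.
requests = [
    (20_000, 100),  # system prompt, CLAUDE.md, message -> Read call
    (1_500, 100),   # Read call + test file             -> Read call
    (2_500, 400),   # Read call + file under test       -> Edit
    (600, 50),      # Edit + its result                 -> npm test
    (700, 150),     # test call + test output           -> summary
]


def session_bill(reqs: list[tuple[int, int]], history_price: float) -> int:
    """Hypothetical helper: sum the per-turn bill across all requests."""
    history, total = 0, 0.0
    for new, out in reqs:
        total += history * history_price + new * NEW + out * OUTPUT
        history += new  # what was new this turn is history on the next one
    return round(total)


print(session_bill(requests, READ))  # 38310
print(session_bill(requests, NEW))   # 119400
```

The second call charges the history at full price, which is what the same fix would cost in this model with no cache at all.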

“This applies on a subscription too. You don't see these prices directly, but the same requests are what draw down your limits.”

The cache has to match from the very start of the request forward, and requests always go out in the same order: tool definitions, then the system prompt, then the conversation (with CLAUDE.md at the front of it).

If anything in that prefix changes, everything behind it gets prefilled again. A tool result appended to the end of the conversation is the ideal case, since nothing is behind it. What throws the cache away is anything that changes the request further towards the front, or changes what the cache is keyed on:

  • /model: every model has its own cache, so on the next turn the entire conversation gets prefilled again at full price. (This includes opusplan, which switches models every time you go in or out of plan mode.)
  • /effort: the effort level is part of what the cache is keyed on too, so it's the same story. It's why both /model and /effort ask you to confirm when you switch in the middle of a conversation.
  • Fast mode: also part of the key, and the re-prefill happens at fast mode prices, so if you're going to turn it on, turn it on at the start. (Turning it off again is free, cache-wise.)
  • /compact: the conversation gets replaced with a shorter one, so nothing in it matches anymore (the system prompt in front of it survives). Writing the summary itself is cheap as long as the old conversation is still in the cache, so it's a lot cheaper before a long break than after one.
  • Time: every turn resets the clock, but the cache expires after an hour on a subscription or five minutes on an API key (ENABLE_PROMPT_CACHING_1H=1 makes it an hour). Come back later than that, and the next turn prefills the whole conversation again. Resuming an old session almost always does too: the cache is usually gone by then, and the system prompt gets rebuilt at launch anyway.
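The list above can be sketched as a single check: will the next turn find the conversation in the cache? This only restates those rules and isn't Claude Code's actual logic; the class, function, field names, and sample values are all hypothetical.

```python
from dataclasses import dataclass, replace


@dataclass(frozen=True)
class Settings:
    """Hypothetical stand-in for the settings the cache is keyed on."""
    model: str
    effort: str
    fast_mode: bool = False


def conversation_cached(
    prev: Settings,
    nxt: Settings,
    idle_minutes: float,
    ttl_minutes: float = 60,  # 60 on a subscription, 5 on an API key
    compacted: bool = False,
) -> bool:
    if idle_minutes > ttl_minutes:
        return False  # Time: the cache has expired
    if compacted:
        return False  # /compact: the conversation was replaced
    if (prev.model, prev.effort) != (nxt.model, nxt.effort):
        return False  # /model or /effort changed
    if nxt.fast_mode and not prev.fast_mode:
        return False  # turning fast mode on; turning it off is free
    return True


now = Settings(model="sonnet", effort="low")  # sample values
print(conversation_cached(now, now, idle_minutes=10))                         # True
print(conversation_cached(now, now, idle_minutes=10, ttl_minutes=5))          # False
print(conversation_cached(now, replace(now, effort="high"), idle_minutes=1))  # False
```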

None of this means you should never switch models or effort. It means there are cheap moments to do it (the start of a session, or right after a /clear) and expensive ones (the middle of a long conversation).

“Tip: if the last few turns went somewhere you don't want to keep, /rewind to just before them instead of running /compact. Rewinding only cuts those turns off the end, so everything before them is still cached and it costs nothing. Compacting rewrites the whole conversation, so it always costs something.”
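To put rough numbers on "always costs something", here's a sketch of what a /compact might cost with a warm cache and with an expired one. The conversation and summary sizes are invented, costs are in units of one input token, and treating a compact as "read the history, write a summary, prefill the summary" is a simplifying assumption.

```python
READ, NEW, OUTPUT = 0.1, 1.0, 5.0  # relative to one input token


def compact_cost(history: int, summary: int, cached: bool) -> int:
    """Hypothetical helper modeling /compact as three assumed steps."""
    read_history = history * (READ if cached else NEW)
    write_summary = summary * OUTPUT
    prefill_summary = summary * NEW  # the next turn starts from the summary
    return round(read_history + write_summary + prefill_summary)


# Made-up sizes: an 80,000-token conversation and a 2,000-token summary.
print(compact_cost(80_000, 2_000, cached=True))   # 20000
print(compact_cost(80_000, 2_000, cached=False))  # 92000
```

A /rewind has none of those three steps: no summary to write, and the shorter conversation is still a prefix of the cached one.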

What decides how many tokens a session sends

The main thing to know here is that nothing gets sent just once. Everything that ends up in the conversation (a file Claude read, the output of a command it ran) gets sent again on every turn after it, for the rest of the session.

It's cached, so each of those re-sends is cheap. But cheap isn't free, and all of it takes up room in the context the model has to think around on every turn.

That's really the whole cost model of a session: how many tokens end up in the context, how many turns they stay there, and how many contexts you're running at the same time.
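Those three factors fit in a few lines. This is a rough sketch of the input side only, assuming every re-send is a 0.1x cache read and ignoring the cache write premium; the sizes, turn counts, and function names are made up.

```python
def carry_cost(tokens: int, later_turns: int) -> float:
    """Hypothetical helper: full price once, then 0.1x on every later turn."""
    return tokens * (1.0 + 0.1 * later_turns)


def input_cost(contexts: list[list[tuple[int, int]]]) -> int:
    """Hypothetical helper: sum every (tokens, later_turns) item in every context."""
    return round(sum(carry_cost(t, n) for items in contexts for t, n in items))


# Made-up items: a file read early on, and a test run later in the session.
one_context = [(5_000, 30), (2_000, 10)]

print(input_cost([one_context]))               # 24000
print(input_cost([one_context, one_context]))  # 48000
```

In this model, a 5,000-token file that sticks around for 30 more turns ends up costing four times its size.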

What ends up in the context

Part of what's in the context is there before you type anything: the tool definitions, the system prompt, CLAUDE.md, and whatever else gets loaded at startup.

“Tip: run /context in a fresh session to see what's in there before you've typed anything. Keep the instructions in CLAUDE.md specific, and move the ones that only apply to a single workflow into skills, which only get loaded when they're used. If there's an MCP server you don't need in this session, turn it off with /mcp.”

Nearly everything else that gets added during the session is tool results: the files Claude reads, and the output of the commands it runs.

How much Claude reads mostly comes down to how much it has to figure out on its own. If you say "the tests are failing", it first has to find out which tests: a grep or two, a few files opened to see which one is relevant, and all of those results stay in the context long after they've stopped being useful.

"Fix the failing test in utils.test.ts" skips the searching and costs one Read call for the file, and "Fix the failing test in @utils.test.ts" doesn't cost the Read call either.

“Tip: when you're referring to a file, @-mention it instead of typing the path. Claude Code attaches the file to your message before anything gets sent, so it's in the very first request and there's no Read call for it. The file itself takes up the same room in the context either way, so you only need to mention it once per conversation: it stays there, and @-mentioning it again on a later turn generally attaches a second copy.”
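Here's a sketch comparing the three prompts above, up to the point where the model has the test file in front of it. All token counts are invented, costs are in units of one input token, and it assumes each tool call is its own request with the history read from the cache.

```python
READ, NEW, OUTPUT = 0.1, 1.0, 5.0  # relative to one input token
CALL = 100  # assumed size of one tool call, in tokens


def cost_until_file_seen(first_request: int, results: list[int]) -> tuple[int, int]:
    """Hypothetical helper: return (cost so far, tokens left in the context)."""
    cost, history = first_request * NEW, first_request
    for result in results:
        new = CALL + result  # the call and its result get appended together
        cost += CALL * OUTPUT + history * READ + new * NEW
        history += new
    return round(cost), history


# Made-up sizes: 20,000-token first request, 1,500-token test file.
vague = cost_until_file_seen(20_000, [800, 3_000, 1_500])  # grep, wrong file, test
named = cost_until_file_seen(20_000, [1_500])              # one Read call
mentioned = cost_until_file_seen(20_000 + 1_500, [])       # attached up front

print(vague)      # (33590, 25600)
print(named)      # (24100, 21600)
print(mentioned)  # (21500, 21500)
```

The second number matters too: whatever the search left behind gets re-sent on every later turn.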

The other thing that fills up the context is the output of the commands Claude runs. Every time it runs your tests, a build, or a git log, whatever that prints gets appended to the conversation just like a file it read, and stays there for the same number of turns.

Really big outputs are actually fine: past 30,000 characters, Claude Code writes the output to a file and only puts a short preview and the path in the conversation (set BASH_MAX_OUTPUT_LENGTH if you want to change that limit).

The problem is everything under that. A test runner that prints 400 passing tests one line at a time comes in under the limit, and those 400 lines are now part of every remaining turn.
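A small sketch of that cutoff, using an invented test-runner line format:

```python
LIMIT = 30_000  # characters


def lands_in_context(output: str) -> str:
    """Hypothetical helper: how much of the output lands in the conversation."""
    if len(output) > LIMIT:
        return "a short preview and the file path"
    return f"all {len(output)} characters"


def fake_test_run(tests: int) -> str:
    """Invented format: 35 characters per passing test (for up to 1,000 tests)."""
    return "".join(f"PASS  src/utils.test.ts > case {i:03d}\n" for i in range(tests))


print(lands_in_context(fake_test_run(400)))    # all 14000 characters
print(lands_in_context(fake_test_run(1_000)))  # a short preview and the file path
```

The smaller run is the one that leaves more behind.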

Claude will often take care of this for you with flags and tail, and if you'd rather not leave it up to Claude, there's a small hook in the docs that rewrites noisy commands before they run so only the lines that matter come back.
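This isn't the hook from the docs, just a minimal sketch of the filtering idea: keep the lines that look like failures plus the tail, and drop the rest. The function name, the keywords, and the log format are assumptions you'd adjust for your own test runner.

```python
def quiet(output: str, keep: tuple[str, ...] = ("FAIL", "Error"), tail: int = 1) -> str:
    """Hypothetical filter: matching lines, plus the last `tail` lines."""
    lines = output.splitlines()
    cut = max(len(lines) - tail, 0)
    matches = [line for line in lines[:cut] if any(word in line for word in keep)]
    return "\n".join(matches + lines[cut:])


# Invented log: 399 passing tests, one failure, and a summary line.
results = [f"PASS case {i}" for i in range(400)]
results[17] = "FAIL case 17"
log = "\n".join(results + ["1 failed, 399 passed"])

print(quiet(log))
# FAIL case 17
# 1 failed, 399 passed
```

Keeping the tail regardless of keywords means a summary printed at the end survives even when nothing failed.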

“Tip: put the two or three commands you run all day in CLAUDE.md, quiet flags included, the way you'd type them yourself ("run a single test file with npx vitest run <file> --reporter=dot"). It's a small addition, but it saves a turn and a few hundred lines of output in every session after it.”

How many turns it stays there

One long session costs more than the same work spread over a few short ones, and by more than you'd think, because turn 40 is also re-reading the 39 turns before it. You want the context in your session to be short and relevant, so don't carry one task's context into the next: /clear when you start something new, and /compact when the earlier part of the same task is done.
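Here's a rough sketch of the input cost of 40 turns in one session versus four sessions of ten. It assumes a 20,000-token startup context and 2,000 new tokens per turn (both made up), 0.1x cache reads, and that each fresh session pays full price for its startup context again.

```python
STARTUP = 20_000  # assumed: tools, system prompt, CLAUDE.md
PER_TURN = 2_000  # assumed: new tokens added on each turn


def session_input_cost(turns: int) -> int:
    """Hypothetical helper: input cost in units of one uncached token."""
    history, total = 0, 0.0
    for turn in range(turns):
        new = PER_TURN + (STARTUP if turn == 0 else 0)
        total += 0.1 * history + new  # cache read on the history, full price on new
        history += new
    return round(total)


print(session_input_cost(40))      # 334000
print(4 * session_input_cost(10))  # 268000
```

Because each turn re-reads all the turns before it, the cache reads grow with the square of the session length, so the gap keeps widening as the session gets longer.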

“Tip: /rename before you /clear if you'll want the session back later. When you /compact, tell it what to keep, or put a "Compact instructions" section in CLAUDE.md if it's always the same thing. And if you're on a 1M model and would rather have the auto-compact safety net where it used to be, /autocompact 200k puts it back (needs Claude Code v2.1.221+).”

Keep an eye on turns that happen when you're not typing, too. A /loop fires as a full turn in the session you set it up in, carrying that whole conversation with it every time, and if the cache has expired since the last turn, it's a cache miss on top. Start a fresh session in another terminal and run the loop from there.
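A sketch of what carrying the conversation costs a loop, with made-up context sizes and intervals. It assumes a one-hour cache, no other turns between runs, and a context that doesn't grow while the loop is going.

```python
def loop_history_cost(context: int, runs: int, interval_min: int, ttl_min: int = 60) -> int:
    """Hypothetical helper: cost of re-sending the context on every run."""
    price = 0.1 if interval_min <= ttl_min else 1.0  # cache read vs. full prefill
    return round(context * price * runs)


# Made-up sizes: a 120,000-token working session vs. a 20,000-token fresh one.
print(loop_history_cost(120_000, runs=8, interval_min=30))  # 96000
print(loop_history_cost(120_000, runs=8, interval_min=90))  # 960000
print(loop_history_cost(20_000, runs=8, interval_min=90))   # 160000
```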

Subagents

The other way to keep something out of your context is to have it happen in a different one, which is what subagents are for. A subagent gets its own context window, with its own system prompt, the tools, and your CLAUDE.md, but not your conversation. It runs its own turns, and the only thing that comes back to the main session is its answer. Everything else is thrown away once it's done.

The downside of not having your conversation is that a subagent sometimes has to re-read things the main session already had, and it's paying for its own turns while it does. For a small job it's just overhead.

It pays off when a job produces a lot of output you don't need to keep, like going through a log. Claude will often reach for one on its own for that kind of thing, and you can ask for one directly when it doesn't ("go through this log in a subagent"). Just keep in mind that the main session only gets back what the subagent chose to report.
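To see where the trade-off tips, here's a simplified comparison. It assumes the subagent runs on the same model, needs two requests, starts from a 10,000-token context, and sends back a 300-token answer. Those numbers and the function names are invented, and costs are in units of one input token.

```python
READ, OUTPUT = 0.1, 5.0          # relative to one input token
STARTUP, ANSWER = 10_000, 300    # assumed subagent context and answer sizes


def inline_cost(job: int, later_turns: int) -> int:
    """Hypothetical helper: the job's output stays in the main context."""
    return round(job * (1 + READ * later_turns))


def subagent_cost(job: int, later_turns: int) -> int:
    """Hypothetical helper: only the answer stays in the main context."""
    own_turns = STARTUP + (STARTUP * READ + job) + ANSWER * OUTPUT
    carried = ANSWER * (1 + READ * later_turns)
    return round(own_turns + carried)


print(inline_cost(15_000, 30), subagent_cost(15_000, 30))  # 60000 28700
print(inline_cost(500, 30), subagent_cost(500, 30))        # 2000 14200
```

With these numbers the subagent roughly halves the cost of a big log, while for the small job its startup overhead makes it about seven times more expensive.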

“Tip: if there's a noisy job you hand off over and over, give it a subagent definition of its own with model: haiku (or sonnet). Otherwise it runs on whatever your main session is running on.”
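A definition like that might look roughly like this. The name log-reader, the description, and the prompt are made up, and the file location (.claude/agents/log-reader.md) and every field other than model are assumptions worth checking against the subagent docs.

```markdown
---
# Hypothetical subagent; assumed location: .claude/agents/log-reader.md
name: log-reader
description: Goes through long logs and reports only the failures.
model: haiku
---

Read the log you're given. Report each distinct error once, with its line
number and the few lines around it. Leave out everything that succeeded.
```

Since the answer is all the main session gets, it helps to spell out in the prompt exactly what that answer should contain.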

Where to look first

Of everything above, four things are worth keeping an eye on, roughly in order of how much they cost:
