Meet the winners of the Built with Opus 4.7 Claude Code hackathon

From medical training and electronics repair to coding education and factory maintenance, see the projects built by the winners of our latest virtual hackathon.

  • Product: Claude Code
  • Date: June 15, 2026
  • Reading time: 18 min

Last week, we hosted Claude Build Day, our latest hackathon, where builders gathered in San Francisco to put their ideas to work using Claude Opus 4.8.

While we wait to see what they built, we chatted with the winners of our Built with Opus 4.7 hackathon about their projects. They tackled medical training, electronics repair, computer science education, interactive play, home repair, and factory maintenance.

Congratulations to the winners and to everyone who participated! We hope their ideas will inspire you.

First place: Medkit, Bedirhan Keskin

Bedirhan Keskin, an Istanbul-based physician turned software engineer, used Claude Managed Agents to build Medkit, a learning tool for medical residents and junior doctors that simulates real-life patient encounters in a gamified clinic.

"When you're alone in an emergency department with 50 patients waiting and you realize there are cases you never practiced in medical school, you end up practicing them on real patients in real time," says Bedirhan.

With Medkit, medical students practice on simulated patients: they take a medical history, order labs, read imaging, make a diagnosis, and prescribe treatment. At the end, an agentic grader assesses the full encounter against the same published clinical guidelines that a board examiner would use.
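
One simple way to picture that grading step is a weighted checklist. Here is a minimal sketch, assuming a model has already turned the encounter into a set of named actions. The `Criterion` type, the action names, the weights, and the "critical step" rule are all hypothetical; they are not Medkit's code or a real clinical guideline.

```python
from dataclasses import dataclass


@dataclass(frozen=True)
class Criterion:
    """Hypothetical rubric item, for illustration only."""
    action: str     # step the guideline expects
    weight: int     # relative importance of the step
    critical: bool  # missing a critical step fails the encounter


def grade(actions_taken: set[str], rubric: list[Criterion]) -> dict:
    """Score one encounter against a weighted checklist."""
    missed = [c for c in rubric if c.action not in actions_taken]
    total = sum(c.weight for c in rubric)
    earned = total - sum(c.weight for c in missed)
    return {
        "score": earned / total,
        "passed": not any(c.critical for c in missed),
        "missed": [c.action for c in missed],
    }


# Assumed rubric: the actions and weights are made up.
RUBRIC = [
    Criterion("take_history", 2, False),
    Criterion("order_labs", 3, True),
    Criterion("read_imaging", 2, False),
    Criterion("prescribe_treatment", 3, True),
]

result = grade({"take_history", "order_labs", "prescribe_treatment"}, RUBRIC)
print(result)  # {'score': 0.8, 'passed': True, 'missed': ['read_imaging']}
```

Returning the missed steps alongside the score gives the learner something specific to practice next.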

Bedirhan built Medkit across four separate Claude Code sessions (voice engine, content generation, 3D game layer, and core app), keeping each context clean while making progress on all four at once. He followed a “talk, don’t type” approach, working almost entirely by voice.

Medkit is already gaining traction, with three medical faculties and a pharma company, all based in Istanbul, set to start running pilots in the coming weeks.

Advice to other builders: Work with Claude as a thought partner, not just a coding agent.

Bedirhan’s first instinct was to self-host the voice engine, but Claude suggested using a cloud provider to move faster. “What I value most about Claude is it’s not just a code generator, but a thought partner helping me see options I'd otherwise miss,” he says.

Medkit on GitHub

Second place: Wrench Board, Alexis Chapellier

Alexis Chapellier from Reignier-Ésery, France, spent years fixing electronics before creating RepairMind, an AI-powered management platform for repair shops. His Opus 4.7 hackathon project, Wrench Board, helps independent technicians figure out complex repairs. Users drop in a schematic and a boardview and describe the symptoms, and the agent creates a unified electrical graph, reasons over it, points to the exact pad to probe, reads measurements, and updates its hypotheses until it diagnoses the issue.
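
To make that probe-measure-update loop concrete, here is a rough sketch that swaps in a plain Bayesian update for the agent's reasoning. It picks the test point whose reading is hardest to predict, then reweights the candidate faults. The fault names, test points, and probabilities are invented for illustration and say nothing about how Wrench Board is actually built.

```python
def next_probe(beliefs: dict, p_low: dict, done: set) -> str:
    """Heuristic: pick the unprobed pad whose outcome is closest to 50/50."""
    def distance_from_even(pad: str) -> float:
        p = sum(beliefs[f] * p_low[pad][f] for f in beliefs)
        return abs(p - 0.5)
    return min((pad for pad in p_low if pad not in done), key=distance_from_even)


def update(beliefs: dict, p_low: dict, pad: str, read_low: bool) -> dict:
    """Apply Bayes' rule for one measurement and renormalize."""
    weighted = {}
    for fault, prior in beliefs.items():
        p = p_low[pad][fault]
        weighted[fault] = prior * (p if read_low else 1 - p)
    total = sum(weighted.values())
    return {fault: w / total for fault, w in weighted.items()}


# Assumed data: prior belief in each hypothetical fault.
priors = {"shorted_cap": 0.5, "dead_regulator": 0.3, "open_fuse": 0.2}
# Assumed data: probability that a pad reads low, given each fault.
P_LOW = {
    "TP1": {"shorted_cap": 0.9, "dead_regulator": 0.9, "open_fuse": 0.9},
    "TP2": {"shorted_cap": 0.9, "dead_regulator": 0.1, "open_fuse": 0.1},
    "TP3": {"shorted_cap": 0.9, "dead_regulator": 0.9, "open_fuse": 0.1},
}

pad = next_probe(priors, P_LOW, done=set())
posterior = update(priors, P_LOW, pad, read_low=True)
print(pad, max(posterior, key=posterior.get))  # TP2 shorted_cap
```

TP1 reads low equally often under every fault, so probing it would teach the technician nothing; TP2 splits the candidates.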

Alexis prototyped Wrench Board in Claude Design, separating the app’s responsibilities (design, schematic ingestion, boardview, diagnostic agent) and producing first a spec and then a plan for each one. He executed in Claude Code’s multi-agent mode, benchmarking at every step by running five or six agents in parallel during debugging, with one dedicated agent per domain.

Alexis’s big bet was on Opus 4.7’s new ability to understand visual schematics; he says he knew it was working when he asked the model to trace a power path on a motherboard.

“I watched Wrench Board’s boardview light up step by step, arrows appearing, components getting pointed at, names surfacing. At that moment, I understood the idea was holding up,” he says.
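
Reading the schematic is the hard part. Once the board exists as a graph, a power path is a route through it. This small sketch uses breadth-first search over a made-up board; the net and component names are hypothetical, and the search is our stand-in rather than Wrench Board's method.

```python
from collections import deque
from typing import Optional


def trace_path(graph: dict, source: str, target: str) -> Optional[list]:
    """Breadth-first search: return the path with the fewest hops, or None."""
    queue = deque([[source]])
    seen = {source}
    while queue:
        path = queue.popleft()
        if path[-1] == target:
            return path
        for node in graph.get(path[-1], []):
            if node not in seen:
                seen.add(node)
                queue.append(path + [node])
    return None


# Assumed board: each net or component maps to what it feeds downstream.
BOARD = {
    "VBAT": ["F1"],
    "F1": ["VIN"],
    "VIN": ["C1", "U1"],
    "C1": ["GND"],
    "U1": ["3V3"],
    "3V3": ["U2"],
}

route = trace_path(BOARD, "VBAT", "U2")
print(" -> ".join(route))  # VBAT -> F1 -> VIN -> U1 -> 3V3 -> U2
```

Because the result is an ordered list, a boardview could highlight it one hop at a time.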

Wrench Board’s next phase is to build a community of electronics repairers who want to try the app and experts who can enrich it with their field experience. His Claude credits will go toward RepairMind, those first users, and the infrastructure currently in progress.

“This hackathon is proof that a self-taught person coming out of a repair shop can ship an ambitious system in five days,” says Alexis, who was applying for “survival jobs” when he entered. “Claude Code amplifies whoever has an idea and the endurance to execute on it, regardless of their starting point.”

Advice to other builders: Go deep in the brainstorm and push back on the model.

Alexis uses Superpowers, a skills framework integrated into Claude that structures the brainstorm-then-plan steps, sometimes running brainstorms in parallel to make progress on different fronts. He starts in Claude Design, then hands off to Claude Code using the built-in button that shares the project directly, and pushes the model when it tells him no.

“During the hackathon, Claude told me several times that this or that wouldn't fit in the time available. In reality, I had plenty of time,” he says. “You have to know how to tell it, ‘I'm going to try anyway.’”

Wrench Board on GitHub

Third place: Maieutic, Paula Vásquez-Henríquez

Paula Vásquez-Henríquez, who teaches computer science at Universidad del Desarrollo in Concepción, Chile, says that over the past two years she has seen more students pass tests without understanding their own code.

“Students now use AI to manufacture code, but they have no idea what the code does,” she says. “They never learn to state a problem precisely, to draft a plan before coding, or to read their own code critically and notice where it drifted from what they intended. The autocomplete delivers working code before they've even finished forming the question, so the metacognitive loop, the thinking-about-your-thinking that actually creates a programmer, never closes. They graduate able to generate code but not reason about it.”

Paula, whose PhD research in artificial intelligence focuses on student–AI interaction patterns, entered the hackathon to tackle this problem from both the student's and the instructor's perspective.

Maieutic is an IDE designed to make students slow down at key moments. Students must describe in plain language what their program should do before writing any code; Claude asks targeted clarifying questions and keeps the editor locked until the spec is detailed enough that a competent programmer could implement it without guessing.
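
The lock itself can be thought of as a small gate: the editor stays closed for as long as the reviewer has questions. In this minimal sketch, `SpecGate` and `toy_review` are hypothetical names, and a keyword check stands in for Claude's judgment of the spec.

```python
from typing import Callable


class SpecGate:
    """Hypothetical gate: unlocks the editor only when no questions remain."""

    def __init__(self, review: Callable[[str], list]):
        self._review = review
        self.editor_locked = True

    def submit(self, spec: str) -> list:
        questions = self._review(spec)
        self.editor_locked = bool(questions)
        return questions


def toy_review(spec: str) -> list:
    """Assumption: a keyword check stands in for the model's review."""
    checks = {
        "input": "What input does the program receive?",
        "return": "What should it return?",
        "empty": "What happens when there is no data?",
    }
    return [q for keyword, q in checks.items() if keyword not in spec.lower()]


gate = SpecGate(toy_review)
first = gate.submit("Average some numbers.")
print(len(first), gate.editor_locked)   # 3 True
second = gate.submit("Input: a list of numbers. Return the mean, or None if empty.")
print(len(second), gate.editor_locked)  # 0 False
```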

Students can then start writing Python, but autocomplete is off. A chat panel answers reference questions directly and meets reasoning questions with counter-questions rather than fixes, refusing to do the student's thinking for them.
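
One possible shape for that behavior is to classify the question first and then attach a different instruction for each kind. The cue words, policy text, and function names in this sketch are assumptions; a real tool would more likely let the model make the call.

```python
# Assumed cue words: a crude stand-in for a model-based classifier.
REASONING_CUES = ("why", "fix", "wrong", "my code", "should i")

# Hypothetical instructions for each kind of question.
POLICIES = {
    "reference": "Answer directly and briefly.",
    "reasoning": "Reply with one guiding question. Do not provide a fix.",
}


def classify(question: str) -> str:
    """Label a question as 'reasoning' if it contains any cue word."""
    text = question.lower()
    return "reasoning" if any(cue in text for cue in REASONING_CUES) else "reference"


def build_request(question: str) -> dict:
    """Pair the student's question with the policy the tutor should follow."""
    kind = classify(question)
    return {"kind": kind, "instructions": POLICIES[kind], "question": question}


print(build_request("What does str.split return?")["kind"])           # reference
print(build_request("Why does my code skip the last item?")["kind"])  # reasoning
```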

In the Intent-Diff Review, the core of the tool, Claude compares the spec against the final code, classifies each divergence as drift, revision, or bug, and then asks a neutral, non-accusatory question that prompts the student to explain the issue themselves.
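
A review like that is easier to display if the model returns structured output that the app validates. Here is a sketch, assuming a JSON reply: the three labels come from the description of the tool, while the field names, the sample reply, and the question-mark check are hypothetical.

```python
import json
from dataclasses import dataclass
from enum import Enum


class Kind(Enum):
    DRIFT = "drift"
    REVISION = "revision"
    BUG = "bug"


@dataclass(frozen=True)
class Divergence:
    """Hypothetical record for one spec-versus-code mismatch."""
    spec_says: str
    code_does: str
    kind: Kind
    question: str


def parse_review(raw: str) -> list:
    """Parse the reply; raise ValueError on unknown labels or non-questions."""
    items = []
    for entry in json.loads(raw):
        if not entry["question"].endswith("?"):
            raise ValueError("feedback must be phrased as a question")
        items.append(Divergence(entry["spec_says"], entry["code_does"],
                                Kind(entry["kind"]), entry["question"]))
    return items


# Assumed model reply, written by hand for illustration.
reply = json.dumps([{
    "spec_says": "return None for an empty list",
    "code_does": "divides by the list length without checking it",
    "kind": "bug",
    "question": "What does your function do when the list is empty?",
}])

review = parse_review(reply)
print(review[0].kind)  # Kind.BUG
```

Showing the student only the question, and holding back the label, would be one way to keep the tone neutral.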

For instructors, a live dashboard shows one row per student with a one-sentence cognitive summary (e.g., "written the spec three times, still hasn't considered empty input"). Teachers can click on a student to follow that student's interactions with Claude. Claude also analyzes the full cohort and surfaces misunderstandings shared across the class so instructors can close those gaps.
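
If each session were tagged with the misunderstandings it revealed, the class-wide view could be as simple as counting students per tag. The tags, student IDs, and 50% cutoff in this sketch are assumptions, not details of Maieutic.

```python
from collections import Counter


def shared_gaps(tags_by_student: dict, min_share: float = 0.5) -> list:
    """Return (tag, student count) for tags held by at least min_share of the class."""
    # set() counts each student once per tag, even if they repeat the mistake.
    counts = Counter(tag for tags in tags_by_student.values() for tag in set(tags))
    class_size = len(tags_by_student)
    return [(tag, n) for tag, n in counts.most_common() if n / class_size >= min_share]


# Assumed data: hypothetical tags produced for four students.
cohort = {
    "s1": ["empty_input", "off_by_one"],
    "s2": ["empty_input", "empty_input"],
    "s3": ["type_confusion"],
    "s4": ["empty_input"],
}

print(shared_gaps(cohort))  # [('empty_input', 3)]
```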

Since the hackathon ended, researchers at the University of Houston have reached out about co-authoring a paper, and Paula is putting her prize credits toward developing the tool further. She says hackathon week showed her that the gap between understanding a problem and shipping a tool for it has collapsed.

“I’m an educator in Concepción, Chile, not Silicon Valley,” she says. “I shipped a working full-stack product in a week because the tools let me stay in the role I'm genuinely expert in while they handle the rest. The people closest to real problems can now build for them directly.”

Advice to other builders: Think before you build.

This project was Paula dogfooding her own philosophy: specify before you build. “Maieutic exists because students jump straight to code, and the only way I built it well was by refusing to do exactly that myself,” she says. She dedicated two days to pure thought work, creating the design spec and the technical spec before writing a single line of code.

“Those two days of spec felt slow at the time (there's real pressure in a hackathon to start shipping immediately), but they were what let the rest of the week move fast,” she says.

Most Creative Use of Opus 4.7: Virtual Puppet Theater, Rene Hangstrup Møller

Intrigued by Opus 4.7’s spatial reasoning capabilities, full-stack developer Rene Hangstrup Møller built Virtual Puppet Theater, a browser-based app that turns webcam video and voice into an interactive puppet show. A puppet animated in real time mirrors the user’s movements while a second, AI-driven companion puppet banters with them; spoken prompts can transform the scenery and spawn 3D props on the fly.

Rene used Claude across the full pipeline (concept discussion, planning, and code writing) while he handled direction, architecture, review, and decision-making. The app is built on Bun, Vite, and TypeScript, with MediaPipe (running in WASM) for hand tracking and Three.js to render the puppet stage in 3D at 60 fps. A small WebSocket server connects to Claude Opus 4.7 via the Anthropic SDK to drive the AI puppet's dialogue and generate the 3D props. Voice input goes through the Web Speech API and voice output through ElevenLabs, with browser speech synthesis as a fallback. Opus's spatial reasoning, refined through a screenshot-based feedback loop, handles the visual output.
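
A screenshot feedback loop generally means render, look, adjust, repeat. Rene's app is TypeScript; this is just a Python sketch of the general pattern, with hypothetical `toy_render` and `toy_critique` functions standing in for the 3D renderer and the model, and an assumed cap of five rounds.

```python
from typing import Callable


def refine(scene: dict, render: Callable, critique: Callable, max_rounds: int = 5) -> dict:
    """Render the scene, ask for adjustments, and apply them until none remain."""
    scene = dict(scene)  # work on a copy so the caller's scene is unchanged
    for _ in range(max_rounds):
        adjustments = critique(render(scene))
        if not adjustments:
            break
        for key, delta in adjustments.items():
            scene[key] += delta
    return scene


def toy_render(scene: dict) -> dict:
    """Assumption: the 'screenshot' only shows the prop's gap above the floor."""
    return {"gap": scene["prop_y"] - scene["prop_height"] / 2}


def toy_critique(screenshot: dict) -> dict:
    """Assumption: stands in for the model; moves the prop to close the gap."""
    gap = screenshot["gap"]
    return {"prop_y": -gap} if abs(gap) > 0.01 else {}


fixed = refine({"prop_y": 2.0, "prop_height": 1.0}, toy_render, toy_critique)
print(fixed)  # {'prop_y': 0.5, 'prop_height': 1.0}
```

The round cap matters because a critic that never declares itself satisfied would otherwise loop forever.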

There's no objective in Virtual Puppet Theater beyond open-ended play, and Rene says he has no product plans for his winning project. For him, it was about learning and fun. “I tested it with my youngest son and he had a blast,” Rene says. “Seeing him interact with the puppet, describe scenes, and giggle at the responses was really the only user validation I needed.”

Virtual Puppet Theater’s source code is available on GitHub under the MIT license, he adds, “if anyone wants to take it further.”

Advice to other builders: If you’re participating in a hackathon, plan time to create the demo video.

“It takes way longer than you think to produce a 3-minute video,” Rene says, noting that he ran right up against the hackathon deadline while using Claude and Hyperframes to create and edit his Virtual Puppet Theater video. “Many people in the hackathon Discord warned about this, and they were right. Next time, I'd reserve that entire last day just for producing the demo.”

Virtual Puppet Theater on GitHub

"Keep Thinking" Prize: MaestrIA, Benjamin Torralbo

Benjamin Torralbo grew up apprenticing alongside his father, Juan Rodrigo Torralbo, a certified Maestro Mayor carpenter in Chiloé, Chile. “My father has 30 years of craft, has restored UNESCO-listed churches, but is still invisible to the Chilean system, like hundreds of thousands of other tradespeople,” Benjamin says. “Meanwhile, people needing home repairs don't know what is wrong, what it costs, who to call, and whether they're being charged fairly.”

His hackathon project, MaestrIA, addresses both problems: it is a web app that gives ordinary people master-level home repair diagnostics and offers skilled tradespeople a way to demonstrate their expertise.

With MaestrIA, users photograph their problem, describe it by voice or text, and share their location. Claude streams its reasoning in real time with animated bounding boxes over the photos, then delivers a structured diagnosis: what's broken, the material, severity on a 1–5 scale, a project budget, and a time estimate. The agent then renders a map of nearby maestros filtered by trade while a second agent drafts a WhatsApp message to send.
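
Here is a rough sketch of those last two steps: a structured diagnosis, then a search for nearby maestros. The fields mirror the ones described, but their names, the added `trade` field, the 30 km radius, the haversine distance, and all sample data are assumptions rather than MaestrIA's code.

```python
from dataclasses import dataclass
from math import asin, cos, radians, sin, sqrt


@dataclass(frozen=True)
class Diagnosis:
    """Hypothetical schema for the structured diagnosis."""
    problem: str
    material: str
    severity: int  # 1 to 5
    budget: int
    days: int
    trade: str     # assumed field, used to filter the map

    def __post_init__(self):
        if not 1 <= self.severity <= 5:
            raise ValueError("severity must be between 1 and 5")


def distance_km(a: tuple, b: tuple) -> float:
    """Great-circle (haversine) distance between two (lat, lon) points."""
    lat1, lon1, lat2, lon2 = map(radians, (*a, *b))
    h = sin((lat2 - lat1) / 2) ** 2 + cos(lat1) * cos(lat2) * sin((lon2 - lon1) / 2) ** 2
    return 2 * 6371 * asin(sqrt(h))  # 6371 km is Earth's mean radius


def nearby(maestros: list, trade: str, home: tuple, radius_km: float = 30) -> list:
    """Names of maestros in the given trade within the radius, nearest first."""
    matches = [(distance_km(home, m["at"]), m["name"])
               for m in maestros if m["trade"] == trade]
    return [name for dist, name in sorted(matches) if dist <= radius_km]


# Assumed data: names, coordinates, and figures are made up.
MAESTROS = [
    {"name": "A", "trade": "carpenter", "at": (-42.60, -73.80)},
    {"name": "B", "trade": "plumber", "at": (-42.51, -73.79)},
    {"name": "C", "trade": "carpenter", "at": (-43.50, -73.80)},
    {"name": "D", "trade": "carpenter", "at": (-42.52, -73.80)},
]
diagnosis = Diagnosis("rising damp", "alerce", 3, 100, 2, "carpenter")
print(nearby(MAESTROS, diagnosis.trade, (-42.50, -73.80)))  # ['D', 'A']
```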

MaestrIA’s technical heart is a JSON file, injected into every diagnosis, that contains 17 diagnostic rules, 7 native Chilote woods, 16 terms of local trade dialect, 19 benchmark prices, and 9 common mistakes of the craft, all distilled from hours of interviews Benjamin did with his father. With no change to the system prompt, that single file lifted his eval score seven percentage points (from 74% to 81%, measured against a human master's judgment). It is also how MaestrIA can diagnose "rising damp on alerce wood siding" instead of generic "wood damage."
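
One way to inject a file like that while leaving the system prompt alone is to serialize it into the user message. In this minimal sketch, the key names, placeholder entries, and prompt text are all hypothetical; only the five categories come from the description above.

```python
import json

# Hypothetical system prompt; it stays fixed whether or not knowledge is attached.
SYSTEM_PROMPT = "You diagnose home repair problems from photos and descriptions."

# Assumed layout: one key per category, with placeholder entries.
KNOWLEDGE = {
    "diagnostic_rules": ["placeholder rule"],
    "native_woods": ["alerce"],
    "trade_terms": ["placeholder term"],
    "benchmark_prices": ["placeholder price"],
    "common_mistakes": ["placeholder mistake"],
}


def build_request(description: str, knowledge: dict) -> dict:
    """Put the craft knowledge ahead of the user's description of the problem."""
    # ensure_ascii=False keeps accented Spanish terms readable in the prompt.
    reference = json.dumps(knowledge, ensure_ascii=False)
    user = f"Craft knowledge:\n{reference}\n\nProblem:\n{description}"
    return {"system": SYSTEM_PROMPT, "messages": [{"role": "user", "content": user}]}


with_file = build_request("Dark stains low on the siding", KNOWLEDGE)
without_file = build_request("Dark stains low on the siding", {})
print(with_file["system"] == without_file["system"])  # True
```

Keeping the knowledge in its own file also makes it easy to run the same eval with and without it.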

With no prior programming experience, Benjamin says his role was site foreman overseeing Claude’s technical execution. “Before writing any feature, I asked Claude Code to design the specs, the staged action plan, and the security model: input sanitization against prompt injection, rate limiting, origin validation, and Zod schemas as the single source of truth,” he says. “Then I reviewed each feature diff by diff.”
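
Two items on that list, origin validation and rate limiting, fit in a few lines. This sketch assumes a sliding-window limiter held in memory, a placeholder allowed origin, and made-up limits. It is not Benjamin's implementation, and it leaves out input sanitization and schema validation.

```python
from collections import defaultdict, deque

# Hypothetical allow-list of browser origins.
ALLOWED_ORIGINS = {"https://app.example.com"}


class RateLimiter:
    """Sliding window: at most `limit` requests per client every `window` seconds."""

    def __init__(self, limit: int, window: float):
        self.limit = limit
        self.window = window
        self._hits = defaultdict(deque)

    def allow(self, client: str, now: float) -> bool:
        hits = self._hits[client]
        while hits and now - hits[0] >= self.window:
            hits.popleft()  # drop timestamps that have left the window
        if len(hits) >= self.limit:
            return False
        hits.append(now)
        return True


def check_request(origin: str, client: str, limiter: RateLimiter, now: float) -> int:
    """Return an HTTP status: 403 bad origin, 429 too many requests, 200 accepted."""
    if origin not in ALLOWED_ORIGINS:
        return 403
    return 200 if limiter.allow(client, now) else 429


limiter = RateLimiter(limit=2, window=60)  # assumed limits
statuses = [check_request("https://app.example.com", "c1", limiter, t)
            for t in (0, 1, 2, 61)]
print(statuses)  # [200, 200, 429, 200]
```

An origin check only constrains browsers, since other clients can set the header themselves.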

Benjamin wants MaestrIA to expand into new builds, hardware-store integration, formal budgets, contracts, reviews, and a certification system. Eventually, each trade, including carpenters, architects, plumbers, electricians, and masons, will have its own Maestro Mayor encoded inside.

His prize credits go toward developing the app, digitizing his father's company as a live pilot, and his own technical growth. “Claude Code lets a 20-year-old from Chiloé with no programming experience build software that his own dad can use and that can help 280,000 more maestros like him in Chile,” he says. “And it opens the door for millions of people who've always had valuable ideas but no way to bring them to life.”

Advice to other builders: Eval first, features later.

“The single most important thing I did was build an auditable 9-dimension eval against 12 real cases with ground truth recorded by my dad,” Benjamin says. “That eval, not my intuition, told me what was working and what wasn't. If I did another hackathon, the eval would be the first commit.”
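
That first commit can be small. Here is a minimal sketch, assuming each dimension is scored as an exact match against the expert's answer; at Benjamin's scale, that would be 12 × 9 = 108 checks. The three dimensions, two cases, and constant baseline shown are placeholders, not his data or scoring rules.

```python
from typing import Callable


def run_eval(cases: list, predict: Callable, dimensions: list) -> dict:
    """Score each dimension and log every miss so the result can be audited."""
    hits = {d: 0 for d in dimensions}
    misses = []
    for case in cases:
        answer = predict(case["input"])
        for d in dimensions:
            if answer.get(d) == case["truth"][d]:
                hits[d] += 1
            else:
                misses.append((case["input"], d, answer.get(d), case["truth"][d]))
    per_dimension = {d: n / len(cases) for d, n in hits.items()}
    overall = sum(hits.values()) / (len(cases) * len(dimensions))
    return {"per_dimension": per_dimension, "overall": overall, "misses": misses}


# Assumed data: hypothetical cases with made-up ground truth.
DIMENSIONS = ["material", "severity", "trade"]
CASES = [
    {"input": "case 1", "truth": {"material": "alerce", "severity": 3, "trade": "carpenter"}},
    {"input": "case 2", "truth": {"material": "copper", "severity": 2, "trade": "plumber"}},
]


def baseline(_: str) -> dict:
    """Stand-in for the app: always gives the same generic answer."""
    return {"material": "wood", "severity": 3, "trade": "carpenter"}


report = run_eval(CASES, baseline, DIMENSIONS)
print(report["per_dimension"])  # {'material': 0.0, 'severity': 0.5, 'trade': 0.5}
```

The per-dimension breakdown shows what to fix next, and the miss log lets the expert check the scoring line by line.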

Best Use of Claude Managed Agents: ARIA, Idriss Benguezzou & Adam Hnaien

Most factories have that one veteran technician who can tell when a machine is about to break, just by the sound it makes. The Best Use of Claude Managed Agents prize-winning project, ARIA (Adaptive Runtime Intelligence), turns an experienced maintenance engineer’s instincts into an affordable, fast-to-set-up AI system that continuously watches factory machines and generates custom diagnostics and repair plans the moment trouble appears.

With ARIA, a maintenance engineer uploads a manufacturer's PDF and answers four plain-language calibration questions, and within 15 minutes the plant is profiled. From there, five agents watch live signals. If an agent detects a failure or predicts one is imminent, it produces a work order covering the component, failure mode, urgency, parts, and intervention window.
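
To illustrate the step from live signal to work order, here is a simple sketch that pairs a hard limit with a z-score check against normal readings. The work order fields follow the description of ARIA; the detection method, thresholds, time windows, and machine profile are assumptions made for this example.

```python
from dataclasses import dataclass
from statistics import mean, stdev
from typing import Optional


@dataclass(frozen=True)
class WorkOrder:
    component: str
    failure_mode: str
    urgency: str
    parts: tuple
    window_hours: int


def check_signal(profile: dict, baseline: list, reading: float) -> Optional[WorkOrder]:
    """Raise a work order if a reading breaks the limit or rises far above normal."""
    z = (reading - mean(baseline)) / stdev(baseline)
    if reading >= profile["limit"]:
        urgency, window = "high", 4     # assumed: limit exceeded, act quickly
    elif z >= 3:
        urgency, window = "medium", 72  # assumed: early warning, schedule a visit
    else:
        return None
    return WorkOrder(profile["component"], profile["failure_mode"],
                     urgency, profile["parts"], window)


# Hypothetical profile and healthy vibration readings.
PROFILE = {"component": "pump bearing", "failure_mode": "wear",
           "parts": ("bearing kit",), "limit": 4.5}
BASELINE = [2.0, 2.1, 1.9, 2.0, 2.0]

for value in (2.05, 2.6, 5.0):
    order = check_signal(PROFILE, BASELINE, value)
    print(value, order.urgency if order else "ok")
# 2.05 ok
# 2.6 medium
# 5.0 high
```

The middle case is the interesting one: 2.6 is well under the limit but far outside this machine's normal range.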

The project’s builders, both of whom have on-the-floor industrial experience, met in the hackathon’s teammate-finding Discord channel. Idriss Benguezzou, a French industrial-software engineer with a Master's in data/AI, had been mapping out the idea and most of its architecture for a while. Adam Hnaien, a self-taught engineering student experienced with Claude Code and multi-agent workflows, immediately recognized ARIA as a valuable solution for industrial maintenance.

Idriss and Adam spent all of the hackathon’s second day in planning mode with a GitHub Project board, scoping every milestone, issue, and acceptance criterion before writing the first line of code. “We wanted to go in at 200% from M2 onward,” Adam says. “One day of planning let us spend the rest of the week executing, not improvising.”

Both estimate that Claude Code wrote about 80% of the raw lines while they made the domain-logic and design decisions themselves. Idriss handled threshold evaluation, the knowledge base (KB) schema, and anomaly detection because, he says, “you can't prompt your way to knowing what a maintenance technician actually looks at.” Adam took on UX, visual language, and ARIA’s constellation concept because, he says, “you can't prompt your way to taste.”

Managed Agents handled agent infrastructure. “Without Claude Managed Agents, we'd have spent the week building infrastructure that Anthropic already hosts: a sandboxed Python environment, secure execution, session persistence, MCP dispatching,” Adam says. “Instead, we spent that week building the product around that infrastructure. That's the difference between shipping ARIA in five days and shipping ARIA in five weeks.”

After the hackathon’s results were announced, companies working on exactly this problem reached out about the project. Idriss will fold ARIA's agent architecture, KB schema, and signal pipeline into his own industrial IoT platform; his credits will go toward more building and experimentation. As for Adam, his plan is to continue exploring opportunities in industrial agentic AI and use the API credits to continue building and experimenting.

Advice to other builders: Let Claude audit.

Before building the next thing, ask Claude to look for anything wrong with what you've already built, says Idriss. “That loop is underrated.”

ARIA on GitHub

Learn about our Claude Community programs, including meetups, hackathons, and more.
