Meet the winners of our Claude Opus 4.8 Build Day hackathon

From reconstructing Tang Dynasty architecture to polling a synthetic San Francisco, see what the winners of our latest hackathon built with Claude Opus 4.8 in a day.

  • Product: Claude Code
  • Date: June 17, 2026
  • Reading time: 8 min

On June 13, we brought more than 300 founders and builders to San Francisco for a 12-hour hackathon with Claude Opus 4.8. More than 1,500 people had applied; 310 took part, many traveling from around the world, each with $500 in credits and one day to turn an idea into a working demo.

We caught up with the three winning teams about what they built and how they used Claude to do it.

Congratulations to the winners and everyone who took part. We hope their projects give you a few ideas of your own.

First place: Tekton, Holly Tang and Austin Burgess

Holly Tang and Austin Burgess built Tekton, a 3D reconstruction platform that brings Tang Dynasty architecture back to life, with every component traceable to its historical source.

When a historic wooden building burns, centuries of craftsmanship can disappear with it. Tekton reconstructs those buildings in 3D and traces every piece back to a documented source.

Give Tekton a historical building and Claude researches it, pulling together schematics, construction documents, photographs, and diagrams, then assembles a 3D model across 339 incremental construction states. When you click any component in the model, Tekton shows where the detail came from and why it was placed there. The team calls this an evidence chain, running from source material to verified model. They built it for academic validation, restoration work, and cultural preservation, starting with Tang Dynasty architecture and the spire of Notre-Dame.
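
One way to picture an evidence chain is as a record attached to every component. This is a minimal sketch, not Tekton's code: the `Source` and `Component` types, their fields, the helper functions, and the sample parts are all hypothetical. It assumes each component is added at one numbered construction state and carries the documents that justify it.

```python
from dataclasses import dataclass


# Hypothetical types, for illustration only.
@dataclass(frozen=True)
class Source:
    kind: str      # e.g. schematic, construction document, photograph, diagram
    citation: str  # where the detail was found


@dataclass(frozen=True)
class Component:
    name: str
    state: int     # assumed: the construction state that adds this part
    rationale: str
    sources: tuple[Source, ...] = ()


def model_at(parts: list[Component], state: int) -> list[str]:
    """Names of the parts present once construction reaches `state`."""
    return [p.name for p in parts if p.state <= state]


def explain(part: Component) -> str:
    """Text a click handler might show: why the part is there, and its sources."""
    cites = "; ".join(f"{s.kind}: {s.citation}" for s in part.sources)
    return f"{part.name}: {part.rationale} [{cites or 'no source'}]"


def unsourced(parts: list[Component]) -> list[str]:
    """Parts whose evidence chain is broken because nothing is cited."""
    return [p.name for p in parts if not p.sources]


# Placeholder data, not real citations.
parts = [
    Component("column", 1, "carries the beam", (Source("schematic", "placeholder-1"),)),
    Component("beam", 2, "spans two columns", (Source("photograph", "placeholder-2"),)),
    Component("ornament", 3, "caps the ridge"),
]

print(model_at(parts, 2))  # ['column', 'beam']
print(unsourced(parts))    # ['ornament']
```

Storing sources on the component itself makes a missing citation something a script can detect, rather than something a reviewer has to notice.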

The verification ran entirely on Opus 4.8. Independent verifier sub-agents, each working in an isolated context window, graded every reconstruction, and self-correction loops rechecked component placement until all 20 tests passed. Every build was measured against the historical record and its citations, so the finished model follows the documented rules of how the structure was originally built.
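
The shape of such a loop can be sketched without any model calls. Here plain functions stand in for the verifier sub-agents, and handing each one its own copy of the model stands in for an isolated context window. The two checks, the fixes, the dimensions, and the `max_rounds` cap are hypothetical, not Tekton's 20 tests.

```python
import copy
from typing import Callable

Model = dict[str, int]  # assumed: heights in centimeters
BEAM_DEPTH = 50         # hypothetical dimension

# Hypothetical stand-ins for verifier sub-agents and their corrections.
checks: dict[str, Callable[[Model], bool]] = {
    "beam on column": lambda m: m["beam_bottom"] == m["column_top"],
    "rafter on beam": lambda m: m["rafter_bottom"] == m["beam_bottom"] + BEAM_DEPTH,
}
fixes: dict[str, Callable[[Model], Model]] = {
    "beam on column": lambda m: {**m, "beam_bottom": m["column_top"]},
    "rafter on beam": lambda m: {**m, "rafter_bottom": m["beam_bottom"] + BEAM_DEPTH},
}


def verify_and_correct(model: Model, max_rounds: int = 5) -> tuple[Model, int]:
    """Rerun every check after each round of fixes until all of them pass."""
    for corrections in range(max_rounds):
        # Each check sees a private copy, so it cannot affect the others.
        failed = [name for name, check in checks.items()
                  if not check(copy.deepcopy(model))]
        if not failed:
            return model, corrections
        for name in failed:
            model = fixes[name](model)
    raise RuntimeError("checks had not all passed within max_rounds")


draft = {"column_top": 400, "beam_bottom": 370, "rafter_bottom": 420}
final, corrections = verify_and_correct(draft)
print(corrections)  # 2
```

The draft needs two rounds because raising the beam breaks the rafter check that passed the first time, which is why the loop reruns every check instead of only the ones that failed.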

Holly Tang and Austin Burgess met a month before the hackathon, in line for coffee at a Code with Claude event. Holly, a designer, has been helping with Austin's startup, Pearl. "I love watching documentaries, and it always upset me to see beautiful buildings lost to fire," Holly says. She had prototyped a single reconstruction on her own; Austin's contribution was scaling it to work on any building, end to end.

To build Tekton, the two worked in stages: they got the spire of Notre-Dame rendering at scale first, then added finer detail, then expanded toward the rest of the structure. Time ran out before the full cathedral was done. Even so, several hackathon attendees asked about it or offered to help make it more accurate. Holly and Austin want to make Tekton open source, so museums, historians, nonprofits, and governments can build on it.

Advice to other builders: Map the whole project before you build any of it.

"We built an entire PRD and a Notion board with around 50 tickets, one for each specific task," Austin says. "It was almost like, here's the complete project end to end, and this is exactly what we want for each step." With the plan set, he broke the build into separate workflows and ran them in parallel.
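
A full ticket list is what makes that split possible: once you know what each task depends on, you can see which ones are safe to run side by side. A small sketch using Python's standard `graphlib`, with hypothetical ticket names and dependencies rather than the team's actual board:

```python
from graphlib import TopologicalSorter

# Hypothetical tickets: each key maps to the tickets it depends on.
tickets = {
    "research sources": set(),
    "scene renderer": set(),
    "evidence schema": {"research sources"},
    "component placement": {"evidence schema", "scene renderer"},
    "click-to-cite UI": {"evidence schema", "scene renderer"},
}


def parallel_waves(graph: dict[str, set[str]]) -> list[list[str]]:
    """Group tickets into waves; tickets in the same wave can run in parallel."""
    sorter = TopologicalSorter(graph)
    sorter.prepare()  # raises CycleError if the plan has circular dependencies
    waves = []
    while sorter.is_active():
        ready = sorted(sorter.get_ready())
        waves.append(ready)
        sorter.done(*ready)
    return waves


for wave in parallel_waves(tickets):
    print(wave)
```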

Tekton on GitHub

Second place: Sim Francisco, Tanmayi Priya Dasari and Tejas Prabhune

Tanmayi Priya Dasari and Tejas Prabhune built Sim Francisco, a Census-seeded digital twin of San Francisco's population that can poll a synthetic city in seconds and forecast real-world outcomes.

Sim Francisco is a working model of San Francisco's population. It has 10,000 synthetic residents drawn from US Census data, each with their own demographics, personal history, and worldview, placed on a map of the city and reacting to the news in real time.
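
A simple way to seed a population like this is weighted sampling from a table of demographic cells. The sketch below assumes that approach; the neighborhoods, age bands, and weights are placeholders rather than Census figures, and the team's method may differ.

```python
import random
from collections import Counter

# Placeholder joint distribution, not real Census data.
cells = {
    ("Neighborhood A", "18-34"): 0.20,
    ("Neighborhood A", "35+"): 0.30,
    ("Neighborhood B", "18-34"): 0.15,
    ("Neighborhood B", "35+"): 0.35,
}


def seed_population(n: int, seed: int = 0) -> list[dict[str, str]]:
    """Draw n residents so each cell appears in proportion to its weight."""
    rng = random.Random(seed)
    draws = rng.choices(list(cells), weights=list(cells.values()), k=n)
    # Assumed: a model fills in personal history and worldview in a later step.
    return [{"neighborhood": hood, "age": age} for hood, age in draws]


residents = seed_population(10_000)
counts = Counter((r["neighborhood"], r["age"]) for r in residents)
shares = {cell: counts[cell] / len(residents) for cell in cells}
print(shares)
```

Sampling neighborhood and age together, rather than separately, preserves how the two are related in the source table.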

Ask the city a question and it polls the entire synthetic electorate, neighborhood by neighborhood. Running on models with an October 2023 knowledge cutoff, it forecast the city's 2024 presidential vote at 81.3% Democratic against an actual 83.8%, and support for San Francisco's March 2024 Prop A at 70% against an actual 70.38%. It tracks prediction markets like Kalshi and Polymarket within a couple of points.*
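
A minimal sketch of polling neighborhood by neighborhood, assuming a hypothetical `ask` function in place of a model call and five made-up residents; only the two forecast and result pairs come from the figures reported here.

```python
from collections import Counter


def ask(resident: dict, question: str) -> bool:
    """Hypothetical stand-in for a model call that answers as this resident."""
    return resident["leans_yes"]


def poll(residents: list[dict], question: str) -> tuple[dict[str, float], float]:
    """Return the percentage answering yes per neighborhood and citywide."""
    yes, total = Counter(), Counter()
    for r in residents:
        total[r["neighborhood"]] += 1
        yes[r["neighborhood"]] += int(ask(r, question))
    by_hood = {hood: 100 * yes[hood] / total[hood] for hood in total}
    citywide = 100 * sum(yes.values()) / sum(total.values())
    return by_hood, citywide


# Placeholder residents.
residents = [{"neighborhood": "A", "leans_yes": v} for v in (True, True, True, False)]
residents.append({"neighborhood": "B", "leans_yes": False})
by_hood, citywide = poll(residents, "Do you support the measure?")
print(by_hood, citywide)  # {'A': 75.0, 'B': 0.0} 60.0

# Absolute error, in percentage points, of the two reported forecasts.
reported = {"presidential": (81.3, 83.8), "Prop A": (70.0, 70.38)}
errors = {k: round(abs(f - a), 2) for k, (f, a) in reported.items()}
print(errors)  # {'presidential': 2.5, 'Prop A': 0.38}
```

The citywide figure counts residents instead of averaging neighborhood percentages, so a small neighborhood does not get the same weight as a large one.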

Opus 4.8 wrote the entire frontend and backend and verified the backend's behavior end to end. To check that work, the team paired Claude with a verifier and an adversarial agent, and together they built a backend that reproduced the city's real demographic distributions.
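
To see why an adversarial check adds something, consider a population that matches the city overall but is wrong in every neighborhood. This sketch assumes total variation distance as the measure of fit; that choice, the tolerance, the function names, and the numbers are all hypothetical.

```python
from collections import Counter

TOLERANCE = 0.05  # hypothetical threshold


def total_variation(counts: Counter, target: dict[str, float]) -> float:
    """Half the summed absolute gap between observed and target shares."""
    n = sum(counts.values())
    keys = set(counts) | set(target)
    return 0.5 * sum(abs(counts[k] / n - target.get(k, 0.0)) for k in keys)


def verifier(by_hood: dict[str, Counter], city_target: dict[str, float]) -> bool:
    """Pass if the citywide distribution is close to its target."""
    citywide = sum(by_hood.values(), Counter())
    return total_variation(citywide, city_target) <= TOLERANCE


def adversary(by_hood: dict[str, Counter],
              hood_targets: dict[str, dict[str, float]]) -> list[str]:
    """Look for neighborhoods that miss their own target."""
    return sorted(hood for hood, counts in by_hood.items()
                  if total_variation(counts, hood_targets[hood]) > TOLERANCE)


# Placeholder data: the two neighborhoods have their age mixes swapped.
city_target = {"18-34": 0.5, "35+": 0.5}
hood_targets = {"A": {"18-34": 0.6, "35+": 0.4}, "B": {"18-34": 0.4, "35+": 0.6}}
synthetic = {"A": Counter({"18-34": 40, "35+": 60}),
             "B": Counter({"18-34": 60, "35+": 40})}

print(verifier(synthetic, city_target))    # True
print(adversary(synthetic, hood_targets))  # ['A', 'B']
```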

Tanmayi Priya Dasari and Tejas Prabhune are electrical engineering and computer science majors at UC Berkeley who met through the Machine Learning club on campus. For Tejas, Sim Francisco doubles as a test for the post-training company he's building, where he's working out whether simulated personas can stay consistent enough to train models on long-horizon tasks.

Advice to other builders: Don't settle for the first approach that works, especially when it's expensive.

The team's first version made a separate inference call for each of the 10,000 residents, which got costly. "Over time, Claude ran an evolutionary clustering algorithm it created itself," Tejas says. The algorithm batched residents into about 300 representative personas. The grouped version held the same accuracy against Kalshi, Polymarket, and historical results while cutting inference cost by a factor of 10 to 100.
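
Going from 10,000 calls to about 300 means roughly 33 times fewer calls per question. The sketch below shows the idea of asking one persona per group and weighting its answer by group size. It swaps in simple grid binning for the team's evolutionary clustering, and the traits, bin count, and `ask` rule are hypothetical.

```python
import random
from collections import defaultdict

BINS = 7  # hypothetical: 7 bins on 3 traits gives at most 343 groups

rng = random.Random(0)
# Placeholder residents: three traits, each scaled to [0, 1).
residents = [tuple(rng.random() for _ in range(3)) for _ in range(10_000)]


def ask(traits: tuple[float, ...]) -> bool:
    """Hypothetical stand-in for one inference call."""
    return sum(traits) > 1.15


# Grid binning (not evolutionary clustering): same cell means same group.
groups = defaultdict(list)
for r in residents:
    groups[tuple(int(t * BINS) for t in r)].append(r)

# One persona per group: the average of its members, plus the group's size.
personas = [(tuple(sum(col) / len(members) for col in zip(*members)), len(members))
            for members in groups.values()]

full = sum(ask(r) for r in residents) / len(residents)
grouped = sum(size for traits, size in personas if ask(traits)) / len(residents)
print(f"{len(residents)} calls: {full:.3f}, {len(personas)} calls: {grouped:.3f}")
```

The size weighting matters: without it, a persona standing in for 10 residents would count as much as one standing in for 50.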

Sim Francisco on GitHub

Third place: Custom Universe, Jake Stevens and Mauricio Pereira

Jake Stevens and Mauricio Pereira built Custom Universe, a real-time engine that turns a single phone photo into a fully editable, photorealistic 3D scene.

Snap a phone photo of a chair, and Custom Universe turns it into a 3D object you can drop into a scene, restyle with a text prompt, and move around while the rendered image updates in real time.

The project is aimed at robotics labs, which need large volumes of synthetic data to train robots for specific tasks and settings. A lab can scan a machine from a factory floor, drop it into a scene, and generate data to fine-tune a robotics model for that exact environment. Building that kind of setup usually means hiring physicists and engineers to handle the physics and collision geometry. Custom Universe lets you arrange a scene by dragging objects around instead, and the team plans to add precise placement, like nudging an object 30 centimeters across a kitchen counter.
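
Precise placement is still on the team's roadmap, so the following is only a sketch of what a 30-centimeter nudge could involve. It assumes each object is reduced to an axis-aligned rectangular footprint on the counter; the `Footprint` type, the `nudge` helper, and the dimensions are hypothetical.

```python
from dataclasses import dataclass, replace


@dataclass(frozen=True)
class Footprint:
    """Hypothetical top-down bounding box: center and size in centimeters."""
    name: str
    x: float
    y: float
    width: float
    depth: float


def overlaps(a: Footprint, b: Footprint) -> bool:
    """Axis-aligned boxes overlap only if they overlap on both axes."""
    return (abs(a.x - b.x) < (a.width + b.width) / 2
            and abs(a.y - b.y) < (a.depth + b.depth) / 2)


def nudge(obj: Footprint, others: list[Footprint], dx: float, dy: float = 0) -> Footprint:
    """Move obj by (dx, dy), refusing a final position that collides."""
    moved = replace(obj, x=obj.x + dx, y=obj.y + dy)
    hits = [o.name for o in others if overlaps(moved, o)]
    if hits:
        raise ValueError(f"{obj.name} would collide with {', '.join(hits)}")
    return moved


mug = Footprint("mug", x=20, y=30, width=10, depth=10)
toaster = Footprint("toaster", x=80, y=30, width=30, depth=20)
moved_mug = nudge(mug, [toaster], dx=30)
print(moved_mug.x)  # 50
```

A second 30-centimeter nudge would put the mug inside the toaster and raise an error. Real collision geometry for scanned meshes is considerably more involved than boxes.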

Opus 4.8 built the project end to end and, throughout the hackathon, operated the remote NVIDIA H100 GPU that ran the project's model. The team also used Claude to work out which models produced the right output and to build the pipeline that brings phone-scanned objects, captured with Apple's RealityKit, into the web app.

Jake Stevens and Mauricio Pereira met at the event. Jake is a Rochester Institute of Technology (RIT) computer-vision graduate who runs Luminal, a startup focused on speeding up AI models; the scene builder started as a side project he had wanted to try. Mauricio, an MIT robotics graduate who runs Coat Robotics, brought the problem he knew firsthand: robotics still lacks training data, and building synthetic environments is hard. Custom Universe relies on open-source models and algorithms and is free to use; the team says users can run it on their own GPUs.

Advice to other builders: Use Claude to choose your tools, not just to write the code.

"A lot of the iteration was looking at which model was giving us the right output, so we used Claude to do a lot of the research," Mauricio says. The team also handed Claude unfamiliar technologies to integrate. "For example, Apple RealityKit, and how we were going to make sure people can input their scanned objects to our website. We asked Claude: add this to the pipeline."

Custom Universe on GitHub

Learn about our Claude Community programs, including meetups, hackathons, and more.

*Sim Francisco is an independent hackathon project that uses forecasting election outcomes as an example. This does not represent an Anthropic endorsement of using AI-simulated election predictions as a use case.
