Bringing memory to Claude

  • Product: Claude Enterprise, Claude apps
  • Date: September 11, 2025
  • Reading time: 5 min

Editor's note: Mentions of Max in this post from before October 30, 2026 include what are now the Max and Ultra plans.

Update: Expanding to Pro and Max plans (Oct 23, 2025)

Memory is now rolling out to Pro and Max plan users

Whether you’re iterating on a strategy proposal, debugging an issue, or managing multiple projects, Claude picks up right where you left off. Like Team and Enterprise users, you get project-scoped memory (each project has its own separate memory), full control to view and edit what Claude remembers, and incognito chat for conversations that don’t save to memory.

Before this rollout, we ran extensive safety testing across sensitive wellbeing-related topics and edge cases, including whether memory could reinforce harmful patterns in conversations, lead to over-accommodation, or enable attempts to bypass our safeguards. This testing surfaced areas where Claude’s responses needed refinement, and we made targeted adjustments to how memory functions. These iterations helped us shape memory so that Claude’s responses stay both helpful and safe.

To get started, enable memory in Settings.

Today, we’re introducing memory to the Claude app. Claude now remembers projects and preferences for you and your team, eliminating the need to re-explain context and keeping complex work moving forward.

Memory is fully optional, with granular controls for managing what Claude remembers. We’re also introducing incognito chats, which don’t appear in your conversation history or save to memory.

Memory is rolling out to Team and Enterprise plan users starting today. Enterprise admins can disable memory for their organization at any time. Incognito chat is available to all Claude users.

Memory built for work

With memory, Claude focuses on learning your professional context and work patterns to maximize productivity. It remembers your team’s processes, client needs, project details, and priorities. Sales teams keep client context across deals, product teams maintain specifications across sprints, and executives track initiatives without constantly rebuilding context.

If you use projects, Claude creates a separate memory for each one. Your product launch planning stays separate from client work, and confidential discussions stay separate from general operations. These project boundaries help you and your teams manage complex, concurrent initiatives without mixing unrelated details, and they act as a guardrail that keeps sensitive conversations contained.
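
To picture that boundary, here is a minimal sketch in Python, assuming each project’s memory can be modeled as its own list of notes keyed by project name. The class ProjectScopedMemory, its methods, and the sample notes are all hypothetical; this illustrates the idea rather than how Claude actually stores memory.

```python
from collections import defaultdict


class ProjectScopedMemory:
    """Hypothetical model of per-project memory, not Claude's implementation."""

    def __init__(self) -> None:
        # Assumption: one independent list of notes per project name.
        self._by_project: defaultdict[str, list[str]] = defaultdict(list)

    def remember(self, project: str, note: str) -> None:
        # A write only touches the named project's list.
        self._by_project[project].append(note)

    def recall(self, project: str) -> list[str]:
        # A read only sees the named project's list; return a copy so
        # callers cannot modify the stored notes by accident.
        return list(self._by_project.get(project, []))


# Hypothetical projects and notes.
memory = ProjectScopedMemory()
memory.remember("launch-planning", "Beta opens to internal testers first")
memory.remember("client-work", "Client prefers weekly written updates")

print(memory.recall("launch-planning"))  # ['Beta opens to internal testers first']
print(memory.recall("general-ops"))      # []
```

Because every read and write names a single project, this sketch has no path for a note from client work to surface in launch planning.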

[Image: Two side-by-side Claude chat interface screenshots showing project-specific conversations]

Claude collects all of its memories in a single memory summary that you can view and edit. In Settings, you can see exactly what Claude remembers from your conversations, and you can update the summary at any time by chatting with Claude. Claude adjusts the memories it references based on what you tell it to focus on or ignore.

Incognito chat

Sometimes you need Claude’s help without using or adding to memory. Incognito chat gives you a clean slate for conversations that you don’t want to preserve in memory. Use it for sensitive brainstorming, for confidential strategy discussions, or whenever you want a fresh conversation without context from previous chats. Your regular memory and conversation history remain untouched. If you’re using memory on a Team or Enterprise plan, your standard data retention settings apply.
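
The difference between a regular chat and an incognito chat can be sketched as a single flag that turns off both reading from and writing to memory and history. Account, run_chat, and their parameters are names made up for illustration, not Claude’s implementation.

```python
from dataclasses import dataclass, field


@dataclass
class Account:
    """Hypothetical user state, not Claude's data model."""

    memory: list[str] = field(default_factory=list)
    history: list[list[str]] = field(default_factory=list)


def run_chat(account: Account, messages: list[str], new_memories: list[str], incognito: bool = False) -> list[str]:
    """Hypothetical helper: returns the remembered context the chat started with."""
    if incognito:
        # Clean slate: no memory is read, and nothing is written back.
        return []

    context = list(account.memory)          # start from existing memory
    account.history.append(list(messages))  # the chat appears in history
    account.memory.extend(new_memories)     # added to the memory summary
    return context


# Hypothetical conversations.
account = Account()
run_chat(account, ["Draft the Q3 plan"], ["Working on the Q3 plan"])
print(run_chat(account, ["Private brainstorm"], ["Exploring a new idea"], incognito=True))  # []
print(account.memory)        # ['Working on the Q3 plan']
print(len(account.history))  # 1
```

The sketch covers only memory and conversation history; it does not model data retention settings.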

[Image: A Claude chat interface in Incognito mode, indicated by a ghost icon]

Starting with teams at work

Memory introduces new safety considerations, so we’ve designed the feature to be useful in work settings while avoiding sensitive conversations and topics. We’re also taking a phased approach to deploy these capabilities responsibly, and we will continue to evaluate and test how memory works across the different ways people use Claude before expanding availability.

Getting started

To see memory in action, enable the feature in Settings and let Claude generate memory from your past chats during initial setup. Ask Claude questions like “What were we working on last week?” to see what it remembers across your existing chats and connected tools. To bring your memory details over from a different AI tool, or to export your memory from Claude for backup or migration, follow these instructions.

Great work builds over time. With memory, each conversation with Claude improves the next.
