Introducing the Message Batches API

Claude now offers a Message Batches API that processes large volumes of queries asynchronously at lower cost.

  • Product: Claude Platform
  • Date: October 8, 2024
  • Reading time: 4 min

Update (December 17, 2024): The Message Batches API is now generally available on the Anthropic API. Customers using Claude in Amazon Bedrock can use batch inference. Batch predictions are also available in preview on Google Cloud’s Vertex AI.

We’re introducing the Message Batches API, a powerful, cost-effective way to process large volumes of queries asynchronously.

Developers can send up to 10,000 queries per batch. Each batch is processed in less than 24 hours and costs 50% less than standard API calls, which makes it a more efficient and cost-effective way to run tasks that aren't time-sensitive.
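A workload larger than 10,000 queries has to be split before it is sent. Here is a minimal sketch of that step. Only the 10,000 limit comes from this post: the helper `build_batches`, the sample prompts, the model ID, and the request fields (`custom_id`, `params`) are assumptions to check against the documentation.

```python
MAX_BATCH_SIZE = 10_000  # per-batch limit stated in this post


def build_batches(prompts, model, max_tokens=1024):
    """Hypothetical helper: group prompts into batches of at most MAX_BATCH_SIZE."""
    requests = [
        {
            # Assumed request shape: a caller-chosen ID plus message parameters.
            "custom_id": f"query-{i}",
            "params": {
                "model": model,
                "max_tokens": max_tokens,
                "messages": [{"role": "user", "content": prompt}],
            },
        }
        for i, prompt in enumerate(prompts)
    ]
    # Slice the flat list into consecutive chunks; the last one may be shorter.
    return [
        requests[start:start + MAX_BATCH_SIZE]
        for start in range(0, len(requests), MAX_BATCH_SIZE)
    ]


# Illustrative workload; the model ID is an assumption.
prompts = [f"Summarize customer review {n}" for n in range(25_000)]
batches = build_batches(prompts, model="claude-3-haiku-20240307")
print([len(batch) for batch in batches])  # [10000, 10000, 5000]
```

Numbering the IDs before slicing keeps them unique across every batch, so each result can be traced back to its original prompt.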

The Batches API is available today in public beta with support for Claude 3.5 Sonnet, Claude 3 Opus, and Claude 3 Haiku on the Anthropic API. Customers using Claude in Amazon Bedrock can use batch inference. Support for batch processing for Claude on Google Cloud’s Vertex AI is coming soon.

High throughput at half the cost

Developers often use Claude to process vast amounts of data for tasks that don't need real-time responses, from analyzing customer feedback to translating languages.

Instead of managing complex queuing systems or worrying about rate limits, you can use the Batches API to submit groups of up to 10,000 queries and let Anthropic handle the processing at a 50% discount. Batches are processed within 24 hours, and often much sooner. Additional benefits include:

  • Enhanced throughput: Use higher rate limits to process much larger request volumes without affecting your standard API rate limits.
  • Scalability for big data: Handle large-scale tasks such as analyzing or classifying large datasets, or running extensive model evaluations, without infrastructure concerns.
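On the client side, the queuing logic can shrink to three steps: submit the batch, check on it periodically, and collect the results. The sketch below shows that loop under stated assumptions. The methods `submit`, `is_done`, and `results`, the request and result fields, and `FakeClient` are all hypothetical stand-ins, not the SDK's interface; only the 24-hour window comes from this post.

```python
import time

DEADLINE_SECONDS = 24 * 60 * 60  # processing window stated in this post


def run_batch(client, requests, poll_seconds=60, sleep=time.sleep):
    """Hypothetical helper: submit a batch, poll until done, return results by ID."""
    batch_id = client.submit(requests)
    waited = 0
    while not client.is_done(batch_id):
        if waited >= DEADLINE_SECONDS:
            raise TimeoutError(f"{batch_id} still running after 24 hours")
        sleep(poll_seconds)
        waited += poll_seconds  # counts time spent sleeping between polls
    # Key by ID so the caller does not depend on the order of results.
    return {r["custom_id"]: r["text"] for r in client.results(batch_id)}


class FakeClient:
    """Hypothetical offline stand-in that reports done on the third poll."""

    def __init__(self):
        self.polls = 0
        self.requests = []

    def submit(self, requests):
        self.requests = requests
        return "batch-1"

    def is_done(self, batch_id):
        self.polls += 1
        return self.polls >= 3

    def results(self, batch_id):
        # Uppercase each prompt and return the results in reverse order.
        return [
            {"custom_id": r["custom_id"], "text": r["prompt"].upper()}
            for r in reversed(self.requests)
        ]


requests = [
    {"custom_id": "a", "prompt": "hello"},
    {"custom_id": "b", "prompt": "world"},
]
# Skip real sleeping so the example finishes immediately.
results = run_batch(FakeClient(), requests, sleep=lambda seconds: None)
print(results["a"], results["b"])  # HELLO WORLD
```

To run this against the live service, you would replace `FakeClient` with a thin wrapper around the calls described in the documentation and add handling for individual queries that fail.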

The Batches API opens up large-scale data processing that was previously impractical or cost-prohibitive. For example, analyzing an entire corporate document repository, which might hold millions of files, becomes more economically viable with the batching discount.
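A rough worked estimate shows the scale. The workload is hypothetical: N = 2,000,000 files, one query per file, averaging 1,500 input and 200 output tokens each, which totals 3,000 million input tokens and 400 million output tokens. The rates are the Claude 3 Haiku batch prices per million tokens listed under Pricing, B is the number of batches, and C is the cost in dollars.

```latex
% Assumed workload: N = 2,000,000 files, 1,500 input and 200 output tokens each
\begin{aligned}
B &= \left\lceil \frac{N}{10{,}000} \right\rceil
   = \left\lceil \frac{2{,}000{,}000}{10{,}000} \right\rceil = 200 \\
C_{\text{batch}} &= 3{,}000 \times 0.125 + 400 \times 0.625 = 375 + 250 = 625 \\
C_{\text{standard}} &= \frac{C_{\text{batch}}}{1 - 0.5} = 1{,}250
\end{aligned}
```

Under these assumptions, the job fits in 200 batches and costs about $625 instead of $1,250.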

Pricing

The Batches API lets you take advantage of infrastructure cost savings through a 50% discount on both input and output tokens. Prices are listed per million tokens (MTok).

Claude 3.5 Sonnet
  • Our most intelligent model to date
  • 200K context window
  • Batch input: $1.50 / MTok
  • Batch output: $7.50 / MTok

Claude 3 Opus
  • Powerful model for complex tasks
  • 200K context window
  • Batch input: $7.50 / MTok
  • Batch output: $37.50 / MTok

Claude 3 Haiku
  • Fastest, most cost-effective model
  • 200K context window
  • Batch input: $0.125 / MTok
  • Batch output: $0.625 / MTok
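To compare models for a given job, you can plug these prices into a small estimator. This is a minimal sketch: the prices and the 50% discount come from this post, while the helper `batch_cost` and the token counts (1,000 input and 400 output tokens per query) are assumptions for illustration.

```python
# Batch prices in USD per million tokens (input, output), as listed above.
BATCH_PRICES = {
    "Claude 3.5 Sonnet": (1.50, 7.50),
    "Claude 3 Opus": (7.50, 37.50),
    "Claude 3 Haiku": (0.125, 0.625),
}
DISCOUNT = 0.5  # batch pricing is 50% off standard pricing


def batch_cost(model, queries, input_tokens, output_tokens):
    """Hypothetical helper: USD cost given average token counts per query."""
    input_price, output_price = BATCH_PRICES[model]
    input_mtok = queries * input_tokens / 1_000_000
    output_mtok = queries * output_tokens / 1_000_000
    return input_mtok * input_price + output_mtok * output_price


# Assumed workload: one full batch, 1,000 input and 400 output tokens per query.
for name in BATCH_PRICES:
    cost = batch_cost(name, 10_000, 1_000, 400)
    standard = cost / (1 - DISCOUNT)  # undo the discount
    print(f"{name}: ${cost:.2f} batch vs. ${standard:.2f} standard")

# Claude 3.5 Sonnet: $45.00 batch vs. $90.00 standard
# Claude 3 Opus: $225.00 batch vs. $450.00 standard
# Claude 3 Haiku: $3.75 batch vs. $7.50 standard
```

Output tokens cost five times as much as input tokens for all three models, so response length can dominate the total even when prompts are longer than replies.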

Customer spotlight: Quora

Quora, a user-driven question-and-answer platform, uses Anthropic's Batches API for summarization and highlight extraction to create new end-user features.

"Anthropic's Batches API provides cost savings while also reducing the complexity of running a large number of queries that don't need to be processed in real time," said Andy Edmonds, Product Manager at Quora. "It's very convenient to submit a batch and download the results within 24 hours, instead of having to deal with the complexity of running many parallel live queries to get the same result. This frees up time for our engineers to work on more interesting problems."

Get started

To start using the Batches API in public beta on the Anthropic API, explore our documentation and pricing page.
