Make long-running agents faster with message threads

New in the Messages API: send your conversation once, then send only what’s new on each turn after that.

  • Product: Claude Platform
  • Date: November 2, 2026
  • Reading time: 3 min

Message threads is now available in public beta on the Claude Platform. With message threads, agents no longer need to resend the full conversation history on every turn, reducing latency for long-running sessions.

How message threads works

A coding agent might make hundreds of requests in one session, and each request resends every earlier message and tool result. Once a conversation reaches hundreds of thousands of tokens, resending all of it adds time before Claude starts responding. With message threads, agents send only what’s new since the last turn, which reduces time to first token (TTFT).
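
To see why resending adds up, here is a minimal sketch that compares the total data uploaded over a session under both approaches. The function name, the turn count, and the 8 KB of new content per turn are illustrative assumptions, not measurements, and the sketch treats everything a turn adds as a single number.

```python
def cumulative_upload_kb(turn_sizes_kb: list[int]) -> tuple[int, int]:
    """Return total KB uploaded as (full resend, new content only)."""
    history = 0      # size of the conversation so far
    full_resend = 0  # total uploaded when every request carries the whole history
    new_only = 0     # total uploaded when every request carries only the new turn
    for size in turn_sizes_kb:
        history += size
        full_resend += history
        new_only += size
    return full_resend, new_only


# Assumption: a hypothetical session of 300 turns, each adding 8 KB.
full_resend, new_only = cumulative_upload_kb([8] * 300)
print(f"full resend: {full_resend:,} KB")  # full resend: 361,200 KB
print(f"new only: {new_only:,} KB")        # new only: 2,400 KB
```

With equal-sized turns, the full-resend total grows quadratically with the number of turns, while the new-only total grows linearly.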

Message threads is on by default for most Claude Code users, where requests with 500k to 1M tokens see median TTFT drop by about 35%.

To use message threads, add the thread parameter to Messages API requests. The first request includes the full conversation and starts a thread. Each request after that includes only the new messages and the ID of the previous response.

Between turns, we hold each thread encrypted in memory and do not write it to disk. A thread expires 5 minutes after its last request, at which point your client resends the full conversation to start a new one. Each request is smaller with message threads, but Claude still reads the full conversation on every turn, so token usage stays the same.
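
The client-side flow can be sketched with an in-memory stand-in for the server. FakeServer, ThreadedClient, ThreadExpired, the previous_id argument, and the response ID format are all hypothetical names for illustration, not the Messages API; the actual shape of the thread parameter and the way expiry is reported may differ. Only the 5-minute lifetime and the overall request pattern come from the description above.

```python
from typing import Optional

THREAD_TTL_SECONDS = 5 * 60  # a thread expires 5 minutes after its last request


class ThreadExpired(Exception):
    """Hypothetical error: the server no longer holds the referenced thread."""


class FakeServer:
    """Hypothetical stand-in for the API; not the real request or response shape."""

    def __init__(self) -> None:
        # Maps a response ID to (stored conversation, time of last request).
        self.threads: dict[str, tuple[list[dict], float]] = {}
        self.count = 0

    def create(
        self, messages: list[dict], previous_id: Optional[str], now: float
    ) -> tuple[str, dict]:
        stored: list[dict] = []
        if previous_id is not None:
            entry = self.threads.pop(previous_id, None)
            if entry is None or now - entry[1] >= THREAD_TTL_SECONDS:
                raise ThreadExpired(previous_id)
            stored = entry[0]
        # The model still sees the whole conversation, however little was sent.
        full = stored + messages
        reply = {"role": "assistant", "content": f"messages read: {len(full)}"}
        self.count += 1
        response_id = f"resp_{self.count}"  # assumed ID format
        self.threads[response_id] = (full + [reply], now)
        return response_id, reply


class ThreadedClient:
    """Hypothetical client that sends only new messages while a thread is alive."""

    def __init__(self, server: FakeServer) -> None:
        self.server = server
        self.history: list[dict] = []  # local copy, needed to restart a thread
        self.previous_id: Optional[str] = None

    def send(self, text: str, now: float) -> tuple[int, str]:
        """Return (number of messages sent, reply text)."""
        message = {"role": "user", "content": text}
        self.history.append(message)
        # First request: full conversation. Later requests: only the new message.
        payload = list(self.history) if self.previous_id is None else [message]
        try:
            response_id, reply = self.server.create(payload, self.previous_id, now)
        except ThreadExpired:
            # The thread is gone: resend everything to start a new one.
            payload = list(self.history)
            response_id, reply = self.server.create(payload, None, now)
        self.history.append(reply)
        self.previous_id = response_id
        return len(payload), reply["content"]


client = ThreadedClient(FakeServer())
first = client.send("Run the tests", now=0)
second = client.send("Fix the failure", now=60)
third = client.send("Commit the change", now=460)  # idle for 400 seconds
print(first)   # (1, 'messages read: 1')
print(second)  # (1, 'messages read: 3')
print(third)   # (5, 'messages read: 5')
```

The second turn sends one message while the server reads three, which is why the request shrinks but token usage does not. The third turn arrives after the thread has expired, so the client falls back to its local copy of the conversation.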

Message threads is best for active sessions where latency matters, including:

  • Long-running coding agents, where each tool result or file edit adds to the conversation.
  • Computer use agents, where screenshots stay with the thread instead of being re-uploaded on every turn.
  • Document- and image-heavy workflows, where large files are sent once per thread instead of with every request.

The more context an agent carries, the more message threads can reduce time to first token.
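
As a rough illustration for a computer use agent, the sketch below estimates the upload time saved on a single request. The 300 KB screenshot, the 20 Mbit/s uplink, inline base64 encoding, one screenshot per turn, and the function names are all assumptions. It covers only the upload portion of TTFT and ignores text, network latency, and model processing time.

```python
import math

SCREENSHOT_BYTES = 300_000  # assumption: size of one screenshot
UPLINK_MBPS = 20            # assumption: client upload bandwidth in Mbit/s


def base64_size(num_bytes: int) -> int:
    """Padded base64 encodes every 3 input bytes as 4 characters."""
    return 4 * math.ceil(num_bytes / 3)


def upload_seconds(payload_bytes: int) -> float:
    """Time to transmit the payload at the assumed bandwidth."""
    return payload_bytes * 8 / (UPLINK_MBPS * 1_000_000)


def seconds_saved(turn: int) -> float:
    """Upload time saved on the given turn (1-based) by sending only the new screenshot."""
    encoded = base64_size(SCREENSHOT_BYTES)
    return upload_seconds(turn * encoded) - upload_seconds(encoded)


for turn in (1, 10, 50):
    print(f"turn {turn}: {seconds_saved(turn):.2f} s saved")
# turn 1: 0.00 s saved
# turn 10: 1.44 s saved
# turn 50: 7.84 s saved
```

Under these assumptions, the first turn saves nothing because it starts the thread, and the saving grows with each screenshot already in the conversation.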

Getting started

Message threads is available now in public beta on the native Claude Platform, Claude Platform on AWS, Claude in Microsoft Foundry, and Claude Models on Google Cloud (Anthropic managed). Standard Claude token rates and existing rate limits apply. See the documentation to get started.
