Claude Enterprise supports Microsoft Purview sensitivity labels (MIP)

  • Product: Claude Enterprise, Claude apps
  • Date: December 9, 2026
  • Reading time: 5 min

Claude Enterprise now supports Microsoft Purview sensitivity labels (MIP), so the classification your company already uses for files and email can also govern how your employees use Claude. You can block labeled content in the Microsoft 365 connector and in Claude for Microsoft 365, check files uploaded to chats and projects in real time with inference hooks, and review the labels on uploaded files after the fact in the Compliance API.

The security center is also now generally available for Claude Enterprise. In beta, admins can view their organization's connectors through the Admin API and Compliance API.

Block labeled files and emails in the Microsoft 365 connector and Claude for Microsoft 365

Owners can now choose which Microsoft Purview sensitivity labels to block. Connect your Microsoft Entra tenant in Organization settings and pick your labels. Claude won't act on files and emails that carry those labels, whether in the Microsoft 365 connector or in Claude for Excel, PowerPoint, Word, and Outlook. One list covers both the connector and the add-ins for each Office app.

When Claude tries to open a blocked file or email through the Microsoft 365 connector, Claude gets a notice instead of the content. In the add-ins, people see a message that Claude is unavailable for that document or email. Blocking a label doesn't change anyone's access in Microsoft 365.
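As a rough mental model, the sketch below shows how one block list can lead to different results on the two surfaces. It is not how Claude implements the feature: the label ID, the Item type, the open_item function, the surface names, and the message wording are all hypothetical.

```python
from dataclasses import dataclass
from typing import Optional

# Hypothetical label ID; one list is shared by the connector and the add-ins.
BLOCKED_LABEL_IDS = {"label-highly-confidential"}

# Placeholder wording, not the text Claude actually shows.
CONNECTOR_NOTICE = "Notice: this item is blocked by its sensitivity label."
ADD_IN_MESSAGE = "Claude is unavailable for this document or email."


@dataclass(frozen=True)
class Item:
    """Hypothetical file or email."""
    content: str
    label_id: Optional[str]  # None when no label is reported for the item


def open_item(item: Item, surface: str) -> str:
    """Return the content, or a surface-specific message if the label is blocked."""
    if surface not in ("connector", "add_in"):
        raise ValueError(f"unknown surface: {surface}")
    # An item with no reported label never matches the block list.
    if item.label_id not in BLOCKED_LABEL_IDS:
        return item.content
    return CONNECTOR_NOTICE if surface == "connector" else ADD_IN_MESSAGE


print(open_item(Item("Q3 forecast", "label-highly-confidential"), "connector"))
```

In this model the check only changes what Claude returns; the item itself and its permissions are never modified.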

Label blocking depends on the labels Microsoft reports and doesn't cover every file or surface. See the Help Center for its limitations.

Check files uploaded to chats and projects with inference hooks

Inference hooks connect Claude to the data security tools your organization already uses. With file checks, now in beta, your tools can allow or deny a file based on its Microsoft Purview sensitivity label or its content when someone attaches it in a chat or project, including chats in the unified Claude experience. Denied files aren't stored or passed to Claude.

You set the rules in your own tools. File checks are off by default for existing inference hook customers, and sending file content is a separate setting, so you can check labels without sending the file itself. File checks don't cover every file or every Claude surface. See our documentation for what is and isn't checked.
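Here is a minimal sketch of the kind of rule your own tool might apply. It takes the file's labels list, where each entry has a label_id to compare with the GUIDs of the labels you block, and the file's text if you have it. The function, its "allow" and "deny" return values, and the content pattern are the sketch's own, and the GUID is a placeholder.

```python
import re

# Placeholder GUID of a label that this organization chooses to deny.
DENIED_LABEL_IDS = {"00000000-0000-0000-0000-000000000001"}

# Example content rule: text shaped like a US Social Security number.
SSN_PATTERN = re.compile(r"\b\d{3}-\d{2}-\d{4}\b")


def check_file(labels: list, content=None) -> str:
    """Return "allow" or "deny" for one file."""
    # Label check: works even when file content isn't sent.
    if DENIED_LABEL_IDS.intersection(label["label_id"] for label in labels):
        return "deny"

    # Content check: runs only when content is passed in.
    if content is not None and SSN_PATTERN.search(content):
        return "deny"

    # Policy choice in this sketch: anything not denied above is allowed.
    return "allow"


print(check_file([{"label_id": "00000000-0000-0000-0000-000000000001"}]))  # deny
print(check_file([], "Team offsite agenda"))  # allow
```

Because the label check runs first and needs no content, the same rule still works if you leave content sending turned off. A stricter policy might deny unlabeled files instead of allowing them.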

See labels on uploaded files in the Compliance API

Your team can also see labels after a user uploads a file. For Word, Excel, PowerPoint, and PDF files, the upload event in the Compliance API's Activity Feed can now include the IDs of sensitivity labels read from the file, though not every label or upload is covered. The IDs appear in a new field on upload events, so your SIEM can read them from the feed it already ingests, with no new endpoint. For example, you can set an alert on the ID of your Highly Confidential label.
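An alert like that might look something like the sketch below, which filters events you have already pulled from the feed. The label GUIDs are placeholders; check the Compliance API documentation for the full schema.

```python
from typing import Iterable

# Placeholder GUID standing in for your Highly Confidential label.
WATCHED_LABEL_IDS = {"00000000-0000-0000-0000-000000000001"}

# Upload activities that can include sensitivity labels.
UPLOAD_TYPES = {
    "claude_file_uploaded",
    "claude_project_file_uploaded",
    "claude_project_document_uploaded",
}


def uploads_to_alert(events: Iterable[dict]) -> list:
    """Return IDs of upload events that carry a watched label."""
    alerts = []
    for event in events:
        if event.get("type") not in UPLOAD_TYPES:
            continue
        # Events without label data don't raise an alert here.
        labels = (event.get("purview_sensitivity_labels") or {}).get("labels") or []
        if WATCHED_LABEL_IDS.intersection(label["label_id"] for label in labels):
            alerts.append(event["id"])
    return alerts


# Made-up sample events.
sample_events = [
    {"id": "evt-1", "type": "claude_file_uploaded",
     "purview_sensitivity_labels": {
         "labels": [{"label_id": "00000000-0000-0000-0000-000000000001"}]}},
    {"id": "evt-2", "type": "claude_file_uploaded"},
    {"id": "evt-3", "type": "claude_project_file_uploaded",
     "purview_sensitivity_labels": {
         "labels": [{"label_id": "00000000-0000-0000-0000-000000000002"}]}},
]
print(uploads_to_alert(sample_events))  # ['evt-1']
```

Since coverage is partial, a missing label field is best read as "unknown" rather than as proof that a file is unlabeled.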

Review your security posture in the security center

Beyond sensitivity labels, the security center is now generally available for Claude Enterprise customers. It compares your organization's Claude Enterprise settings with Anthropic's configuration best practices. You can see each control's status, record attestations for controls Claude can't check, and download a PDF report. With role-based access controls, you can now create a custom role, such as a security auditor, that lets people view the security center without making them Owners.
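To illustrate the difference between checked and attested controls, here is a simplified sketch. The control names and recommended values are hypothetical and don't reflect Anthropic's actual best practices or how the security center works internally.

```python
# Hypothetical controls whose settings can be read and compared automatically.
RECOMMENDED = {"sso_required": True, "public_sharing": False}

# Hypothetical controls that can't be checked and need a human attestation.
ATTESTATION_ONLY = ["access_review_done"]


def control_statuses(settings: dict, attested: set) -> dict:
    """Map each control name to a result string."""
    statuses = {}
    for name, expected in RECOMMENDED.items():
        # A control that could not be read is not rated.
        if name not in settings:
            statuses[name] = "descriptive"
        else:
            statuses[name] = "passed" if settings[name] == expected else "failed"
    for name in ATTESTATION_ONLY:
        # `attested` holds controls with a Completed or Accepted risk attestation in effect.
        statuses[name] = "passed" if name in attested else "not_attested"
    return statuses


print(control_statuses({"sso_required": True, "public_sharing": True}, set()))
```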

View your organization's connectors in the Admin API and Compliance API

Admins can now use the Admin API and Compliance API to see how each connector in their organization is configured, who created it, and who last updated it. This is available in beta for Claude Enterprise, excluding HIPAA-ready organizations.
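One way you might use this data is to flag connectors created or changed by someone outside an approved group. The sketch below assumes you have already fetched the connector records; the URLs and email addresses are sample data.

```python
# Hypothetical list of people approved to manage connectors.
APPROVED_ADMINS = {"it-admin@example.com", "security@example.com"}


def is_approved(actor) -> bool:
    """Return True if the actor has an approved email address."""
    return actor is not None and actor.get("email_address") in APPROVED_ADMINS


def connectors_to_review(connectors: list) -> list:
    """Return URLs of connectors created or last updated by an unapproved person."""
    return [
        connector["url"]
        for connector in connectors
        # An actor without an approved email address is flagged. updated_by is null
        # until someone changes the connector, or when the last change was Anthropic's.
        if not is_approved(connector.get("created_by"))
        or (
            connector.get("updated_by") is not None
            and not is_approved(connector["updated_by"])
        )
    ]


# Made-up sample records.
sample_connectors = [
    {"url": "https://wiki.example.com",
     "created_by": {"email_address": "it-admin@example.com"},
     "updated_by": {"email_address": "security@example.com"}},
    {"url": "https://crm.example.com",
     "created_by": {"email_address": "it-admin@example.com"},
     "updated_by": {"email_address": "contractor@example.com"}},
]
print(connectors_to_review(sample_connectors))  # ['https://crm.example.com']
```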

Getting started

Label blocking is generally available for Claude Enterprise. File checks, label IDs in the Compliance API, and connector visibility are in beta, and availability varies by organization.
