Millennium and Anthropic are building a digital risk analyst with Claude

  • Category: Enterprise
  • Product: Claude Enterprise
  • Date: August 6, 2026
  • Reading time: 4 min

Anthropic is working with Millennium, one of the world's largest alternative investment management firms, to co-develop a digital risk analyst: an AI teammate that works alongside the firm's risk managers, under their supervision, to surface new risk insights and form opinions on risk exposure across asset classes.

Claude and Claude Code are already used broadly across Millennium, from trading desks and engineering to core business functions. The digital risk analyst extends the firm’s use of Claude by helping risk managers speed up and enrich their analysis of risk positions.

Evaluating financial risk with Claude

Investment firms have spent decades using technology to improve risk measurement, moving from traditional assessments to more complex, real-time scenario analysis. Millennium’s digital risk analyst is designed to tackle critical risk workflows by combining the firm’s proprietary data with Claude’s frontier intelligence.

The digital risk analyst retains and recalls information over time, applying new reasoning capabilities to help explain daily risk changes. Millennium’s human risk managers then validate and enrich its findings.
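To make that loop concrete, here is a minimal sketch of retaining, recalling, and validating findings, assuming risk is summarized as one number per asset class. It is not Millennium's or Anthropic's implementation: every name (`RiskMemory`, `Finding`, `flag_changes`, `validate`), the threshold, and the figures are hypothetical, and a simple day-over-day difference stands in for the model's reasoning.

```python
from dataclasses import dataclass, field


# Hypothetical types and names, for illustration only.
@dataclass
class Finding:
    asset_class: str
    change: float            # today's risk minus the previous day's risk
    prior_notes: list[str]   # human notes recalled from earlier days
    validated: bool = False  # stays False until a risk manager signs off


@dataclass
class RiskMemory:
    last_risk: dict[str, float] = field(default_factory=dict)
    notes: dict[str, list[str]] = field(default_factory=dict)

    def flag_changes(self, today: dict[str, float], threshold: float) -> list[Finding]:
        """Return moves at or above the threshold, largest first."""
        findings = []
        for name in sorted(set(self.last_risk) | set(today)):
            change = today.get(name, 0.0) - self.last_risk.get(name, 0.0)
            if abs(change) >= threshold:
                # Recall: attach what reviewers said about this asset class before.
                findings.append(Finding(name, change, list(self.notes.get(name, []))))
        self.last_risk = dict(today)  # Retain: today becomes tomorrow's baseline.
        return sorted(findings, key=lambda f: abs(f.change), reverse=True)

    def validate(self, finding: Finding, note: str) -> None:
        """Record a risk manager's sign-off and keep the note for later recall."""
        finding.validated = True
        self.notes.setdefault(finding.asset_class, []).append(note)


# Made-up figures in arbitrary risk units.
memory = RiskMemory(last_risk={"equities": 10.0, "rates": 6.0})
day1 = memory.flag_changes({"equities": 14.0, "rates": 6.5}, threshold=1.0)
memory.validate(day1[0], "hedge removed")
day2 = memory.flag_changes({"equities": 12.0, "rates": 6.5}, threshold=1.0)

for f in day2:
    print(f.asset_class, f.change, f.prior_notes)  # equities -2.0 ['hedge removed']
```

In this sketch, the only notes recalled on later days are those a human added through `validate`, so the context carried forward has already been reviewed.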

“At Millennium, we believe AI can help set a new bar for what our people can achieve,” said Vlad Torgovnik, Chief Information Officer at Millennium. “Our work with Anthropic is a great example of this and shows how AI is driving innovation in core parts of our business while keeping human judgment at the center of decision making. We are excited to continue our work with an industry leader finding new ways AI can add value to our business.”

How Millennium employees use Claude

Millennium was an early adopter of Claude and Claude Code. Employees use Claude Code to write software, build products, and improve workflows, including across many of Millennium's 340+ investment teams.

The digital risk analyst provides secure, auditable analysis by logging its reasoning, testing its actions in sandboxed environments, and requiring human experts to evaluate and approve its decisions. Millennium's risk experts are building it in the firm's AI lab, with Anthropic's research and applied AI teams working alongside them.
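Those three safeguards (logged reasoning, a sandboxed test, and human approval) can be sketched as a sequence of gates. This is an illustration under stated assumptions, not the system's actual design: the names (`Proposal`, `ReviewedWorkflow`, `submit`), the gross exposure limit, and the positions are all hypothetical, and a deep copy of the data stands in for a real sandboxed environment.

```python
import copy
from dataclasses import dataclass, field
from typing import Callable

Positions = dict[str, float]


# Hypothetical types and names, for illustration only.
@dataclass
class Proposal:
    description: str
    reasoning: str
    action: Callable[[Positions], None]  # mutates whatever positions it is given


@dataclass
class ReviewedWorkflow:
    positions: Positions
    gross_limit: float  # assumed check: cap on the sum of absolute positions
    audit_log: list[tuple[str, str]] = field(default_factory=list)
    accepted: list[Proposal] = field(default_factory=list)

    def submit(self, proposal: Proposal,
               approve: Callable[[Proposal, Positions], bool]) -> bool:
        # Step 1: record the reasoning before anything runs.
        self.audit_log.append(("reasoning", proposal.reasoning))

        # Step 2: run the action on a copy (a stand-in for a real sandbox).
        sandbox = copy.deepcopy(self.positions)
        proposal.action(sandbox)
        gross = sum(abs(v) for v in sandbox.values())
        if gross > self.gross_limit:
            self.audit_log.append(("sandbox_failed", f"gross={gross}"))
            return False
        self.audit_log.append(("sandbox_passed", f"gross={gross}"))

        # Step 3: a human expert sees the proposal and its simulated result.
        if not approve(proposal, sandbox):
            self.audit_log.append(("rejected", proposal.description))
            return False
        self.audit_log.append(("approved", proposal.description))
        self.accepted.append(proposal)
        return True


def halve_equities(p: Positions) -> None:
    p["equities"] /= 2


# Made-up positions; the lambda stands in for a reviewer who approves.
workflow = ReviewedWorkflow({"equities": 80.0, "rates": -30.0}, gross_limit=100.0)
idea = Proposal("Halve equity exposure", "Gross exposure is over the limit", halve_equities)
ok = workflow.submit(idea, approve=lambda proposal, result: True)

print(ok, [step for step, _ in workflow.audit_log])
# True ['reasoning', 'sandbox_passed', 'approved']
```

The action only ever touches the copy, and both rejection paths write to the log, so a declined proposal stays as traceable as an approved one.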

Millennium also uses its internal AI lab to keep pushing the frontier, pressure-testing Anthropic's latest Claude models against ambitious use cases and putting Claude to work in a fast-paced environment.

“Financial services requires AI that people can trust in complex, demanding environments,” said Belinda Neal, Managing Director, Financial Services at Anthropic. “Millennium has been an early adopter of Claude and Claude Code, and our work with its risk teams will show how AI can inform the analysis that risk managers at Millennium make every day.”

“Claude can reason through risk positions, explain daily changes, and carry what it learned into the next question,” said Peter Nolan, Head of Asset and Wealth Management at Anthropic. “Millennium’s risk managers will use frontier intelligence to deliver automated recommendations with the goal of saving valuable time.”

Learn more about Claude for financial services, or contact our team to talk about what Claude can do inside your firm.
