More ways to work with Claude: Sheets, Whiteboards, and Interactive Connectors
Work at the speed of thought
We've seen Claude Code change how developers work. Engineers went from writing code line by line to describing ideas and reviewing what Claude built. It reconnected them with the joy of building. Our goal is to bring that magic to every team, and today we're expanding what Claude makes possible. We're introducing three new artifact types: Claude Sheets, Claude Whiteboards, and Claude Data. We're also upgrading interactive connectors so it's easier to work in your most-used apps. Claude Meetings is coming soon.
All your connectors and context
In Claude Code, the context Claude needs is already in the codebase. For other teams, context sprawls across emails, apps, and drives. Claude reaches it through connectors built on the Model Context Protocol (MCP), the open standard we introduced for connecting AI to the tools you use. Claude Marketplace lists more than 9,000 connectors and plugins, including community-built ones.
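For a rough picture of what a connector does, here is a minimal sketch of one MCP-style exchange. MCP messages use JSON-RPC 2.0, and a client invokes a tool with the `tools/call` method. The `search_drive` tool, its data, and the `handle` function are hypothetical, and the sketch leaves out initialization, transport, and authorization.

```python
import json

# Hypothetical documents standing in for a team's shared drive.
DRIVE = {
    "q3-plan": "Q3 plan: expand to two new regions",
    "offsite": "Offsite agenda and travel details",
}


def search_drive(query: str) -> list[str]:
    """Hypothetical tool: return the ids of documents containing the query."""
    return [doc_id for doc_id, text in DRIVE.items() if query.lower() in text.lower()]


TOOLS = {"search_drive": search_drive}


def handle(raw: str) -> str:
    """Answer a single JSON-RPC request; only tools/call is supported here."""
    request = json.loads(raw)
    params = request.get("params", {})
    reply = {"jsonrpc": "2.0", "id": request["id"]}
    if request["method"] != "tools/call":
        reply["error"] = {"code": -32601, "message": "Method not found"}
    elif params.get("name") not in TOOLS:
        reply["error"] = {"code": -32602, "message": "Unknown tool"}
    else:
        # Run the tool and return its output as a text content item.
        found = TOOLS[params["name"]](**params.get("arguments", {}))
        reply["result"] = {"content": [{"type": "text", "text": json.dumps(found)}]}
    return json.dumps(reply)


message = json.dumps({
    "jsonrpc": "2.0",
    "id": 1,
    "method": "tools/call",
    "params": {"name": "search_drive", "arguments": {"query": "regions"}},
})
response = json.loads(handle(message))
print(response["result"]["content"][0]["text"])  # ["q3-plan"]
```

Because the request shape stays the same from tool to tool, one client can pull context from many different connectors.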
Interactive connectors take this further. Starting today, partners can embed their apps directly in Claude, so you can work in Adobe, Atlassian, and others without switching tabs. Plugins from Salesforce (beta), NetSuite, and Workday (beta) come with built-in skills, so sellers can prep for a call, accountants can analyze financial data, and HR teams can handle time off and expenses.
Bring ideas to life faster, together
Starting today, Claude can build spreadsheets, whiteboards, and dashboards with your team. These work alongside its existing ability to create documents, slide decks, and designs, and with Claude Motion (beta), which helps you turn content into short animations. In each one, Claude quickly picks up what you need, so your thinking sets the pace of work:
- New artifact types:
  - Claude Sheets lets your team and Claude build spreadsheets together: organize data, create and edit formulas, and work across multiple tabs.
  - Claude Whiteboards is a digital whiteboard your team can use to lay out and organize ideas together in a meeting, then ask Claude to summarize the findings.
  - Claude Data (formerly Dashboards) connects to tools like Snowflake and Salesforce and can use definitions your data team certifies (beta) to create dashboards, visual data stories, or short narrated videos.
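To illustrate why certified definitions matter, here is a minimal sketch, assuming a data team keeps one approved formula per metric and every dashboard looks it up by name. The registry, the `orders` table, the sample rows, and `metric_by` are all hypothetical, SQLite stands in for a warehouse, and none of this describes how Claude Data is built.

```python
import sqlite3

# Hypothetical registry: one approved SQL expression per metric name.
CERTIFIED = {
    "net_revenue": "SUM(amount - refunded)",
    "order_count": "COUNT(*)",
}
# Hypothetical allowlist of columns a dashboard may group by.
DIMENSIONS = {"region"}


def metric_by(conn: sqlite3.Connection, metric: str, dimension: str) -> list[tuple]:
    """Compute a certified metric grouped by an approved dimension."""
    if metric not in CERTIFIED or dimension not in DIMENSIONS:
        raise ValueError("not a certified metric or dimension")
    # Both interpolated values come from the allowlists, never from free text.
    sql = (
        f"SELECT {dimension}, {CERTIFIED[metric]} FROM orders "
        f"GROUP BY {dimension} ORDER BY {dimension}"
    )
    return conn.execute(sql).fetchall()


# Made-up rows, for illustration only.
conn = sqlite3.connect(":memory:")
conn.execute("CREATE TABLE orders (region TEXT, amount INTEGER, refunded INTEGER)")
conn.executemany(
    "INSERT INTO orders VALUES (?, ?, ?)",
    [("east", 100, 10), ("east", 50, 0), ("west", 80, 5)],
)
print(metric_by(conn, "net_revenue", "region"))  # [('east', 140), ('west', 75)]
```

With a single shared formula, a dashboard and a data story that both ask for net revenue get the same number.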
You can also ask Claude to build custom artifacts for the way your team works, like an account tracker, a daily briefing, a project status board, or a contract review table. Since Claude keeps the same context through every step, an idea can move from a whiteboard to a spreadsheet to a dashboard without you having to repeat the details.
Coming soon, Claude Meetings will let you add Claude to a call to take notes and update the documents your team is working on during the conversation.
Teams already working this way
Inside Anthropic, non-technical teams are starting to get as much out of Claude as our engineers. Our legal team worked with Claude to build a Slack-based legal review tool that automatically draws redlines from the team's own playbook. The tool cut marketing reviews from three days to 24 hours, and easy fixes now get made before a lawyer reviews the draft. Our finance team turned a long business update document for executives into an interactive page, and now the whole team updates it together with Claude.
Neither of these teams writes code, but they're experts in their fields. They used Claude to turn that knowledge into tools that saved them time, and that others can use. Our customers are working this way too:
“At Accenture, Claude is helping us transform the way our legal teams work. We're excited about the opportunity to reimagine legal workflows and unlock new ways for our legal professionals to support our business.”
“Our FP&A team used to spend about 10 hours every forecast cycle on slides, commentary, and validation. We automated that assembly work in Claude and brought it down to under 30 minutes. Claude took all of that off our plate. Now we're doing what finance is supposed to do: finding the insight and driving the decision. That's a meaningful shift for a team supporting a business of this size.”
“At Datadog, Claude has extended from coding to knowledge work. Our product managers are using Claude to move from an idea to a feature brief, PRD, and testable prototype much faster, giving them more time to focus on customer needs, product judgment, and the right problems to solve. When someone builds something good with Claude at Datadog, it spreads fast.”
At Gusto, one member of the commercial legal team took a few hours to build a tool that turns negotiated terms into signature-ready contracts. Turnaround went from over a week to hours, and that person still reviews anything negotiated.
“Claude and HubSpot work seamlessly together, so our CSMs have all the context they need to walk in prepared for every call. Live dashboards in Claude pull from HubSpot to show what matters for each call and which customers to reach out to next, and follow-up emails are drafted within 30 minutes of a call ending. Work that used to take hours every week now runs in the background, so our team can focus on helping customers build better solutions, prove value, and grow better.”
Built for and with enterprises
As Claude connects to more tools, businesses need better ways to oversee its access and actions. We build in security and compliance controls to help enterprises meet their own requirements, and we use the same Claude for our own most sensitive work. On Enterprise plans, admins decide who can use which products and connectors, and they can set granular spend limits for the organization.
That control extends to the tools Claude connects to. With Claude auto-connect, now in beta on eligible Team and Enterprise plans, connecting an app like Notion, Atlassian, or Dropbox is a one-time setup. Employees are then connected to the tool the first time they use it in Claude, instead of setting up each connection themselves.
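The flow can be pictured as one organization-wide setup followed by a connect-on-first-use step for each employee. This is a minimal sketch under that reading; the `AutoConnect` class, its methods, and the employee names are hypothetical, and connecting is reduced to recording a pair in a set.

```python
class AutoConnect:
    """Hypothetical model of one-time setup plus connect-on-first-use."""

    def __init__(self) -> None:
        self.enabled: set[str] = set()  # apps set up for the organization
        self.connections: set[tuple[str, str]] = set()  # (employee, app) pairs

    def set_up(self, app: str) -> None:
        """One-time, organization-wide setup."""
        self.enabled.add(app)

    def use(self, employee: str, app: str) -> str:
        """Connect the employee on first use; reuse the connection afterward."""
        if app not in self.enabled:
            raise PermissionError(f"{app} has not been set up")
        if (employee, app) in self.connections:
            return "reused"
        self.connections.add((employee, app))
        return "connected"


org = AutoConnect()
org.set_up("Notion")
print(org.use("ada", "Notion"))  # connected
print(org.use("ada", "Notion"))  # reused
```

In this sketch, a connection exists only for employees who have actually used the app.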
Whichever way a tool is connected, Claude works within your existing permissions. Admins can also limit what each connector does: for example, Claude might be allowed to read Slack but not to send messages on your behalf.
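One way to think about these two layers is as a set intersection: an action goes through only if both your own permissions and the admin's limit allow it. A minimal sketch, with hypothetical action names:

```python
# Hypothetical: what each employee can already do in each app.
USER_PERMISSIONS = {("ada", "Slack"): {"read", "send"}}

# Hypothetical: what admins let each connector do.
ADMIN_LIMITS = {"Slack": {"read", "search"}}


def allowed_actions(user: str, app: str) -> set[str]:
    """Return the actions permitted by both layers."""
    own = USER_PERMISSIONS[(user, app)]
    limit = ADMIN_LIMITS[app]
    return own & limit


print(allowed_actions("ada", "Slack"))  # {'read'}
```

Here sending is blocked by the admin limit and searching is blocked by the employee's own permissions, so neither layer can widen what the other allows.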
Protecting sensitive business data is core to how we build, and we're continuing to harden those protections as Claude takes on longer, more complex work:
- Data from Enterprise organizations is encrypted in transit and at rest.
- On Enterprise plans, security teams can see how Claude is being used through audit logs and a Compliance API that works with more than 100 security and compliance tools, including Splunk and CrowdStrike.
- In the new Claude experience on Enterprise, each cloud session runs in its own isolated virtual machine, with connector credentials kept outside it.
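A common way to keep credentials outside a session is a broker: the session holds only an opaque handle, and the broker attaches the secret on its behalf. The sketch below assumes that pattern and is not a description of Claude's architecture. `CredentialBroker`, `send_upstream`, and the token are hypothetical, and a single process can only suggest the boundary a virtual machine would enforce.

```python
import secrets


def send_upstream(token: str, action: str) -> str:
    """Hypothetical stand-in for the connected app's API."""
    return f"ok: {action}" if token == "example-token" else "unauthorized"


class CredentialBroker:
    """Assumed to run outside the session's virtual machine."""

    def __init__(self, credentials: dict[str, str]) -> None:
        self._credentials = credentials
        self._sessions: dict[str, set[str]] = {}

    def open_session(self, connectors: set[str]) -> str:
        """Issue a random handle scoped to the given connectors."""
        handle = secrets.token_hex(16)
        self._sessions[handle] = set(connectors)
        return handle

    def close_session(self, handle: str) -> None:
        """Revoke the handle so it can no longer be used."""
        self._sessions.pop(handle, None)

    def call(self, handle: str, connector: str, action: str) -> str:
        """Check the handle's scope, attach the secret, return only the result."""
        if connector not in self._sessions.get(handle, set()):
            raise PermissionError("handle is not valid for this connector")
        return send_upstream(self._credentials[connector], action)


broker = CredentialBroker({"Slack": "example-token"})
session = broker.open_session({"Slack"})
print(broker.call(session, "Slack", "read"))  # ok: read
```

The benefit of this design is that anything read from inside the session reveals only a revocable handle, not the long-lived credential.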
Work that keeps up with your ideas
Modern work is set up around software, but Claude works around you. It knows your team's work through the tools you connect, helps you bring ideas to life in the formats you need, and runs within the controls your admins set. That leaves you more time to focus and make progress on big goals.