Morgan Stanley works with Claude to investigate financial differences and support fund administration

Morgan Stanley worked with Anthropic to create agents that trace information and investigate exceptions, giving finance and fund specialists more time for work that requires their judgment.

  • Category: Enterprise
  • Date: December 18, 2026
  • Reading time: 4 min

When Morgan Stanley closes its books each month, finance staff known as controllers trace information across multiple systems to find out why some records don’t match. Morgan Stanley worked with Anthropic to build an AI agent that helps them investigate. In its first month of use, the agent processed 18,000 of these differences, known in finance as breaks, investigating them across systems to identify their causes.
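
To make the idea of a break concrete, here is a minimal sketch that compares records from two systems and flags those that don’t match. It assumes each system can be reduced to a mapping from record ID to amount. The `find_breaks` function, the record IDs, the amounts, and the one-cent tolerance are all hypothetical and do not describe Morgan Stanley’s systems or agent.

```python
from decimal import Decimal


def find_breaks(system_a, system_b, tolerance=Decimal("0.01")):
    """Hypothetical helper: return (record_id, kind, difference) for each break.

    Assumes both inputs map a shared record ID to a Decimal amount.
    The difference is A minus B, treating a missing record as zero.
    """
    breaks = []
    # Walk the union of IDs so one-sided records are caught too.
    for record_id in sorted(system_a.keys() | system_b.keys()):
        a = system_a.get(record_id)
        b = system_b.get(record_id)
        if a is None:
            breaks.append((record_id, "missing in A", -b))
        elif b is None:
            breaks.append((record_id, "missing in B", a))
        elif abs(a - b) > tolerance:  # assumed tolerance for rounding noise
            breaks.append((record_id, "amount mismatch", a - b))
    return breaks


# Made-up records for illustration only.
system_a = {"T1": Decimal("100.00"), "T2": Decimal("250.00"), "T3": Decimal("75.00")}
system_b = {"T1": Decimal("100.00"), "T2": Decimal("205.00"), "T4": Decimal("10.00")}

for record_id, kind, difference in find_breaks(system_a, system_b):
    print(record_id, kind, difference)
# T2 amount mismatch 45.00
# T3 missing in B 75.00
# T4 missing in A -10.00
```

A comparison like this only shows that a break exists. The slower work is tracing each one back to its cause.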

Morgan Stanley Fund Services (MSFS), which provides key back-office operations for hedge funds, is also working with Claude. Client-specific rules and exceptions add steps to the workflows that teams navigate each day. Claude-powered agents can help handle those rules, investigate exceptions, and work through complex processes. In both businesses, the agents give Morgan Stanley’s people more time for analysis and judgment.

Investigating breaks in finance

In under five months, Morgan Stanley worked with Anthropic to develop an agent using Claude Sonnet 4.6. Now in production, the agent draws on controllers’ expertise to help them investigate breaks and to suggest actions for their review, so they can spend more time on analysis, judgment, and strategic decisions. Morgan Stanley plans to move the agent to a more powerful model, Claude Opus 5.5.
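
The pattern of suggesting actions for review can be sketched as a simple approval gate, assuming that nothing the agent proposes proceeds until a named controller signs off. The `Suggestion` type, its fields, the helper functions, and the sample data are hypothetical illustrations, not details of the production agent.

```python
from dataclasses import dataclass
from typing import List, Optional


@dataclass
class Suggestion:
    """Hypothetical record of what an agent proposes for one break."""
    break_id: str
    likely_cause: str
    proposed_action: str
    approved_by: Optional[str] = None  # stays None until a controller signs off


def approve(suggestion: Suggestion, controller: str) -> None:
    """Record which controller reviewed and accepted the suggestion."""
    suggestion.approved_by = controller


def ready_to_act(suggestions: List[Suggestion]) -> List[Suggestion]:
    """Return only the suggestions that a controller has approved."""
    return [s for s in suggestions if s.approved_by is not None]


# Made-up suggestions for illustration only.
queue = [
    Suggestion("B1", "timing difference", "recheck after the next data load"),
    Suggestion("B2", "duplicate entry", "reverse the duplicate"),
]
approve(queue[1], "controller_a")

print([s.break_id for s in ready_to_act(queue)])  # ['B2']
```

Storing the approver’s name, rather than a yes-or-no flag, keeps a record of who is accountable for each action.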

Morgan Stanley is now building more of the controllers’ expertise into agents across products, processes, and financial controls, while maintaining rigorous oversight.

"We're no longer talking about what AI might do. We're seeing it work in production, tackling some of the most time-consuming work in Finance," said Sharon Yeshaya, Chief Financial Officer of Morgan Stanley. "Together with Anthropic, we're putting the expertise of our controllers to work in an entirely new way—solving problems faster, strengthening our controls, and giving our people more time to focus on judgment and insights that matter most. And we're just getting started."

Applying agents across fund administration

Morgan Stanley Fund Services runs critical operations for more than 350 hedge fund clients globally, from keeping their books and records to calculating what their funds are worth and serving their investors. It has nearly $1 trillion in assets under administration. The business is embedding agents powered by Opus 5.5 across daily reconciliations, monthly net asset value (NAV) processes, investor servicing, financial reporting, and tax.
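
For readers new to the term, NAV is how a fund’s worth is expressed. The simplified sketch below assumes a single share class; the symbols ($A$ for total assets, $L$ for total liabilities, $N$ for shares outstanding) and the figures are illustrative assumptions, not MSFS data or methodology.

$$
\text{NAV} = A - L, \qquad \text{NAV per share} = \frac{A - L}{N}
$$

With hypothetical values of $A = 120$ million, $L = 20$ million, and $N = 1$ million shares:

$$
\text{NAV per share} = \frac{120{,}000{,}000 - 20{,}000{,}000}{1{,}000{,}000} = 100
$$

The arithmetic is simple. The effort lies in confirming that the asset and liability figures feeding it are complete and reconciled.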

As hedge funds become more complex, administering them typically requires more manual work. MSFS is using agents to take on that work and serve clients faster as they grow.

"AI agents have the potential to fundamentally change the economics of fund administration," said Jessica Zoob, Chief Executive Officer of Morgan Stanley Fund Services. "Every new client and layer of complexity has historically meant more manual work. With Claude, we can start to break that link—absorbing complexity into our workflows so we can grow with our clients and serve them better and faster. Our ambition is to agentify the business, not just automate individual tasks."

Across both businesses, Morgan Stanley professionals remain accountable for oversight, controls, and outcomes. Shared technology, testing, and monitoring will let teams build on existing agents rather than start from scratch each time.
