Multi-agent coordination patterns: Five approaches and when to use them

Five multi-agent coordination patterns, their trade-offs, and when to evolve from one to another.

  • Product: Claude Platform
  • Date: April 10, 2026
  • Reading time: 19 min

In an earlier post, we explored when multi-agent systems provide value and when a single agent is the better choice. This post is for teams that have made that call and now need to decide which coordination pattern fits their problem.

We've seen teams choose patterns based on what sounds sophisticated rather than what fits the problem at hand. We recommend starting with the simplest pattern that could work, watching where it struggles, and evolving from there. This post examines the mechanics and limitations of five patterns:

  • Generator-verifier, for quality-critical output with explicit evaluation criteria
  • Orchestrator-subagent, for clear task decomposition with bounded subtasks
  • Agent teams, for parallel, independent, long-running subtasks
  • Message bus, for event-driven pipelines with a growing agent ecosystem
  • Shared state, for collaborative work where agents build on each other's findings

Pattern 1: Generator-verifier

This is the simplest multi-agent pattern and among the most deployed. We introduced it as the verification subagent pattern in our previous post, and here we use the broader generator-verifier framing because the generator need not be an orchestrator.

How it works

A generator receives a task and produces an initial output, which it passes to a verifier for evaluation. The verifier checks whether the output meets the required criteria and either accepts it as complete or rejects it with feedback. If rejected, that feedback is routed back to the generator, which uses it to produce a revised attempt. This loop continues until the verifier accepts the output or the maximum number of iterations is reached.
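
A minimal sketch of this loop might look like the following. All names here (generate_and_verify, Verdict, the two stubs) and the limit of three iterations are hypothetical, and the stub functions stand in for what would normally be model calls.

```python
from dataclasses import dataclass
from typing import Callable, Optional


@dataclass
class Verdict:
    """Hypothetical verifier result: accept, or reject with feedback."""
    accepted: bool
    feedback: str = ""


def generate_and_verify(
    task: str,
    generator: Callable[[str, Optional[str]], str],
    verifier: Callable[[str, str], Verdict],
    max_iterations: int = 3,  # assumed limit, tune per workload
) -> tuple[str, bool, int]:
    """Return (last output, whether it was accepted, attempts used)."""
    output, feedback = "", None
    for attempt in range(1, max_iterations + 1):
        output = generator(task, feedback)
        verdict = verifier(task, output)
        if verdict.accepted:
            return output, True, attempt
        # Route the rejection feedback into the next generation attempt.
        feedback = verdict.feedback
    return output, False, max_iterations


# Hypothetical stubs standing in for model calls.
def stub_generator(task: str, feedback: Optional[str]) -> str:
    draft = f"Reply about {task}."
    return draft if feedback is None else f"{draft} Revised: {feedback}."


def stub_verifier(task: str, output: str) -> Verdict:
    if "pricing tier" in output:
        return Verdict(True)
    return Verdict(False, "name the pricing tier")


print(generate_and_verify("exports", stub_generator, stub_verifier))
```

Returning the accepted flag alongside the output lets the caller tell a verified result from one that simply ran out of attempts.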

Where it works well

Consider a support system that generates email responses to customer tickets. The generator produces an initial response using product documentation and ticket context. The verifier checks accuracy against the knowledge base, evaluates tone against brand guidelines, and confirms the response addresses each issue raised. Failed checks return to the generator with feedback that names the exact problem, such as a feature misattributed to the wrong pricing tier or a ticket issue left unanswered.

Use this pattern when output quality is critical and evaluation criteria can be made explicit. It’s effective for code generation (one agent writes code, another writes and runs tests), fact-checking, rubric-based grading, compliance verification, and any domain where an incorrect output costs more than an additional generation cycle.

Where it struggles

The verifier is only as good as its criteria. A verifier told only to check whether output is good, with no further criteria, will rubber-stamp the generator's output. Teams most often fail by implementing the loop without defining what verification means, which creates the illusion of quality control without the substance. (We discussed this early victory problem in the previous post.)
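
One way to make criteria explicit is to write each one as a separate check that names the exact problem it found. This sketch borrows the support-email scenario; the check functions, the feature-to-tier mapping, and the substring matching are all illustrative assumptions, and a real verifier would likely back some checks with a model or a knowledge base lookup.

```python
# Hypothetical knowledge base entry: which tier includes which feature.
FEATURE_TIERS = {"audit logs": "Enterprise"}


def check_issues_addressed(issues: list[str], draft: str) -> list[str]:
    """Flag every ticket issue the draft never mentions."""
    text = draft.lower()
    return [
        f"Ticket issue not addressed: {issue}"
        for issue in issues
        if issue.lower() not in text
    ]


def check_tiers(issues: list[str], draft: str) -> list[str]:
    """Flag features mentioned without naming their correct tier."""
    return [
        f"'{feature}' belongs to the {tier} tier"
        for feature, tier in FEATURE_TIERS.items()
        if feature in draft.lower() and tier not in draft
    ]


CHECKS = [check_issues_addressed, check_tiers]


def verify(issues: list[str], draft: str) -> list[str]:
    """Run every check; an empty list means the draft is accepted."""
    return [problem for check in CHECKS for problem in check(issues, draft)]


problems = verify(["audit logs", "refund"], "Audit logs are included in Pro.")
print(problems)
```

Because acceptance requires every named check to pass, the verifier can't approve a draft on a general impression of quality.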

The pattern also assumes generation and verification are separable skills. If evaluating a creative approach is as hard as generating one, the verifier may not reliably catch problems.

Finally, iterative loops can stall. If the generator can't address the verifier's feedback, the system oscillates without converging. A maximum iteration limit with a fallback strategy (escalate to a human, return the best attempt with caveats) prevents this from becoming an infinite loop.
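
A rough sketch of both fallbacks follows. It assumes the verifier returns a list of problems, treats the attempt with the fewest problems as the best one, and treats a repeated set of problems as a sign of oscillation. Those heuristics and all names are assumptions for illustration.

```python
from dataclasses import dataclass
from typing import Callable


@dataclass
class Outcome:
    status: str  # "accepted", "best_effort", or "escalated"
    output: str
    caveats: list[str]


def run_with_fallback(
    generate: Callable[[list[str]], str],
    verify: Callable[[str], list[str]],
    max_iterations: int = 5,  # assumed limit
) -> Outcome:
    if max_iterations < 1:
        raise ValueError("max_iterations must be at least 1")
    seen: set[frozenset[str]] = set()
    best = None
    problems: list[str] = []
    for _ in range(max_iterations):
        output = generate(problems)
        problems = verify(output)
        if not problems:
            return Outcome("accepted", output, [])
        # Keep the attempt with the fewest open problems so far.
        if best is None or len(problems) < len(best.caveats):
            best = Outcome("best_effort", output, problems)
        # The same set of problems twice suggests a stall: hand off to a human.
        key = frozenset(problems)
        if key in seen:
            return Outcome("escalated", best.output, best.caveats)
        seen.add(key)
    return best  # limit reached: best attempt, with its problems as caveats


# Hypothetical stubs: fixing accuracy breaks tone, and vice versa.
def flip_flop(problems: list[str]) -> str:
    return "accurate but curt" if "inaccurate" in problems else "friendly but wrong"


def judge(output: str) -> list[str]:
    return ["inaccurate"] if "wrong" in output else ["curt tone"]


print(run_with_fallback(flip_flop, judge))
```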

Pattern 2: Orchestrator-subagent

Hierarchy defines this pattern. One agent acts as a team lead that plans work, delegates tasks, and synthesizes results. Subagents handle specific responsibilities and report back.

How it works

A lead agent receives a task and determines how to approach it. It may handle some subtasks directly while dispatching others to subagents. Subagents complete their work and return results, which the orchestrator synthesizes into a final output.
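
As a minimal sketch, the control flow reduces to plan, dispatch, and synthesize. The toy codebase, the fixed plan, and the function names are hypothetical; in practice the plan and each subagent would be model calls.

```python
# Hypothetical toy codebase that only the subagent reads in full.
CODEBASE = {
    "auth.py": "def login(): ...",
    "api.py": "from auth import login",
    "util.py": "def slugify(): ...",
}


def search_subagent(term: str) -> str:
    """Scan every file, but return only a one-line summary."""
    hits = sorted(name for name, text in CODEBASE.items() if term in text)
    return f"'{term}' appears in {', '.join(hits)}"


SUBAGENTS = {"search": search_subagent}


def plan(task: str) -> list[tuple[str, str]]:
    """Hypothetical fixed plan of (handler, instruction) pairs."""
    return [("self", task), ("search", "login"), ("search", "slugify")]


def orchestrate(task: str) -> str:
    results = []
    for handler, instruction in plan(task):
        if handler == "self":
            # The lead agent handles this step directly.
            results.append(f"Goal: {instruction}")
        else:
            # Delegated step: only the returned summary reaches the lead.
            results.append(SUBAGENTS[handler](instruction))
    return "\n".join(results)  # synthesis, simplified to concatenation


print(orchestrate("rename helpers"))
```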

Claude Code uses this pattern. The main agent writes code, edits files, and runs commands itself. When it needs to search a large codebase or investigate independent questions, it dispatches subagents in the background so its own work continues while results stream back. Each subagent operates in its own context window and returns distilled findings. This keeps the orchestrator's context focused on the primary task while exploration happens in parallel.

Where it works well

Consider an automated code review system. When a pull request arrives, the system needs to check for security vulnerabilities, verify test coverage, assess code style, and evaluate architectural consistency. Each check is distinct, requires different context, and produces a clear output. An orchestrator dispatches each check to a specialized subagent, collects the results, and synthesizes a unified review.

Use this pattern when task decomposition is clear and subtasks have minimal interdependence. The orchestrator maintains a coherent view of the overall goal while subagents stay focused on specific responsibilities.

Where it struggles

The orchestrator becomes an information bottleneck. When a subagent discovers something relevant to another subagent's work, that information has to travel back through the orchestrator. If the security subagent finds an authentication flaw that affects the architecture subagent's analysis, the orchestrator must recognize this dependency and route the information appropriately. After several such handoffs, critical details are often lost or summarized away.
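
The following sketch illustrates the bottleneck: a finding reaches another subagent only if the orchestrator knows about the dependency and forwards it. Declaring dependencies up front and ordering them with a topological sort is our own simplification, and the stub subagents and their findings are hypothetical.

```python
from graphlib import TopologicalSorter


# Hypothetical stub subagents; each receives only what the lead forwards.
def security(inputs: dict[str, str]) -> str:
    return "auth flaw: session tokens never expire"


def architecture(inputs: dict[str, str]) -> str:
    if "auth flaw" in inputs.get("security", ""):
        return "revisit session design"
    return "no concerns"


SUBAGENTS = {"security": security, "architecture": architecture}


def review(depends_on: dict[str, set[str]]) -> dict[str, str]:
    """Run subagents in dependency order, forwarding upstream results."""
    results: dict[str, str] = {}
    for name in TopologicalSorter(depends_on).static_order():
        # Forward upstream results verbatim rather than re-summarizing them.
        inputs = {dep: results[dep] for dep in depends_on.get(name, ())}
        results[name] = SUBAGENTS[name](inputs)
    return results


missed = review({"security": set(), "architecture": set()})
routed = review({"security": set(), "architecture": {"security"}})
print(missed["architecture"])  # no concerns
print(routed["architecture"])  # revisit session design
```

The hard cases are the dependencies nobody declared in advance, since the orchestrator has to notice them at run time.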

Sequential execution also limits throughput. Unless explicitly parallelized, subagents run one after another, meaning the system incurs multi-agent token costs without the speed benefit.
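
A small sketch of the difference, assuming each subagent call is I/O-bound and using a short sleep as a hypothetical stand-in for model latency:

```python
import asyncio
import time

CHECKS = ["security", "coverage", "style", "architecture"]


async def run_check(name: str) -> str:
    await asyncio.sleep(0.1)  # hypothetical model latency
    return f"{name}: done"


async def sequential(checks: list[str]) -> list[str]:
    # Each call waits for the previous one, so latencies add up.
    return [await run_check(check) for check in checks]


async def parallel(checks: list[str]) -> list[str]:
    # All calls are in flight at once; results keep the input order.
    return list(await asyncio.gather(*(run_check(check) for check in checks)))


def timed(coroutine):
    start = time.perf_counter()
    result = asyncio.run(coroutine)
    return result, time.perf_counter() - start


seq_result, seq_seconds = timed(sequential(CHECKS))
par_result, par_seconds = timed(parallel(CHECKS))
print(f"sequential {seq_seconds:.2f}s, parallel {par_seconds:.2f}s")
```

Both versions make the same number of calls, so token cost is unchanged; only wall-clock time drops, toward the duration of the slowest check.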

Pattern 3: Agent teams

When work decomposes into parallel subtasks that can proceed independently for extended periods, orchestrator-subagent can become unnecessarily constraining.

How it works

A coordinator spawns multiple worker agents as independent processes. Teammates claim tasks from a shared queue, work on them autonomously across multiple steps, and signal completion.

The difference from orchestrator-subagent is worker persistence. The orchestrator spawns a subagent for one bounded subtask, and the subagent terminates after returning a result. Teammates stay alive across many assignments, accumulating context and domain specialization that improve their performance over time. The coordinator assigns work and collects outcomes but doesn’t reset workers between tasks.
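
A minimal sketch of persistent workers claiming from a shared queue appears below. Threads stand in for independent processes, and a plain list stands in for accumulated context; both substitutions and all names are assumptions.

```python
import queue
import threading


class Teammate(threading.Thread):
    """Hypothetical long-lived worker that keeps context between tasks."""

    def __init__(self, name: str, tasks: queue.Queue, results: queue.Queue):
        super().__init__(name=name)
        self.tasks = tasks
        self.results = results
        self.memory: list[str] = []  # survives across assignments

    def run(self) -> None:
        while True:
            task = self.tasks.get()  # claim the next available task
            if task is None:  # sentinel: no work left
                return
            # Report who did the task and how much prior context it had.
            self.results.put((self.name, task, len(self.memory)))
            self.memory.append(task)


def run_team(work: list[str], size: int):
    tasks: queue.Queue = queue.Queue()
    results: queue.Queue = queue.Queue()
    for item in work + [None] * size:  # one sentinel per teammate
        tasks.put(item)
    team = [Teammate(f"teammate-{i}", tasks, results) for i in range(size)]
    for member in team:
        member.start()
    for member in team:
        member.join()
    return [results.get() for _ in work], team


outcomes, team = run_team(["billing", "auth", "search", "email"], size=2)
print(outcomes)  # which teammate claims which task can vary between runs
```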

Where it works well

Consider migrating a large codebase from one framework to another. Each service has its own dependencies, test suite, and deployment configuration, so it can be migrated independently. A coordinator assigns each service to a teammate, and each teammate works through the migration autonomously: dependency updates, code changes, test fixes, validation. The coordinator collects completed migrations and runs integration tests across the full system.

Use this pattern when subtasks are independent and benefit from sustained, multi-step work. Each teammate builds up context about its domain rather than starting fresh with each dispatch.

Where it struggles

Independence is the critical requirement. In orchestrator-subagent, the orchestrator can mediate between subagents and route information; teammates, by contrast, operate autonomously and can't easily share intermediate findings. If one teammate's work affects another's, neither knows it, and their outputs may conflict.

Completion detection is also harder. Since teammates work autonomously for variable durations, the coordinator must handle partial completion where one teammate finishes in two minutes and another takes twenty.
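
One possible approach is for the coordinator to check in at a deadline and classify each teammate's work as done, failed, or still running. In this sketch the service names, durations, and deadline are hypothetical and scaled down to fractions of a second.

```python
import time
from concurrent.futures import ThreadPoolExecutor, wait


def migrate(service: str, seconds: float) -> str:
    """Hypothetical migration; one service is hard-coded to fail."""
    time.sleep(seconds)
    if service == "search":
        raise RuntimeError("tests failed")
    return f"{service} migrated"


def status_at_deadline(jobs: dict[str, float], deadline: float) -> dict[str, str]:
    pool = ThreadPoolExecutor(max_workers=len(jobs))
    futures = {pool.submit(migrate, s, t): s for s, t in jobs.items()}
    # Block until everything finishes or the deadline passes.
    done, not_done = wait(futures, timeout=deadline)
    status = {
        futures[f]: "failed" if f.exception() is not None else "done"
        for f in done
    }
    status.update({futures[f]: "running" for f in not_done})
    pool.shutdown(wait=False)  # let slow teammates keep working
    return status


status = status_at_deadline({"billing": 0.01, "search": 0.01, "auth": 1.0}, 0.3)
print(status)
```

Separating the three states lets the coordinator collect finished work, retry or reassign failures, and keep waiting on the rest.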

Shared resources compound both problems. When multiple teammates operate on the same codebase, database, or file system, two teammates may edit the same file or make incompatible changes. The pattern requires careful task partitioning and conflict resolution mechanisms.
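
A simple partitioning check, sketched under the assumption that each task can declare the files it will touch ahead of time, is to detect overlaps before any work starts and reserve contested files for the coordinator. The paths and function name are hypothetical.

```python
from collections import Counter


def partition(
    plans: dict[str, set[str]],
) -> tuple[dict[str, set[str]], set[str]]:
    """Split declared files into exclusive sets plus a contested set."""
    counts = Counter(path for paths in plans.values() for path in paths)
    contested = {path for path, n in counts.items() if n > 1}
    # Each teammate keeps only the files nobody else declared.
    exclusive = {name: paths - contested for name, paths in plans.items()}
    return exclusive, contested


# Hypothetical file plans for two teammates.
exclusive, contested = partition({
    "billing": {"billing/app.py", "shared/config.py"},
    "auth": {"auth/app.py", "shared/config.py"},
})
print(contested)  # {'shared/config.py'}
```

This catches only same-file edits. Incompatible changes in different files still need integration tests or review.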

Pattern 4: Message bus

As agent count increases and interaction patterns grow complex, direct coordination becomes difficult to manage. A message bus introduces a shared communication layer where agents publish and subscribe to events.

How it works

Agents interact through two primitives: publish and subscribe. Agents subscribe to the topics they care about, and a router delivers matching messages. New agents with new capabilities can start receiving relevant work without rewiring existing connections.
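
An in-process sketch of the two primitives is below, using security alerts as sample events. The MessageBus class, topic names, and handlers are hypothetical, and routing is exact topic matching; a production system would more likely sit on a durable broker.

```python
from collections import defaultdict, deque
from typing import Callable


class MessageBus:
    """Hypothetical single-process bus with exact topic matching."""

    def __init__(self) -> None:
        self._subscribers: dict[str, list[Callable]] = defaultdict(list)
        self._pending: deque = deque()

    def subscribe(self, topic: str, handler: Callable[[dict], None]) -> None:
        self._subscribers[topic].append(handler)

    def publish(self, topic: str, payload: dict) -> None:
        self._pending.append((topic, payload))

    def run(self) -> None:
        """Deliver queued events in order, including ones handlers publish."""
        while self._pending:
            topic, payload = self._pending.popleft()
            for handler in self._subscribers.get(topic, []):
                handler(payload)


bus = MessageBus()
handled: list[str] = []

# Triage republishes each raw alert under a topic derived from its kind.
bus.subscribe("alert.raw", lambda a: bus.publish(f"alert.{a['kind']}", a))
bus.subscribe("alert.network", lambda a: handled.append(f"network: {a['detail']}"))
# A new agent joins by subscribing; triage needs no changes.
bus.subscribe("alert.credential", lambda a: handled.append(f"identity: {a['detail']}"))

bus.publish("alert.raw", {"kind": "network", "detail": "port scan"})
bus.publish("alert.raw", {"kind": "credential", "detail": "password spray"})
bus.run()
print(handled)  # ['network: port scan', 'identity: password spray']
```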

Where it works well

A security operations automation system demonstrates where this pattern excels. Alerts arrive from multiple sources, and a triage agent classifies each by severity and type, routing high-severity network alerts to a network investigation agent and credential-related alerts to an identity analysis agent. Each investigation agent may publish enrichment requests that a context-gathering agent fulfills. Findings flow to a response coordination agent that determines the appropriate action.

This pipeline suits the message bus because events flow from one stage to the next, new agent types can be added as threat categories evolve, and teams can develop and deploy each agent independently.

Use this pattern for event-driven pipelines where the workflow emerges from events rather than a predetermined sequence, and where the agent ecosystem is likely to grow.

Where it struggles

The flexibility of event-driven communication makes tracing harder. When an alert triggers a cascade of events across five agents, understanding what happened requires careful logging and correlation. Debugging is harder than following an orchestrator's sequential decisions.
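
One common way to make cascades traceable is to stamp every event with a correlation ID (shared by the whole cascade) and a causation ID (the event that triggered it). The field names, helpers, and topics in this sketch are assumptions.

```python
import uuid
from dataclasses import dataclass, field
from typing import Optional


@dataclass(frozen=True)
class Event:
    topic: str
    correlation_id: str  # same for every event in one cascade
    causation_id: Optional[str]  # ID of the event that triggered this one
    event_id: str = field(default_factory=lambda: uuid.uuid4().hex)


def start(topic: str) -> Event:
    """Begin a cascade; the first event's ID becomes the correlation ID."""
    root_id = uuid.uuid4().hex
    return Event(topic, root_id, None, root_id)


def follow(parent: Event, topic: str) -> Event:
    return Event(topic, parent.correlation_id, parent.event_id)


def causal_chain(log: list[Event], event: Event) -> list[str]:
    """Walk causation IDs back to the root and return topics in order."""
    by_id = {e.event_id: e for e in log}
    chain = [event]
    while chain[-1].causation_id is not None:
        chain.append(by_id[chain[-1].causation_id])
    return [e.topic for e in reversed(chain)]


# Hypothetical interleaved log containing one unrelated alert.
alert = start("alert.raw")
unrelated = start("alert.raw")
triaged = follow(alert, "alert.network")
finding = follow(triaged, "finding.ready")
log = [alert, unrelated, triaged, finding]
print(causal_chain(log, finding))  # ['alert.raw', 'alert.network', 'finding.ready']
```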

Routing accuracy is also critical. If the router misclassifies or drops an event, the system fails silently: the event never gets proper handling, yet nothing crashes. LLM-based routers provide semantic flexibility but introduce their own failure modes.
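
A dead-letter queue is one way to turn dropped events into visible ones. This sketch assumes the classifier reports a confidence score; the lookup-table classifier, the 0.7 threshold, and all names are hypothetical.

```python
from typing import Optional

# Hypothetical classifier output: event -> (topic, confidence).
CLASSIFICATIONS = {
    "port scan": ("network", 0.95),
    "odd login": ("credential", 0.40),
    "usb insert": ("endpoint", 0.90),
}
HANDLERS = {
    "network": lambda event: f"investigating {event}",
    "credential": lambda event: f"reviewing {event}",
}
dead_letters: list[tuple[str, str]] = []


def route(event: str, min_confidence: float = 0.7) -> Optional[str]:
    """Deliver the event, or record why it could not be delivered."""
    topic, confidence = CLASSIFICATIONS[event]
    if confidence < min_confidence:
        dead_letters.append((event, f"low confidence for {topic}"))
        return None
    if topic not in HANDLERS:
        dead_letters.append((event, f"no subscriber for {topic}"))
        return None
    return HANDLERS[topic](event)


results = [route(event) for event in CLASSIFICATIONS]
print(results, dead_letters)
```

Monitoring the dead-letter queue surfaces drops and uncertain routes. It won't catch a confident misclassification, which needs sampling or downstream review.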

Pattern 5: Shared state

Orchestrators, team leads, and message routers in the previous patterns all centrally manage information flow. Shared state removes the intermediary by letting agents coordinate through a persistent store that all can read and write directly.

How it works

Agents operate autonomously, reading from and writing to a shared database, file system, or document. There's no central coordinator. Agents check the store for relevant information, act on what they find, and write their findings back. Work typically begins when an initialization step seeds the store with a question or dataset, and ends when a termination condition is met: a time limit, a convergence threshold, or a designated agent determining the store contains a sufficient answer.
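
A minimal sketch, assuming an append-only in-memory store, shows the seed, read, write, and terminate cycle. The loop only takes turns among agents in place of real concurrency; it never routes findings. The agents, text prefixes, and round limit are hypothetical.

```python
import threading
from typing import Optional


class SharedStore:
    """Hypothetical append-only store of (author, text) entries."""

    def __init__(self) -> None:
        self._entries: list[tuple[str, str]] = []
        self._lock = threading.Lock()

    def write(self, author: str, text: str) -> None:
        with self._lock:
            self._entries.append((author, text))

    def read_since(self, cursor: int) -> tuple[list[tuple[str, str]], int]:
        """Return entries after the cursor, plus the new cursor position."""
        with self._lock:
            return self._entries[cursor:], len(self._entries)


# Hypothetical agents: each reacts to one kind of entry.
def academic(text: str) -> Optional[str]:
    return "lead: researcher at company-x" if text.startswith("question:") else None


def industry(text: str) -> Optional[str]:
    return "answer: company-x profiled" if text.startswith("lead:") else None


def run(store: SharedStore, agents: dict, max_rounds: int = 5) -> int:
    """Return the number of rounds used."""
    cursors = dict.fromkeys(agents, 0)
    for round_number in range(1, max_rounds + 1):
        for name, react in agents.items():
            new, cursors[name] = store.read_since(cursors[name])
            for author, text in new:
                finding = react(text) if author != name else None
                if finding:
                    store.write(name, finding)
        # Termination: stop once the store holds an answer.
        if any(t.startswith("answer:") for _, t in store.read_since(0)[0]):
            return round_number
    return max_rounds


store = SharedStore()
store.write("init", "question: who leads this field?")  # seed the store
rounds = run(store, {"industry": industry, "academic": academic})
print(rounds)  # 2
```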

Where it works well

Consider a research synthesis system where multiple agents investigate different aspects of a complex question. One explores academic literature, another analyzes industry reports, a third examines patent filings, and a fourth monitors news coverage. Each agent's findings may inform the others' investigations. The academic literature agent might discover a key researcher whose company the industry agent should examine more closely.

With shared state, findings go directly into the store. The industry agent can see the academic agent's discoveries immediately, without waiting for a coordinator to route the information. Agents build on each other’s work, and the shared store becomes an evolving knowledge base.

Shared state also removes the coordinator as a single point of failure. If any one agent stops, the others continue reading and writing, provided the store itself stays available. In orchestrator and message-bus systems, a coordinator or router failure halts everything.

Where it struggles

Without explicit coordination, agents may duplicate work or pursue contradictory approaches. Two agents might independently investigate the same lead. System behavior emerges from agent interactions rather than from top-down design, which makes outcomes less predictable.
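
Duplicate investigation can be reduced by having agents claim a lead in the store before working on it. This sketch assumes the store is SQLite and relies on a primary key so only the first claim succeeds; the table layout and names are hypothetical.

```python
import sqlite3

# Hypothetical claims table; a real system would use a shared database.
conn = sqlite3.connect(":memory:")
conn.execute("CREATE TABLE claims (lead TEXT PRIMARY KEY, agent TEXT NOT NULL)")


def try_claim(lead: str, agent: str) -> bool:
    """Return True only for the first agent to claim a lead."""
    key = lead.strip().lower()  # light normalization of the lead name
    with conn:  # commits on success, rolls back on error
        cursor = conn.execute(
            "INSERT OR IGNORE INTO claims (lead, agent) VALUES (?, ?)",
            (key, agent),
        )
    # An ignored insert changes no rows, so a later claimant gets False.
    return cursor.rowcount == 1


first = try_claim("Company-X", "industry")
second = try_claim("company-x ", "news")
print(first, second)  # True False
```

A production version would likely add an expiry so a crashed agent doesn't hold a lead forever.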

The harder failure mode is reactive loops. For example, Agent A writes a finding, Agent B reads it and writes a follow-up, and Agent A sees the follow-up and responds, restarting the cycle. The system keeps burning tokens on work that isn’t converging. Duplicate work and concurrent writes have known engineering fixes (locking, versioning, partitioning). Reactive loops are a behavioral problem and need first-class termination conditions: a time budget, a convergence threshold (no new findings for N cycles), or a designated agent whose job is to decide when the store contains a sufficient answer. Systems that treat termination as an afterthought tend to cycle indefinitely or stop arbitrarily when one agent's context fills.
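
All three conditions can be sketched as one policy object checked after every cycle. The class name, the thresholds, and the use of exact string matching to decide whether a finding is new are assumptions, and the is_sufficient callback stands in for the designated agent.

```python
import itertools
import time
from typing import Callable, Optional


class TerminationPolicy:
    """Hypothetical policy combining the three stopping conditions."""

    def __init__(self, time_budget_s: float, quiet_cycles: int,
                 is_sufficient: Callable[[set[str]], bool]) -> None:
        self.deadline = time.monotonic() + time_budget_s
        self.quiet_cycles = quiet_cycles
        self.is_sufficient = is_sufficient
        self.seen: set[str] = set()
        self.quiet = 0  # consecutive cycles with no new findings

    def check(self, written: set[str]) -> Optional[str]:
        """Return a stop reason, or None to keep going."""
        self.quiet = 0 if written - self.seen else self.quiet + 1
        self.seen |= written
        if self.is_sufficient(self.seen):
            return "sufficient answer"
        if self.quiet >= self.quiet_cycles:
            return "converged"
        if time.monotonic() >= self.deadline:
            return "time budget exhausted"
        return None


# Simulate a reactive loop: two agents repeat themselves indefinitely.
policy = TerminationPolicy(60, quiet_cycles=3, is_sufficient=lambda seen: False)
writes = itertools.cycle([{"finding from A"}, {"follow-up from B"}])
for cycle, written in enumerate(writes, start=1):
    reason = policy.check(written)
    if reason:
        break
print(cycle, reason)  # 5 converged
```

Agents tend to rephrase rather than repeat verbatim, so a real novelty test would probably need semantic comparison, with the time budget as a backstop.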

Choosing and evolving between patterns

The right pattern depends on a handful of structural questions about the system. In our previous post, we argued for context-centric decomposition, which divides work by what context each agent needs rather than by what type of work it does. That principle applies here too. The patterns differ in how they manage context boundaries and information flow.

Orchestrator-subagent vs. agent teams

Both involve a coordinator dispatching work to other agents. The question is how long workers need to maintain their context.

  • Choose orchestrator-subagent when subtasks are short, focused, and produce clear outputs. The code review system works well here because each check runs its analysis, generates a report, and returns within a single bounded invocation. The subagent doesn't need to carry context across multiple cycles.
  • Choose agent teams when subtasks benefit from sustained, multi-step work. The codebase migration fits here because each teammate develops real familiarity with its assigned service: the dependency graph, test patterns, deployment configuration. That accumulated context improves performance in ways one-shot dispatch can't replicate.

When subagents need to retain state across invocations, agent teams are the better fit.

Orchestrator-subagent vs. message bus

Both can handle multi-step workflows. The question is how predictable the workflow structure is.

  • Choose orchestrator-subagent when the sequence of steps is known in advance. The code review system follows a fixed pipeline: receive a PR, run checks, synthesize results.
  • Choose message bus when the workflow emerges from events and may vary based on what's discovered. The security operations system can't predict what alerts will arrive or what investigation paths they'll require. New alert types may emerge that need new handling. The message bus accommodates that variability by routing events to capable agents rather than following a predetermined sequence.

When the orchestrator starts accumulating conditional logic to handle an expanding variety of cases, moving to a message bus makes that routing explicit and extensible.

Agent teams vs. shared state

Both involve agents working autonomously. The question is whether agents need each other's findings.

  • Choose agent teams when agents work on separate partitions that don't interact. The codebase migration fits here because each teammate handles its service and the coordinator combines results at the end.
  • Choose shared state when agents' work is collaborative and findings should flow between them in real time. The research synthesis system is a better match because the academic agent's discovery of a key researcher immediately becomes relevant to the industry agent's investigation.

Once teammates need to communicate with each other rather than only share final results, shared state makes that more natural.

Message bus vs. shared state

Both support complex multi-agent coordination. The question is whether work flows as discrete events or accumulates into a shared knowledge base.

  • Choose message bus when agents react to events in a pipeline. The security operations system processes alerts stage by stage, with each stage publishing an event that triggers the next. The pattern is efficient at routing events to capable agents.
  • Choose shared state when agents build on accumulated findings over time. The research synthesis system gathers knowledge continuously. Agents return to the store repeatedly, seeing what others have discovered and adjusting their investigations.

The message bus still has a router, which means a central component decides where events go. Shared state is decentralized. If eliminating single points of failure is a priority, shared state gets closer to that goal.

If agents in a message bus system are publishing events to share findings rather than trigger actions, shared state is a better fit.

Getting started

Production systems often combine patterns. A common hybrid uses orchestrator-subagent for the overall workflow with shared state for a collaboration-heavy subtask. Another uses message bus for event routing with agent team-style workers handling each event type. These patterns are building blocks, not mutually exclusive choices.

The following table summarizes when each pattern is appropriate.

Situation                                             | Pattern
------------------------------------------------------|----------------------
Quality-critical output, explicit evaluation criteria | Generator-verifier
Clear task decomposition, bounded subtasks            | Orchestrator-subagent
Parallel workload, independent long-running subtasks  | Agent teams
Event-driven pipeline, growing agent ecosystem        | Message bus
Collaborative research, agents share discoveries      | Shared state
No single point of failure required                   | Shared state

For most use cases, we recommend starting with orchestrator-subagent. It handles the widest range of problems with the least coordination overhead. Observe where it struggles, then evolve toward other patterns as specific needs become clear.

In upcoming posts, we will examine each pattern in depth with production implementations and case studies. For background on when multi-agent systems are worth the investment, see Building multi-agent systems: when and how to use them.

Acknowledgements

Written by Cara Phillips, with contributions from Eugene Yan, Jiri De Jonghe, Samuel Weller, and Erik S.

Multi-agent coordination patterns: Five approaches and when to use them | Claude by Anthropic