New agents and products for security, productivity, and creative work on Claude Marketplace

  • Date: November 4, 2026
  • Reading time: 5 min

We’ve added new agents and products to Claude Marketplace, where teams find partner tools and services that help them get more from Claude. The additions cover security, developer infrastructure, creative work, and productivity.

Eligible enterprise customers can apply a portion of their committed Anthropic spend toward these solutions. This lets them use one commitment across Claude and partner products, whether they’re buying something new or expanding with a platform they already use.

There are now over 25 partner agents and products on the marketplace. Here are the latest additions and what teams can do with them.

Products and agents for securing code and systems

Chainguard: Chainguard Harness builds applications from source in an isolated microVM and probes the live app for exploitable vulnerabilities. It helps teams fix what Claude finds, with custom remediation recommendations for reproducible vulnerabilities.

Checkmarx: Checkmarx One pairs rules-based analysis with AI reasoning to find vulnerabilities in code. It helps teams prioritize findings and fix them before code ships.

Cyera: Cyera Agent Guardian inventories Claude deployments, governs permissions before Claude runs, and enforces policy on prompts, files, and tool calls. It helps teams test those controls through red teaming.

Rubrik: Rubrik Code Guardian uses frontier AI models from Anthropic to review a secure copy of GitHub or Azure DevOps repositories for multi-step attack paths. It helps security and engineering teams rank issues by severity and turn confirmed critical ones into tracked tickets.

Tanium: Tanium Cloud gives teams real-time visibility and control across their endpoints. It helps IT and security teams find and fix vulnerabilities, misconfigurations, and missing patches.

Development infrastructure for engineering teams

Datadog: Datadog Agent Observability traces agent execution across tools and services. It surfaces production patterns and recommends fixes, helping teams improve agent quality, performance, and cost efficiency.

Netlify: Netlify Enterprise deploys apps, sites, and agents to a global edge network, with preview URLs on every change. It helps teams take what they build with Claude from prototype to production with no infrastructure to configure, and includes SSO, role-based access, and audit logs.

Tools for marketing and creative work

AirOps: AirOps provides an agentic platform for AI search strategy, content, and multichannel execution. It helps marketing teams analyze brand performance in AI search and tie results to pipeline and revenue.

Runway: Runway generates and edits video, images, and audio. It helps creative and marketing teams turn a brief into finished assets and edit footage with natural language.

Webflow: Webflow provides tools to build, manage, and optimize websites. It helps marketers, designers, developers, and agents make site changes, with controls and governance built in.

Productivity apps for every team

Asana: Asana AI Teammates are prebuilt agents that use context from the Asana Work Graph. Each has its own identity, scoped permissions, and audit trail. They help teams handle multi-step work and route decisions that need judgment to the owner.

Glean: Glean connects company knowledge and workflows across systems. It helps employees find answers and complete multi-step tasks in connected apps.

monday: monday agents work inside projects, boards, docs, and meetings, using the owners and deadlines attached to that work as context. They help PMO, IT, marketing, finance, and operations teams control what AI can access, approve, and spend.

Zoom: Zoom Agentic Search answers questions inside Claude using the latest meeting summaries, work conversations, documents, and connected third-party sources. Teams get permission-aware results without analyzing raw transcripts or chaining tools together.

Get started

You can browse all agents and products on Claude Marketplace and request to buy from any listing. If you’re building on Claude, see the ways to join the marketplace.
