Deploying agentic AI across the enterprise with Claude Cowork

Learn how organizations are using Claude Cowork to transform their day-to-day work, with use cases and best practices from Anthropic’s own teams.

  • Product: Claude Cowork
  • Date: April 29, 2026
  • Reading time: 3 min

Just a few years ago, using AI at work meant typing into a chat window: ask a question, get an answer. In 2025, Claude Code put an agent in the command line, where it could connect to developers' most critical business systems. Developers started delegating some of their most tedious and time-intensive workflows to it, from parsing data and modernizing legacy systems to shipping features across multi-service codebases.

Now, Claude Cowork brings that same capability to the desktop for everyone else at your company: analysts, lawyers, account executives, marketers, and more. Claude Cowork meets work where it already lives: local files and folders, connected apps like Slack and Google Drive, and the browser. Paired with Claude for Excel and Claude for PowerPoint, it can also carry context across spreadsheets and slide decks in a single workflow. And plugins, skills, and commands extend what Claude can do and let you tailor it to your work environment.

To help teams get the most out of Claude Cowork, we put together a guide to deploying it across a business function. It covers where to start, how to structure your pilot, common use cases, and best practices for driving adoption at scale. Many of the examples come from Anthropic's own teams and from customers such as Thomson Reuters, Zapier, and Jamf, but the patterns and lessons apply broadly across industries and companies.

Inside the guide, we share:

  • A five-level maturity model for Claude Cowork adoption, from chat Q&A to department-wide plugins
  • How to choose your first use case and structure a pilot evaluation
  • A six-month roadmap for moving from champion teams to organization-wide deployment
  • How Anthropic's finance, legal, sales, and product teams use Claude Cowork in production
  • Customer stories from Thomson Reuters, Zapier, and Jamf

Check out the guide here.

Get started with Claude Cowork today.
