New in Claude Managed Agents: dreaming, outcomes, and multiagent orchestration

  • Product: Claude Platform
  • Date: May 19, 2026
  • Reading time: 6 min

Today we're launching dreaming in Claude Managed Agents as a research preview. Dreaming extends memory by reviewing past sessions to find patterns and help agents self-improve. We're also making outcomes, multiagent orchestration, and webhooks available to developers building with Managed Agents. Together, these updates make agents more capable at handling complex tasks with minimal steering.

Build self-improving agents with dreaming

Dreaming is a scheduled process in Claude Managed Agents that reviews agent sessions and memory stores, extracts patterns, and curates memories so agents improve over time. You decide how much control you want: dreaming can update memory automatically, or you can review changes before they land.
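
The choice between automatic and reviewed updates can be sketched as a gate in front of the memory store. This is a minimal model; MemoryChange, MemoryStore, land_changes, and approve are hypothetical names for illustration, not the Managed Agents API.

```python
from dataclasses import dataclass, field
from typing import Callable, Optional


# All names here are hypothetical, not the Managed Agents API.
@dataclass(frozen=True)
class MemoryChange:
    key: str
    value: Optional[str]  # None means "delete this memory"


@dataclass
class MemoryStore:
    entries: dict[str, str] = field(default_factory=dict)

    def apply(self, change: MemoryChange) -> None:
        if change.value is None:
            self.entries.pop(change.key, None)
        else:
            self.entries[change.key] = change.value


def land_changes(
    store: MemoryStore,
    proposed: list[MemoryChange],
    approve: Optional[Callable[[MemoryChange], bool]] = None,
) -> list[MemoryChange]:
    """Apply proposed changes and return the ones a reviewer held back."""
    held = []
    for change in proposed:
        # No reviewer means automatic mode: every change lands.
        if approve is None or approve(change):
            store.apply(change)
        else:
            held.append(change)
    return held


store = MemoryStore({"deploy": "use script v1", "stale": "old note"})
proposed = [MemoryChange("deploy", "use script v2"), MemoryChange("stale", None)]

# Review mode: this stand-in reviewer accepts edits but holds deletions.
held = land_changes(store, proposed, approve=lambda c: c.value is not None)
print(store.entries)  # {'deploy': 'use script v2', 'stale': 'old note'}
```

Calling land_changes without approve models automatic mode, where both the edit and the deletion land.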

Dreaming surfaces patterns that a single agent can't see on its own, including recurring mistakes, workflows that agents converge on, and preferences shared across a team. It also restructures the memory store so the contents stay high-signal as they evolve. This is especially useful for long-running work and multiagent orchestration.
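
To see why a cross-session view helps, consider a toy version that keeps only the notes recorded independently by several agents. This sketch assumes notes arrive as (agent, text) pairs and swaps in simple text normalization and counting for whatever analysis dreaming actually performs; recurring_patterns and min_agents are hypothetical.

```python
from collections import defaultdict


# Hypothetical stand-in for pattern extraction, not how dreaming works internally.
def recurring_patterns(
    notes: list[tuple[str, str]], min_agents: int = 2
) -> list[tuple[str, int]]:
    """Return (note, agent count) for notes seen by at least min_agents agents."""
    agents_by_note: dict[str, set[str]] = defaultdict(set)
    for agent, note in notes:
        # Lowercase and collapse whitespace so trivial variants merge.
        key = " ".join(note.lower().split())
        agents_by_note[key].add(agent)

    shared = [
        (note, len(agents))
        for note, agents in agents_by_note.items()
        if len(agents) >= min_agents
    ]
    # Most widely shared first, ties broken alphabetically.
    return sorted(shared, key=lambda item: (-item[1], item[0]))


notes = [
    ("agent-a", "Forgot to pin the lockfile"),
    ("agent-b", "forgot to  pin the lockfile"),
    ("agent-c", "Forgot to pin the lockfile"),
    ("agent-a", "retried flaky upload"),
    ("agent-a", "retried flaky upload"),
]
patterns = recurring_patterns(notes)
print(patterns)  # [('forgot to pin the lockfile', 3)]
```

Counting distinct agents rather than raw occurrences separates a team-wide mistake from one agent repeating itself: each agent saw the lockfile issue only once, so none of them could have spotted it as recurring.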

Together, memory and dreaming form a robust memory system for self-improving agents. Memory lets each agent capture what it learns as it works. Dreaming refines that memory between sessions, pulling together learnings shared across agents and keeping the store up to date.

Dreaming is available in Managed Agents on the Claude Platform; developers can request access to the research preview.

Outcomes: define the quality bar for agent work

With outcomes, you write a rubric describing what success looks like and the agent works toward it. A separate grader evaluates the output against your criteria in its own context window, so it isn't influenced by the agent's reasoning. When something isn't right, the grader pinpoints what needs to change and the agent takes another pass.
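
That generate, grade, and revise cycle can be sketched as a short loop. In this minimal model, plain predicate functions stand in for a written rubric and a model-based grader; grade, run_outcome, toy_agent, and the max_passes cap are hypothetical, not the outcomes API.

```python
from typing import Callable, Optional

# Hypothetical names throughout. A rubric maps criterion name -> pass/fail check.
Rubric = dict[str, Callable[[str], bool]]
Agent = Callable[[str, str, list[str]], str]  # (task, previous output, feedback)


def grade(output: str, rubric: Rubric) -> list[str]:
    """Return failed criteria. Sees only the output, never the agent's reasoning."""
    return [name for name, check in rubric.items() if not check(output)]


def run_outcome(
    agent: Agent, task: str, rubric: Rubric, max_passes: int = 5
) -> Optional[str]:
    output, feedback = "", []
    for _ in range(max_passes):
        output = agent(task, output, feedback)
        feedback = grade(output, rubric)
        if not feedback:
            return output  # every criterion passed
    return None  # bar not met within the assumed pass budget


def toy_agent(task: str, previous: str, feedback: list[str]) -> str:
    # First pass emits a bare title; later passes add each missing section.
    if not previous:
        return task
    return previous + "".join(f"\n{section}:" for section in feedback)


rubric: Rubric = {
    "Summary": lambda text: "Summary:" in text,
    "Risks": lambda text: "Risks:" in text,
}
result = run_outcome(toy_agent, "Quarterly report", rubric)
print(repr(result))  # 'Quarterly report\nSummary:\nRisks:'
```

The grader's signature carries the isolation: it takes the output and the rubric and nothing else, and it returns specific failed criteria instead of a bare pass or fail.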

Agents do their best work when they know what "good" looks like, whether that is a structural framework, a presentation standard, or a set of requirements that must be met. With outcomes, agents can check their work against that bar and self-correct until the output clears it, without a human needing to review each attempt.

Outcomes is particularly useful for tasks that require attention to detail and exhaustive coverage. It also works for subjective quality, like whether copy matches a brand voice or a design follows visual guidelines. In testing, outcomes improved task success by up to 10 points over a standard prompting loop, with the largest gains on the hardest problems. Outcomes also improved file generation quality, with +8.4% task success on docx and +10.1% on pptx in our internal benchmarks.

You can also now define an outcome, let the agent run, and get notified by a webhook when it's done.
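
On the receiving side, a webhook handler typically verifies the sender. A minimal sketch follows; it checks the HMAC-SHA256 signature and reads the payload fields resource_id and event_type.

```python
import hashlib
import hmac
import json


# The signature is a hex HMAC-SHA256 of the raw body, and the
# payload has "resource_id" and "event_type" fields.
def handle_webhook(body: bytes, signature: str, secret: bytes) -> str:
    expected = hmac.new(secret, body, hashlib.sha256).hexdigest()
    # compare_digest is designed to resist timing attacks.
    if not hmac.compare_digest(expected, signature):
        return "rejected"

    event = json.loads(body)
    return f"session {event['resource_id']}: {event['event_type']}"


secret = b"example-secret"
body = json.dumps({"resource_id": "s-42", "event_type": "session.status_idled"}).encode()
signature = hmac.new(secret, body, hashlib.sha256).hexdigest()

result = handle_webhook(body, signature, secret)
print(result)  # session s-42: session.status_idled
```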

Multiagent orchestration: handle complex tasks with multiple agents

When there is too much work for a single agent to do well, multiagent orchestration lets a lead agent break the job into pieces and delegate each one to a specialist with its own model, prompt, and tools. For example, a lead agent can run an investigation while subagents fan out through deploy history, error logs, metrics, and support tickets.
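
The investigation example follows a fan-out, fan-in shape. This is a minimal sketch using local threads and a stub in place of real subagent calls; Specialist, run_specialist, investigate, and the model and tool names are hypothetical, not the Managed Agents API.

```python
from concurrent.futures import ThreadPoolExecutor
from dataclasses import dataclass


# Hypothetical names; each specialist gets its own model, prompt, and tools.
@dataclass(frozen=True)
class Specialist:
    name: str
    model: str
    prompt: str
    tools: tuple[str, ...]


def run_specialist(spec: Specialist, question: str) -> str:
    # Stub: a real subagent would call spec.model with spec.prompt and spec.tools.
    return f"{question} checked with {', '.join(spec.tools)}"


def investigate(question: str, team: list[Specialist]) -> dict[str, str]:
    """Fan the question out in parallel, then collect findings by specialist."""
    with ThreadPoolExecutor() as pool:
        # map yields results in input order, so zip pairs them correctly.
        findings = pool.map(lambda spec: run_specialist(spec, question), team)
        return {spec.name: found for spec, found in zip(team, findings)}


team = [
    Specialist("deploys", "small-model", "Review deploy history.", ("git_log",)),
    Specialist("errors", "large-model", "Review error logs.", ("log_search",)),
    Specialist("metrics", "small-model", "Review metrics.", ("metrics_query",)),
    Specialist("tickets", "small-model", "Review support tickets.", ("ticket_search",)),
]
report = investigate("latency spike", team)
print(report["errors"])  # latency spike checked with log_search
```

Because configuration lives on each specialist, the lead agent can give a hard slice of the job a more capable model without changing the others.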

These specialists work in parallel on a shared filesystem and contribute to the lead agent's overall context. The lead agent can check back in with other agents mid-workflow because events are persistent and every agent remembers what it has done. You can also trace every step in the Claude Console (which agent did what, in what order, and why) for full visibility into how your task was delegated and executed.
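
One way to picture persistent events is an append-only log, which supports both mid-workflow check-ins and a full trace. This sketch assumes a JSON Lines file written by threads in a single process; EventLog and its fields are hypothetical and say nothing about how Managed Agents stores events.

```python
import json
import tempfile
import threading
from pathlib import Path
from typing import Optional


# Hypothetical append-only log, not the Managed Agents storage format.
class EventLog:
    def __init__(self, path: Path) -> None:
        self.path = path
        self._lock = threading.Lock()  # serializes writers within one process
        path.touch()  # creates the file if missing, keeps existing contents

    def record(self, agent: str, action: str, reason: str) -> None:
        line = json.dumps({"agent": agent, "action": action, "reason": reason})
        with self._lock, self.path.open("a", encoding="utf-8") as f:
            f.write(line + "\n")

    def trace(self, agent: Optional[str] = None) -> list[dict]:
        """Return events in write order, optionally for a single agent."""
        lines = self.path.read_text(encoding="utf-8").splitlines()
        events = [json.loads(line) for line in lines]
        return [e for e in events if agent is None or e["agent"] == agent]


with tempfile.TemporaryDirectory() as shared:
    path = Path(shared) / "events.jsonl"
    log = EventLog(path)
    log.record("lead", "delegate", "split the investigation")
    log.record("errors", "search logs", "find the first failure")
    log.record("lead", "check in", "ask for interim findings")

    # A fresh reader recovers the history from disk.
    reopened = EventLog(path)
    full_trace = reopened.trace()
    lead_actions = [e["action"] for e in reopened.trace("lead")]

print(lead_actions)  # ['delegate', 'check in']
```

Filtering by agent answers "what has this agent done so far?", while the unfiltered trace answers who did what, in what order, and why.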

What teams are building

Teams are using dreaming, outcomes, and multiagent orchestration to ship agents that verify their own work, learn across sessions, and parallelize complex jobs:

  • Harvey uses Managed Agents to coordinate complex legal work like long-form drafting and document creation. With dreaming, their agents remember what they learned between sessions, including filetype workarounds and tool-specific patterns. Completion rates went up ~6x in their tests.
  • Netflix's platform team built an analysis agent that processes logs from hundreds of builds across different sources. When a change affects thousands of applications, what matters is finding the issues that recur across many of them. Multiagent orchestration lets the agent analyze batches in parallel and surface only the patterns worth acting on.
  • Spiral by Every is using multiagent orchestration and outcomes to power the writing agent behind their new API and CLI. The lead agent runs on Haiku: it fields incoming requests, poses quick follow-up questions when needed, then delegates the drafting to subagents running on Opus. When a user asks for multiple drafts, the subagents run in parallel. Writing quality is Spiral's core value, so they use outcomes to enforce it. Each draft is scored against a rubric of Every's editorial principles and the user's voice, both pulled from memory. Only drafts that clear the bar are returned.
  • Wisedocs built a document quality check agent on Managed Agents, using outcomes to grade each review against their internal guidelines. Reviews now run 50% faster while staying aligned with their team's standards.
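
The Spiral flow combines these features: parallel drafting, a bar assembled from memory, and a gate on what gets returned. Here is a minimal sketch of that shape, not Spiral's implementation; the canned drafts, the banned-phrase and word-count checks, and every function name are assumptions for illustration.

```python
from concurrent.futures import ThreadPoolExecutor

# Hypothetical memory contents: editorial principles plus the user's voice.
MEMORY = {
    "editorial": {"banned": ["fast-paced world"]},
    "voice": {"max_words": 12},
}


def write_draft(request: str, variant: int) -> str:
    # Stub for a drafting subagent; returns canned text instead of calling a model.
    openings = [
        "We shipped it.",
        "In today's fast-paced world, we shipped it.",
        "You asked, we shipped it.",
    ]
    return f"{openings[variant % len(openings)]} {request}"


def clears_bar(draft: str, memory: dict) -> bool:
    # Stand-in for rubric scoring: both the editorial and voice checks must pass.
    banned = memory["editorial"]["banned"]
    editorial_ok = not any(phrase in draft.lower() for phrase in banned)
    voice_ok = len(draft.split()) <= memory["voice"]["max_words"]
    return editorial_ok and voice_ok


def handle_request(request: str, count: int, memory: dict) -> list[str]:
    """Draft in parallel, then return only the drafts that clear the bar."""
    with ThreadPoolExecutor() as pool:
        drafts = list(pool.map(lambda i: write_draft(request, i), range(count)))
    return [draft for draft in drafts if clears_bar(draft, memory)]


returned = handle_request("The CLI is live.", 3, MEMORY)
print(len(returned))  # 2
```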

Getting started

Dreaming is available in research preview; outcomes, multiagent orchestration, and memory are available in public beta as part of Managed Agents. To get started with dreaming, request access here. Explore our documentation to learn more, or visit the Claude Console to deploy your first agent.
