New ways to build with Claude on AWS
Claude Managed Agents for Amazon Bedrock and Claude via AWS AI Factories give customers more choice in how they build agents and where they deploy Claude.
This week at re:Invent, we’re announcing two new ways to build with Claude on AWS: Claude Managed Agents for Amazon Bedrock and Claude via AWS AI Factories.
Claude Managed Agents for Amazon Bedrock lets teams build and run agents that can work for hours at a time, with AWS operating the service and processing the data.
Claude via AWS AI Factories brings Claude models into a customer’s own data center, on infrastructure that AWS deploys and operates.
New: Claude Managed Agents for Amazon Bedrock
Running an agent for hours usually means building an environment to run it and a way to save its progress. With Claude Managed Agents for Amazon Bedrock, now in public preview, AWS operates the service that handles both. Teams can build with Claude Managed Agents under the AWS governance controls they already use, including IAM to manage agent access and CloudTrail to log activity.
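To make “a way to save its progress” concrete, here is a minimal sketch of the kind of checkpointing a team might otherwise build itself: record each finished step, then skip it on restart. It illustrates the general pattern only and is not how Claude Managed Agents stores state. The function names, step names, and JSON checkpoint file are all hypothetical.

```python
import json
import os
import tempfile
from pathlib import Path


def run_with_checkpoints(steps, checkpoint_path):
    """Run (name, function) steps in order, skipping any already recorded."""
    # Assumption: a local JSON file stands in for durable storage. This is a
    # hypothetical pattern, not the Claude Managed Agents implementation.
    path = Path(checkpoint_path)
    results = json.loads(path.read_text()) if path.exists() else {}
    for name, step in steps:
        if name in results:
            continue  # finished in an earlier run
        results[name] = step()
        # Write to a temporary file and rename it, so an interrupted write
        # does not overwrite the last good checkpoint.
        tmp = path.with_suffix(".tmp")
        tmp.write_text(json.dumps(results))
        os.replace(tmp, path)
    return results


calls = []


def make_step(name, fail=False):
    """Build a hypothetical step that logs its call and optionally fails."""
    def step():
        calls.append(name)
        if fail:
            raise RuntimeError("interrupted")
        return name + " done"
    return name, step


with tempfile.TemporaryDirectory() as workdir:
    checkpoint = os.path.join(workdir, "progress.json")
    try:
        # The first run is interrupted during its second step.
        run_with_checkpoints(
            [make_step("inventory"), make_step("translate", fail=True)], checkpoint
        )
    except RuntimeError:
        pass
    # The second run skips the finished step and retries the failed one.
    final = run_with_checkpoints(
        [make_step("inventory"), make_step("translate")], checkpoint
    )

print(calls)  # ['inventory', 'translate', 'translate']
```

Because an interrupted step runs again from the start, each step in a design like this needs to be safe to repeat.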
Claude Managed Agents is ideal for long-running, complex work that spans many systems. A manufacturer, for example, could build an agent to move a decades-old system to a modern language while its engineers review the changes. A financial services firm could use an agent to test controls ahead of an audit and report what needs fixing. A software company could build agents into the products it offers customers: in a project management tool, for instance, an agent could draft a campaign brief from a project’s tasks and files, then return it for review.
New: Claude via AWS AI Factories
Regulation and sovereignty rules require some organizations to keep their most sensitive data in their own data centers, where Claude hasn’t been available until now. With Claude via AWS AI Factories, AWS and Anthropic are bringing Claude models on premises for the first time.
Customers will have access to Claude Opus, Claude Sonnet, and Claude Haiku models. Access to Claude Fable will vary by geography. With AWS AI Factories, inference runs entirely in the customer’s own data center, so prompts and outputs stay on premises by default.
For example, a bank required by local regulation to keep account records in its own data centers could use Claude for critical work, such as fraud prevention or anti-money laundering investigations that correlate sensitive financial activity across millions of transactions.
Enterprise Frontier Safeguards for AWS customers
As customers decide how to build with Claude on AWS, many in regulated industries like financial services and healthcare need to prevent misuse of AI without giving up control over where their data is stored or who has access to it. Enterprise Frontier Safeguards (EFS), developed with more than 100 customers and with cloud partners including AWS, provides state-of-the-art detection of sophisticated misuse while remaining compatible with zero data retention (ZDR). With EFS, automated safety monitoring analyzes data that is stored on infrastructure the customer controls.
EFS is in public beta for eligible customers and will also be available in AWS AI Factories. On Amazon Bedrock, AWS operates the safeguards. Once the customer connects its own Amazon S3 bucket, prompts and responses stay within the AWS boundary, in storage the customer controls, and findings go to the customer’s own team. Neither Anthropic nor AWS retains the customer’s data. EFS doesn’t currently cover Claude Managed Agents sessions.
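Because the customer controls that bucket, its access settings are the customer’s to define. As a minimal sketch, assuming an existing bucket and a boto3 S3 client, a team might block public access and reject requests that don’t use TLS. These are general S3 controls, and the sketch leaves out whatever permissions EFS itself needs. The helper names and bucket name are hypothetical.

```python
import json


def tls_only_policy(bucket):
    """Return a bucket policy that denies any request not sent over TLS."""
    # Assumption: the standard "aws" partition; GovCloud (US) ARNs differ.
    arn = f"arn:aws:s3:::{bucket}"
    return {
        "Version": "2012-10-17",
        "Statement": [
            {
                "Sid": "DenyInsecureTransport",
                "Effect": "Deny",
                "Principal": "*",
                "Action": "s3:*",
                # Cover both the bucket itself and the objects inside it.
                "Resource": [arn, f"{arn}/*"],
                "Condition": {"Bool": {"aws:SecureTransport": "false"}},
            }
        ],
    }


def harden_bucket(s3, bucket):
    """Hypothetical helper; s3 is assumed to be a boto3 S3 client."""
    # Turn on all four S3 Block Public Access settings.
    s3.put_public_access_block(
        Bucket=bucket,
        PublicAccessBlockConfiguration={
            "BlockPublicAcls": True,
            "IgnorePublicAcls": True,
            "BlockPublicPolicy": True,
            "RestrictPublicBuckets": True,
        },
    )
    # This call replaces the existing policy and grants nothing to EFS.
    s3.put_bucket_policy(Bucket=bucket, Policy=json.dumps(tls_only_policy(bucket)))


policy = tls_only_policy("example-efs-bucket")  # hypothetical bucket name
print(json.dumps(policy, indent=2))
```

Since `put_bucket_policy` overwrites the whole policy, any statements the bucket already relies on should be merged into the same document first.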
Other ways to build with Claude and AWS
Many companies choose an option based on who will work with Claude, whether that’s developers building products or employees doing everyday work. They also consider whether they want AWS or Anthropic to operate the service. Customers can combine options as their needs change.
- Claude on Amazon Bedrock: Developers build with Claude models through AWS’s own service. This option suits customers that want AWS as their data processor or need inference kept in a supported geography, and it includes select models in AWS GovCloud (US).
- Claude Platform on AWS: Developers can access the full Claude Platform, operated by Anthropic. New features and betas typically arrive the same day as on the native Claude Platform.
- Claude Enterprise in AWS Marketplace: Companies can give employees Chat, Claude Cowork, and Claude Code in a single seat, with enterprise admin controls.
- Claude Desktop on Amazon Bedrock: Employees work in the Claude desktop app, including Chat, Claude Cowork, and Claude Code, with requests running through Amazon Bedrock in the company’s own AWS account.
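For developers weighing Claude on Amazon Bedrock, a request can be sketched with the Amazon Bedrock Converse API. This minimal sketch assumes boto3 is installed, AWS credentials are configured, and the account has access to a Claude model. The helper names, token limit, and sample response are hypothetical, and the Region and model ID are left for the caller to supply.

```python
def build_request(model_id, prompt, max_tokens=512):
    """Build keyword arguments for a single-turn Converse call."""
    # Assumption: 512 is an arbitrary output limit chosen for illustration.
    return {
        "modelId": model_id,
        "messages": [{"role": "user", "content": [{"text": prompt}]}],
        "inferenceConfig": {"maxTokens": max_tokens},
    }


def extract_text(response):
    """Join the text blocks of a Converse response, ignoring other block types."""
    blocks = response["output"]["message"]["content"]
    return "".join(block["text"] for block in blocks if "text" in block)


def ask_claude(region, model_id, prompt):
    """Hypothetical helper; assumes credentials and model access are set up."""
    import boto3  # imported here so the other helpers work without the SDK

    client = boto3.client("bedrock-runtime", region_name=region)
    return extract_text(client.converse(**build_request(model_id, prompt)))


# Hypothetical response, trimmed to the fields that extract_text reads.
sample = {
    "output": {"message": {"role": "assistant", "content": [{"text": "Hello"}]}}
}
print(extract_text(sample))  # Hello
```

Where a request is processed depends on both the Region and the model or inference profile ID, so teams with geography requirements should check both.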
To get started, contact your AWS or Anthropic account team.