Observability for developers building connectors

Developers can now monitor their connectors' performance across Claude products and submit connectors to the directory in-app.

  • Product: Claude apps
  • Date: June 8, 2026
  • Reading time: 2 min

Monitor, debug, and improve connectors

Connectors published in the directory now have a dashboard showing how they're performing across Claude product surfaces. Connector owners can use it to:

  • Track adoption. Monitor active users, total tool calls, and directory rank over time.
  • Diagnose errors and latency. See the connector's health score, error rates, and latency at a glance, with per-tool error breakdowns to pinpoint what's failing.
  • Break down usage by product. Compare tool calls across Claude, Claude Code, Cowork, and more to understand where users are engaging.

Figure: Stylized view of observability for connectors. Data is illustrative.
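
To give a feel for what these metrics measure, here is a minimal sketch that derives similar numbers from a log of tool calls. The ToolCall record, its fields, the summarize function, the sample data, and the choice of median for latency are all assumptions made for illustration; the dashboard's own definitions may differ. Health score and directory rank are left out because they can't be derived from a log like this one without knowing how they are defined.

```python
from collections import Counter, defaultdict
from dataclasses import dataclass
from statistics import median


@dataclass(frozen=True)
class ToolCall:
    """Hypothetical log record; not the dashboard's actual schema."""
    user_id: str
    tool: str
    product: str
    latency_ms: float
    is_error: bool


def summarize(calls: list[ToolCall]) -> dict:
    """Compute adoption, per-product, and per-tool figures from a call log."""
    # Group calls by tool name for the per-tool breakdown.
    by_tool = defaultdict(list)
    for call in calls:
        by_tool[call.tool].append(call)

    return {
        # Assumption: an active user is any user with at least one call.
        "active_users": len({call.user_id for call in calls}),
        "total_calls": len(calls),
        "calls_by_product": dict(Counter(call.product for call in calls)),
        "per_tool": {
            tool: {
                # Fraction of this tool's calls that failed.
                "error_rate": sum(c.is_error for c in group) / len(group),
                # Assumption: latency is reported as the median.
                "median_latency_ms": median(c.latency_ms for c in group),
            }
            for tool, group in by_tool.items()
        },
    }


# Made-up sample data with hypothetical tool names.
sample = [
    ToolCall("u1", "search", "Claude", 120.0, False),
    ToolCall("u2", "search", "Claude Code", 180.0, True),
    ToolCall("u2", "fetch", "Cowork", 90.0, False),
    ToolCall("u1", "fetch", "Claude", 110.0, False),
]
report = summarize(sample)
print(report["per_tool"]["search"]["error_rate"])  # prints 0.5
```

In this sample, one call in four fails overall, but grouping by tool shows that the failure belongs to search, which fails half the time, while fetch never does.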

The dashboard is available today in public beta. Find it in Claude under Directory in Organization settings. It requires Admin or Owner access on a Team or Enterprise plan. On Enterprise, Owners can also delegate access through a custom role that has the Directory management or Libraries permission.
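
These access rules can be read as a simple check. The sketch below is one interpretation of them, not Claude's actual permission logic; the function name and the lowercase strings for plans, roles, and permissions are hypothetical labels chosen for illustration.

```python
# Hypothetical labels; not real identifiers from Claude's settings.
ELIGIBLE_PLANS = {"team", "enterprise"}
BUILT_IN_ROLES = {"admin", "owner"}
DELEGATING_PERMISSIONS = {"directory_management", "libraries"}


def can_view_dashboard(plan: str, role: str,
                       permissions: frozenset[str] = frozenset()) -> bool:
    """Return True if the stated access rules would allow this member in."""
    if plan not in ELIGIBLE_PLANS:
        return False
    if role in BUILT_IN_ROLES:
        return True
    # Delegation: Enterprise only, via a custom role holding either permission.
    return (plan == "enterprise"
            and role == "custom"
            and not DELEGATING_PERMISSIONS.isdisjoint(permissions))


print(can_view_dashboard("team", "admin"))  # prints True
print(can_view_dashboard("team", "custom", frozenset({"libraries"})))  # prints False
```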

Joining the directory

Connectors are built on the Model Context Protocol (MCP). The directory lists over 300 third-party connectors, used by millions of people every day. You can now submit your own MCP server to the directory directly in Claude.
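
For a sense of what a tool call looks like in MCP, here is a minimal sketch of a server handling a tools/call request. MCP messages use JSON-RPC 2.0, and a tool can report its own failure by setting isError in the result. The divide tool, the TOOLS registry, and the handle_tools_call function are hypothetical, and transport, initialization, and authentication are omitted, so this is not a complete server.

```python
import json


def divide(arguments: dict) -> str:
    """Hypothetical tool used only for illustration."""
    return str(arguments["a"] / arguments["b"])


# Hypothetical registry mapping tool names to functions.
TOOLS = {"divide": divide}


def handle_tools_call(raw: str) -> str:
    """Answer one JSON-RPC request, assumed to be a tools/call request."""
    request = json.loads(raw)
    params = request["params"]
    response = {"jsonrpc": "2.0", "id": request["id"]}

    tool = TOOLS.get(params["name"])
    if tool is None:
        # Protocol error: -32602 is JSON-RPC's "Invalid params" code.
        response["error"] = {"code": -32602,
                             "message": f"Unknown tool: {params['name']}"}
        return json.dumps(response)

    try:
        text, is_error = tool(params.get("arguments", {})), False
    except Exception as exc:
        # Tool execution error: reported inside the result, not as a protocol error.
        text, is_error = f"Tool failed: {exc}", True

    response["result"] = {"content": [{"type": "text", "text": text}],
                          "isError": is_error}
    return json.dumps(response)


request = json.dumps({
    "jsonrpc": "2.0", "id": 1, "method": "tools/call",
    "params": {"name": "divide", "arguments": {"a": 1, "b": 0}},
})
reply = json.loads(handle_tools_call(request))
print(reply["result"]["isError"])  # prints True
```

Keeping the two failure paths separate lets a caller tell a request the server couldn't route from a tool that ran and failed. How the dashboard counts each kind is not something this sketch assumes.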
