Onboarding Claude Code like a new developer: Lessons from 17 years of development

The methodology that onboards new developers to MacCoss Lab's 700,000-line codebase works on Claude Code, too. Here's how Brendan MacLean, a Claude Developer Ambassador whose lab is part of our Claude for Open Source program, did it.

Skyline, the open source protein analysis software maintained by principal developer Brendan MacLean at the University of Washington's MacCoss Lab, has been in active development since 2008. Skyline helps researchers detect and quantify proteins in samples such as blood plasma and tissue, work that is vital for biomarker discovery, disease research, and drug development. The codebase contains 700,000+ lines of C#, maintained for 17 years by a small team running 200,000+ automated nightly tests.

A 3D illustration of the Seattle skyline created in Blender, representing the home of the University of Washington's MacCoss Lab, where Brendan MacLean and his team have developed and maintained Skyline since 2008. Claude helped Brendan add the Claude logo in the background. Image courtesy of MacCoss Lab.

For nearly three decades, Brendan has been Skyline’s connective tissue, onboarding dozens of undergrads, grad students, and postdocs to the lab.*

As developers joined and left, the codebase absorbed their contributions. By 2024, it carried the usual burdens of a long-lived project, including areas that turnover had left untouchable.

After decades of training lab members, Brendan knew how to bring researchers up to speed on the lab’s massive codebase. What he didn't expect was that the same methodology, applied to an AI tool, would make Skyline’s codebase manageable again.

The same onboarding problem, a different kind of developer

Brendan was skeptical that modern AI coding tools could understand C# code as well as a tool purpose-built for that language and environment already did.

Early experiments with Claude.ai in the browser confirmed his doubts. He'd describe a problem, get a response, and copy a whole C# file back into his project. That limited him to self-contained problems he could explain without any reference to project code.

"It became very laborious once changes became more incremental," Brendan says.

Every session with Claude.ai felt like starting from scratch: it had no understanding of what Skyline was, how its components related, or what 17 years of development had established.

Brendan faced the same problem every time he onboarded a new developer, which gave him an idea.

"I could introduce Claude through Claude Code to my large project as I would a trainee developer: by explaining enough to achieve a successful limited project and produce improved context for the next iteration," Brendan says.

He moved all AI context into its own repository, pwiz-ai, kept separate from the codebase so it applies across all branches and time points. The CLAUDE.md file at the root handles environment setup and points Claude to the relevant documentation: think of it as the ‘lay of the land,’ not the expertise itself.

The expertise lives in skills, an open format for giving agents new capabilities and domain knowledge. His debugging skill, for example, is designed to pull Claude out of what he calls "guess and test" mode, pushing it toward root cause analysis before it attempts any fix. Skills can be triggered manually or automatically, and Brendan tunes his most critical ones with explicit conditions. The debugging skill's description reads "ALWAYS load when investigating bugs, failures, or unexpected behavior."
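
To make that concrete, here's a minimal sketch of what such a skill file could look like. A skill is a SKILL.md file that opens with YAML frontmatter holding a name and a description. Only the description below comes from Brendan's skill; the render_skill helper and the four steps are hypothetical stand-ins for his actual instructions.

```python
import json


def render_skill(name: str, description: str, steps: list[str]) -> str:
    """Hypothetical helper: build SKILL.md text from frontmatter plus numbered steps."""
    numbered = "\n".join(f"{i}. {step}" for i, step in enumerate(steps, start=1))
    # A JSON string is also a valid double-quoted YAML scalar, so punctuation stays safe.
    return (
        f"---\nname: {name}\ndescription: {json.dumps(description)}\n---\n\n"
        f"{numbered}\n"
    )


DEBUGGING_SKILL = render_skill(
    name="debugging",
    description="ALWAYS load when investigating bugs, failures, or unexpected behavior.",
    # Assumed steps, illustrating root cause analysis ahead of any fix.
    steps=[
        "Reproduce the failure and record the exact steps.",
        "Gather evidence (logs, stack traces, diagnostics) before editing code.",
        "State the root cause and the evidence that supports it.",
        "Only then propose a fix, along with a test that fails without it.",
    ],
)

if __name__ == "__main__":
    print(DEBUGGING_SKILL)
```

The description carries the trigger condition, while the ordering of the steps does the rest: the fix comes last.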

The pwiz-ai repository structure, showing how context, skills, and MCP integrations connect to Skyline's codebase. Image courtesy of MacCoss Lab.
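
If you want to try the same split, a rough starting point is a script that scaffolds a context repository whose root CLAUDE.md only points at documentation. The topics, the docs/ paths, and both function names below are hypothetical, not the real pwiz-ai layout.

```python
import tempfile
from pathlib import Path

# Hypothetical topic-to-document map; replace with your project's own.
DOCS = {
    "Environment setup": "docs/setup.md",
    "Architecture overview": "docs/architecture.md",
    "Running tests": "docs/testing.md",
}


def render_claude_md(docs: dict[str, str]) -> str:
    """Return a short orientation file that lists where each topic is documented."""
    lines = ["# Project orientation", "", "Read the relevant document before starting:", ""]
    lines += [f"- {topic}: {path}" for topic, path in docs.items()]
    return "\n".join(lines) + "\n"


def scaffold(root: Path, docs: dict[str, str] = DOCS) -> Path:
    """Create stub documents and (re)generate the root CLAUDE.md."""
    root.mkdir(parents=True, exist_ok=True)
    for topic, relative in docs.items():
        doc = root / relative
        doc.parent.mkdir(parents=True, exist_ok=True)
        if not doc.exists():  # never overwrite documentation that already exists
            doc.write_text(f"# {topic}\n", encoding="utf-8")
    claude_md = root / "CLAUDE.md"
    claude_md.write_text(render_claude_md(docs), encoding="utf-8")
    return claude_md


if __name__ == "__main__":
    with tempfile.TemporaryDirectory() as tmp:
        print(scaffold(Path(tmp)).read_text(encoding="utf-8"))
```

The root file stays small however large the documentation grows, because it holds pointers rather than content.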

With context established, the overhead of teaching Claude how to debug the codebase drops significantly. Claude already knows what the code does, so the interaction starts from understanding rather than from zero.

“What seemed like a major concern—'Claude can't truly learn about my large project'—grows ever clearer: context is just another artifact to maintain and grow,” Brendan says.

Reducing tech debt and accelerating development

A year-long project to build a Files View panel in Skyline (a new interface showing all document-related files, with file system monitoring and drag-and-drop organization) sat unfinished after the developer who owned it left. Brendan picked it up with Claude Code.

Two weeks later it was done, with all final commits co-authored by Claude.

"Prior efforts left in that shape have typically ended up being discarded," says Brendan. In an academic lab, developers rotate often: grad students finish degrees, postdocs move on, and interns leave at the end of summer. In the past, the unfinished work they left behind would have stayed shelved for good.

Three years ago, Brendan stopped adding features to Skyline's nightly test management module after losing the developer who maintained it. The module was written in Java as part of the LabKey Server scientific data web portal. Recently, after a skilled LabKey developer used Claude Code to create setup documentation, Brendan spent less than a day adding features he'd wanted for years and updating the page layout with CSS, work he had previously always hired designers to do.

New infrastructure followed.

Screenshot reproduction for Skyline's 2,000+ tutorial images is now fully automated and nearly 100% reproducible. Claude Code extended it with diff-only views and pixel change amplification, and Claude wrote an MCP server in C# so that it can “see” these diffs. Each morning, Claude Code also generates a summary of test failures, exceptions, and open support threads, pulled from Skyline's nightly test infrastructure, that lands in Brendan's inbox before he sits down to work.

To make the daily summary possible, Claude wrote another MCP server, this one in Python. It draws from three separate relational data streams on a LabKey Server, from team email, and from code with release tags on GitHub.
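
The aggregation step of a report like this can be sketched in a few lines. This is an assumption about the general shape, not the lab's implementation: build_summary is a hypothetical name, each data source is reduced to a function returning strings, and the sample entries are made up.

```python
from collections import Counter
from collections.abc import Callable
from datetime import date

Fetcher = Callable[[], list[str]]


def build_summary(day: date, sources: dict[str, Fetcher]) -> str:
    """Hypothetical helper: render one section per source, most frequent items first."""
    lines = [f"Nightly summary for {day.isoformat()}"]
    for title, fetch in sources.items():
        try:
            items = fetch()
        except Exception as exc:  # one unreachable source shouldn't sink the report
            lines += ["", f"{title}: unavailable ({exc})"]
            continue
        lines += ["", f"{title} ({len(items)})"]
        # Collapse repeats so one noisy item doesn't bury everything else.
        for item, count in Counter(items).most_common():
            lines.append(f"  {item} x{count}" if count > 1 else f"  {item}")
    return "\n".join(lines)


# Made-up sample data standing in for real queries.
SAMPLE_SOURCES: dict[str, Fetcher] = {
    "Test failures": lambda: ["TestB", "TestA", "TestA"],
    "Exceptions": lambda: ["NullReferenceException in Example.cs"],
    "Open support threads": lambda: [],
}

if __name__ == "__main__":
    print(build_summary(date.today(), SAMPLE_SOURCES))
```

Hiding each source behind the same small interface means adding a new one is a single dictionary entry.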

A daily summary email generated automatically by Claude Code, pulling from Skyline's nightly test infrastructure. Image courtesy of MacCoss Lab.
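
As for the screenshot tooling, one plausible way to get a diff-only view with pixel change amplification is to take the absolute per-pixel difference and multiply it by a gain. The sketch below assumes 8-bit grayscale images stored as nested lists; the function names and the gain of 16 are hypothetical, and Skyline's own method may differ.

```python
Image = list[list[int]]  # assumed format: rows of grayscale values, 0 to 255


def amplified_diff(old: Image, new: Image, gain: int = 16) -> Image:
    """Unchanged pixels become 0 (black); changes are scaled up and clamped to 255."""
    if len(old) != len(new) or any(len(a) != len(b) for a, b in zip(old, new)):
        raise ValueError("images must have the same dimensions")
    return [
        [min(255, abs(a - b) * gain) for a, b in zip(old_row, new_row)]
        for old_row, new_row in zip(old, new)
    ]


def changed_region(diff: Image):
    """Return inclusive (left, top, right, bottom) of changed pixels, or None."""
    points = [(x, y) for y, row in enumerate(diff) for x, v in enumerate(row) if v]
    if not points:
        return None
    xs, ys = zip(*points)
    return min(xs), min(ys), max(xs), max(ys)


if __name__ == "__main__":
    before = [[200, 200, 200], [200, 200, 200]]
    after = [[200, 203, 200], [200, 200, 100]]
    diff = amplified_diff(before, after)
    print(diff)  # [[0, 48, 0], [0, 0, 255]]
    print(changed_region(diff))  # (1, 0, 2, 1)
```

A shift of 3 gray levels is hard to spot by eye, but amplified to 48 on a black background it stands out, and the bounding box tells a reviewer where to look.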

Brendan's developers now write very little code themselves. They largely instruct Claude Code instead, and they use it to autonomously generate automation scripts and MCP implementations. One developer in the lab who had been skeptical of agentic coding tools built and shipped a new plotting extension, a mobilogram pane for visualizing ion mobility data, and credited Claude Code.

The mobilogram pane, built with Claude Code, visualizes ion mobility data alongside mass spectrometry results. Image courtesy of MacCoss Lab.

"I am seeing almost everyone taking on fun new features that they might have felt too buried in other work to attempt," says Brendan.

Advice for developers working on legacy codebases

Based on 17 years of onboarding developers and more than a year of applying the same methodology to Claude Code, here's what Brendan would tell developers working on legacy codebases.

Context is your best friend

The to-do lists and plans Claude generates don't persist across sessions. Context is what persists, and it has to be maintained deliberately. This is the part most developers skip, and it's why their results plateau.

“Understand that Claude can't learn without you recording ‘context.’ Don't expect magic,” says Brendan. “Invest in building and maintaining your context layer. And treat it like any other project artifact: version it, grow it, maintain it.”

Brendan keeps the AI context in a separate repository because it grows at a different pace than the code and applies to all branches and time points; inside the code repository, it was becoming limiting. Keeping context in the same repo is a valid alternative. What matters is that it's versioned, maintained, and available when needed.
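
Recording context can start small. Here's a minimal sketch, assuming a single dated notes file that you commit like any other change; the record_lesson helper, the lessons.md name, and the entry format are all hypothetical.

```python
import tempfile
from datetime import date
from pathlib import Path


def record_lesson(notes: Path, lesson: str, day: date) -> bool:
    """Hypothetical helper: append a dated lesson; return False if already recorded."""
    lesson = " ".join(lesson.split())  # normalize whitespace to a single line
    text = notes.read_text(encoding="utf-8") if notes.exists() else "# Lessons learned\n\n"
    # Assumed entry format is "- YYYY-MM-DD: lesson"; compare only the lesson part.
    known = {
        line.split(": ", 1)[1]
        for line in text.splitlines()
        if line.startswith("- ") and ": " in line
    }
    if lesson in known:
        return False
    if not text.endswith("\n"):
        text += "\n"
    notes.parent.mkdir(parents=True, exist_ok=True)
    notes.write_text(f"{text}- {day.isoformat()}: {lesson}\n", encoding="utf-8")
    return True


if __name__ == "__main__":
    with tempfile.TemporaryDirectory() as tmp:
        path = Path(tmp) / "docs" / "lessons.md"
        record_lesson(path, "Rebuild before running the test suite.", date.today())
        print(path.read_text(encoding="utf-8"))
```

Once the file is committed and referenced from CLAUDE.md, what one session learned is there for the next.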

Invest in building your skill library

Use skills to encode domain knowledge any Claude instance can load. Brendan's skills follow a "reference, do not embed" principle: each skill points into a central documentation knowledge base rather than duplicating its content, which keeps skills lightweight and easy to maintain.

His most-used skills include a skyline-development skill that orients Claude to the project and its documentation, a version-control skill that encodes project-specific commit and PR conventions, and the debugging skill that pushes Claude toward root cause analysis before it attempts any fix.
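
Skills that reference rather than embed can be checked mechanically. A small sketch, assuming skills point to documentation with relative Markdown links; the lint_skill name and the 60-line budget are hypothetical choices, not part of Brendan's setup.

```python
import re
import tempfile
from pathlib import Path

# Captures the target of [text](target), dropping any #fragment.
LINK = re.compile(r"\[[^\]]*\]\(([^)#]+)(?:#[^)]*)?\)")


def lint_skill(skill: Path, max_lines: int = 60) -> list[str]:
    """Hypothetical check: flag skills that embed too much or link to missing docs."""
    text = skill.read_text(encoding="utf-8")
    problems = []
    if len(text.splitlines()) > max_lines:  # assumed budget
        problems.append("too long: move detail into the docs")
    local_targets = [t for t in LINK.findall(text) if "://" not in t]
    if not local_targets:
        problems.append("no references to local docs")
    for target in local_targets:
        # Links resolve relative to the directory holding the skill file.
        if not (skill.parent / target).exists():
            problems.append(f"broken reference: {target}")
    return problems


if __name__ == "__main__":
    with tempfile.TemporaryDirectory() as tmp:
        path = Path(tmp) / "SKILL.md"
        path.write_text("See [commit rules](docs/commits.md).\n", encoding="utf-8")
        print(lint_skill(path))  # ['broken reference: docs/commits.md']
```

The trade-off of pointers is that they can go stale when documents move, so a check like this is worth running whenever the context repository changes.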

Use MCP integrations when data access is key

Build MCP integrations where Claude needs access to real data: test results, exception reports, support threads.
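
To show what such an integration exposes, here's a minimal sketch of the two MCP requests at its core, tools/list and tools/call, as plain JSON-RPC messages. It leaves out the initialization handshake and transport, which an MCP SDK would normally handle. The get_test_failures tool, the in-memory SQLite table, and its rows are hypothetical stand-ins for a real results store.

```python
import json
import sqlite3

# Hypothetical results store with made-up rows.
db = sqlite3.connect(":memory:")
db.execute("CREATE TABLE failures (night TEXT, test TEXT)")
db.executemany(
    "INSERT INTO failures VALUES (?, ?)",
    [("2025-01-01", "TestA"), ("2025-01-02", "TestC"), ("2025-01-02", "TestB")],
)

# Hypothetical tool; the description and schema tell the model when and how to call it.
TOOL = {
    "name": "get_test_failures",
    "description": "List the tests that failed on a given night (YYYY-MM-DD).",
    "inputSchema": {
        "type": "object",
        "properties": {"night": {"type": "string"}},
        "required": ["night"],
    },
}


def handle(request: dict) -> dict:
    """Answer one JSON-RPC request with either a result or an error."""
    reply = {"jsonrpc": "2.0", "id": request["id"]}
    params = request.get("params", {})
    if request["method"] == "tools/list":
        reply["result"] = {"tools": [TOOL]}
    elif request["method"] != "tools/call":
        reply["error"] = {"code": -32601, "message": "Method not found"}
    elif params.get("name") != TOOL["name"]:
        reply["error"] = {"code": -32602, "message": "Unknown tool"}
    else:
        # A parameterized query keeps model-supplied input out of the SQL text.
        rows = db.execute(
            "SELECT test FROM failures WHERE night = ? ORDER BY test",
            (params["arguments"]["night"],),
        )
        tests = [test for (test,) in rows]
        reply["result"] = {"content": [{"type": "text", "text": json.dumps(tests)}]}
    return reply


if __name__ == "__main__":
    call = {"name": "get_test_failures", "arguments": {"night": "2025-01-02"}}
    print(handle({"jsonrpc": "2.0", "id": 1, "method": "tools/call", "params": call}))
```

A narrow, read-only tool like this gives Claude the data it needs without handing it the whole database.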

For open source projects, building and maintaining a context layer carries particular weight. There's no onboarding budget, no institutional memory beyond what gets written down, and no guarantee that any contributor will still be around next year. Context, once built, is available to every contributor and persists across the project's lifetime in a way that human institutional knowledge never does. The pwiz-ai repository is itself an open source artifact: context that belongs to the project rather than to any one contributor, and that outlasts everyone who built it.

Seventeen years of onboarding, one conclusion

You wouldn't hand a new hire a 700,000-line codebase and expect results on day one. You'd find them a contained project, walk them through it, and expand their scope as their understanding grew.

As Brendan learned, the context you build with Claude works the same way.

Once engineers know a codebase well enough, they can work across branches and time points. Claude, given sufficient context and direction, can do the same.

*Dario Amodei, co-founder of Anthropic, was previously a member of the MacCoss Lab.

Onboarding Claude Code like a new developer: Lessons from 17 years of development | Claude by Anthropic