Optimize code performance quickly

Go from reactive profiling to proactive optimization. Find and fix bottlenecks in your codebase before they slow down production.

  • Product: Claude Code
  • Date: October 6, 2025
  • Reading time: 9 min

Performance bottlenecks sneak up on you. Your API was fast last week, but now it's timing out. User dashboards that used to load instantly are suddenly crawling. The payment flow that worked fine in testing chokes under real traffic.

Traditional code optimization requires deep expertise: understanding profiler output, analyzing algorithmic complexity, and correlating performance metrics with business logic. Each optimization cycle means profiling, analyzing, implementing, and testing, which stretches performance improvements across multiple sprints.

Here's how to turn reactive performance fixes into proactive optimization that prevents bottlenecks before they impact users.

How most performance optimization happens

Profile and analyze bottlenecks

Performance optimization typically starts when users complain or monitoring alerts fire. Developers reach for profiling tools like Chrome DevTools, New Relic, or Datadog to identify where applications spend time. They examine flame graphs, identify CPU hotspots, and correlate slow functions with business logic.

Profiling reveals where time gets spent but not why specific code paths are inefficient. Production profiling requires careful sampling to avoid impacting performance further, leaving you with data pointing to slow functions without clear optimization paths.
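
To see that gap between "where" and "why," here is a minimal sketch using Python's built-in cProfile as a stand-in for the tools named above. The functions is_known, count_known, and profile_report and the sample data are hypothetical.

```python
import cProfile
import io
import pstats


def is_known(user_id, known_ids):
    # Hypothetical hotspot: "in" on a list scans elements one by one.
    return user_id in known_ids


def count_known(user_ids, known_ids):
    return sum(1 for uid in user_ids if is_known(uid, known_ids))


def profile_report(func, *args, top=5):
    """Run func under cProfile and return (result, text report)."""
    profiler = cProfile.Profile()
    result = profiler.runcall(func, *args)
    buffer = io.StringIO()
    # Sort by time spent inside each function, excluding its callees.
    pstats.Stats(profiler, stream=buffer).sort_stats("tottime").print_stats(top)
    return result, buffer.getvalue()


# Hypothetical data: 2,000 lookups against a list of even IDs.
result, report = profile_report(count_known, range(2000), list(range(0, 4000, 2)))
print(report)
```

The report should point at is_known, but nothing in it says that the cause is a linear list scan or that a set would fix it. That diagnosis is still up to you.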

Review algorithms manually

Next comes systematically reviewing code for nested loops, inefficient data structures, and redundant operations. This means calculating time complexity and replacing brute-force solutions with optimized implementations.

The challenge is that this requires deeper codebase knowledge, and modern codebases can contain upwards of hundreds of thousands of lines. Critical bottlenecks hide in unexpected places that escape initial review.
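
A typical find from this kind of review might look like the sketch below, assuming a hypothetical duplicate-ID check over hashable values. Both function names are illustrative.

```python
def has_duplicate_quadratic(ids):
    # Hypothetical brute force: compares every pair, O(n^2) in the worst case.
    for i in range(len(ids)):
        for j in range(i + 1, len(ids)):
            if ids[i] == ids[j]:
                return True
    return False


def has_duplicate_linear(ids):
    # One pass with a set: average O(1) membership checks, O(n) overall.
    seen = set()
    for value in ids:
        if value in seen:
            return True
        seen.add(value)
    return False


print(has_duplicate_linear([4, 8, 15, 8]))  # True
```

The faster version trades O(n) extra memory for the set against a much smaller number of comparisons.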

Load test and benchmark

To better stress-test applications, developers create traffic simulations to establish performance baselines, implement improvements, then measure throughput and latency changes under simulated production load.

Accurate load testing needs sophisticated environment setup and realistic data generation. The cycle of implementing changes, deploying to test environments, and collecting metrics extends optimization projects across multiple sprints.
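
The core measurement loop is small even when the environment around it is not. This is a rough sketch of a baseline run, assuming a hypothetical handle_request that sleeps in place of real work; the request count and concurrency are arbitrary.

```python
import statistics
import time
from concurrent.futures import ThreadPoolExecutor


def handle_request(request_id):
    # Hypothetical stand-in for an I/O-bound endpoint.
    time.sleep(0.002)
    return request_id


def timed_call(handler, request_id):
    start = time.perf_counter()
    handler(request_id)
    return time.perf_counter() - start


def run_load(handler, total=200, concurrency=10):
    """Send `total` requests from `concurrency` threads and summarize them."""
    start = time.perf_counter()
    with ThreadPoolExecutor(max_workers=concurrency) as pool:
        latencies = list(pool.map(lambda i: timed_call(handler, i), range(total)))
    elapsed = time.perf_counter() - start
    # 99 cut points: index 49 is the 50th percentile, index 94 the 95th.
    cuts = statistics.quantiles(latencies, n=100)
    return {
        "requests": len(latencies),
        "throughput_rps": total / elapsed,
        "p50_ms": cuts[49] * 1000,
        "p95_ms": cuts[94] * 1000,
    }


baseline = run_load(handle_request)
print(baseline)
```

Record the baseline, apply one change, and rerun with the same settings. Tracking p95 alongside p50 helps catch slowdowns that only some users experience.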

Refactor code incrementally

Incremental refactoring replaces inefficient code with proven alternatives one change at a time: optimizing database queries, adding caching, and rewriting slow algorithms.

This approach minimizes deployment risk but requires coordination across multiple engineers and extensive testing. Large-scale optimizations span repositories and demand understanding complex interactions between system components.
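
One low-risk incremental step is putting a cache in front of a repeated lookup. A minimal sketch with functools.lru_cache, assuming a hypothetical fetch_plan_price backend call and made-up prices that rarely change:

```python
from functools import lru_cache

PLAN_PRICES_CENTS = {"basic": 500, "pro": 1500}  # hypothetical data
backend_calls = []


def fetch_plan_price(plan):
    # Hypothetical slow lookup; each call is recorded so it can be counted.
    backend_calls.append(plan)
    return PLAN_PRICES_CENTS[plan]


@lru_cache(maxsize=128)
def get_plan_price(plan):
    # Same signature as the original, so callers can migrate one at a time.
    return fetch_plan_price(plan)


def invoice_total(plans):
    return sum(get_plan_price(plan) for plan in plans)


total = invoice_total(["basic", "pro", "basic"] * 100)
print(total, len(backend_calls))  # 250000 2
```

The cache is per process and never expires on its own, so a price change would need a call to get_plan_price.cache_clear().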

Systematic optimization with Claude

Many development teams are moving beyond reactive profiling tools toward proactive performance engineering with AI coding assistants like Claude. These tools analyze functions instantly, identify algorithmic bottlenecks, and suggest specific ways to improve your code. You can work with Claude in two ways:

  • Claude.ai: Free web interface. Paste slow functions, get complexity analysis and optimization recommendations. Any browser, no setup required.
  • Claude Code: Agentic terminal coding tool that integrates with your development environment. Analyzes project-wide performance patterns, directly implements optimizations across multiple files. Install with npm.

Start with Claude.ai

Before setting up complex profiling environments or writing benchmark suites, paste short code snippets into Claude.ai to quickly determine whether a performance issue is algorithmic, structural, or configuration-related. Unlike traditional profilers that only show where time is spent, Claude explains why code is slow and how to fix it. This initial analysis helps you decide between a quick code change and a comprehensive architectural review.

Get quick optimization ideas

The most straightforward approach with Claude.ai is copying a problematic function and asking for help. Developers typically paste anywhere from a few lines to entire functions that are causing bottlenecks in their applications. Claude analyzes the code structure, identifies inefficient patterns like nested loops or redundant operations, and suggests specific optimizations.

User: "This function is slowing down our user dashboard. How can I make it faster?"

[pastes 20-line function with nested loops]

Claude: "I see two main bottlenecks here:

1. The nested loop creates O(n²) complexity
2. You're making a database call inside the inner loop

Here's an optimized version using a single query and hash map lookup..."
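
The exchange doesn't show the code, so here is a guess at what such a before and after could look like. The products table, the user and order data, and both function names are hypothetical, with in-memory SQLite standing in for the real database.

```python
import sqlite3

# Hypothetical schema and data for a per-user spending dashboard.
db = sqlite3.connect(":memory:")
db.execute("CREATE TABLE products (id INTEGER PRIMARY KEY, price INTEGER)")
db.executemany("INSERT INTO products VALUES (?, ?)", [(1, 300), (2, 500)])
users = [1, 2, 3]
orders = [(1, 1), (1, 2), (2, 2)]  # (user_id, product_id)


def totals_slow(db, users, orders):
    totals = {}
    for user in users:
        totals[user] = 0
        for order_user, product_id in orders:  # rescans all orders per user
            if order_user == user:
                # One query per matching order, inside the inner loop.
                (price,) = db.execute(
                    "SELECT price FROM products WHERE id = ?", (product_id,)
                ).fetchone()
                totals[user] += price
    return totals


def totals_fast(db, users, orders):
    # Single query, loaded into a hash map keyed by product ID.
    prices = dict(db.execute("SELECT id, price FROM products").fetchall())
    totals = dict.fromkeys(users, 0)
    for user, product_id in orders:  # one pass over the orders
        if user in totals:
            totals[user] += prices[product_id]
    return totals


print(totals_fast(db, users, orders))  # {1: 800, 2: 500, 3: 0}
```

Loading every price assumes the table is small; for a large catalog you would likely filter the query to the product IDs actually ordered.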

Typical questions that work well:

Understand why your code is slow

Sometimes you need to understand the root cause before jumping into optimization. Claude.ai excels at breaking down performance issues in accessible language, explaining exactly why certain code patterns become bottlenecks as your application scales. You can paste code that's consuming excessive memory, causing API timeouts, or degrading under load, then ask Claude to explain what's happening.
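
As one example of a pattern that only hurts at scale, this sketch compares building a full list with streaming through a generator. The functions are hypothetical, and str(i) stands in for a real record.

```python
import tracemalloc


def total_length_eager(n):
    # Hypothetical: holds every record in memory at once.
    rows = [str(i) for i in range(n)]
    return sum(len(row) for row in rows)


def total_length_lazy(n):
    # Produces one record at a time, so earlier ones can be freed.
    return sum(len(str(i)) for i in range(n))


def peak_bytes(func, *args):
    """Return (result, peak traced memory in bytes) for one call."""
    tracemalloc.start()
    try:
        result = func(*args)
        _, peak = tracemalloc.get_traced_memory()
    finally:
        tracemalloc.stop()
    return result, peak


eager_result, eager_peak = peak_bytes(total_length_eager, 50_000)
lazy_result, lazy_peak = peak_bytes(total_length_lazy, 50_000)
print(eager_peak, lazy_peak)
```

Both versions return the same answer, but the eager version's peak memory grows with the input while the lazy version's stays roughly flat.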

Scale optimizations with Claude Code

For performance challenges that span multiple files or require architectural changes, Claude Code works as an agent across your whole project, providing optimization capabilities that traditional profiling tools can't match.

Install:

npm install -g @anthropic-ai/claude-code

Launch in your project:

claude

Start asking Claude about ways to optimize your code:

Claude Code autonomously analyzes your entire codebase, correlates recent changes with performance degradation, and provides specific optimization recommendations targeting root causes rather than symptoms.

Implement with automated testing

Once Claude Code identifies bottlenecks, it applies targeted fixes through a step-by-step workflow that generates tests, validates improvements, and guards against regressions.

> Optimize this payment processing function and benchmark results

Claude Code identifies inefficient algorithms, suggests optimized implementations, and can write benchmark code to help you measure performance improvements.
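
A benchmark of this kind might check correctness first and speed second. This sketch is not Claude Code's actual output; the running-balance functions, the benchmark helper, and the payment amounts are all hypothetical.

```python
import timeit
from itertools import accumulate


def balances_original(amounts):
    # Hypothetical slow version: re-sums the whole prefix for each payment, O(n^2).
    return [sum(amounts[: i + 1]) for i in range(len(amounts))]


def balances_optimized(amounts):
    # Carries the running total forward, O(n).
    return list(accumulate(amounts))


def benchmark(original, optimized, data, number=2, repeat=3):
    """Verify identical output, then return the best seconds per call."""
    if original(data) != optimized(data):
        raise AssertionError("optimized version changed the result")

    def best(func):
        runs = timeit.repeat(lambda: func(data), number=number, repeat=repeat)
        return min(runs) / number

    return {"original_s": best(original), "optimized_s": best(optimized)}


amounts = [(i % 7) * 100 - 250 for i in range(2000)]  # hypothetical cents
timings = benchmark(balances_original, balances_optimized, amounts)
print(timings)
```

Taking the minimum of several runs reduces noise from other processes, and integer cents keep the equality check free of floating-point rounding.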

Handle enterprise-scale improvements

Claude Code optimizes workflows in large codebases, updating code to increase efficiency:

Focus on critical paths: Run Claude Code inside performance-critical directories (api/, core/) to avoid analyzing static assets or configuration files that don't impact performance.

Apply systematic patterns: Claude Code identifies recurring inefficiencies and suggests architectural improvements that address multiple bottlenecks at once, such as connection pooling, strategic caching, and optimized database query patterns.
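
Connection pooling, for instance, reuses a fixed set of connections instead of opening one per request. The ConnectionPool class and connect helper here are hypothetical and only sketch the idea; in production you would normally use the pool your database driver or ORM provides.

```python
import queue
import sqlite3
from contextlib import contextmanager


class ConnectionPool:
    """Hypothetical fixed-size pool with no health checks or reconnects."""

    def __init__(self, connect, size):
        self._idle = queue.Queue()
        for _ in range(size):
            self._idle.put(connect())  # pay the setup cost once, up front

    @contextmanager
    def connection(self, timeout=5.0):
        # Blocks until a connection is free; raises queue.Empty on timeout.
        conn = self._idle.get(timeout=timeout)
        try:
            yield conn
        finally:
            self._idle.put(conn)  # return it even if the caller raised


opened = []


def connect():
    # In-memory SQLite stands in for a networked database.
    conn = sqlite3.connect(":memory:", check_same_thread=False)
    opened.append(conn)
    return conn


pool = ConnectionPool(connect, size=2)
results = []
for i in range(50):
    with pool.connection() as conn:
        results.append(conn.execute("SELECT ? + 1", (i,)).fetchone()[0])

print(len(results), len(opened))  # 50 2
```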

Example: eliminate N+1 database queries

An N+1 problem occurs when code runs one query to fetch a list of records and then one more query for each record. Claude Code scans your codebase for loops that trigger database queries, identifies the specific ORM patterns causing N+1 problems, implements eager loading or batch query solutions, measures query reduction and response time improvements, and generates tests that prevent N+1 regressions.
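
The batch-query fix and its regression check can be sketched as follows, assuming a hypothetical authors and posts schema and raw SQLite in place of an ORM. The helper names are illustrative.

```python
import sqlite3

# Hypothetical schema: five authors with two posts each.
db = sqlite3.connect(":memory:")
db.execute("CREATE TABLE authors (id INTEGER PRIMARY KEY)")
db.execute("CREATE TABLE posts (id INTEGER PRIMARY KEY, author_id INTEGER, title TEXT)")
db.executemany("INSERT INTO authors VALUES (?)", [(a,) for a in range(1, 6)])
db.executemany(
    "INSERT INTO posts (author_id, title) VALUES (?, ?)",
    [(a, f"post {a}-{n}") for a in range(1, 6) for n in range(2)],
)


def author_ids(db):
    return [row[0] for row in db.execute("SELECT id FROM authors ORDER BY id")]


def posts_n_plus_one(db):
    # 1 query for the authors, then 1 more per author.
    sql = "SELECT title FROM posts WHERE author_id = ? ORDER BY id"
    return {a: [r[0] for r in db.execute(sql, (a,))] for a in author_ids(db)}


def posts_batched(db):
    # 1 query for the authors, then 1 query for all of their posts.
    ids = author_ids(db)
    grouped = {a: [] for a in ids}
    marks = ", ".join("?" for _ in ids)
    sql = f"SELECT author_id, title FROM posts WHERE author_id IN ({marks}) ORDER BY id"
    for author_id, title in db.execute(sql, ids):
        grouped[author_id].append(title)
    return grouped


def count_selects(db, func):
    """Run func(db) and return (result, number of SELECT statements executed)."""
    statements = []
    db.set_trace_callback(statements.append)
    try:
        result = func(db)
    finally:
        db.set_trace_callback(None)
    return result, sum(s.lstrip().upper().startswith("SELECT") for s in statements)


slow, slow_queries = count_selects(db, posts_n_plus_one)
fast, fast_queries = count_selects(db, posts_batched)
print(slow_queries, fast_queries)  # 6 2
```

Asserting on the query count rather than on elapsed time gives a regression test that doesn't depend on machine speed.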

Claude Code typically identifies additional optimizations such as adding composite indexes on frequently queried columns or implementing Redis caching for repeated queries.
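
To check whether a composite index is actually used, you can compare query plans. A minimal sketch with SQLite's EXPLAIN QUERY PLAN, assuming a hypothetical orders table and index name; other databases have their own plan syntax and output.

```python
import sqlite3

QUERY = "SELECT total FROM orders WHERE customer_id = ? AND status = ?"


def plan_for(with_index):
    """Build the hypothetical table and return the plan text for QUERY."""
    db = sqlite3.connect(":memory:")
    db.execute(
        "CREATE TABLE orders (id INTEGER PRIMARY KEY,"
        " customer_id INTEGER, status TEXT, total INTEGER)"
    )
    if with_index:
        # One index covering both columns in the WHERE clause.
        db.execute(
            "CREATE INDEX idx_orders_customer_status ON orders (customer_id, status)"
        )
    rows = db.execute("EXPLAIN QUERY PLAN " + QUERY, (42, "open")).fetchall()
    db.close()
    return " ".join(row[-1] for row in rows)  # last column is the description


before, after = plan_for(False), plan_for(True)
print(before)
print(after)
```

Without the index the plan reports a full table scan; with it, a search on the index. Column order matters, since this index also serves lookups on customer_id alone but generally not on status alone.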

Choose your optimization approach

Claude.ai: Use Claude.ai when you're investigating a specific slow function, validating an optimization approach, or looking for quick analysis without environment setup. The browser interface makes it ideal for sharing optimization ideas with others or getting second opinions on performance tradeoffs.

Claude Code: Use Claude Code when performance issues span multiple files, require coordinated changes across services, or need automated testing to verify improvements. The terminal integration is essential for implementing optimizations that touch database schemas, API contracts, or caching layers.

Real results with Ramp

Ramp uses Claude Code to accelerate delivery across hundreds of services.

Results:

  • 1M+ lines of AI-suggested code in 30 days
  • 80% reduction in incident triage time
  • 50% weekly active usage across engineering teams

"When we discovered Claude Code, our teams immediately recognized its potential and integrated it into our workflows"

— Austin Ray, Senior Software Engineer at Ramp

Get started with systematic optimization

Immediate performance analysis: Visit Claude.ai, paste slow functions, and get instant complexity analysis and optimization recommendations.

Comprehensive optimization: Install Claude Code:

npm install -g @anthropic-ai/claude-code

Whether you're targeting sub-100ms API response times, reducing memory consumption, or eliminating database bottlenecks, Claude serves as your thinking partner. It helps you ship faster, more efficient software without the manual guesswork that drags out development cycles. Get started today.

FAQ

Common causes of slow code include algorithmic bottlenecks like O(n²) complexity from nested loops, N+1 query problems from database calls inside loops, inefficient database queries that don't use indexes properly, lack of caching for repeated operations, and redundant data processing.
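
Redundant processing often means recomputing something inside a loop that never changes between iterations. A small sketch, assuming a hypothetical email filter and blocklist:

```python
def normalize(domains):
    return {domain.strip().lower() for domain in domains}


def allowed_redundant(emails, blocked):
    # Hypothetical slow version: rebuilds the same set for every email.
    return [e for e in emails if e.rsplit("@", 1)[-1].lower() not in normalize(blocked)]


def allowed_hoisted(emails, blocked):
    blocked_set = normalize(blocked)  # computed once, outside the loop
    return [e for e in emails if e.rsplit("@", 1)[-1].lower() not in blocked_set]


emails = ["a@example.com", "b@Spam.test", "c@example.org"]
print(allowed_hoisted(emails, [" spam.test "]))  # ['a@example.com', 'c@example.org']
```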

You can identify bottlenecks by pasting suspicious functions into Claude.ai for immediate analysis, or by using Claude Code to scan your entire codebase for performance issues. Traditional approaches use profiling tools like Chrome DevTools, New Relic, or Datadog to examine flame graphs and CPU hotspots, but these show where time is spent without explaining why code is inefficient.

For best results, use traditional profilers and AI tools together. Profiling tools like Chrome DevTools or Datadog show where your application spends time and help identify hotspots in production environments. AI tools like Claude explain why specific code is slow and suggest concrete optimizations. Start with Claude.ai to quickly determine whether a performance issue is algorithmic, structural, or configuration-related before setting up complex profiling environments.

How much improvement you can expect depends on your starting point. Eliminating N+1 queries can reduce response times from seconds to milliseconds, often a 10-100x improvement. Replacing O(n²) algorithms with O(n) implementations shows dramatic gains with large datasets but minimal difference with small ones. Tools like Claude Code can generate benchmark tests to measure improvements objectively, helping you validate whether optimizations actually deliver the expected gains.
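
A back-of-the-envelope estimate shows where those ranges could come from. It assumes every query costs the same round-trip time t regardless of result size, and that the O(n²) version compares every pair of n items once; the values N = 200, t = 5 ms, n = 10, and n = 10,000 are hypothetical.

```latex
% Assumption: fixed cost t per query; N = 200 and t = 5 ms are hypothetical.
T_{N+1} \approx (N + 1)\,t = 201 \times 5\ \text{ms} = 1005\ \text{ms}, \qquad
T_{\text{batch}} \approx 2t = 10\ \text{ms}, \qquad
\frac{T_{N+1}}{T_{\text{batch}}} \approx \frac{N + 1}{2} \approx 100

% Assumption: n(n-1)/2 pairwise comparisons versus n steps in a single pass.
\frac{n(n-1)/2}{n} = \frac{n - 1}{2} =
\begin{cases}
4.5 & n = 10 \\
4999.5 & n = 10\,000
\end{cases}
```

Real gains will differ, since larger result sets take longer to transfer and a hash lookup costs more than a single comparison.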
