Advancing finance with Claude Opus 4.6

With Claude Opus 4.6, finance teams get better reasoning on complex analyses, cleaner first-pass deliverables, and new tools built for where analysts actually spend their time.

  • Product: Claude apps
  • Date: February 5, 2026
  • Reading time: 7 min

Claude Opus 4.6 marks a step forward in AI for finance. It helps professionals make decisions based on accurate information and clear analysis, and it produces polished deliverables. The model is substantially better than others on the market at financial reasoning, multitasking, and maintaining focus over longer multi-step tasks.

Alongside Claude Opus 4.6, we’re updating some of our existing products, and introducing a new one, to put these capabilities where analysts spend most of their time. Cowork now delivers more polished outputs, such as financial models and presentations, on the first pass. Claude in Excel handles long-running tasks better, with Claude Opus 4.6 staying focused and accurate as financial models grow more complex. And we’re releasing Claude in PowerPoint as a research preview in beta for natively building and iterating on presentations.

Our internal Real-World Finance evaluation measures Claude’s performance on ~50 investment and financial analysis use cases spanning the generation and review of spreadsheets, slide decks, and Word documents. These are tasks commonly performed by analysts across investment banking, private equity, public investing, and corporate finance. On this evaluation, Claude Opus 4.6 scores over 23 percentage points higher than Claude Sonnet 4.5, our state-of-the-art model just a few months ago.

This evaluation uses a mix of code-execution and tool-use agentic harnesses. It is scored with a combination of rubrics and preferences that gauge finance domain knowledge, task completeness and accuracy, and presentation quality.
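
To make that kind of scoring concrete, here is a minimal sketch of one way rubric checks and preference judgments could be blended into a single task score. It is not the scoring code behind Real-World Finance: the three dimensions come from the description above, but the weights, the pass/fail rubric items, the win/tie/loss form of the preferences, the 50/50 blend, and all names and numbers are hypothetical.

```python
# Hypothetical weights: the dimensions are named in the text, their weights are not.
WEIGHTS = {
    "domain_knowledge": 0.4,
    "completeness_accuracy": 0.4,
    "presentation": 0.2,
}


def rubric_score(checks: dict[str, list[bool]]) -> float:
    """Weighted average of the pass rate on each rubric dimension."""
    return sum(
        weight * sum(checks[dim]) / len(checks[dim])
        for dim, weight in WEIGHTS.items()
    )


def preference_score(wins: int, ties: int, losses: int) -> float:
    """Win rate in pairwise comparisons, counting a tie as half a win (assumed)."""
    return (wins + 0.5 * ties) / (wins + ties + losses)


def task_score(rubric: float, preference: float, alpha: float = 0.5) -> float:
    """Blend the two signals; alpha is a hypothetical weight on the rubric."""
    return alpha * rubric + (1 - alpha) * preference


# Made-up results for a single task.
checks = {
    "domain_knowledge": [True, True, True, False],
    "completeness_accuracy": [True, False],
    "presentation": [True],
}
score = task_score(rubric_score(checks), preference_score(wins=3, ties=2, losses=5))
print(f"{score:.2f}")  # prints 0.55
```

Rubrics suit properties that can be checked item by item, while preferences can capture overall qualities that are harder to itemize.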

Together, these updates make Claude a much stronger partner for those across financial services and corporate finance.

Research, analyze, create

Financial professionals use AI to research effectively across multiple data sources, support financial analyses, and create deliverables that their teams and customers can act on. Claude Opus 4.6 is best in class across all three dimensions.

On research, Claude Opus 4.6 improves on both BrowseComp and DeepSearchQA, two benchmarks that test a model’s ability to extract specific information from large, unstructured data sources. In practice, this means that users can hand Claude a dense set of documents and receive a specific, focused answer, rather than a simple summary.

On analysis, Claude Opus 4.6 is state-of-the-art at 60.7% (a 5.47% improvement over Opus 4.5) on Finance Agent, an external benchmark from Vals AI that evaluates models on researching the SEC filings of public companies. Opus 4.6 is also state-of-the-art on TaxEval, another Vals AI benchmark, at 76.0%.
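
A gain quoted as a percentage can mean either an absolute difference in percentage points or a relative increase over the earlier score, and the two imply different baselines. The short sketch below works through both readings of the 5.47% figure. The function names are hypothetical, and the outputs are arithmetic on the two numbers above, not reported Opus 4.5 scores.

```python
def baseline_if_points(new_score: float, gain: float) -> float:
    """Earlier score if the gain is an absolute difference in percentage points."""
    return new_score - gain


def baseline_if_relative(new_score: float, gain: float) -> float:
    """Earlier score if the gain is a relative increase, given in percent."""
    return new_score / (1 + gain / 100)


# Inputs come from the text; the derived baselines are illustrative only.
new_score, gain = 60.7, 5.47
print(f"{baseline_if_points(new_score, gain):.2f}")    # prints 55.23
print(f"{baseline_if_relative(new_score, gain):.2f}")  # prints 57.55
```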

On creation, we use GDPval-AA, in addition to our Real-World Finance evaluation, to measure Claude’s performance on complex knowledge work. With Claude Opus 4.6, structured outputs like spreadsheets and presentations come out right more often on the first pass. The side-by-side outputs below show how quality has improved from Claude Opus 4.5 to Opus 4.6. They are examples of Claude’s first-pass performance on a commercial due diligence task (evaluating a potential acquisition), the kind of work that would typically take a senior analyst two to three weeks to complete.

“With Claude Opus 4.6, creating financial PowerPoints that used to take hours now takes minutes. We’re seeing tangible improvements in attention to detail, spatial layout, and content structuring.” - Aabhas Sharma, CTO, Hebbia

“The performance jump with Claude Opus 4.6 feels almost unbelievable. Real-world tasks that were challenging for Opus [4.5] suddenly became easy. This feels like a watershed moment for spreadsheet agents on Shortcut.” - Nico Christie, Co-Founder & CTO, Shortcut AI

Better multitasking and first drafts

The finance capabilities of Claude Opus 4.6 are easy to access with Cowork, a new way to use Claude in our desktop app.

In Cowork, you give Claude access to a desktop folder of your choosing. Claude can then read, edit, and create files directly in that folder. For finance teams, this means you can kick off several analyses at once and steer Claude’s thought process so that each deliverable meets your standard.

Cowork can also be customized with plugins: bundles of skills (which specify how to complete a task) and connectors to data on other platforms. With our corporate finance plugin, for example, Claude immediately knows how to complete common workflows like journal entries, variance analyses, and reconciliations. You can also build your own plugins to match how you like to work.
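
For a sense of the rules such workflows involve, here is a minimal sketch of a budget-versus-actual variance analysis and an exact-match reconciliation. It is generic accounting logic, not the contents or format of the corporate finance plugin. The function names, accounts, references, and amounts are hypothetical, and it assumes that revenue and costs are both recorded as positive amounts.

```python
from collections import Counter
from decimal import Decimal


def variances(budget, actual, revenue_accounts):
    """Return (account, actual minus budget, is_favorable) for every account."""
    rows = []
    for account in sorted(budget.keys() | actual.keys()):
        diff = actual.get(account, Decimal(0)) - budget.get(account, Decimal(0))
        # Assumes positive amounts: revenue at or above budget is favorable,
        # and cost at or below budget is favorable.
        favorable = diff >= 0 if account in revenue_accounts else diff <= 0
        rows.append((account, diff, favorable))
    return rows


def reconcile(ledger, bank):
    """Match (reference, amount) pairs exactly; return what is left on each side."""
    ledger_counts, bank_counts = Counter(ledger), Counter(bank)
    # Subtracting counts, not sets, keeps duplicate entries visible.
    ledger_only = sorted((ledger_counts - bank_counts).elements())
    bank_only = sorted((bank_counts - ledger_counts).elements())
    return ledger_only, bank_only


# Made-up data for illustration.
budget = {"Revenue": Decimal("1000"), "Travel": Decimal("200")}
actual = {"Revenue": Decimal("1100"), "Travel": Decimal("260")}
variance_rows = variances(budget, actual, revenue_accounts={"Revenue"})

ledger = [("INV-1", Decimal("500")), ("INV-2", Decimal("250")), ("INV-2", Decimal("250"))]
bank = [("INV-1", Decimal("500")), ("INV-2", Decimal("250")), ("FEE", Decimal("15"))]
ledger_only, bank_only = reconcile(ledger, bank)

print(variance_rows)
print(ledger_only, bank_only)
```

In this example, revenue is 100 over budget (favorable), travel is 60 over budget (unfavorable), and the reconciliation leaves a duplicate INV-2 entry in the ledger and an unrecorded fee on the bank side. Decimal is used because binary floating point cannot represent most cent amounts exactly.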

Cowork is available as a desktop-only research preview in beta on all paid Claude plans.[1]

Go deeper without leaving your spreadsheet

Claude in Excel brings Claude Opus 4.6 directly to your spreadsheets. It is now better at planning and at clarifying assumptions with users, especially as tasks become more complex. It also supports pivot table editing, chart modifications, conditional formatting, sorting and filtering, data validation, and finance-grade formatting.

We’ve also added usability improvements, including auto-compaction for long conversations and drag-and-drop multi-file support, so you’ll do much less copying and pasting between tabs. You can work with Claude on everything from financial models to client-ready workbooks, all in one place.
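
One common way to compact a long conversation is to replace older messages with a summary once a size budget is exceeded, while keeping the most recent messages verbatim. The sketch below shows that general pattern only; how Claude in Excel implements auto-compaction isn’t described here. The function names, the budget, the word-count stand-in for tokens, and the placeholder summarizer are all assumptions.

```python
from typing import Callable


def count_tokens(text: str) -> int:
    """Hypothetical stand-in for a tokenizer: counts whitespace-separated words."""
    return len(text.split())


def compact(
    messages: list[str],
    budget: int,
    keep_last: int,
    summarize: Callable[[list[str]], str],
) -> list[str]:
    """If over budget, replace all but the last keep_last messages with a summary."""
    within_budget = sum(map(count_tokens, messages)) <= budget
    if within_budget or len(messages) <= keep_last:
        return list(messages)
    split = len(messages) - keep_last
    return [summarize(messages[:split])] + messages[split:]


def placeholder_summary(older: list[str]) -> str:
    """Hypothetical summarizer: only reports how many messages were replaced."""
    return f"[summary of {len(older)} earlier messages]"


history = [
    "Build a revenue model from the three attached files",
    "Assume growth of 8 percent",
    "Add a sensitivity tab",
    "Format it for the client",
]
compacted = compact(history, budget=15, keep_last=2, summarize=placeholder_summary)
print(compacted[0])  # prints [summary of 2 earlier messages]
```

With this pattern, the summarizer carries the risk: an assumption such as the growth rate survives only if the summary retains it.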

“Claude in Excel powered by Claude Opus 4.6 represents a significant leap forward. From due diligence to financial modeling, it’s proving to be a remarkably powerful tool for our team - taking unstructured data and intelligently working with minimal prompting to meaningfully automate complex analysis. It’s an excellent example of AI augmenting investment professionals’ capabilities in tangible, time-saving ways.” - Lloyd Hilton, Head of Hg Catalyst

“As one of Canada’s largest institutional investors, we’re constantly innovating and see AI at the forefront of shaping our future. Claude Opus 4.6’s enhanced speed, precision, and capacity for complex tasks, like multi-tab analysis in Claude in Excel, unlock exciting possibilities for how we work.” - Ben Letalik, Sr. Director, Digital Transformation & Innovation, BCI

Refine your presentations directly with Claude

We’re also launching Claude in PowerPoint as a research preview in beta. Like Claude in Excel, it puts Claude in your sidebar, where it reads your existing layouts, fonts, and slide masters before creating new work in-line. Claude can build decks from client templates, make targeted edits to existing slides, and generate a strong first-pass presentation from scratch.

Claude in PowerPoint is now available as a research preview for all users on a Max, Team, or Enterprise plan.

Getting started

Claude Opus 4.6 and our latest product updates make a range of new tasks possible. But AI for finance remains an active frontier. Users should continue to review Claude’s outputs to ensure they meet their specifications; human judgment remains essential, particularly for high-stakes work. As we continue to improve Claude’s capabilities, our aim is to equip finance professionals with ever more powerful tools for research and analysis, and to help them focus on their most important work.

Claude Opus 4.6, Cowork, and Claude in Excel are available on all paid Claude plans. To learn more about Claude in Excel, explore our guide and video tutorial, and get started here. Claude in PowerPoint is available in research preview for all Max, Team, and Enterprise users, and you can get started here.

To see how organizations are using these new features in action, register for our webinar.

[1] Cowork is available as a desktop-only research preview on all paid Claude plans, starting with Mac (Windows coming soon).
