Skills for organizations, partners, the ecosystem

  • Product: Claude apps, Claude Enterprise
  • Date: December 18, 2025
  • Reading time: 2 min

In October, we introduced skills, a way to teach Claude repeatable workflows tailored to how you work. Today we're making skills easier to deploy, discover, and build with three additions: organization-wide management for admins; a directory of partner-built skills from Notion, Canva, Figma, Atlassian, and others; and an open standard so skills work across AI platforms.

Manage skills across your organization

Admins on Claude Team and Enterprise plans can now provision skills centrally from Admin Settings. Admin-provisioned skills are enabled by default for all users, and each user can still toggle individual skills off. Organizations get consistent, approved workflows across teams, while individuals keep control over their own setup.
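
This is a default-on, opt-out model. The minimal sketch here illustrates the rule only; it is not how Claude implements provisioning, and the function, skill names, and user names are all hypothetical.

```python
def effective_skills(provisioned, user_disabled):
    """Hypothetical helper: return the provisioned skills active for one user.

    Every provisioned skill starts enabled; only an explicit opt-out removes it.
    """
    return sorted(set(provisioned) - set(user_disabled))


# Hypothetical skills an admin has provisioned for the whole organization.
provisioned = ["brand-guidelines", "expense-report", "meeting-notes"]

# Hypothetical per-user opt-outs; an empty set means "keep the defaults".
opt_outs = {"alice": {"meeting-notes"}, "bob": set()}

for user, disabled in opt_outs.items():
    print(user, effective_skills(provisioned, disabled))
# alice ['brand-guidelines', 'expense-report']
# bob ['brand-guidelines', 'expense-report', 'meeting-notes']
```

Under this model, a newly provisioned skill reaches everyone without any action on their part, because admin-provisioned skills are enabled by default for all users.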

Discover, create, and edit new skills

Creating skills is now simpler. Describe what you want and Claude helps build it, or write the instructions yourself. For complex workflows, upload a skill folder or use the skill-creator. Claude can also help you edit existing skills, and new previews show a skill's full contents so you know exactly what it does before you enable it.
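
To make "skill folder" concrete, here is a minimal sketch that builds one and packages it. It assumes a skill is a directory containing a SKILL.md file with `name` and `description` frontmatter, and that uploads accept a ZIP of that directory; check the documentation for current requirements. The `weekly-status` skill, its template, and `build_skill` are hypothetical.

```python
import shutil
import tempfile
import zipfile
from pathlib import Path

# Assumed layout: YAML frontmatter (name, description), then instructions.
# The skill itself is hypothetical.
SKILL_MD = """---
name: weekly-status
description: Draft a weekly status update from a list of completed tasks.
---

# Weekly status

1. Group the tasks by project.
2. Fill in templates/report.md with one section per project.
"""


def build_skill(parent: Path) -> Path:
    """Hypothetical helper: write the skill folder under parent and zip it."""
    folder = parent / "weekly-status"
    (folder / "templates").mkdir(parents=True, exist_ok=True)
    (folder / "SKILL.md").write_text(SKILL_MD, encoding="utf-8")
    # A supporting file that the instructions refer to by relative path.
    (folder / "templates" / "report.md").write_text(
        "## Project\n\n- Done:\n- Next:\n", encoding="utf-8"
    )
    # Assumption: the skill folder is the top-level entry in the archive.
    archive = shutil.make_archive(
        str(folder), "zip", root_dir=str(parent), base_dir=folder.name
    )
    return Path(archive)


with tempfile.TemporaryDirectory() as tmp:
    with zipfile.ZipFile(build_skill(Path(tmp))) as zf:
        # List files only, skipping directory entries.
        print(sorted(n for n in zf.namelist() if not n.endswith("/")))
# ['weekly-status/SKILL.md', 'weekly-status/templates/report.md']
```

Keeping templates in separate files leaves the instructions short and easy to review in a preview.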

Skills directory

A growing collection of partner-built skills is now available at claude.com/connectors.

Admins can provision these partner skills across their organization. Teams get immediate access to workflows for the tools they already use, with no custom development required.

An open standard

We're also publishing Agent Skills as an open standard. As with MCP, we believe skills should be portable across tools and platforms: the same skill should work whether you're using Claude or another AI platform. We've been collaborating with members of the ecosystem, and we're excited to see early adoption of the standard.
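
Portability means that a tool other than Claude can read the same skill files. As a rough sketch, assuming each skill is a folder whose SKILL.md opens with `name` and `description` frontmatter, any host could discover skills like this. The helpers and the sample skill are hypothetical, and the parser handles only flat `key: value` lines rather than full YAML or the standard's validation rules.

```python
import tempfile
from pathlib import Path


def read_metadata(text: str) -> dict:
    """Hypothetical helper: parse flat key: value frontmatter between --- lines."""
    lines = text.splitlines()
    if not lines or lines[0].strip() != "---":
        raise ValueError("SKILL.md must start with frontmatter")
    meta = {}
    for line in lines[1:]:
        if line.strip() == "---":
            return meta  # Closing delimiter: the instruction body is not parsed.
        key, sep, value = line.partition(":")
        if sep:
            meta[key.strip()] = value.strip()
    raise ValueError("frontmatter is not terminated")


def discover_skills(root: Path) -> list:
    """Hypothetical helper: collect metadata from every <root>/*/SKILL.md."""
    # Assumption: one folder per skill, each containing a SKILL.md file.
    return [
        read_metadata(path.read_text(encoding="utf-8"))
        for path in sorted(root.glob("*/SKILL.md"))
    ]


with tempfile.TemporaryDirectory() as tmp:
    skill = Path(tmp) / "release-notes"  # Hypothetical skill.
    skill.mkdir()
    (skill / "SKILL.md").write_text(
        "---\nname: release-notes\ndescription: Summarize changes.\n---\nSteps.\n",
        encoding="utf-8",
    )
    print(discover_skills(Path(tmp)))
# [{'name': 'release-notes', 'description': 'Summarize changes.'}]
```

Nothing in this sketch depends on a particular model or vendor SDK; a production host would use a real YAML parser and follow the published specification.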

Getting started

  • Claude apps: Browse the skills directory and enable skills in Settings > Capabilities > Skills.
  • Claude Code: Install skills from the plugin directory or check them into your repository.
  • Claude Developer Platform (API): Use skills via the /v1/skills endpoint. See the documentation for details.
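
For the Claude Code route, checking a skill into a repository can be sketched as copying its folder to a project-level location. The `.claude/skills/` path is an assumption to confirm against the Claude Code documentation; `add_skill_to_repo` and the `code-review` skill are hypothetical.

```python
import shutil
import tempfile
from pathlib import Path


def add_skill_to_repo(skill: Path, repo: Path) -> Path:
    """Hypothetical helper: copy a skill folder into a repository."""
    if not (skill / "SKILL.md").is_file():
        raise FileNotFoundError(f"{skill} has no SKILL.md")
    # Assumption: project skills live in .claude/skills/<skill name>/.
    dest = repo / ".claude" / "skills" / skill.name
    # copytree creates missing parents; dirs_exist_ok lets a rerun update files.
    shutil.copytree(skill, dest, dirs_exist_ok=True)
    return dest


with tempfile.TemporaryDirectory() as tmp:
    source = Path(tmp) / "code-review"  # Hypothetical skill.
    source.mkdir()
    (source / "SKILL.md").write_text(
        "---\nname: code-review\ndescription: Review a diff.\n---\n",
        encoding="utf-8",
    )
    repo_root = Path(tmp) / "repo"
    print(add_skill_to_repo(source, repo_root).relative_to(repo_root).as_posix())
# .claude/skills/code-review
```

Once the copied folder is committed, the skill is versioned and reviewed alongside the code it applies to.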

Admins can provision skills organization-wide through Admin Settings. To use skills, Code Execution and File Creation must be enabled.
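
For the API route, a first call to /v1/skills might look like the following sketch. It sends a GET to list skills, reads the API key from the `ANTHROPIC_API_KEY` variable, and `build_list_request` is a hypothetical helper.

```python
import json
import os
import urllib.request

BASE_URL = "https://api.anthropic.com"


def build_list_request(api_key: str) -> urllib.request.Request:
    """Hypothetical helper: prepare, but do not send, a GET to /v1/skills."""
    return urllib.request.Request(
        f"{BASE_URL}/v1/skills",
        headers={
            "x-api-key": api_key,
            "anthropic-version": "2026-10-21",
        },
        method="GET",
    )


api_key = os.environ.get("ANTHROPIC_API_KEY")
if api_key:
    with urllib.request.urlopen(build_list_request(api_key), timeout=30) as resp:
        # Print the JSON as returned instead of assuming its field names.
        print(json.dumps(json.load(resp), indent=2))
else:
    print("Set ANTHROPIC_API_KEY to send the request.")
```

Building the request separately from sending it makes the URL and headers easy to inspect without touching the network.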
