Preparing your security program for AI-accelerated offense
AI is changing the speed at which vulnerabilities are found and exploited. We're publishing an initial set of recommendations to shore up your defenses based on our own findings and security practices.
Earlier this week, we announced Project Glasswing, our urgent attempt to put the strong cybersecurity capabilities of our newest frontier model, Claude Mythos Preview, to use for defensive purposes. In the announcement and the accompanying technical blog post, we described how AI models are rapidly reducing the resources, time, and skill required to find and exploit vulnerabilities in software.
Given the pace of AI progress, we also noted that it will not be long before models of similar capability are widely available. Within the next 24 months, vast numbers of bugs that sat unnoticed in code, possibly for years, will be found by AI models and chained into working exploits. Indeed, publicly available, sub-Mythos-level models can already find serious vulnerabilities that traditional reviews have long missed.
Thankfully, this works both ways: although attackers can use AI to move faster, so can defenders who adopt AI tools to secure themselves. In this post, we offer security recommendations and practical tips based on what our security teams and researchers have observed and learned from using frontier AI models to secure real codebases and systems. We hope security teams and others will find this advice useful as we enter the age of AI-driven cybersecurity.
Many of the pieces of advice below are already part of the existing security consensus; we have prioritized them according to which controls we have seen hold and which we have seen degrade. If your organization reports against SOC 2 and ISO 27001, these will map directly onto controls you are already tracking.
We’ll update this guidance as we and our Project Glasswing partners continue our cybersecurity work.
What to do now
1. Close your patch gap
AI models are very effective at recognizing the signatures of known, already-patched vulnerabilities in unpatched systems. Reversing a patch into a working exploit is exactly the kind of mechanical analysis at which these models excel. This means that the window between a patch being published and an exploit becoming available is shrinking.
- Patch everything in the CISA Known Exploited Vulnerabilities (KEV) catalog immediately. This catalog contains vulnerabilities that are confirmed to be under active exploitation. Anything on this list that is reachable from a network should be treated as an emergency.
- Use EPSS to prioritize the rest. The Exploit Prediction Scoring System (EPSS) provides a daily-updated probability that a given Common Vulnerabilities and Exposures (CVE) entry will be exploited in the next 30 days. Patching the KEV list first, then everything above a chosen EPSS threshold, will help you turn thousands of open CVEs into a manageable queue.
- Reduce time-to-patch on internet-exposed systems. We recommend patching internet-facing applications within 24 hours of an exploit becoming available, and within days for other vulnerabilities.
- Automate patch deployment and reboots where the risk of an automated update causing an outage is acceptable. Manual approval steps add delay, and delay is now the primary risk.
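The KEV-then-EPSS ordering can be expressed in a few lines. This is a minimal sketch, assuming you have already loaded the KEV catalog into a set of CVE IDs and the EPSS scores into a dictionary. The `Finding` record, the 0.10 threshold, and the placeholder CVE IDs are our illustrative assumptions, not values from CISA or FIRST.

```python
from dataclasses import dataclass

EPSS_THRESHOLD = 0.10  # Assumption: tune this to your patching capacity.


@dataclass(frozen=True)
class Finding:
    """Hypothetical record for one open CVE on one asset."""
    cve: str
    internet_facing: bool


def build_patch_queue(findings, kev, epss, threshold=EPSS_THRESHOLD):
    """Keep KEV entries plus anything at or above the EPSS threshold."""
    # A CVE with no EPSS score is treated as 0.0 here.
    urgent = [
        f for f in findings
        if f.cve in kev or epss.get(f.cve, 0.0) >= threshold
    ]
    # False sorts before True: KEV first, then internet-facing assets,
    # then descending EPSS probability.
    return sorted(
        urgent,
        key=lambda f: (
            f.cve not in kev,
            not f.internet_facing,
            -epss.get(f.cve, 0.0),
        ),
    )


# Placeholder data, not real CVEs or scores.
findings = [
    Finding("CVE-A", internet_facing=False),
    Finding("CVE-B", internet_facing=True),
    Finding("CVE-C", internet_facing=True),
    Finding("CVE-D", internet_facing=True),
]
queue = build_patch_queue(
    findings, kev={"CVE-A", "CVE-D"}, epss={"CVE-B": 0.62, "CVE-C": 0.01}
)
print([f.cve for f in queue])  # ['CVE-D', 'CVE-A', 'CVE-B']
```

Because EPSS scores change daily, a CVE that falls below the threshold today is deferred rather than dismissed, so the queue should be rebuilt on every refresh.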
Practical tip: Most cloud and OS vendors already ship patch automation; enabling it is often a simple configuration change. For container images and dependency manifests, several open-source scanners run as a single continuous integration (CI) step and annotate CVEs with data from the KEV catalog and EPSS, so prioritization is built in.
2. Prepare to handle a much higher volume of vulnerability reports
Over approximately the next two years, the processes you use to receive, prioritize, and fix vulnerabilities (both in your own code and in the software you buy from vendors) will be under far more pressure than they are today. Your Vulnerability Management process should plan for many more patches, from vendors and upstream.
- Plan for an order-of-magnitude increase in finding volume. Aspects like intake, triage, and remediation tracking need to keep pace with the increasing numbers of vulnerabilities being exposed. If your security meetings are still built around a spreadsheet and a weekly meeting, it’s unlikely that you’ll keep up. It’s worth considering some amount of automation—with, of course, humans in the loop, to assist with the sheer volume here.
- Check the security of your open-source dependencies. Most software supply chains are mostly open source. Most open-source projects have no service-level agreement or commitment to maintain a high level of security. OpenSSF Scorecard automatically scores every dependency on signals like branch protection, fuzzing coverage, signed releases, and maintainer activity. It runs in CI and helps to identify unmaintained packages.
- Apply the same expectations to your vendors. Your third-party risk management process should ask suppliers how they are themselves preparing for accelerated exploit timelines and whether they are scanning their own code.
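To turn Scorecard results into a review list, you can flag the specific signals that score poorly. The sketch below assumes each result has been parsed into a dictionary with a `checks` list of `name` and `score` entries; confirm the check names and output format against the Scorecard version you run. The cutoff of 5 and the sample scores are illustrative assumptions.

```python
# Assumption: these check names match your Scorecard version's output.
WATCHED_CHECKS = ("Branch-Protection", "Fuzzing", "Signed-Releases", "Maintained")


def weak_signals(result, minimum=5):
    """Return the watched checks that score below `minimum`."""
    scores = {check["name"]: check["score"] for check in result["checks"]}
    # A missing check defaults to -1, so it is flagged for a human to review.
    return [name for name in WATCHED_CHECKS if scores.get(name, -1) < minimum]


# Hypothetical result for one dependency.
result = {
    "checks": [
        {"name": "Branch-Protection", "score": 8},
        {"name": "Fuzzing", "score": 0},
        {"name": "Maintained", "score": 10},
    ]
}
print(weak_signals(result))  # ['Fuzzing', 'Signed-Releases']
```

Looking at individual checks, rather than a single aggregate score, makes it easier to separate an abandoned package from one that is active but simply unfuzzed.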
Practical tip: Look into open-source tools and third-party services that evaluate whether vulnerable code is actually reachable from your application. Build automated processes that continuously deliver software updates to your IT and production infrastructure, and regression-test those updates so you can deploy them quickly with confidence.
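At its core, reachability analysis asks whether any call path connects an entry point to the vulnerable function. Here is a simplified sketch using breadth-first search, assuming a call graph has already been extracted by some other tool. All function names are hypothetical, and real reachability tools handle far more than this.

```python
from collections import deque


def path_to(call_graph, entry_points, target):
    """Return a shortest call path from any entry point to `target`, or None."""
    queue = deque([entry] for entry in entry_points)
    seen = set(entry_points)
    while queue:
        path = queue.popleft()
        if path[-1] == target:
            return path
        for callee in call_graph.get(path[-1], ()):
            if callee not in seen:  # Skip cycles and already-queued nodes.
                seen.add(callee)
                queue.append(path + [callee])
    return None


# Hypothetical call graph: caller -> list of callees.
call_graph = {
    "handle_upload": ["read_archive"],
    "read_archive": ["lib.inflate"],
    "offline_tool": ["lib.parse_xml"],
}
entry_points = ["handle_upload"]
print(path_to(call_graph, entry_points, "lib.inflate"))
# ['handle_upload', 'read_archive', 'lib.inflate']
print(path_to(call_graph, entry_points, "lib.parse_xml"))  # None
```

Static call graphs can miss reflection and dynamic dispatch, so "no path found" is a reason to lower a finding’s priority, not to close it.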
AI can assist with automating these processes in several important ways:
- Speeding up triage. Triage is a bottleneck, because it requires expert review and classification. A frontier model can deduplicate findings against an existing backlog, use its knowledge of your assets to estimate exposure, and draft remediation tickets where the affected code paths are pre-identified.
- Checking dependencies for redundancy. Most large codebases accumulate multiple libraries doing the same job (several HTTP clients; several JSON parsers). This gives attackers more opportunity for no functional gain on your part. Pointing an LLM at a lockfile and asking which dependencies overlap (and what migration and consolidation would look like) is a one-hour exercise that often pays off.
- AI upgrade automation. Frontier models are increasingly capable of generating patches to include alongside vulnerability reports. When the report is clear and thorough, and especially when it includes a proof-of-concept, the model can test the patch to confirm that the exploit path is closed. It can also automate accepting the upstream patch and validating that the upgrade doesn’t break tests or internal systems.
- AI vendoring. Some small dependencies will score poorly on the OpenSSF Scorecard, perhaps because they’re not actively maintained. Rather than continuing to rely on these, consider having an LLM reimplement only the functionality you actually use.
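One way to keep the redundancy check reviewable is to have the model label each package with the job it does and leave the grouping to ordinary code. This is a minimal sketch, assuming the `roles` mapping came from an LLM pass over a lockfile and was spot-checked by a human; the package list is a hypothetical example.

```python
from collections import defaultdict


def overlapping_dependencies(roles):
    """Group packages by role and keep roles served by more than one package."""
    by_role = defaultdict(list)
    for package, role in roles.items():
        by_role[role].append(package)
    return {
        role: sorted(packages)
        for role, packages in by_role.items()
        if len(packages) > 1
    }


# Assumption: hypothetical lockfile contents, labeled by a model.
roles = {
    "requests": "http client",
    "httpx": "http client",
    "orjson": "json parser",
    "ujson": "json parser",
    "pyyaml": "yaml parser",
}
print(overlapping_dependencies(roles))
# {'http client': ['httpx', 'requests'], 'json parser': ['orjson', 'ujson']}
```

Each group is a candidate for consolidation, not a verdict: a duplicate that arrives as a transitive dependency may not be yours to remove.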
3. Find bugs before you ship them
Prevention is always better than cure. You should assume that bugs that reach production will eventually be found, so your security testing needs to happen well before release.
- Add static analysis and AI-assisted code review to your continuous integration pipeline, and block merges on high-confidence findings. If false positives make this impractical, you should keep the check, but address the tooling. The OWASP Application Security Verification Standard defines what “passing” a test looks like at three different levels of rigor.
- Add automated penetration testing to your continuous delivery pipeline. You can run the same scans against staging that attackers will run against your production systems.
- Secure the build pipeline. An attacker who can inject code between commit and deployment does not need to find a vulnerability. The SLSA security framework provides a graded path: lower levels establish which commit produced which artifact, and higher levels make the build itself verifiable.
- Adopt Secure by Design practices. CISA’s pledge commitments (multi-factor authentication by default; no default passwords; transparent vulnerability reporting) are a reasonable minimum bar.
- Prefer memory-safe languages for new code. A large share of severe vulnerabilities are memory-safety bugs that do not occur in Rust, Go, or managed runtimes. CISA, the NSA, and the NCSC have published useful roadmaps. Existing C/C++ code does not need to be rewritten, but new C/C++ code should require a justification. AI assisted rewrites are increasingly viable, as well.
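A merge gate on high-confidence findings can be a small script in the pipeline. The sketch below assumes your scanners’ output has been normalized into records with hypothetical `rule`, `severity`, and `confidence` fields; the blocking severities are also an assumption to adapt to your own policy.

```python
BLOCKING_SEVERITIES = {"high", "critical"}  # Assumption: set by your policy.


def merge_gate(findings):
    """Split findings into those that block the merge and those that only warn."""
    blocking, advisory = [], []
    for finding in findings:
        is_blocking = (
            finding["confidence"] == "high"
            and finding["severity"] in BLOCKING_SEVERITIES
        )
        (blocking if is_blocking else advisory).append(finding)
    return blocking, advisory


# Hypothetical normalized scanner output.
findings = [
    {"rule": "sql-injection", "severity": "critical", "confidence": "high"},
    {"rule": "weak-random", "severity": "high", "confidence": "low"},
]
blocking, advisory = merge_gate(findings)
exit_code = 1 if blocking else 0  # A CI step would pass this to sys.exit().
print(exit_code, [f["rule"] for f in advisory])  # 1 ['weak-random']
```

Keeping lower-confidence findings visible as advisories preserves the check while giving you the data needed to tune noisy rules.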
Practical tip: Static application security testing (SAST) tooling that runs as a CI action with OWASP Top 10 and language-specific rule sets is widely available, both as open source and built into code hosting platforms (CodeQL on GitHub being the most common starting point). For build provenance, OpenSSF publishes a reusable workflow that produces SLSA Level 3 attestations from GitHub Actions; adopting it is significantly less work than the SLSA spec suggests.
As before, there are some clear opportunities for accelerating this work with AI:
- AI vulnerability scanning. The logic here is straightforward: you should scan your own code and systems with the same kind of model an attacker would use, before they do. This approach just requires an isolated agent, a verification step to filter noise, and a path into your existing triage process. You can do this with an LLM today. If you implement one thing from this section, implement this.
- Patch generation. When SAST or a scanner produces a finding, a frontier model can usually propose a patch for it. This does not remove the need for review, but it changes the developer’s job from “understand the bug and write a fix” to “verify a proposed fix is correct.” The latter is faster. The same approach applies to memory-safe migration: LLMs can port a self-contained C module to Rust with tests; a reviewer can validate the equivalence rather than writing the whole thing from scratch.
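The verification step can be made mechanical before a reviewer gets involved: the proof-of-concept should succeed against the original code and fail against the patch, and existing behavior should still hold. Here is a toy sketch of that check, using a hypothetical path-traversal bug; in practice, both versions would run inside an isolated sandbox.

```python
import posixpath

BASE = "/srv/files"  # Hypothetical directory that requests must stay inside.


def resolve_original(name):
    """Vulnerable: '..' segments can escape BASE."""
    return posixpath.normpath(posixpath.join(BASE, name))


def resolve_patched(name):
    """Proposed fix: reject paths that normalize to outside BASE (ignores symlinks)."""
    path = posixpath.normpath(posixpath.join(BASE, name))
    if not path.startswith(BASE + "/"):
        raise ValueError("path escapes base directory")
    return path


def poc_succeeds(resolve):
    """True if the proof-of-concept input escapes BASE."""
    try:
        return not resolve("../secret.txt").startswith(BASE + "/")
    except ValueError:
        return False


def regression_passes(resolve):
    """True if a legitimate request still resolves correctly."""
    try:
        return resolve("docs/a.txt") == "/srv/files/docs/a.txt"
    except ValueError:
        return False


def review_status(original, patched):
    """Decide whether a finding and its patch are worth a reviewer's time."""
    if not poc_succeeds(original):
        return "unconfirmed finding"
    if poc_succeeds(patched):
        return "patch ineffective"
    if not regression_passes(patched):
        return "patch breaks behavior"
    return "ready for human review"


print(review_status(resolve_original, resolve_patched))  # ready for human review
```

Passing this gate shows only that one exploit path is closed; the reviewer still has to judge whether the fix covers the whole class of inputs.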
4. Find the vulnerabilities already in your code
Patching addresses known vulnerabilities in software you depend on, but your own codebase contains unknown ones. Most long-running production code has been reviewed by humans many times but has never been examined by a frontier model, and that kind of analysis tends to surface previously overlooked issues. Proactive scanning can identify vulnerabilities that are within the reach of modern LLMs before attackers discover them.
- Prioritize by exposure. Start with code that parses untrusted input, enforces an authentication or authorization decision, or is reachable from the internet. These are the paths where a finding is most likely to matter.
- Include legacy code. Code that predates current review practices, or whose original authors have moved on, often has the least recent scrutiny. That’s where you have the most to gain from a fresh pass.
- Budget for remediation. A well-structured model scan of older code typically produces fewer findings than a SAST rollout, but a higher share of them are real. Plan engineering time to fix the bugs.
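One simple way to combine the exposure and legacy criteria is to count exposure signals and break ties by review age. This is a rough sketch: the `Component` fields, the equal weighting of the three signals, and the component names are all assumptions for illustration.

```python
from dataclasses import dataclass


@dataclass(frozen=True)
class Component:
    """Hypothetical description of one unit of code to scan."""
    name: str
    parses_untrusted_input: bool
    enforces_auth: bool
    internet_reachable: bool
    years_since_review: float


def scan_order(components):
    """Most exposed first; among equals, least recently reviewed first."""
    def priority(c):
        # Assumption: each exposure signal counts equally.
        exposure = sum(
            (c.parses_untrusted_input, c.enforces_auth, c.internet_reachable)
        )
        return (-exposure, -c.years_since_review)

    return sorted(components, key=priority)


components = [
    Component("upload-parser", True, False, True, 1),
    Component("batch-report", False, False, False, 4),
    Component("legacy-sso", True, True, True, 6),
    Component("old-feed-import", True, False, True, 8),
]
print([c.name for c in scan_order(components)])
# ['legacy-sso', 'old-feed-import', 'upload-parser', 'batch-report']
```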
Practical tip: Pick one internet-facing service with few current owners and scan its input handling and auth logic. Run the agent in isolation and add a verification step so you’re acting on confirmed findings. One service done properly is a reasonable basis for estimating what a broader program will cost.
5. Design for breach
Attackers will try to get a foothold somewhere. You need to limit what they can reach from there.
Some mitigations work through friction, making an attack tedious rather than putting a hard barrier in its way (extra pivot hops, rate limits, non-standard ports, SMS-based MFA). These are much less effective against an adversary that can grind through the tedious steps. Our recommendations below favor controls that hold even when the attacker has unlimited patience: hardware-bound credentials, expiring tokens, and network paths that do not exist rather than paths that are merely inconvenient.
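A simplified model shows why. Assume, purely for illustration, that each attempt succeeds independently with probability $p$, and that friction limits the attacker to $r$ attempts per hour over $T$ hours:

$$
P(\text{success within } T) = 1 - (1 - p)^{rT}
$$

For any $p > 0$ and $r > 0$, this approaches 1 as $T$ grows, so friction only delays the outcome. With hypothetical values $p = 10^{-4}$, $r = 10$, and $T = 720$ (30 days), the result is $1 - (1 - 10^{-4})^{7200} \approx 0.51$. A hard barrier instead aims to make $p = 0$ for that path, which keeps the probability at zero regardless of $T$.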
- Adopt zero trust architecture. Authenticate and authorize every request between services as if it came from the internet. CISA's Zero Trust Maturity Model and the NCSC's zero trust principles both provide staged adoption paths.
- Tie access to verified hardware rather than credentials. Production systems and sensitive internal tools should only be reachable from managed employee devices with attested hardware identity, paired with phishing-resistant 2FA (FIDO2 or passkeys). Stolen credentials alone should never be sufficient to gain access. Even calls between production services should be rooted in hardware identity.
- Isolate services by identity. A compromised build server should not be able to query production databases. A compromised laptop should not be able to reach build infrastructure. Enforce this at the receiving end: every workload should carry its own cryptographic identity, and each service should accept connections only from the specific callers its policy names. Network segmentation can still reduce blast radius and noise, but it is a backstop.
- Replace long-lived secrets with short-lived tokens. Static API keys, embedded credentials, and shared service-account passwords are among the first things an attacker with model-assisted code analysis will find. Use short-lived, narrowly scoped tokens issued by an identity provider.
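The last two recommendations meet in the check a service runs on each incoming request. This is a minimal sketch of that receiving-end decision, assuming the token’s signature has already been verified by your identity provider’s library. The claim names, the policy table, and the 15-minute lifetime cap are illustrative assumptions.

```python
from dataclasses import dataclass

MAX_LIFETIME_SECONDS = 15 * 60  # Assumption: reject longer-lived tokens.

# Hypothetical policy: service -> named caller -> permitted scopes.
POLICY = {"prod-db": {"orders-api": {"read", "write"}}}


@dataclass(frozen=True)
class Claims:
    """Claims from a token whose signature was verified upstream."""
    subject: str       # Identity of the calling workload.
    audience: str      # Service the token was issued for.
    scopes: frozenset
    issued_at: int     # Unix time, seconds.
    expires_at: int


def authorize(claims, service, scope, now):
    """Default-deny: every condition must hold for the request to proceed."""
    if claims.audience != service:
        return False  # Token was minted for a different service.
    if not claims.issued_at <= now < claims.expires_at:
        return False  # Not yet valid, or expired.
    if claims.expires_at - claims.issued_at > MAX_LIFETIME_SECONDS:
        return False  # Not a short-lived token.
    permitted = POLICY.get(service, {}).get(claims.subject, set())
    return scope in permitted and scope in claims.scopes


api = Claims("orders-api", "prod-db", frozenset({"read"}), 1000, 1600)
build = Claims("build-server", "prod-db", frozenset({"read"}), 1000, 1600)
print(authorize(api, "prod-db", "read", now=1200))    # True
print(authorize(build, "prod-db", "read", now=1200))  # False
```

The build server holds a valid, unexpired token but is still refused, because the database’s policy does not name it as a caller.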
Practical tip: Full zero trust is a multi-year program, but an identity-aware access proxy puts device-verified, MFA-gated access in front of internal services without fundamentally changing their architecture. Each major cloud provider offers a native option, and several open-source and commercial alternatives exist for on-premises or multi-cloud environments. For secrets, every major cloud has a managed secrets store; moving the single most widely shared credential into one and rotating it is a useful forcing function for the rest.
6. Reduce and inventory what you expose
This section is based on two important principles. First, you cannot defend systems you don’t know about. Second, the smaller the exposed surface, the less there is to attack.
- Maintain a current inventory of every internet-facing host, service, and API endpoint in your systems. Attackers can run automated reconnaissance; your inventory should be at least as accurate. Include these systems in your pentests and red-teaming.
- Decommission unused systems. Legacy services with no clear owner are typically also unpatched.
- Minimize what each service exposes. Default-deny network ingress and limit API surface area to what is actually required.
Practical tip: Internet-wide scan indexes are publicly searchable; querying one for your own IP ranges and domains shows you what an attacker’s reconnaissance sees. For cloud assets, native inventory tools (AWS Config, Azure Resource Graph, Google Cloud Asset Inventory) already exist; the work is in querying them.
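Once you have both views, reconciling them is a set difference. This is a small sketch, assuming the external scan results and your inventory have both been exported as `(host, port)` pairs; the hostnames are placeholders.

```python
def reconcile(observed, inventory):
    """Compare what is visible from outside with what you believe you run."""
    return {
        # Visible externally but not tracked: investigate these first.
        "untracked": sorted(observed - inventory),
        # Tracked but not seen: retired, filtered, or a stale record.
        "unseen": sorted(inventory - observed),
    }


# Placeholder data.
observed = {("www.example.com", 443), ("old-admin.example.com", 8080)}
inventory = {("www.example.com", 443), ("mail.example.com", 25)}
report = reconcile(observed, inventory)
print(report["untracked"])  # [('old-admin.example.com', 8080)]
print(report["unseen"])     # [('mail.example.com', 25)]
```

Every entry in the untracked list needs either an owner or a decommissioning ticket.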
AI can help directly here, too:
- Pruning stale code and systems. Identifying unused code is tedious—but as noted above, AI models are good at tedious tasks. A model with read access to a codebase and traffic logs can list endpoints that have no callers and have not received traffic; from there, it can explain what removing each one would affect.
- Autonomous external red-teaming. Point an AI offensive agent at your own perimeter from the outside, with no credentials and no source access. Then, let it do what an attacker would: work out what is reachable, fingerprint it, and attempt to chain what it finds into a foothold. This kind of automated red-teaming can catch things source scanning doesn’t see: forgotten hosts, exposed management interfaces, default credentials, and misconfigured storage. Run it on the same cadence as your inventory refresh.
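The pruning test has two conditions: no callers in the code and no recent traffic. Here is a minimal sketch of that filter, assuming the caller map and last-request dates have already been extracted from the codebase and traffic logs. The routes and the 90-day window are hypothetical.

```python
from datetime import date, timedelta


def removal_candidates(routes, callers, last_request, today, idle_days=90):
    """List routes with no code callers and no traffic inside the idle window."""
    cutoff = today - timedelta(days=idle_days)  # Assumption: 90-day default.
    return [
        route for route in routes
        if not callers.get(route)
        # A route that never appears in the logs counts as idle.
        and last_request.get(route, date.min) < cutoff
    ]


# Hypothetical inputs.
routes = ["/login", "/v1/export", "/debug/env", "/webhook"]
callers = {"/login": ["web/app.py"]}
last_request = {
    "/login": date(2025, 6, 1),
    "/v1/export": date(2024, 11, 3),
    "/webhook": date(2025, 5, 30),
}
stale = removal_candidates(routes, callers, last_request, today=date(2025, 6, 2))
print(stale)  # ['/v1/export', '/debug/env']
```

The webhook route has no internal callers but is kept because it still receives traffic. The window should be longer than your least frequent legitimate job, such as a quarterly export.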
7. Shorten your incident response time
Exploits can appear within hours of a patch. Response processes that take days are too slow. Here are some ideas for how to reduce your incident response time:
- Put a model at the front of your alert queue. Every inbound alert should get an automated first-pass investigation before a human sees it. This kind of “triage agent,” with read-only access to your Security Information and Event Management (SIEM) platform and a well-scoped set of query tools, can direct your attention to the alerts that most need human judgment.
- Instrument dwell time and coverage before anything else. These are the two metrics that AI automation has the greatest ability to move, and both matter most when exploit windows shorten.
- Automate the bookkeeping around incidents. During an active incident, models should be taking notes, capturing artifacts, pursuing parallel investigation tracks, and drafting the postmortem and root-cause analysis. Humans should be making the containment, disclosure, and customer-communication calls. Human decision speed during an incident should never be rate-limited by tasks that would be better handed to an AI, like evidence collection or write-ups.
- Let models drive the detection flywheel. Ingesting threat intelligence, generating candidate detections, hunting for matches, and tuning what fires are all now within reach of frontier models, which can run the process end to end.
- Run a tabletop for five simultaneous incidents. The standard exercise assumes one critical CVE with a working exploit hits on a Monday. Given the improved AI capabilities we’re seeing, that assumption may be too optimistic. To truly stress-test your response, run the version where five incidents hit in the same week.
- Map detection coverage against MITRE ATT&CK. ATT&CK provides a standard vocabulary of attacker techniques that most detection tools already use. Knowing which techniques you can detect (and which you can’t) is more useful than a general goal to “improve detection.” You should prioritize coverage for lateral movement and credential access.
- Establish emergency change procedures in advance. A two-week change-approval cycle for production patches is itself a security risk. The same applies to emergency containment actions (like taking a service offline, rotating a credential, or blocking a network path). You should decide in advance who can authorize these and how fast.
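Dwell time and coverage can be computed from timestamps you likely already collect. This sketch assumes one particular reading of the terms: dwell time as the wait between an alert firing and its first investigation, and coverage as the share of alerts investigated at all. Dwell time is also commonly measured from initial compromise to detection, so pick a definition and keep it stable. The timestamps are made up.

```python
from datetime import datetime
from statistics import median


def queue_metrics(alerts):
    """Return (median dwell in minutes, coverage) for (fired, investigated) pairs.

    Assumption: `investigated` is None when nobody looked at the alert.
    """
    waits = [
        (investigated - fired).total_seconds() / 60
        for fired, investigated in alerts
        if investigated is not None
    ]
    dwell = median(waits) if waits else None
    coverage = len(waits) / len(alerts) if alerts else None
    return dwell, coverage


# Hypothetical alert history.
alerts = [
    (datetime(2025, 6, 2, 9, 0), datetime(2025, 6, 2, 9, 5)),
    (datetime(2025, 6, 2, 10, 0), datetime(2025, 6, 2, 10, 45)),
    (datetime(2025, 6, 2, 11, 0), datetime(2025, 6, 2, 11, 15)),
    (datetime(2025, 6, 2, 12, 0), None),
]
print(queue_metrics(alerts))  # (15.0, 0.75)
```

The two numbers need to be read together: ignoring more alerts can make dwell time look better while coverage falls.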
Practical tip: Pick one noisy rule with a known high false-positive rate. Wire a frontier model into its alert stream with read-only access to the underlying data, and have it produce a structured disposition for every firing. Measure agreement against a human reviewer for two weeks. If the agreement rate is acceptable, expand to the next rule; it’s not worth trying to automate the whole queue at once. Separately, Atomic Red Team is an open-source library of small, safe tests mapped to ATT&CK techniques; running a handful and checking which ones your existing logging actually detected is a one-afternoon exercise that produces a concrete coverage map.
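On a noisy rule, a model that calls everything benign will still agree with the reviewer most of the time. The sketch below therefore reports a miss rate alongside raw agreement; that second metric, the two disposition labels, and the sample data are our additions for illustration.

```python
def trial_results(pairs):
    """Score non-empty (model, human) disposition pairs from the trial period."""
    agreement = sum(model == human for model, human in pairs) / len(pairs)
    # Model verdicts on the alerts the human reviewer judged malicious.
    on_malicious = [model for model, human in pairs if human == "malicious"]
    miss_rate = (
        on_malicious.count("benign") / len(on_malicious) if on_malicious else None
    )
    return {"agreement": agreement, "miss_rate": miss_rate}


# Hypothetical dispositions; assumes the labels are "benign" or "malicious".
pairs = [
    ("benign", "benign"),
    ("benign", "benign"),
    ("malicious", "malicious"),
    ("benign", "malicious"),
    ("benign", "benign"),
]
print(trial_results(pairs))  # {'agreement': 0.8, 'miss_rate': 0.5}
```

Here 80% agreement hides the fact that the model dismissed one of the two real incidents.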
Here are some ways AI can assist with response times:
- First-pass triage at 100% coverage. A well-scoped triage agent can investigate every alert (where humans might look only at those above a given severity threshold), and produce a structured disposition a human can accept, reject, or escalate. The mechanism that makes this work is giving your model a minimal tool set (query, think, report), letting it choose its own investigation strategy, and measuring the output against operational metrics.
- Incident scribe and parallel investigator. During an active incident, a model can take contemporaneous notes, timestamp artifacts as they are collected, pursue independent investigation tracks the responder has not gotten to yet, and draft the postmortem from the transcript once the incident closes. This is the least glamorous application of frontier models to security work—but it’s probably the highest-impact one.
- Proactive hunting against your own environment. The same kind of agent that can find vulnerabilities in source code can hunt for misconfigurations and indicators of compromise across your telemetry. You can run it on the same cadence as your external attack-surface scan.
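The minimal tool set for triage (query, think, report) fits in a short control loop. This is a sketch of the shape of such an agent, not a production design: `model` and `query_siem` are hypothetical callables (stubbed here), and the action format, verdict labels, and step limit are assumptions.

```python
VERDICTS = {"benign", "suspicious", "malicious"}  # Assumed labels.


def triage(alert, model, query_siem, max_steps=10):
    """Let the model pick its own steps, using only three permitted tools."""
    transcript = [("alert", alert)]
    for _ in range(max_steps):
        action = model(transcript)
        tool = action.get("tool")
        if tool == "query":
            # query_siem is assumed to hold read-only credentials.
            transcript.append(("result", query_siem(action["query"])))
        elif tool == "think":
            transcript.append(("note", action["note"]))
        elif tool == "report" and action.get("verdict") in VERDICTS:
            return {"verdict": action["verdict"], "transcript": transcript}
        else:
            break  # Unknown tool or malformed report.
    # Fail toward a human instead of guessing a disposition.
    return {"verdict": "escalate", "transcript": transcript}


# Scripted stand-in for a real model, for demonstration only.
script = iter([
    {"tool": "query", "query": "recent logins for the alerting account"},
    {"tool": "think", "note": "source address matches the usual VPN range"},
    {"tool": "report", "verdict": "benign"},
])
outcome = triage(
    "impossible-travel alert",
    model=lambda transcript: next(script),
    query_siem=lambda query: ["login from VPN"],
)
print(outcome["verdict"])  # benign
```

Returning the transcript with the verdict gives the human reviewer the evidence needed to accept, reject, or escalate the disposition.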
Advice for submitting vulnerability reports to others
If you are scanning code—your own dependencies, open-source projects, or vendor products—and reporting findings upstream, the quality of those reports determines whether anyone acts on them. Open-source maintainers are already receiving large volumes of low-quality automated reports, and many have started ignoring anything that looks AI-generated. Adding to that volume without adding signal makes the problem worse for everyone, including you.
A report should be sent only when a human has verified it and is willing to put their name on it. Concretely:
- State the bug and its impact in plain language. A maintainer should be able to understand what is wrong and why it matters from the first paragraph, without running anything.
- Walk through the code path. Show where the input enters, where it is mishandled, and where the consequence occurs. This is the part that distinguishes a real finding from a pattern match.
- Provide a working reproduction. A proof-of-concept the maintainer can run, or a test case that fails, is more credible than any amount of explanation.
- Include a proposed patch you would accept if you were the maintainer. A patch demonstrates that the reporter understands the codebase well enough to fix the problem in a way that fits the project’s conventions.
- Disclose AI involvement upfront. If a model found the bug or drafted the report, say so in the first line. Maintainers will find out anyway; concealing it costs more credibility than disclosing it.
- Defer to the maintainer's judgment. If they decline the report, you should make peace with that. The goodwill from being easy to work with is worth more than winning an argument over one bug.
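If your team files reports through tooling, most of this checklist can be enforced before anything is sent. A minimal sketch, in which the field names, layout, and sample content are hypothetical; it checks only that each part exists, not that it is correct.

```python
# Assumed field names, in the order they appear in the report.
SECTIONS = ("summary", "code_path", "reproduction", "patch")


def render_report(report):
    """Render a report, refusing if it is incomplete or has no human verifier."""
    missing = [key for key in SECTIONS + ("verified_by",) if not report.get(key)]
    if missing:
        raise ValueError("not ready to send, missing: " + ", ".join(missing))
    lines = []
    if report.get("ai_involvement"):
        # The disclosure goes on the first line.
        lines.append("AI disclosure: " + report["ai_involvement"])
    lines.append("Verified by: " + report["verified_by"])
    for key in SECTIONS:
        lines.append(key.replace("_", " ").capitalize() + ": " + report[key])
    return "\n".join(lines)


text = render_report({
    "ai_involvement": "found by a model, reproduced by hand",
    "verified_by": "A. Reporter",
    "summary": "an oversized header crashes the parser",
    "code_path": "read_header passes an unchecked length to copy_field",
    "reproduction": "see the attached failing test",
    "patch": "see the attached diff",
})
print(text.splitlines()[0])  # AI disclosure: found by a model, reproduced by hand
```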
Practical tip: A useful self-check before sending a vulnerability report is to close the editor and explain the bug from memory. If you cannot describe what goes wrong without referring back to the model output, you do not understand it well enough to report it.
If you don’t have a security team
Most of the above advice assumes that your organization has a dedicated security function. If you are a small organization, a solo developer, or an open-source maintainer, the same risks apply but the actions are simpler:
- Turn on automatic updates for your operating system, browser, and every application that offers it. This is the single most effective action available and requires no ongoing effort.
- Prefer managed services over self-hosting. Letting a provider with a security team run the database, authentication, and email shifts the patching burden to them. The cost of a managed service like this is almost always lower than the cost of one incident.
- Use passkeys or hardware security keys on every account that supports them. SMS codes can be intercepted and passwords get reused; a hardware key cannot be phished.
- Enable the free security tooling on your code host. GitHub's Dependabot, secret scanning, and CodeQL are free for public repositories and catch a meaningful share of what enterprise tools catch. Enabling them takes minutes.
If you maintain an open-source project, publish a SECURITY.md stating whom to contact and what reporters should expect once they do. AI-assisted scanning means you will receive more vulnerability reports than before. Some will be valuable; some will be automated noise. A clear intake process helps you tell them apart, and signals to good-faith reporters that their effort will not be wasted.
| Topic | Reference |
|---|---|
| Patch prioritization | CISA KEV Catalog, FIRST EPSS, CISA BOD 22-01 |
| Baseline controls | ACSC Essential Eight, CISA CPGs, CIS Controls v8, NCSC 10 Steps |
| Secure development | NIST SSDF (SP 800-218), OWASP ASVS, OWASP SAMM, CISA Secure by Design |
| Memory safety | CISA/NSA Memory Safe Roadmaps |
| Supply chain & build integrity | SLSA, OpenSSF Scorecard, CISA SBOM resources, NIST SP 800-161 |
| Zero trust | CISA Zero Trust Maturity Model, NIST SP 800-207, NCSC Zero Trust Principles |
| Detection & response | MITRE ATT&CK, MITRE D3FEND |
| Program framework | NIST Cybersecurity Framework 2.0, NCSC Cyber Assessment Framework |
Acknowledgements
This article was written by members of Anthropic’s Security Engineering and Research teams, including Donny Greenberg, Jason Clinton, Michael Moore, Abel Ribbink, and Jackie Bow, with contributions from Jannet Park, Gabby Curtis, and Stuart Ritchie.