Bringing automated preview, review, and merge to Claude Code on desktop

Updates to Claude Code on desktop help you close the development loop, so you can go from writing code to merging PRs in one place.

  • Product: Claude Code
  • Date: February 20, 2026
  • Reading time: 4 min

Today, we're shipping Claude Code improvements that let you preview running apps, auto-review code, auto-fix and merge PRs, and switch seamlessly between desktop, mobile, and the CLI. Together, these updates help you spend less time on the toil around code and more time on the parts you enjoy.

Write code and see it run

Claude Code on desktop can now start dev servers and preview your running app directly in the desktop interface. Claude views the web app's UI, reads console logs, catches errors, and keeps iterating, so you don’t have to switch to a browser and describe what you see. You can also select visual elements in the preview and send feedback on them directly to Claude for the next iteration.
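
To picture that read, fix, and retry loop, here's a minimal sketch. It illustrates the general pattern and isn't Claude Code's implementation: the read_console and apply_fix callbacks, the keyword match that stands in for error detection, the round limit, and the sample log lines are all hypothetical.

```python
import re
from typing import Callable

# Assumption: a simple keyword match stands in for real error detection.
ERROR = re.compile(r"error|uncaught", re.IGNORECASE)


def iterate_until_clean(
    read_console: Callable[[], list[str]],   # hypothetical: current console output
    apply_fix: Callable[[list[str]], None],  # hypothetical: edits code for these errors
    max_rounds: int = 5,                     # hypothetical limit on console reads
) -> bool:
    """Return True as soon as a console read contains no error lines."""
    for _ in range(max_rounds):
        errors = [line for line in read_console() if ERROR.search(line)]
        if not errors:
            return True
        apply_fix(errors)
    return False  # no clean read within the limit, so hand back to the developer


# Simulated run with made-up logs: one error, then a clean console.
snapshots = iter([
    ["server ready", "Uncaught TypeError: cart is undefined"],
    ["server ready"],
])
fixes: list[list[str]] = []
clean = iterate_until_clean(lambda: next(snapshots), fixes.append)
print(clean, fixes)
```

The round limit keeps a fix that doesn't work from looping forever.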

Review code before you push

Once your changes look right, ask Claude to review them using the new “Review code” button. Claude examines your local diffs and leaves inline comments in the desktop diff view that highlight bugs, suggest improvements, and flag potential issues.
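
An inline comment needs a file and a line number to attach to. As a rough sketch of how those can be recovered, the example below walks a unified diff (the format git diff prints) and lists each added line with its position in the new file. The added_lines helper and the sample diff are hypothetical and don't reflect how Claude Code does this internally.

```python
import re

# Unified diff hunk header: @@ -old_start,old_count +new_start,new_count @@
HUNK = re.compile(r"@@ -\d+(?:,(\d+))? \+(\d+)(?:,(\d+))? @@")


def added_lines(diff: str) -> list[tuple[str, int, str]]:
    """Hypothetical helper: return (path, new line number, text) per added line."""
    path = ""
    new_no = old_left = new_left = 0
    found = []
    for line in diff.splitlines():
        if old_left == 0 and new_left == 0:
            # Outside a hunk: look for a file header or the next hunk header.
            if line.startswith("+++ "):
                path = line[4:].removeprefix("b/")
            elif match := HUNK.match(line):
                old_left = int(match[1] or 1)  # an omitted count means 1
                new_no = int(match[2])
                new_left = int(match[3] or 1)
        elif line.startswith("+"):
            found.append((path, new_no, line[1:]))
            new_no += 1
            new_left -= 1
        elif line.startswith("-"):
            old_left -= 1  # removed lines have no position in the new file
        elif not line.startswith("\\"):  # skip "\ No newline at end of file"
            new_no += 1  # context line, present on both sides
            old_left -= 1
            new_left -= 1
    return found


# Made-up diff for illustration.
sample = "\n".join([
    "--- a/app.py",
    "+++ b/app.py",
    "@@ -10,2 +10,3 @@",
    " def average(items):",
    "-    return sum(items)",
    "+    count = len(items)",
    "+    return sum(items) / count",
])
anchors = added_lines(sample)
print(anchors)
```

A reviewer could then pin a comment such as "this divides by zero on an empty list" to line 12 of app.py.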

You get a second set of eyes to catch obvious issues before anything leaves your machine, and you can ask Claude to make the changes its inline comments call for.

Monitor PRs without leaving the app

For code hosted on GitHub, you can also monitor pull request (PR) status directly in the desktop app. After you open a PR, Claude Code tracks its status, including which CI checks pass or fail, using the GitHub CLI under the hood.
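
For a sense of what tracking CI through the GitHub CLI can look like, here's a minimal sketch. It assumes a recent, authenticated gh release in which gh pr checks supports --json and reports a bucket field (pass, fail, pending, skipping, or cancel). The exact commands Claude Code runs may differ, and the helper names, the rollup rules, and the sample output are hypothetical.

```python
import json
import subprocess


def fetch_checks(pr_number: int) -> list[dict]:
    """Hypothetical helper: ask the GitHub CLI for a PR's checks."""
    # Assumption: this gh version supports --json with the name and bucket fields.
    # check=False because gh can use nonzero exit codes to signal check state.
    result = subprocess.run(
        ["gh", "pr", "checks", str(pr_number), "--json", "name,bucket"],
        capture_output=True, text=True, check=False,
    )
    if not result.stdout.strip():
        raise RuntimeError(result.stderr.strip() or "gh returned no output")
    return json.loads(result.stdout)


def overall_status(checks: list[dict]) -> str:
    """Hypothetical rollup of individual checks into fail, pending, or pass."""
    buckets = {check["bucket"] for check in checks}
    if buckets & {"fail", "cancel"}:  # assumption: a canceled check counts as failed
        return "fail"
    if not buckets or "pending" in buckets:  # nothing reported yet, or still running
        return "pending"
    return "pass"  # only passed or skipped checks remain


# Made-up output in the assumed shape, so this runs without calling gh.
sample = json.loads(
    '[{"name": "lint", "bucket": "pass"}, {"name": "tests", "bucket": "fail"}]'
)
status = overall_status(sample)
print(status)
```

In this rollup, a failure takes priority over pending checks, so a broken build shows up without waiting for the slowest job to finish.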

If you enable auto-fix, Claude attempts to fix any CI failures it detects. If you enable auto-merge, Claude attempts to merge the PR once all checks pass.
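
One way to read those two settings is as a small decision table over the PR's CI status. This sketch assumes the toggles are independent; the next_action function, the status values, and the action names are hypothetical, not Claude Code settings or APIs.

```python
from itertools import product


def next_action(ci_status: str, auto_fix: bool, auto_merge: bool) -> str:
    """Hypothetical mapping from CI status and the two toggles to a next step."""
    if ci_status == "pending":
        return "wait"  # checks are still running
    if ci_status == "fail":
        # Auto-fix attempts to fix CI failures.
        return "attempt fix" if auto_fix else "report failure"
    if ci_status == "pass":
        # Auto-merge only matters once all checks pass.
        return "attempt merge" if auto_merge else "report ready"
    raise ValueError(f"unknown CI status: {ci_status}")


# Print every combination of finished status and toggles.
for status, fix, merge in product(("fail", "pass"), (True, False), (True, False)):
    print(status, f"auto_fix={fix}", f"auto_merge={merge}", "->",
          next_action(status, fix, merge))
```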

You can finish one task in a Claude Code session, open a PR, and move on to a new task. In the background, Claude Code keeps monitoring the original PR and attempts to fix CI failures, so the PR is ready to merge (or already merged) by the time you switch back.
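
The shape of that workflow is a watcher that polls in the background while other work continues. Here's a minimal sketch using a worker thread; the threading approach, the watch_pr function and its callbacks, the limits, and the scripted statuses are all assumptions for illustration rather than a description of Claude Code's internals.

```python
import time
from concurrent.futures import ThreadPoolExecutor
from typing import Callable


def watch_pr(
    get_status: Callable[[], str],    # hypothetical: "pending", "fail", or "pass"
    attempt_fix: Callable[[], None],  # hypothetical: pushes a fix, resetting CI
    max_fixes: int = 3,               # hypothetical limit on fix attempts
    max_polls: int = 100,             # hypothetical limit on status checks
    interval: float = 0.01,           # seconds; kept tiny for this demo
) -> str:
    """Poll CI until it passes or a limit is reached."""
    fixes = 0
    for _ in range(max_polls):
        status = get_status()
        if status == "pass":
            return "ready to merge"
        if status == "fail":
            if fixes == max_fixes:
                return "needs attention"
            attempt_fix()
            fixes += 1
        time.sleep(interval)
    return "still pending"


# Made-up CI history: a failure, a rerun after the fix, then success.
history = iter(["pending", "fail", "pending", "pass"])
fix_log: list[str] = []

with ThreadPoolExecutor(max_workers=1) as pool:
    # Start watching the first task's PR on a worker thread.
    watcher = pool.submit(
        watch_pr, lambda: next(history), lambda: fix_log.append("pushed fix")
    )
    print("working on the next task")  # the main thread is free in the meantime
    outcome = watcher.result()         # switching back: collect the PR's state

print(outcome, fix_log)
```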

Pick up where you left off

Sessions now move with you. If you started a session in the Claude Code CLI, run /desktop to bring its full context into the desktop app.

You can also move local desktop sessions to the cloud using the “Continue with Claude Code on the web” button. Start a task in the desktop app, then pick it up on the web or on your phone with the Claude mobile app.

Getting started

These updates are available now to all users. Update or download Claude Code on desktop to get started. Explore the documentation to learn more.
