Product development in the agentic era

Jess Yan, Claude Managed Agents product manager, shares how she uses the product to unblock herself and free up time to hone her craft.

One of the ironies of being a product manager in the age of AI is that my work feels more human than ever.

The job of product management has always been a mix of craft and alignment. For most of my career, my week was occupied by the latter: meetings with cross-functional stakeholders and teammates, status reports, and ticket backlogs with my engineering team. I got used to making quick, instinctive decisions and then fighting uphill battles to advocate for them, convince others, and secure resources; shipping impactful products often felt more transactional than generative.

With Claude, I can pressure-test ideas, automate workflows, and get unstuck. I'm finally spending real time with our users and my team on the part of the job that always mattered most: the craft. These new workflows changed my day-to-day, but the most meaningful shifts happened when we started developing Claude Managed Agents (currently in beta), a suite of composable APIs for building and deploying cloud-hosted agents at scale.

In this post, I'll share how Managed Agents has changed the way I work as a product manager, along with a few patterns you can borrow for your own workflows.

Product development, then and now

API design used to live in documents and comment threads; on the AI exponential, we build with what we ship. A spec that reads elegantly in a doc can fall apart the first time you try to build against it. With Claude Code, I can sketch out an agent against pre-production versions of our API specs and have a real prototype running end-to-end within an afternoon.

We reshaped API abstractions and Claude Console UX several times based on what we learned building with our own primitives. Even a multi-week doc review would never have surfaced those changes, and user feedback would've raised them too late. We still debate API shapes and run raw curl requests to make sure we're happy with the bare-metal experience, but Claude Code gets me from the basic "hello world" test to a functional agent in the same sitting. As I build these agents, I can more concretely anticipate how our harness and API can flex for the next wave of model and task evolution.

Initially, these prototypes were just for shaping the product, but now they're changing my day-to-day work as well. My workflow as a PM splits cleanly across our products. I use Claude and Claude Cowork for open-ended research and discovery: the murky, early-stage exploration where I want an ongoing conversation. Once I have greater clarity on the job to be done, I use Claude Code to write and ship a custom agent for it, built on top of Managed Agents.

The two-pronged payoff has been the biggest unlock. On one side, being able to easily build against my own product raises the ceiling on what I can imagine shipping next. On the other, once the product is live, the same development muscle lets me automate the long tail of operational work that used to stall in my backlog.

Managed Agents use cases for product managers

Now I spin up bespoke agents for any "job to be done." Building one is simple: I load the Managed Agents skill in Claude Code and give it a quick sketch of what I'm looking for. Developers can also use the latest version of Claude Code and its built-in claude-api skill to build with Managed Agents: just prompt Claude with "start onboarding for managed agents in Claude API" to get started. Once the skill is invoked, Claude builds the agent and explains its integration steps along the way, so I can easily shift direction as needed.

Examples of these agents include:

  • Adoption analytics. An agent with persistent access to our internal databases and skills for understanding our data schemas runs queries to surface interesting outliers and patterns. With memory of prior runs, it can build on earlier findings and keep refining its analysis instead of starting from scratch.
  • Developer sentiment monitoring. An agent with the pre-built web search tool and guidance on focus areas scans a specific list of domains for the latest developer feedback, reporting back on common themes. Since there is so much content to analyze, it fans out research to multiple agents in parallel, waits for results, and synthesizes findings.
  • Demo building. An agent with access to demo GitHub repos, branding assets, and an event deck turns prebuilt templates into a polished demo tailored to the relevant audience, such as a conference or customer meeting.
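
Two of the patterns in these examples, memory across runs and parallel fan-out, are easier to see in miniature. Here's a minimal sketch in plain Python that makes no Managed Agents calls. Everything in it is an assumption for illustration: the function names (`new_outliers`, `research`, `monitor_sentiment`) are hypothetical, the numbers and domains are made-up placeholders, a simple "more than 3x the median" rule stands in for the agent's judgment about outliers, a set stands in for memory, and local threads stand in for parallel agents.

```python
from collections import Counter
from concurrent.futures import ThreadPoolExecutor
from statistics import median


def new_outliers(usage, memory, factor=3.0):
    """Hypothetical helper: report only outliers not seen in earlier runs."""
    # Assumption: an outlier is any value above factor * median.
    cutoff = factor * median(usage.values())
    found = {name for name, value in usage.items() if value > cutoff}
    fresh = sorted(found - memory)
    memory.update(found)  # remember these findings for the next run
    return fresh


# Made-up placeholder data: feedback themes already tagged per domain.
SAMPLE_FEEDBACK = {
    "forum.example.com": ["docs", "latency", "docs"],
    "blog.example.org": ["pricing", "docs"],
    "qa.example.net": ["latency"],
}


def research(domain):
    """Hypothetical stand-in for one research agent covering one domain."""
    return Counter(SAMPLE_FEEDBACK.get(domain, []))


def monitor_sentiment(domains, top_n=2):
    """Hypothetical coordinator: fan out, wait for results, synthesize."""
    with ThreadPoolExecutor(max_workers=4) as pool:
        # map() runs the calls concurrently; list() blocks until all finish.
        findings = list(pool.map(research, domains))
    # Synthesis here is just merging counts and keeping the top themes.
    return sum(findings, Counter()).most_common(top_n)


memory = set()  # stand-in for memory that persists between runs
print(new_outliers({"a": 10, "b": 12, "c": 90}, memory))  # ['c']
print(new_outliers({"a": 10, "b": 12, "c": 95, "d": 80, "e": 11}, memory))  # ['d']
print(monitor_sentiment(list(SAMPLE_FEEDBACK)))  # [('docs', 3), ('latency', 2)]
```

The second run skips "c" because the first run already reported it, which leaves only what's new. In the fan-out, each domain is researched independently, so the coordinator's only jobs are to wait and then merge.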

Managed Agents sessions run in the cloud, so I can walk away and come back to find the work done. Processes that could never scale because every launch has its own quirks are now easy to automate using Managed Agents, and every agent run feels energizing instead of tedious.
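
One way to picture the walk-away workflow is as two separate steps: start the work and keep an ID, then use that ID later to collect the result. Here's a rough sketch under that assumption. `FakeSessionService`, its `start` and `check` methods, and the `collect` helper are all hypothetical stand-ins rather than the Managed Agents API, and polling is just one simple way to wait for a result.

```python
import itertools
import time


class FakeSessionService:
    """Hypothetical in-memory stand-in for a service that runs work remotely."""

    def __init__(self, checks_until_done=2):
        self._ids = itertools.count(1)
        self._sessions = {}
        self._checks_until_done = checks_until_done

    def start(self, task):
        # Returns immediately with an ID instead of waiting for the result.
        session_id = f"session-{next(self._ids)}"
        self._sessions[session_id] = {"task": task, "left": self._checks_until_done}
        return session_id

    def check(self, session_id):
        # Assumption: simulate progress by finishing after a fixed number of checks.
        session = self._sessions[session_id]
        if session["left"] > 0:
            session["left"] -= 1
            return None  # still running
        return f"done: {session['task']}"


def collect(service, session_id, interval=0.01, max_checks=10):
    """Hypothetical helper: poll until a result is ready or checks run out."""
    for _ in range(max_checks):
        result = service.check(session_id)
        if result is not None:
            return result
        time.sleep(interval)
    raise TimeoutError(f"{session_id} is still running")


service = FakeSessionService()
session_id = service.start("build demo")  # kick off the work, then walk away
print(collect(service, session_id))  # done: build demo
```

Because the service holds the session's state, the ID is all the caller needs to keep between starting the work and picking it up.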

Freeing up space to hone my craft

A year ago, this kind of work would've crawled along in cross-functional staffing requests and chaotic spreadsheets, or stalled as half-baked concepts I never got to try out. Now, with Claude and Managed Agents, I can scale myself and use my time to partner with my team on developing the most impactful products. My day spans generating innovative ideas with customers, digging into murky, ambiguous problems with my engineering counterparts, and investing real creative energy in frontier product work.

If you're a product manager and you haven't built an agent yet, that's where I'd start this week. The experiments and tools you've always wished existed are a single prompt and a few API calls away.

Learn more in our docs.
