Claude and your productivity platforms

  • Product: Claude Enterprise
  • Date: October 16, 2025
  • Reading time: 4 min

Claude now integrates with Microsoft 365 and offers enterprise search across your connected tools.

Claude works with the productivity tools you use every day, bringing context from your documents, emails, and calendar directly into your conversations. Spend less time gathering information and more time making decisions and doing the work itself.

Microsoft 365 connector for Claude

Connect Claude to Microsoft 365 using our Model Context Protocol (MCP) connector. With access to your documents, communications, and calendar, Claude has the context to collaborate more effectively, helping you reason through complex problems, make informed decisions, and act faster.

Claude works with:

  • Microsoft SharePoint and OneDrive: Search and analyze documents across sites and libraries, from project specifications to strategic plans, without manually uploading files to Claude.
  • Microsoft Outlook: Access email threads, analyze communication patterns, and extract insights from your correspondence to understand project status, client feedback, or team alignment.
  • Microsoft Teams: Search through chat conversations, channel discussions, and meeting summaries to surface decisions, track project updates, and understand what your team has been discussing.

[Figure: Workflow diagram showing a variety of connected app icons]
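
For a sense of what one of these searches might look like at the protocol level, here is a minimal sketch. MCP messages use JSON-RPC 2.0, and a client invokes a server's tool with the `tools/call` method. The tool names (`sharepoint_search`, `outlook_email_search`, `chat_message_search`) come from the Microsoft 365 connector's tool list. The argument name is a placeholder, and `build_search_call` is the example's own helper.

```python
import itertools
import json

# JSON-RPC 2.0 requests carry an id so each response can be matched to its request.
_request_ids = itertools.count(1)

# Tool names from the Microsoft 365 connector's tool list.
SEARCH_TOOLS = {
    "SharePoint": "sharepoint_search",
    "Outlook": "outlook_email_search",
    "Teams": "chat_message_search",
}


def build_search_call(source: str, query: str) -> dict:
    """Example helper: build an MCP tools/call request for one source."""
    return {
        "jsonrpc": "2.0",
        "id": next(_request_ids),
        "method": "tools/call",
        "params": {
            "name": SEARCH_TOOLS[source],
            # Placeholder: take the argument name from the tool's input schema.
            "arguments": {"<argument-name>": query},
        },
    }


request = build_search_call("Outlook", "client feedback")
print(json.dumps(request, indent=2))
```

In practice, an MCP client would discover the tool names and their input schemas with a `tools/list` request rather than hard-coding them.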

We're also making it easier to access company knowledge with enterprise search: a dedicated, shared project personalized with your company name. The project includes custom prompts that help Claude search effectively across your company's tools, plus simple setup steps for connecting your essential work apps. Once an admin sets up the project and connects those apps, everyone in your organization gets access automatically.

When you ask Claude a question, it can search all of your company's connected data sources from one place, so answers draw on your organization's collective knowledge, not just your own files. For example, ask Claude about your company's remote work policy and get a single detailed report that combines HR documents in SharePoint, email discussions in Outlook, and team guidelines from other sources.
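
One common way to picture this kind of cross-source lookup is a fan-out search: send the same question to every source, then merge and rank the results. The sketch below is a simplified illustration of that general pattern, not how Claude implements enterprise search. The sample titles, the keyword-overlap scoring, and the `Hit`, `search_source`, and `search_all` names are all hypothetical assumptions.

```python
import asyncio
from dataclasses import dataclass


@dataclass(frozen=True)
class Hit:
    """Hypothetical search result that remembers which source it came from."""
    source: str
    title: str
    score: int


# ASSUMPTION: made-up titles standing in for real connected data sources.
SAMPLE_SOURCES = {
    "SharePoint": ["HR remote work policy", "Travel expense policy"],
    "Outlook": ["Re: remote work schedule", "Lunch order"],
    "Teams": ["Team guidelines for remote days", "Release standup notes"],
}


async def search_source(source: str, query: str) -> list[Hit]:
    """Score each title by how many query words it contains (assumed scoring)."""
    await asyncio.sleep(0)  # Placeholder for a network call to the source.
    terms = set(query.lower().split())
    hits = []
    for title in SAMPLE_SOURCES[source]:
        score = len(terms & set(title.lower().split()))
        if score > 0:
            hits.append(Hit(source, title, score))
    return hits


async def search_all(query: str) -> list[Hit]:
    """Query every source concurrently, then merge and rank by score."""
    results = await asyncio.gather(
        *(search_source(source, query) for source in SAMPLE_SOURCES)
    )
    merged = [hit for hits in results for hit in hits]
    return sorted(merged, key=lambda hit: hit.score, reverse=True)


hits = asyncio.run(search_all("remote work policy"))
for hit in hits:
    print(f"{hit.score}  {hit.source}: {hit.title}")
```

Keeping the source on each hit lets a final report say where every piece of information came from. Plain keyword overlap is deliberately crude: it also matches the unrelated travel policy on the word "policy", so a real system would need better relevance ranking.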

Enterprise search is particularly valuable for onboarding new team members, answering strategic questions (such as which patterns recur in customer feedback), and quickly identifying the right internal experts to consult on a topic.

Getting started

The Microsoft 365 connector is available today for all Claude Team and Enterprise plan customers. Administrators must enable the connector for their organization before individual users can authenticate with their accounts.

Enterprise search is enabled for all Team and Enterprise organizations. Admins must customize the project and curate its data sources before teams can use it.
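
Both features follow an admin-first order, which can be sketched as a small model of the prerequisites. The `Organization` class, its fields and methods, and the sample user are hypothetical assumptions used only to show the sequence; they are not a Claude API.

```python
from dataclasses import dataclass, field

# Plans named in the announcement.
ELIGIBLE_PLANS = {"Team", "Enterprise"}


@dataclass
class Organization:
    """Hypothetical model of the setup order, not a real API."""
    plan: str
    connector_enabled: bool = False  # Admin step for the Microsoft 365 connector.
    search_configured: bool = False  # Admin step: customize project, curate sources.
    authenticated_users: set[str] = field(default_factory=set)

    def authenticate(self, user: str) -> None:
        """User step: allowed only on an eligible plan with the connector enabled."""
        if self.plan not in ELIGIBLE_PLANS or not self.connector_enabled:
            raise PermissionError("An admin must enable the connector first.")
        self.authenticated_users.add(user)

    def can_use_connector(self, user: str) -> bool:
        """Requires both the admin step and this user's own sign-in."""
        return self.connector_enabled and user in self.authenticated_users

    def can_use_enterprise_search(self) -> bool:
        """Requires an eligible plan and the admin's project setup."""
        return self.plan in ELIGIBLE_PLANS and self.search_configured


org = Organization(plan="Team")
org.connector_enabled = True  # Admin enables the connector.
org.authenticate("alice")     # A hypothetical user then signs in.
print(org.can_use_connector("alice"), org.can_use_enterprise_search())
```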
