Projects redesigned: from folder to conversation

A new experience for Claude projects, now available in beta in Claude Code

  • Product: Claude Code
  • Date: September 17, 2026
  • Reading time: 5 min

Managing multiple sessions across a build used to mean dividing the work, juggling handoffs, and stitching the results back together yourself. Now, in a Claude Code project, you describe what needs to get done and Claude manages the work.

Claude scopes the request, delegates the work, coordinates parallel threads, reviews the outputs, and assembles the finished result. You can steer progress throughout, even from your phone, and Claude keeps working after you step away from your computer.

For example, configure a project and set a goal to reduce your app's p75 (75th-percentile) checkout latency. Then ask Claude to profile each endpoint, test optimizations, and open PRs in parallel threads. Or connect your API, web, and mobile repos and set a goal to retire a deprecated v1 endpoint. Claude creates a thread per repo to migrate the callers, run the tests, and open PRs, then tells you which PRs need to merge first.
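
To see why merge order matters in the v1 case, here is a minimal sketch that treats it as a topological sort, assuming the API can only drop the endpoint once both callers have migrated. The PR names, the dependency map, and `merge_batches` are hypothetical, and this is one way to reason about ordering rather than a description of how Claude does it.

```python
from graphlib import TopologicalSorter  # Python 3.9+


def merge_batches(deps: dict[str, set[str]]) -> list[list[str]]:
    """Hypothetical helper: group PRs into batches that can merge in any order."""
    sorter = TopologicalSorter(deps)  # maps each PR to the PRs it waits on
    sorter.prepare()  # raises CycleError if PRs wait on each other
    batches = []
    while sorter.is_active():
        ready = sorted(sorter.get_ready())  # PRs with nothing left to wait on
        batches.append(ready)
        sorter.done(*ready)  # treat this batch as merged
    return batches


# Assumption: removing v1 is only safe after both callers stop using it.
deps = {"api: remove v1": {"web: migrate off v1", "mobile: migrate off v1"}}

batches = merge_batches(deps)
print(batches)
# [['mobile: migrate off v1', 'web: migrate off v1'], ['api: remove v1']]
```

Under that assumption, the two caller PRs can land in either order, while the API PR waits for both.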

Starting today, updated projects are available in beta to select Claude Pro and Max subscribers who use cloud sessions in Claude Code and don’t have any existing projects on the web or desktop.

Over the coming week, we'll expand access to more Claude Code users on those plans. After that, updated projects will roll out across all of Claude and to Team and Enterprise plans. If you're on Pro or Max and don't have access yet, you can join the waitlist.

Existing projects on Pro and Max plans keep working as they do today. We'll upgrade them as the rollout expands to chat and Cowork.

Threads do the work, Claude directs it

Projects have threads that do the work and a coordinator that directs them.

When you start a project, you choose a goal along with the repo or other context. Claude then suggests work it can pick up right away. You can configure the project’s cloud environment, connectors, plugins, instructions, and model.

You can monitor and guide progress in the main project chat, or dive into an individual thread to examine and steer the details. Brief Claude in the project the way you'd brief a chief of staff, and it routes the work to new or existing threads.
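
Here is a rough sketch of routing a request to a new or pre-existing thread, using word overlap as a deliberately crude rule of its own. `Thread`, `route`, the `min_overlap` threshold, and the sample requests are all hypothetical, not part of any Claude API.

```python
from dataclasses import dataclass, field


@dataclass
class Thread:
    """Hypothetical stand-in for a project thread."""
    goal: str
    requests: list[str] = field(default_factory=list)


def overlap(a: str, b: str) -> int:
    """Count the distinct words two strings share, ignoring case."""
    return len(set(a.lower().split()) & set(b.lower().split()))


def route(request: str, threads: list[Thread], min_overlap: int = 2) -> Thread:
    # This sketch's rule: reuse the thread whose goal shares enough words.
    best = max(threads, key=lambda t: overlap(t.goal, request), default=None)
    if best is None or overlap(best.goal, request) < min_overlap:
        best = Thread(goal=request)  # nothing close enough: open a new thread
        threads.append(best)
    best.requests.append(request)
    return best


threads: list[Thread] = []
route("profile checkout endpoint", threads)   # opens the first thread
route("optimize checkout endpoint", threads)  # shares two words, so reuses it
route("draft release notes", threads)         # unrelated, so opens a second
print(len(threads))  # 2
```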

Claude also checks in and follows through on work. With repositories connected, a thread opens pull requests and runs your tests; with documents, it reads them and drafts.

Under the hood, each thread is a Claude Code cloud session working on its own branch and its own copy of the repo. The coordinator keeps work organized, but if two or more threads change the same code, the overlap is resolved as a merge conflict, just as it would be for any other PR.
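
As an illustration of when two branches collide, here is a simplified line-by-line three-way merge. It assumes neither thread adds or removes lines, and the file contents, branch names, and `merge3` are hypothetical. Git itself compares hunks rather than single lines, so it may also flag edits to adjacent lines that this sketch merges cleanly.

```python
def merge3(base: list[str], a: list[str], b: list[str]) -> tuple[list[str], int]:
    """Hypothetical helper: return merged lines and the number of conflicts."""
    # Assumption: all three versions have the same number of lines.
    if not len(base) == len(a) == len(b):
        raise ValueError("this sketch only handles in-place edits")
    merged: list[str] = []
    conflicts = 0
    for original, left, right in zip(base, a, b):
        if left == right or right == original:
            merged.append(left)   # same edit, no edit, or only thread A edited
        elif left == original:
            merged.append(right)  # only thread B edited
        else:
            conflicts += 1        # both edited the line differently
            merged += ["<<<<<<< thread-a", left, "=======", right, ">>>>>>> thread-b"]
    return merged, conflicts


base = ["timeout = 30", "retries = 3", "cache = off"]
thread_a = ["timeout = 10", "retries = 3", "cache = on"]
thread_b = ["timeout = 30", "retries = 5", "cache = lru"]

merged, conflicts = merge3(base, thread_a, thread_b)
print(conflicts)  # 1
```

In this sketch the `timeout` and `retries` edits combine without trouble; only `cache`, which both threads changed, needs a decision.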

When needed, each thread can split its delegated work further using subagents, loops, and workflows, so large assignments finish faster.
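
Here is a minimal sketch of a familiar fan-out, fan-in pattern with `asyncio`, in which `subagent`, `run_assignment`, the `max_parallel` cap, and the piece names are hypothetical placeholders rather than Claude Code interfaces.

```python
import asyncio


async def subagent(piece: str) -> str:
    """Hypothetical worker: the sleep stands in for real work on one piece."""
    await asyncio.sleep(0.01)
    return f"{piece}: done"


async def run_assignment(pieces: list[str], max_parallel: int = 2) -> list[str]:
    # The sample pieces do not depend on each other, so they can overlap.
    limit = asyncio.Semaphore(max_parallel)  # caps how many run at once

    async def run(piece: str) -> str:
        async with limit:
            return await subagent(piece)

    # gather returns results in input order, whichever piece finishes first.
    return await asyncio.gather(*(run(piece) for piece in pieces))


results = asyncio.run(run_assignment(["cart", "payment", "receipt"]))
print(results)  # ['cart: done', 'payment: done', 'receipt: done']
```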

Context builds over time

Projects are designed for long-running or agentic workflows: work that takes longer than one reply and has more than one part.

Over time, Claude learns the details of the project and applies them to its work. Every thread now adds to and draws from a shared memory, reducing the need for complex prompt engineering.

For example, Claude can remember that the release moved to Friday, why the export was dropped, or who to check in with before touching the billing service.

[Figure: One project across a week. Each request opens a thread on the right; the memory, the decisions, and the results build underneath.]

Claude also remembers your working and communication style. You can ask it to adjust how often it checks in, how frequently it starts new threads, or how much detail it puts in each update.

Alongside memory, projects now include a library that collects the files you add and the artifacts Claude produces. The library makes it easier to find relevant materials and lets new work build on past efforts.

What's next

Projects can run several threads at once, and each one is a full Claude Code session, so projects can reach usage limits faster. You can check project-specific usage and select the model and effort level for both the coordinator chat and the worker threads.
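
A back-of-the-envelope model shows why parallel threads use up a limit sooner. It assumes usage simply adds up across sessions at a steady rate; `hours_to_limit` and every number here are made-up placeholders in arbitrary units, not actual plan limits or rates.

```python
def hours_to_limit(
    limit: float, coordinator_rate: float, thread_rate: float, threads: int
) -> float:
    """Hypothetical estimate of active hours before a usage limit is reached."""
    # Assumption: each thread consumes usage at the same constant rate.
    return limit / (coordinator_rate + threads * thread_rate)


# Placeholder numbers in arbitrary units, chosen only for easy arithmetic.
one = hours_to_limit(limit=100, coordinator_rate=2, thread_rate=8, threads=1)
six = hours_to_limit(limit=100, coordinator_rate=2, thread_rate=8, threads=6)
print(one, six)  # 10.0 2.0
```

In this model the per-thread rate is multiplied by the number of threads, so the worker threads' model and effort settings would matter more as a project runs more of them.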

Threads run in the cloud today. Support for running them on your own machine, behind your network and alongside your local tools and code, is coming very soon.

Start using projects.
