Prompt caching with Claude

Claude caches frequently used context between API calls, reducing costs and latency for long prompts.

  • Product: Claude Platform
  • Date: August 14, 2025
  • Reading time: 4 min

Update (December 17, 2024): Prompt caching is generally available on the Anthropic API. It is also available in preview on Amazon Bedrock and Google Cloud’s Vertex AI.


Prompt caching, which lets developers cache frequently used context between API calls, is now available on the Anthropic API. With prompt caching, customers can give Claude more background knowledge and example outputs while reducing costs by up to 90% and latency by up to 85% for long prompts. Prompt caching is available today in public beta for Claude 3.5 Sonnet, Claude 3 Opus, and Claude 3 Haiku.
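
To make the idea concrete, here is a minimal sketch of a request body that marks a long, stable document as cacheable and keeps the changing question outside it. The `cache_control` field and request shape are assumptions based on the Messages API rather than details from this post, so check them against the documentation. The helper `build_cached_request` and the model ID placeholder are hypothetical, and nothing is sent over the network.

```python
import json


def build_cached_request(model: str, document: str, question: str) -> dict:
    """Hypothetical helper: build a request body with a cacheable prefix."""
    return {
        "model": model,
        "max_tokens": 1024,  # Illustrative value.
        "system": [
            {"type": "text", "text": "Answer questions using the document below."},
            {
                "type": "text",
                "text": document,
                # Assumed field: marks the end of the prefix to cache.
                "cache_control": {"type": "ephemeral"},
            },
        ],
        # The question changes on every call, so it comes after the cached prefix.
        "messages": [{"role": "user", "content": question}],
    }


MODEL = "YOUR_MODEL_ID"  # Placeholder, not a real model ID.
book = "Chapter 1. A stand-in for a long document."

first = build_cached_request(MODEL, book, "Who is the narrator?")
second = build_cached_request(MODEL, book, "Summarize chapter 1.")
print(json.dumps(first, indent=2))
```

Both requests share an identical `system` prefix and differ only in the question, which is the property that lets later calls reuse the cached content.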

When to use prompt caching

Prompt caching can be effective in situations where you want to send a large amount of prompt context once and then refer to that information repeatedly in subsequent requests, including:

  • Conversational agents: Reduce cost and latency for extended conversations, especially those with long instructions or uploaded documents.
  • Coding assistants: Improve autocomplete and codebase Q&A by keeping a summarized version of the codebase in the prompt.
  • Large document processing: Incorporate complete long-form material, including images, in your prompt without increasing response latency.
  • Detailed instruction sets: Share extensive lists of instructions, procedures, and examples to steer Claude's responses. Developers often include only a few examples in their prompt, but with prompt caching you can get even better performance by including dozens of diverse examples of high-quality outputs.
  • Agentic search and tool use: Enhance performance for scenarios involving multiple rounds of tool calls and iterative changes, where each step typically requires a new API call.
  • Talk to books, papers, documentation, podcast transcripts, and other long-form content: Bring any knowledge base to life by embedding entire documents in the prompt and letting users ask questions about them.
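
For the conversational and agentic cases above, the reusable context grows with every turn. One possible approach, sketched here, marks both the long instructions and the newest message as cacheable so the next call can reuse the conversation so far. The `cache_control` field and message layout are assumptions based on the Messages API, not details from this post; `build_turn_request` and the model ID placeholder are hypothetical.

```python
CACHE = {"type": "ephemeral"}  # Assumed cache marker for a content block.


def build_turn_request(model, instructions, history, user_text):
    """Hypothetical helper: history is a list of (role, text) pairs."""
    # Earlier turns are replayed unchanged so the prefix stays identical.
    messages = [
        {"role": role, "content": [{"type": "text", "text": text}]}
        for role, text in history
    ]
    # Mark the newest turn so everything up to it can be reused next time.
    messages.append({
        "role": "user",
        "content": [{"type": "text", "text": user_text, "cache_control": CACHE}],
    })
    return {
        "model": model,
        "max_tokens": 1024,  # Illustrative value.
        "system": [{"type": "text", "text": instructions, "cache_control": CACHE}],
        "messages": messages,
    }


history = [("user", "What does this repo do?"), ("assistant", "It parses logs.")]
request = build_turn_request(
    "YOUR_MODEL_ID",  # Placeholder, not a real model ID.
    "A stand-in for long instructions.",
    history,
    "Which file is the entry point?",
)
```

Appending to the history, rather than editing earlier turns, keeps the start of each request identical to the previous one.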

Early customers have seen substantial speed and cost improvements with prompt caching across a variety of use cases, such as including a full knowledge base, 100-shot examples, or each turn of a conversation in their prompt.

Prompt caching
Use case                                                              | Latency w/o caching (time to first token) | Latency w/ caching (time to first token) | Cost reduction
Chat with a book (100,000 token cached prompt) [1]                    | 11.5s                                     | 2.4s (-79%)                              | -90%
Many-shot prompting (10,000 token prompt) [1]                         | 1.6s                                      | 1.1s (-31%)                              | -86%
Multi-turn conversation (10-turn convo with a long system prompt) [2] | ~10s                                      | ~2.5s (-75%)                             | -53%
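
The latency percentages in the table can be reproduced from the two time-to-first-token columns. This quick check assumes each percentage is the relative drop rounded to the nearest whole number and treats the approximate multi-turn timings as exact; the helper name `percent_drop` is hypothetical.

```python
def percent_drop(before_s: float, after_s: float) -> int:
    """Hypothetical helper: relative latency drop as a whole percentage."""
    return round(100 * (before_s - after_s) / before_s)


# (without caching, with caching) in seconds, taken from the table.
timings = {
    "Chat with a book": (11.5, 2.4),
    "Many-shot prompting": (1.6, 1.1),
    "Multi-turn conversation": (10.0, 2.5),  # Assumes ~10s and ~2.5s are exact.
}

drops = {name: percent_drop(*pair) for name, pair in timings.items()}
print(list(drops.values()))  # [79, 31, 75]
```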

How we price cached prompts

Cached prompts are priced based on the number of input tokens you cache and how frequently you use that content. Writing to the cache costs 25% more than our base input token price for any given model, while using cached content is significantly cheaper, costing only 10% of the base input token price.
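
A rough break-even sketch follows from those two rates. The symbols are introduced for illustration: p is the base input price per token, T is the number of cached tokens, and N is the number of requests that use them. It assumes the first request writes the cache, every later request reads it before it expires, and uncached input and output tokens are ignored.

```latex
% Assumption: one cache write followed by N - 1 cache reads.
\begin{aligned}
C_{\text{uncached}} &= N\,pT \\
C_{\text{cached}}   &= \bigl(1.25 + 0.10\,(N - 1)\bigr)\,pT \\
C_{\text{cached}} < C_{\text{uncached}}
  &\iff 1.15 < 0.90\,N
   \iff N \ge 2 \quad \text{(for integer } N\text{)}
\end{aligned}
```

Under these assumptions, caching pays for itself on the second request (1.35pT versus 2pT), and the savings on the cached tokens approach 90% as N grows.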

Pricing
Model             | Description                        | Context window | Input        | Cache write   | Cache read   | Output
Claude 3.5 Sonnet | Our most intelligent model to date | 200K           | $3 / MTok    | $3.75 / MTok  | $0.30 / MTok | $15 / MTok
Claude 3 Opus     | Powerful model for complex tasks   | 200K           | $15 / MTok   | $18.75 / MTok | $1.50 / MTok | $75 / MTok
Claude 3 Haiku    | Fastest, most cost-effective model | 200K           | $0.25 / MTok | $0.30 / MTok  | $0.03 / MTok | $1.25 / MTok
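
To see what these prices mean in dollars, here is a minimal estimator for the reused portion of a prompt, reading MTok as one million tokens. It assumes one cache write followed only by cache hits and leaves out output tokens and uncached input. The function `prefix_cost` and the 10-request workload are hypothetical.

```python
# USD per million tokens, from the price list: (input, cache write, cache read).
PRICES = {
    "Claude 3.5 Sonnet": (3.00, 3.75, 0.30),
    "Claude 3 Opus": (15.00, 18.75, 1.50),
    "Claude 3 Haiku": (0.25, 0.30, 0.03),
}


def prefix_cost(model: str, tokens: int, requests: int) -> tuple[float, float]:
    """Hypothetical helper: return (uncached, cached) cost in USD."""
    base, write, read = PRICES[model]
    mtok = tokens / 1_000_000
    uncached = requests * mtok * base
    # Assumption: the first request writes the cache, all later ones read it.
    cached = mtok * write + (requests - 1) * mtok * read
    return uncached, cached


# Hypothetical workload: 10 questions about a 100,000 token book.
uncached, cached = prefix_cost("Claude 3.5 Sonnet", 100_000, 10)
print(f"${uncached:.3f} vs ${cached:.3f}")  # $3.000 vs $0.645
```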

Customer spotlight: Notion

Notion is adding prompt caching to the Claude-powered features of its AI assistant, Notion AI. With lower costs and higher speed, Notion can optimize internal operations and create a better, more responsive experience for its customers.

“We're excited to use prompt caching to make Notion AI faster and cheaper, all while maintaining state-of-the-art quality.”

— Simon Last, Co-founder at Notion

Get started

To start using the prompt caching public beta on the Anthropic API, explore our documentation and pricing page.
