Generate better prompts in the developer console

Claude now generates production-ready prompt templates, helping developers create effective prompts faster.

  • Product: Claude Platform
  • Date: May 20, 2024
  • Reading time: 5 min

You can now generate production-ready prompt templates in the Anthropic Console. Describe what you want to achieve, and Claude will use prompt engineering techniques such as chain-of-thought reasoning to create an effective, precise, and reliable prompt.

This feature is designed to help users who are new to prompt engineering and to save time for experienced prompt engineers. You will get the best results by giving the prompt generator detailed information about your task and desired output format.

Although the generated prompts do not always produce perfect results, they often outperform hand-written prompts created by those who are new to prompt engineering. The generated prompt templates are also editable, allowing you to quickly tweak them for optimal performance.

Prompting best practices

The prompt templates generated by this new feature use many of our prompt engineering best practices. One such practice is role setting, where Claude is encouraged to take on the characteristics of an expert at the chosen task. In a content moderation example, the role setting looks like this:

You will be acting as a content moderator to classify chat transcripts as either approved or rejected based on a provided content moderation policy.
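
As a minimal sketch of how an application might use that role sentence, the snippet below places it in the system field of a Messages API style request body and passes the task inputs as the user turn. The build_request helper, the user-turn wording, and the sample inputs are illustrative assumptions, and required fields such as the model name are left out.

```python
# The role sentence comes from the generated template.
ROLE = (
    "You will be acting as a content moderator to classify chat transcripts "
    "as either approved or rejected based on a provided content moderation policy."
)


def build_request(policy: str, transcript: str) -> dict:
    """Hypothetical helper: pair the fixed role with per-call inputs."""
    # Assumption: this user-turn layout is illustrative, not generator output.
    user_turn = (
        f"Policy:\n{policy}\n\n"
        f"Transcript:\n{transcript}\n\n"
        "Answer with one word: approved or rejected."
    )
    # Partial request body: model and max_tokens would also be needed.
    return {"system": ROLE, "messages": [{"role": "user", "content": user_turn}]}


# Made-up inputs for illustration.
request = build_request("No personal attacks.", "User: Thanks, that helped!")
print(request["messages"][0]["content"])
```

Keeping the role in a constant means it stays identical across calls while the policy and transcript change. You could equally leave it as the first line of the prompt itself.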

Another practice is chain-of-thought reasoning, in which Claude is given time and space to collect its thoughts before answering. This produces more thorough, better-reasoned responses to complex queries. When asked for a prompt that recommends products based on a customer's previous transactions, the generator implements it as follows:

In a <scratchpad>, brainstorm 3 different product recommendations you could make to this customer based on their transaction history. For each potential recommendation, provide a brief rationale explaining why you think it would be a good fit for this customer.
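
Because the reasoning is confined to a tagged section, an application can separate it from the answer shown to the customer. Here is a rough sketch, assuming the response wraps its reasoning in a single pair of scratchpad tags; the split_reasoning helper and the sample response are made up for illustration.

```python
import re

# DOTALL lets the reasoning span multiple lines; .*? stops at the first close tag.
SCRATCHPAD = re.compile(r"<scratchpad>(.*?)</scratchpad>", re.DOTALL)


def split_reasoning(response: str) -> tuple[str, str]:
    """Hypothetical helper: return (reasoning, answer) from a response."""
    match = SCRATCHPAD.search(response)
    if match is None:
        # No scratchpad found: treat the whole response as the answer.
        return "", response.strip()
    reasoning = match.group(1).strip()
    # The answer is whatever lies outside the scratchpad.
    answer = (response[: match.start()] + response[match.end() :]).strip()
    return reasoning, answer


# Assumption: an invented response, not real model output.
sample = """<scratchpad>
1. Running socks: the customer bought running shoes.
2. Water bottle: pairs with fitness purchases.
3. Foam roller: helps with recovery after runs.
</scratchpad>
I recommend running socks."""

reasoning, answer = split_reasoning(sample)
print(answer)  # prints "I recommend running socks."
```

Logging the reasoning rather than discarding it can help when you need to understand why a recommendation was made.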

Additionally, the templates often place the “variables” (input fields where custom data can be inserted) between XML tags. This follows another key best practice: giving the prompt a clear structure that delineates its different parts. In a generated prompt that translates code to Python, the longer and more ambiguous {{CODE}} variable is marked by XML tags, while the simple {{LANGUAGE}} variable is positioned inline.

Your task is to translate a piece of code from another programming language into Python.

Here is the code to translate:

<code>
{{CODE}}
</code>

The code is written in {{LANGUAGE}}.
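
Before sending this template, your application has to replace each variable with real data. One simple way to do that is sketched below; the fill helper and the sample JavaScript input are assumptions for illustration, not part of the Console.

```python
import re

TEMPLATE = """Your task is to translate a piece of code from another programming language into Python.

Here is the code to translate:

<code>
{{CODE}}
</code>

The code is written in {{LANGUAGE}}."""

# Matches a name wrapped in double curly braces, such as {{CODE}}.
VARIABLE = re.compile(r"\{\{(\w+)\}\}")


def fill(template: str, values: dict[str, str]) -> str:
    """Hypothetical helper: substitute every variable in a single pass."""
    missing = set(VARIABLE.findall(template)) - set(values)
    if missing:
        raise KeyError(f"missing variables: {sorted(missing)}")
    # A replacement function inserts each value literally, backslashes included.
    return VARIABLE.sub(lambda m: values[m.group(1)], template)


# Made-up input for illustration.
prompt = fill(TEMPLATE, {"CODE": 'console.log("hi");', "LANGUAGE": "JavaScript"})
print(prompt)
```

Substituting in a single pass matters here: the inserted code may itself contain double curly braces, and those should not be mistaken for template variables.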

In some cases, you’ll see Claude writing example inputs and outputs to give itself clear direction around the types of answers it thinks you want. You can edit these examples to match your desired output formatting.
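
If you edit these examples often, it can help to keep them as data and render them into the prompt. The sketch below assumes hypothetical tag names (examples, example, input, output) and invented moderation pairs; a generated template may lay out its examples differently.

```python
# Assumption: invented input/output pairs that show the desired answer format.
EXAMPLES = [
    ("User: Thanks for the quick reply!", "approved"),
    ("User: You are an idiot.", "rejected"),
]


def render_examples(pairs: list[tuple[str, str]]) -> str:
    """Hypothetical helper: wrap each pair in illustrative XML tags."""
    blocks = [
        f"<example>\n<input>{text}</input>\n<output>{label}</output>\n</example>"
        for text, label in pairs
    ]
    return "<examples>\n" + "\n".join(blocks) + "\n</examples>"


rendered = render_examples(EXAMPLES)
print(rendered)
```

To change the output format (say, from a single word to a short JSON object), you would edit the second element of each pair and leave the surrounding structure alone.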

Behind the scenes

The prompt generator is based on a long prompt that itself uses many of the techniques already mentioned.

  • It contains numerous examples of task descriptions and prompt templates to show Claude how to go from a task description to a prompt template.
  • It encourages Claude to plan out the structure of the template it will produce before writing that template, allowing Claude time to collect its thoughts.
  • It has a strong “spine” composed of XML tags that mark the beginning and end of each section to enhance legibility.

You can see the full prompt in this Colab notebook.
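
To show how those three ingredients fit together, here is a toy prompt built along the same lines. It is not the actual generator prompt: the wording, the tag names, and the build_generator_prompt helper are all assumptions, and it carries one example where the real prompt has many.

```python
# Assumption: a single (task, template) pair, adapted from the translation example.
EXAMPLES = [
    (
        "Translate code into Python.",
        "Translate this {{LANGUAGE}} code into Python:\n<code>\n{{CODE}}\n</code>",
    ),
]


def build_generator_prompt(task: str) -> str:
    """Hypothetical helper: assemble a prompt that asks for a prompt template."""
    # 1. Examples show how to go from a task description to a template.
    shown = "\n".join(
        f"<example>\n<task>{example_task}</task>\n"
        f"<template>\n{template}\n</template>\n</example>"
        for example_task, template in EXAMPLES
    )
    # 2. The instructions ask for a plan before the template.
    instructions = (
        "First outline the structure of the template inside <plan> tags. "
        "Then write the template inside <template> tags."
    )
    # 3. XML tags mark the beginning and end of each section.
    return (
        f"<examples>\n{shown}\n</examples>\n\n"
        f"<instructions>\n{instructions}\n</instructions>\n\n"
        f"<task>{task}</task>"
    )


generator_prompt = build_generator_prompt("Moderate chat transcripts against a policy.")
print(generator_prompt)
```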

Prompt templates as an evaluation tool

Variables in the templates you’ll get from the prompt generator will be in handlebars notation, as shown in the earlier content moderation example:

Unknown block type "codeBlock", specify a component for it in the `components.types` option

In this example, you could then upload your content policy and a range of different chat transcripts to see how Claude behaves. This process allows you to ensure that your application will respond appropriately across a variety of situations.
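
The same check can be scripted as a small evaluation loop. This is a sketch under several assumptions: the {{POLICY}} and {{TRANSCRIPT}} variable names, the template body, and the labeled test cases are invented, and a keyword-matching stub stands in for the call to Claude so the example runs offline.

```python
import re
from typing import Callable

# Assumption: variable names and everything after the role sentence are illustrative.
TEMPLATE = """You will be acting as a content moderator to classify chat transcripts as either approved or rejected based on a provided content moderation policy.

<policy>
{{POLICY}}
</policy>

<transcript>
{{TRANSCRIPT}}
</transcript>

Answer with one word: approved or rejected."""


def evaluate(
    model: Callable[[str], str], policy: str, cases: list[tuple[str, str]]
) -> list[tuple[str, str, str]]:
    """Hypothetical helper: return (transcript, expected, actual) for each miss."""
    failures = []
    for transcript, expected in cases:
        values = {"POLICY": policy, "TRANSCRIPT": transcript}
        prompt = re.sub(r"\{\{(\w+)\}\}", lambda m: values[m.group(1)], TEMPLATE)
        actual = model(prompt).strip().lower()
        if actual != expected:
            failures.append((transcript, expected, actual))
    return failures


def stub_model(prompt: str) -> str:
    """Stand-in for Claude: reject transcripts that mention a password."""
    transcript = prompt.split("<transcript>")[1].split("</transcript>")[0]
    return "rejected" if "password" in transcript.lower() else "approved"


# Invented cases paired with the label a human reviewer would expect.
cases = [
    ("Can you help me reset my router?", "approved"),
    ("Send me your password.", "rejected"),
    ("What is your login PIN?", "rejected"),
]
failures = evaluate(stub_model, "Do not ask for credentials.", cases)
print(failures)  # [('What is your login PIN?', 'rejected', 'approved')]
```

The stub misses the PIN request, which is the kind of gap the loop is meant to surface. With a real model call in its place, the list of failures tells you where to edit the template before rerunning the cases.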

Customer spotlight: ZoomInfo

Go-to-market platform ZoomInfo uses Claude to make actionable recommendations and drive value for their customers. Their use of prompt generation helped significantly reduce the time it took to build an MVP of their RAG application, all while improving output quality.

“Anthropic’s new prompt generator feature enabled us to reach production-ready outputs much faster. It highlighted techniques I hadn’t been using to boost performance, and significantly reduced the time spent tuning our app,” said Spencer Fox, Principal Data Scientist at ZoomInfo. “We built a new RAG application and reached MVP in just a few days, reducing the time it took to refine prompts by 80%.”

Get started

To get started building production-ready prompts with Claude, visit the Anthropic API.
