Reducing cost and improving performance with Claude Platform

Tuning prompt caching, instructions, and effort can reduce Claude's cost without sacrificing application performance.

  • Product: Claude Platform
  • Author: Lance Martin
  • Date: September 8, 2026
  • Reading time: 16 min

Update: This article was originally published on September 8, 2026, with benchmarks reflecting the cost and performance of Opus 5 and Sonnet 5. We’ve since re-run several of these benchmarks to incorporate or highlight Opus 5.5, which launched on September 22, 2026.

Performance and cost are often viewed as a trade-off: to spend less, you accept worse results. In practice, we've found that many applications using Claude Platform can cut costs without giving up performance with three fixes: maximize the prompt cache hit rate, remove anti-patterns from your prompts when upgrading to frontier Claude models, and calibrate effort to the task. We've put this guidance into the claude-api skill. In this article, we show how Claude Code with the claude-api skill can often find ways to reduce cost while maintaining or improving performance.

Prompt cache

Before Claude generates a response, it first processes your prompt into an internal working state. This step, called prefill, is the expensive part of handling input. Prompt caching saves that state (the key–value, or KV, cache): when a request starts with the same prefix, Claude reads it back instead of recomputing it. Cache reads are billed at a fraction of the full input price.
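
A rough way to see the payoff: suppose n requests share one prefix, the first writes it to the cache at w times the input price, and the rest read it at r times the input price. Here w = 1.25 is the 5-minute write price, while r = 0.1 and n = 10 are assumptions for illustration (the read price varies by model).

$$
\frac{C_{\text{cached}}}{C_{\text{uncached}}} = \frac{w + (n-1)\,r}{n} = \frac{1.25 + 9 \times 0.1}{10} = 0.215
$$

Under these assumptions the prefix costs about a fifth of the uncached price, and caching already pays off on the second request, since (1.25 + 0.1) / 2 is below 1.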

There are a few practical considerations to ensure effective use of the prompt cache. First, the prompt cache is pinned to a specific model. Second, prompt cache reads must be byte-exact across the full span of the prompt. Finally, the prompt cache has a limited time-to-live (TTL).
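
A toy model can make these three rules concrete. This is a minimal sketch, not how the service is built: the class, the model names, the hash-based key, and the rule that a read refreshes the TTL are all assumptions for illustration.

```python
import hashlib


class ToyPromptCache:
    """Hypothetical toy cache: model-pinned, byte-exact, and TTL-limited."""

    def __init__(self, ttl_seconds: float = 300.0) -> None:
        self.ttl_seconds = ttl_seconds
        self._last_used: dict[str, float] = {}

    @staticmethod
    def _key(model: str, prefix: str) -> str:
        # The key covers the model and every byte of the prefix.
        return hashlib.sha256(f"{model}\0{prefix}".encode("utf-8")).hexdigest()

    def request(self, model: str, prefix: str, now: float) -> str:
        """Return "read" on a cache hit and "write" on a miss."""
        key = self._key(model, prefix)
        last = self._last_used.get(key)
        hit = last is not None and now - last <= self.ttl_seconds
        # Assumption: both reads and writes restart the TTL clock.
        self._last_used[key] = now
        return "read" if hit else "write"


cache = ToyPromptCache()
print(cache.request("model-a", "system prompt", now=0))    # write: first use
print(cache.request("model-a", "system prompt", now=60))   # read: same model and bytes
print(cache.request("model-b", "system prompt", now=61))   # write: different model
print(cache.request("model-a", "system prompt ", now=62))  # write: one extra space
print(cache.request("model-a", "system prompt", now=400))  # write: TTL expired
```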

With these points in mind, here are the common pitfalls to avoid:

  • Avoid changing effort or thinking settings mid-conversation. These settings render into the prompt ahead of your content, so they are part of the cached prefix. With Claude Opus 5 and Fable 5.1 specifically, you can update effort mid-conversation without breaking the cache.
  • Keep volatile values out of the prefix. A dynamic timestamp or ID in the system prompt can change across model calls and break the cache.
  • Avoid tool definitions that reorder themselves. When using the Claude Messages API, the prompt is assembled in a fixed order with tool definitions rendered at the top. Any change to the tool definitions, including their order, will break the cache.
  • Be careful when forking conversations. Subagents and branches only share the parent’s cache when the fork’s prefix is byte-identical, on the same model, and using the same effort.
  • Avoid synchronous tool calls and subagents that outlive the cache TTL. If an agent blocks on a long-running tool call or subagent, the cache can expire before the results come back. The next turn then has to rewrite the cache at 1.25× the normal input price (2× for a 1-hour cache) instead of paying the cheap read price.
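
The cost of that last pitfall can be estimated directly. This sketch prices a fixed-size prefix in multiples of the normal input price, using the 1.25× and 2× write prices. The 0.1× read price, the function name, and the gaps between requests are assumptions.

```python
# Write multipliers for the two TTL options.
WRITE_MULTIPLIER = {"5m": 1.25, "1h": 2.0}
TTL_SECONDS = {"5m": 300, "1h": 3600}
READ_MULTIPLIER = 0.1  # assumption: check the read price for your model


def prefix_cost(gaps_seconds: list[float], ttl: str) -> float:
    """Hypothetical helper: total prefix cost over a run of requests."""
    cost = WRITE_MULTIPLIER[ttl]  # the first request always writes
    for gap in gaps_seconds:
        # A gap longer than the TTL forces a rewrite; otherwise it is a read.
        expired = gap > TTL_SECONDS[ttl]
        cost += WRITE_MULTIPLIER[ttl] if expired else READ_MULTIPLIER
    return cost


fast_tools = [30] * 4   # illustrative: 30 seconds between requests
slow_tools = [600] * 4  # illustrative: 10 minutes between requests
print(f"{prefix_cost(fast_tools, '5m'):.2f} vs {prefix_cost(fast_tools, '1h'):.2f}")  # 1.65 vs 2.40
print(f"{prefix_cost(slow_tools, '5m'):.2f} vs {prefix_cost(slow_tools, '1h'):.2f}")  # 6.25 vs 2.40
```

Under these assumptions, the 5-minute cache is cheaper when turns are quick, but a single avoided rewrite is enough to cover the higher 1-hour write price.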

How to fix it

We’ve accumulated a few lessons for prompt cache management:

  • Monitor your prompt cache hit rate carefully. Claude Console provides prompt cache diagnostics, including the reasons for cache misses (Figure 1). If hits drop unexpectedly, the cache diagnostics API tells you exactly where two requests diverged.
Figure 1. Claude Console can diagnose unexpected prompt cache misses by comparing consecutive requests and identifying exactly where the prompt prefix diverged.
  • Defer rarely used tools. Declare all your tools up front, but mark the rarely used ones with defer_loading. They stay out of the cached prefix and are appended to the conversation only when Claude looks them up with tool search, so the cache is preserved.
  • Apply system prompt updates as messages. Claude Platform lets you add a system instruction as a message mid-conversation instead of editing the system prompt, which preserves the cache.
  • Lay out the request so the stable part stays stable. Put static context (tool definitions and the system prompt) first and the growing conversation after it (Figure 2).
Figure 2. Organize prompts to ensure dynamic content is appended to the end of a stable prefix.
  • Change model or effort when the prompt cache is already going to break. Certain operations, like compaction, already rewrite much of the cache (the conversation). That is a good moment to switch model or effort, since you are paying for a miss anyway.
  • Move the cache breakpoint as the conversation grows. With Claude Platform, you can enable automatic caching, which applies the cache breakpoint to the last cacheable block.
  • Pre-warm the cache. To reduce latency, send a request with max_tokens: 0 and an explicit cache breakpoint. This processes the prompt and writes it to the cache without generating anything. If you run it at session start (for example, while a user is typing), the first real request hits a warm cache.
  • Don’t exceed the prompt cache TTL. The 5-minute cache TTL counts from the start of the request. If an agent blocks on tool calls or subagent requests that run longer than 5 minutes, its cache expires before the result comes back. In cases like this, consider setting a 1-hour TTL on the prefix instead.
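
Several of these lessons come down to how the request body is built. The sketch below assembles Messages API payloads as plain dictionaries without sending them. The model ID, system prompt, tool names, and helper functions are hypothetical, and the exact shapes of cache_control and the tool search entry are assumptions to check against the current API reference.

```python
import json

MODEL_ID = "your-model-id"  # placeholder
SYSTEM_PROMPT = "You are a support agent."  # placeholder; no timestamps or IDs here

ORDER_SCHEMA = {
    "type": "object",
    "properties": {"order_id": {"type": "string"}},
    "required": ["order_id"],
}
TOOLS = [
    # Assumption: tool search entry, needed so deferred tools can be found.
    {"type": "tool_search_tool_regex_20251119", "name": "tool_search_tool_regex"},
    # Hypothetical tools: one always loaded, one rarely used and deferred.
    {"name": "lookup_order", "description": "Fetch an order.",
     "input_schema": ORDER_SCHEMA},
    {"name": "export_invoice", "description": "Export an invoice.",
     "input_schema": ORDER_SCHEMA, "defer_loading": True},
]


def stable_prefix() -> dict:
    """The part of every request that should stay byte-identical."""
    return {
        "model": MODEL_ID,
        # Sorting by name keeps the tool order deterministic.
        "tools": sorted(TOOLS, key=lambda tool: tool["name"]),
        "system": [{
            "type": "text",
            "text": SYSTEM_PROMPT,
            # Assumption: explicit breakpoint with a 1-hour TTL.
            "cache_control": {"type": "ephemeral", "ttl": "1h"},
        }],
    }


def prewarm_request() -> dict:
    """Write the prefix to the cache without generating output."""
    return {**stable_prefix(), "max_tokens": 0,
            "messages": [{"role": "user", "content": "warmup"}]}


def turn_request(history: list[dict], text: str, timestamp: str) -> dict:
    """Append the new turn; the volatile timestamp goes after the prefix."""
    message = {"role": "user", "content": f"[{timestamp}] {text}"}
    return {**stable_prefix(), "max_tokens": 1024,
            # Assumption: top-level cache_control turns on automatic caching.
            "cache_control": {"type": "ephemeral"},
            "messages": [*history, message]}


print(json.dumps(turn_request([], "Where is my order?", "09:00"), indent=2))
```

Earlier messages should be resent exactly as they were first sent, old timestamps included, so the conversation extends the cached prefix rather than changing it. A real system prompt also has to meet the model's minimum cacheable length.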

Instructions

Prompts can accumulate instructions that patch model weaknesses, and those instructions can fall out of step with the capabilities of the latest Claude models. Here are common prompting “anti-patterns” that hobble frontier Claude models and can inadvertently increase costs:

  • Verification rituals. Instructions like "double-check your work" or "verify twice before responding" are often taken literally by frontier models and can waste tokens.
  • Thoroughness and emphasis boosters. Phrases like "Be maximally thorough" or "CRITICAL: YOU MUST ALWAYS…" can lead to verbosity and extra tool calls when working with frontier models.
  • Mandatory procedures and scratchpad scaffolds. Fixed-step processes (e.g., "think step by step in a scratchpad") or reasoning templates are rituals that frontier models don't need. This scaffolding can stack on top of native reasoning and use unnecessary tokens.
  • Stale examples. Few-shot examples tuned to an older model's failure modes can teach a frontier model to imitate long reasoning chains on requests that don't need them.
  • Contradictory rules. Frontier models are better at instruction following, so they can apply contradictory instructions ("always refund within policy" vs. "never issue refunds without escalation") more literally, which degrades performance.
  • Dated configuration. Settings written for an older Claude generation (e.g., manual thinking budgets) can be rejected by Claude Platform when you upgrade to frontier models.
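
Some of these anti-patterns have a recognizable surface form, so a crude first pass can be a keyword scan. This is a minimal regex sketch: the patterns, the function name, and the sample prompt are assumptions, and budget_tokens is assumed to be the field that sets a manual thinking budget.

```python
import re

# Hypothetical, incomplete patterns based on the examples in the list.
PATTERNS = {
    "verification ritual": r"double[- ]check|verify twice",
    "emphasis booster": r"maximally thorough|critical:|you must always",
    "scratchpad scaffold": r"scratchpad|think step by step",
    "dated configuration": r"budget_tokens",  # assumption: manual thinking budget
}


def flag_anti_patterns(prompt: str) -> list[tuple[int, str]]:
    """Return (line number, label) for each line that matches a pattern."""
    return [
        (number, label)
        for number, line in enumerate(prompt.splitlines(), start=1)
        for label, pattern in PATTERNS.items()
        if re.search(pattern, line, flags=re.IGNORECASE)
    ]


sample = "Help customers with refunds.\nVerify twice before responding.\nBe maximally thorough."
print(flag_anti_patterns(sample))
# [(2, 'verification ritual'), (3, 'emphasis booster')]
```

A scan like this cannot catch stale examples or contradictory rules, because those depend on meaning rather than wording.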

How to fix it

We've updated the claude-api skill with a new command that checks for these anti-patterns. In Claude Code, run /claude-api prompt-audit against your prompts, skills, or tool descriptions. The audit covers anything in your working directory, including application code that calls the Claude API and Claude Code's own configuration (e.g., CLAUDE.md or skills).

For example, we tested a model migration from Opus 4.8 to Opus 5.5 on a customer support benchmark. We started from a clean prompt and planted one anti-pattern at a time (a retired thinking setting, a pair of contradictory refund rules, a manual scratchpad, "verify twice", "be maximally thorough", and a mandatory six-step procedure), giving six legacy prompts.

We ran each on Opus 4.8, on Opus 5.5 with only the model ID changed, and on Opus 5.5 after running /claude-api prompt-audit once per prompt (Figure 3 shows the average across the six).

Figure 3. The effect of prompting anti-patterns during model migration from Opus 4.8 to Opus 5.5.

The migration from Opus 4.8 to Opus 5.5 alone reduced cost by around 18%, because input tokens and prompt cache reads are cheaper on Opus 5.5 than on Opus 4.8.

With Opus 5, verification rituals ("verify twice") use unnecessary tokens by duplicating order lookup on every refund. Emphasis boosters ("be maximally thorough") became dozens of unneeded knowledge-base searches.

Running /claude-api prompt-audit removed the anti-patterns and decreased cost by an additional 9%, because it eliminated the extra tool calls and duplicated reasoning. Accuracy rose by around 2 percentage points because the audit removed three sources of failure. The retired thinking setting had made the API reject every routing request outright. The contradictory refund rules had led Opus 5.5 to withhold four refunds it owed while it asked the customer to confirm. And the manual scratchpad had collided with Opus 5.5's built-in thinking: on three tickets it wrote the tool call inside its reasoning and never executed it.
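
As a rough check on the combined effect, the total saving against Opus 4.8 depends on which baseline the 9% is measured from. Both readings are assumptions worked from the rounded figures: the first treats it as relative to the migrated Opus 5.5 cost, the second as relative to the original Opus 4.8 cost.

$$
1 - (1 - 0.18)(1 - 0.09) \approx 0.25 \qquad \text{or} \qquad 0.18 + 0.09 = 0.27
$$

Either way, migration plus the audit cuts roughly a quarter of the original cost.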

Effort

Effort tells Claude “how hard to work.” At low effort, Claude generally reaches conclusions faster. At high effort, Claude deliberates, verifies, and explores alternatives before answering.
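
Effort is set per request. A minimal sketch, with the setting under output_config in the Messages API body; the model ID and helper function are hypothetical, and the levels a given model accepts may differ from the five listed here.

```python
# The five effort levels; support for xhigh and max varies by model.
EFFORT_LEVELS = ("low", "medium", "high", "xhigh", "max")


def request_at_effort(prompt: str, effort: str) -> dict:
    """Hypothetical helper: build a request body at a given effort level."""
    if effort not in EFFORT_LEVELS:
        raise ValueError(f"unknown effort level: {effort}")
    return {
        "model": "your-model-id",  # placeholder
        "max_tokens": 4096,
        "output_config": {"effort": effort},
        "messages": [{"role": "user", "content": prompt}],
    }


# The same prompt at every level, differing only in the effort field.
requests = [request_at_effort("Classify this ticket.", e) for e in EFFORT_LEVELS]
print([r["output_config"]["effort"] for r in requests])
# ['low', 'medium', 'high', 'xhigh', 'max']
```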

On a single model, both cost and performance can change substantially across effort levels. For example, Claude Fable 5 scores 11.5% at low effort for $5.35 per task on FrontierCode Diamond (the hardest 50 tasks). At max effort, Fable 5 gets 30.9% for $19.00 per task; changing effort raises the score about 2.7x (+19 points) for about 3.5x the cost (Figure 4).

On Claude Fable 5.1, Humanity's Last Exam (without tools) shows a steep curve with a diminishing last step. It scores about 53% at low effort for about $0.30 per question and about 61% at max effort for about $2.23; the last step up to max adds about half a point for 46% more cost. That gain falls inside the benchmark's run-to-run noise, so you pay more for no measurable improvement.
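
The diminishing return shows up in the marginal cost per point. Working backward from the rounded figures (so these values are approximations, not reported results), the step below max costs about $2.23 / 1.46 ≈ $1.53 per question and scores about 60.5%.

$$
\text{low to the step below max: } \frac{1.53 - 0.30}{60.5 - 53} \approx 0.16 \qquad \text{last step: } \frac{2.23 - 1.53}{61 - 60.5} \approx 1.40
$$

In dollars per question per point, the last step is roughly nine times as expensive as the climb before it.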

Figure 4. Fable 5 performance vs cost across effort levels on FrontierCode Diamond.

Effort can be miscalibrated in either direction:

  • Assuming higher is always better. High effort can cause over-thinking. Claude spends more time deliberating than the task warrants, which adds cost and latency and can degrade answer quality. Deliberation only helps while there's still evidence to find.
  • Biasing to low effort. Set too low, Claude stops before it has enough evidence. It makes fewer tool calls, so it may answer from the first search result instead of the third. It thinks less on hard steps and skips the check it would normally run on its own. The answer looks finished, but it's built on partial information.

How to fix it

There are some useful ways to calibrate effort:

  • Test stronger models at lower effort. A stronger model at low effort can be cheaper than a weaker model working hard (high effort). For example, on CursorBench 3.2, Claude Fable 5.1 at low effort matches the performance of Fable 5 at high effort at a third of the cost (Figure 5). Two things make the newer model cheaper: at low effort it does less work per task, and Fable 5.1's prompt-cache reads are priced at $0.25 per million tokens versus $1.00 for Fable 5. Even at Fable 5's prices, Fable 5.1 at low effort would cost about 40% less.
Figure 5. Fable 5 vs. Fable 5.1 across effort levels on CursorBench 3.2.
  • Understand your task shape. Measure application performance across a sweep of effort levels to see the cost-performance trade-off for your particular task. On a non-saturated evaluation, a flat curve across effort levels suggests that the task is not bound by thinking compute, so increasing effort will not help.
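
Once a sweep exists, one simple selection rule is to take the cheapest setting whose score is within noise of the best. This is a sketch of that rule; the names are hypothetical, the one-point noise band is an assumption, and the middle row is approximated from the rounded Humanity's Last Exam figures for Fable 5.1.

```python
from typing import NamedTuple


class SweepResult(NamedTuple):
    """Hypothetical record for one point in an effort sweep."""
    label: str
    score: float  # percentage points
    cost: float   # dollars per task


def cheapest_within_noise(sweep: list[SweepResult], noise: float) -> SweepResult:
    """Pick the lowest-cost setting that is within `noise` of the best score."""
    best_score = max(result.score for result in sweep)
    close_enough = [r for r in sweep if r.score >= best_score - noise]
    return min(close_enough, key=lambda r: r.cost)


sweep = [
    SweepResult("low", 53.0, 0.30),
    SweepResult("step below max", 60.5, 1.53),  # approximated, not reported
    SweepResult("max", 61.0, 2.23),
]
# Assumption: run-to-run noise of one point.
print(cheapest_within_noise(sweep, noise=1.0).label)  # step below max
```

On a flat curve every setting falls inside the noise band, so the rule returns the cheapest one.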

This calibration often involves running an evaluation across models and effort levels. In Claude Code, /claude-api hillclimb performs this search for you: it splits your evaluation into train and test sets, proposes configuration changes, and reads failing train examples to fix what it finds.
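
The shape of such a search can be sketched as a greedy loop. This is an illustration under assumptions, not the skill's implementation: the acceptance rule, every function name, and the toy evaluator and proposer are hypothetical stand-ins for a real evaluation and for Claude's proposed changes.

```python
import random


def hillclimb(baseline, cases, evaluate, propose, rounds=5, seed=0):
    """Keep the cheapest config that matches baseline accuracy on train."""
    shuffled = list(cases)
    random.Random(seed).shuffle(shuffled)
    cut = len(shuffled) // 5  # assumption: hold out 20% for the final score
    test, train = shuffled[:cut], shuffled[cut:]

    floor, best_cost, failures = evaluate(baseline, train)
    best = current = baseline
    for _ in range(rounds):
        # The proposer sees only the latest config and its train failures.
        current = propose(current, failures)
        if current is None:
            break
        accuracy, cost, failures = evaluate(current, train)
        if accuracy >= floor and cost < best_cost:
            best, best_cost = current, cost
    # The held-out cases are used once, after the search ends.
    return best, evaluate(best, test)


def toy_evaluate(config, cases):
    """Toy rule: the small model fails multiples of 4 without a routing rule."""
    weak = config["tier"] == "small" and not config["routing_rule"]
    failures = [case for case in cases if weak and case % 4 == 0]
    cost = {"large": 5.0, "small": 1.0}[config["tier"]]
    return 1 - len(failures) / len(cases), cost, failures


def toy_propose(config, failures):
    """Step down a tier first, then repair failures, then stop."""
    if config["tier"] == "large":
        return {**config, "tier": "small"}
    if failures and not config["routing_rule"]:
        return {**config, "routing_rule": True}
    return None


start = {"tier": "large", "routing_rule": False}
best, (accuracy, cost, _) = hillclimb(start, range(20), toy_evaluate, toy_propose)
print(best, accuracy, cost)  # {'tier': 'small', 'routing_rule': True} 1.0 1.0
```

Proposing from the latest candidate rather than the best one lets the loop try a cheaper setup that initially scores worse and then repair it.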

We ran it on a customer support benchmark, starting from Opus 4.8 at its default (high) effort (Figure 6). The hillclimber first tried Opus 5 at low effort, applying prompt-audit to remove mandatory tool-call rituals, scratchpad steps, and contradictory rules. That configuration reached 98.9% train accuracy, clearing the Opus 4.8 baseline, and cut cost to 2.6 cents per ticket.

Figure 6. Hillclimbing improves cost and performance by updating model choice, effort, and prompt.

It then stepped down to Sonnet 5 at low effort, which was cheaper still at 1 cent per ticket, but accuracy fell to 88.9%. Reading the failing train tickets, Claude added routing rules and a refund-cap cross-reference to the prompt, bringing Sonnet 5 up to 98.9% at the same cost.

On the 14 held-out tickets the search never saw, the final configuration scored 90.5% against the original setup's 78.6%, at about one fifth the cost.

Automating cost reduction

Prompt caching, instructions, and effort are common levers for reducing cost. Our documentation covers even more. To run a holistic cost audit of application code that uses the Claude API, we've added /claude-api cost-optimize: it profiles where your spend goes, applies cost reductions, and, if you provide an evaluation, shows how savings trade off with performance.

cost-optimize starts by finding where your tokens go: from your organization's usage and cost reports if you have a Claude Admin API key, from the usage object on each API response if your application logs it, or, failing both, by reading your request-building code and estimating.
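
If you log the usage object, a similar breakdown can be approximated by hand. A minimal sketch, using the Messages API usage fields, where input_tokens counts only uncached input. The function and sample records are hypothetical placeholders; the prices and multipliers are Claude Opus 5.5's.

```python
def profile_spend(usages, input_price, output_price, write_mult=1.25, read_mult=0.05):
    """Hypothetical helper. Prices are dollars per million tokens.

    Defaults: 5-minute cache writes (1.25x) and Claude Opus 5.5's 0.05x read
    price. The read multiplier differs by model.
    """
    def total(field):
        return sum(usage.get(field, 0) for usage in usages)

    uncached = total("input_tokens")
    written = total("cache_creation_input_tokens")
    read = total("cache_read_input_tokens")
    return {
        "uncached_input": uncached * input_price / 1e6,
        "cache_writes": written * input_price * write_mult / 1e6,
        "cache_reads": read * input_price * read_mult / 1e6,
        "output": total("output_tokens") * output_price / 1e6,
        # Share of all input tokens that were served from the cache.
        "hit_rate": read / max(uncached + written + read, 1),
    }


# Placeholder log: one request that writes the cache and one that reads it.
log = [
    {"input_tokens": 200, "cache_creation_input_tokens": 10_000,
     "cache_read_input_tokens": 0, "output_tokens": 500},
    {"input_tokens": 300, "cache_creation_input_tokens": 0,
     "cache_read_input_tokens": 10_000, "output_tokens": 500},
]
report = profile_spend(log, input_price=4.0, output_price=20.0)  # Claude Opus 5.5 prices
for name, value in report.items():
    print(f"{name}: {value:.4f}")
```

A large uncached_input or cache_writes share relative to cache_reads suggests that caching is the first lever to look at.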

It then ranks the available savings, starting with prompt caching, trimming what each request carries (including a prompt-audit), bounding output, and batching unattended work. If you supply an evaluation, it goes further and computes cost and performance across effort levels and model choices.
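
A back-of-the-envelope version of that ranking estimates each lever on its own and sorts by savings. This is a sketch rather than the command's method: the formulas and all of the input figures are placeholders. It uses Claude Opus 5.5's 0.05× read price and the 50% batch discount.

```python
def rank_levers(input_spend, output_spend, cacheable, trimmable, output_cut, batchable):
    """Hypothetical estimator. Spend is in dollars; the rest are 0-1 shares."""
    read_mult = 0.05      # cache read multiplier on Claude Opus 5.5; differs by model
    batch_discount = 0.5  # Batch API discount
    savings = {
        # Ignores the cache write premium, so this is an upper bound.
        "prompt caching": input_spend * cacheable * (1 - read_mult),
        "trimming requests": input_spend * trimmable,
        "bounding output": output_spend * output_cut,
        "batching": (input_spend + output_spend) * batchable * batch_discount,
    }
    # Largest estimated saving first.
    return sorted(savings.items(), key=lambda item: item[1], reverse=True)


# Placeholder workload: $70 of input and $30 of output.
ranking = rank_levers(70, 30, cacheable=0.8, trimmable=0.2, output_cut=0.3, batchable=0.4)
print([name for name, _ in ranking])
# ['prompt caching', 'batching', 'trimming requests', 'bounding output']
```

The estimates overlap (trimmed tokens no longer need caching, for example), so they are useful for ordering the work but should not be added together.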

We ran this on four public benchmarks, starting with Opus 5.5 as a baseline (Figure 7):

  • LegalBench (~67% lower cost): cost-optimize cached part of the prompt, set effort to low, and processed tasks via the lower-cost Batch API. Thinking tokens dropped by ~84%, accuracy moved by less than a point, and cost dropped by ~67%.
  • tau2-bench retail (~73% lower cost): cost-optimize found that ~93% of the prompt could be cached, reducing spend by ~73% with no change in the pass rate.
  • OfficeQA Pro (~72% lower cost): cost-optimize applied the Batch API and trimmed oversized documents to their most relevant sections, reducing cost by ~72% with no significant change in the score.
  • SWE-bench Verified (~24% lower cost): cost-optimize found that prompt caching was already applied, so savings came from setting effort to medium and constraining the agent's output to a few concise sentences. Together, these reduced cost by ~24%.
Figure 7. Cost and performance change across benchmarks with /claude-api cost-optimize.

Getting started

Start with /claude-api prompt-audit when you've migrated to a frontier Claude model and want to check your existing prompts against it. It scans the prompts, skills, and tool descriptions in your working directory, whether they live in application code that calls the Claude API or in Claude Code's configuration (CLAUDE.md, skills), and removes common anti-patterns that hobble frontier models.

Reach for /claude-api cost-optimize when your application uses the Claude API and you want a cost audit. It profiles token spend and then tests different levers: it applies prompt-audit, but also checks for ways to lower cost via prompt caching, batching unattended work, or bounding output. If you provide an evaluation, it measures the effort and model selection trade-offs.

Finally, use /claude-api hillclimb for an iterative search over cost and performance. Given an evaluation, Claude splits it into train and test sets, then proposes updates to your application that aim to reduce cost while maintaining baseline performance. Claude reads the failing train cases to guide the search, and the final configuration is scored on the held-out test set.

To learn more:

  • See our documentation
  • See our cookbook
