Claude takes research to new places

Claude can now conduct in-depth Research by searching across the web and your Google Workspace to deliver comprehensive answers in minutes.

  • Product: Claude apps
  • Date: April 15, 2025
  • Reading time: 6 min

Editor's note: Mentions of Max in this post from before October 30, 2026 include what are now the Max and Ultra plans.

Earlier this year, we introduced our vision for Claude as a collaborative partner that delivers hours of work in minutes. In line with this vision, we’re continuing to expand both the context Claude can access and the kinds of outputs it can generate to support your personal and professional work.

Today, we’re introducing two new capabilities that make Claude a more informed and capable collaborator: Research, and a Google Workspace integration that connects your email, calendar, and documents to Claude. With Research, Claude can search across both your internal work context and the web to help you make decisions and take action faster.

Research

Research transforms how Claude finds and reasons with information. Claude operates agentically, conducting multiple searches that build on each other while determining exactly what to investigate next. It explores different angles of your question automatically and works through open questions systematically. This approach delivers thorough answers, complete with easy-to-check citations so you can trust Claude's findings.
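
To make the idea of searches that build on each other concrete, here is a minimal sketch of such a loop. It is an illustration under stated assumptions, not how Research is implemented: every name (`Finding`, `CORPUS`, `search`, `research`, `write_answer`, `max_searches`) and all of the sample data are hypothetical, and the follow-up questions are hard-coded where a real system would have a model decide what to investigate next.

```python
from collections import deque
from dataclasses import dataclass


@dataclass(frozen=True)
class Finding:
    """Hypothetical search result: a statement, its source, and new questions."""
    text: str
    source: str
    follow_ups: tuple[str, ...] = ()


# Assumption: made-up data standing in for web and Workspace search results.
CORPUS = {
    "launch plan": [
        Finding("The launch depends on pricing and competitors.",
                "doc:plan", ("pricing", "competitors")),
    ],
    "pricing": [
        Finding("Pricing is still under review.",
                "email:pricing", ("competitors",)),
    ],
    "competitors": [
        Finding("Two rivals ship a similar feature.", "web:market"),
    ],
}


def search(query: str) -> list[Finding]:
    """Hypothetical search tool: an exact-match lookup in CORPUS."""
    return CORPUS.get(query, [])


def research(question: str, max_searches: int = 10) -> list[Finding]:
    """Search until no open questions remain or the budget is spent."""
    open_questions = deque([question])
    seen = {question}  # ensures each question is queued only once
    findings: list[Finding] = []
    searches = 0
    while open_questions and searches < max_searches:
        query = open_questions.popleft()
        searches += 1
        for finding in search(query):
            findings.append(finding)
            # Each result can raise questions that drive later searches.
            for follow_up in finding.follow_ups:
                if follow_up not in seen:
                    seen.add(follow_up)
                    open_questions.append(follow_up)
    return findings


def write_answer(findings: list[Finding]) -> str:
    """Join the findings, placing each citation right after its statement."""
    return " ".join(f"{f.text} [{f.source}]" for f in findings)


print(write_answer(research("launch plan")))
```

In this sketch, each finding carries its source from the moment it is retrieved, so the citations in the final answer are easy to trace. The search budget keeps the loop from running indefinitely.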

Research delivers high-quality, comprehensive answers in minutes, making it practical for the many research tasks you tackle throughout your workday. This balance of speed and quality is what sets it apart.

Google Workspace

Claude now integrates with Gmail and Calendar in addition to Google Docs, giving it deeper insight into your work context. Once you connect Google Workspace, Claude can securely search emails, review documents, and see your calendar commitments, so you no longer need to manually upload files or repeatedly provide context about your work and schedule.

[Image: A product screenshot of Claude interacting with Google Workspace]

Ask Claude to pull together meeting notes from last week, identify action items from follow-up email threads, and search relevant documents for additional context. Claude brings these insights directly to you, eliminating hours of manual work and letting you focus on strategic planning instead of information gathering. Claude also provides inline citations, so you can verify each source and confirm it is working from the most recent context.

[Image: Google Drive suggestion chips on the Claude home page]

Using Research with Google Workspace:

  • Marketing teams can plan for product launches faster by having Claude gather competitive intelligence from the web while pulling relevant product specs, positioning, and strategy documents to create comprehensive launch plans.
  • Sales teams can prepare for client meetings more efficiently by having Claude search through correspondence history, calendar invitations with meeting notes, and the latest updates about the prospect's company to create detailed briefing documents.
  • Engineers can create technical solutions that integrate with existing systems by having Claude analyze design documents and system specifications alongside external API documentation, implementation patterns, and security best practices.
  • University students can learn new topics by working with Claude to analyze learning materials and notes from past courses, while searching for the latest academic research, interactive learning resources, and expert explanations to create personalized study plans.
  • Parents can streamline personal organization by having Claude scan emails and calendar events to highlight important commitments, while searching the web for updated school calendars, local community events, and weather forecasts that might affect family plans.

Google Docs cataloging

In addition to Research and Google Workspace, Claude Enterprise administrators can activate cataloging to improve Claude’s retrieval quality and accuracy. When cataloging is enabled, Claude uses a specialized index of your organization’s documents to find the information you need, even when it's buried in lengthy documents or scattered across multiple files.

Cataloging uses secure retrieval-augmented generation (RAG) techniques so that Claude can search across your documents without requiring you to specify exact files. With enterprise-grade security that keeps your data within your control, Claude maintains the confidentiality of your organization's knowledge while delivering precise answers.
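
The general retrieval-augmented pattern can be sketched in a few lines: split documents into passages, index them once, retrieve the best matches for a question, and place them in the prompt. This is a minimal sketch, not the cataloging implementation. Sentence-level passages and TF-IDF keyword scoring are stand-ins chosen for brevity, the names (`Catalog`, `tokenize`, `retrieve`, `build_prompt`, `k`) and sample documents are hypothetical, and the security layer is left out entirely.

```python
import math
import re
from collections import Counter


def tokenize(text: str) -> list[str]:
    """Lowercase the text and split it into alphanumeric terms."""
    return re.findall(r"[a-z0-9]+", text.lower())


class Catalog:
    """Hypothetical passage index scored with TF-IDF (an assumption)."""

    def __init__(self, documents: dict[str, str]) -> None:
        # Assumption: one sentence per passage, tagged with its file name.
        self.passages = [
            (name, sentence)
            for name, text in documents.items()
            for sentence in re.split(r"(?<=[.!?])\s+", text.strip())
        ]
        self.counts = [Counter(tokenize(s)) for _, s in self.passages]
        # Terms that appear in fewer passages receive a higher weight.
        passage_freq = Counter(t for c in self.counts for t in c)
        total = len(self.passages)
        self.idf = {t: math.log(1 + total / n) for t, n in passage_freq.items()}

    def retrieve(self, query: str, k: int = 2) -> list[tuple[str, str]]:
        """Return up to k (file, passage) pairs sharing terms with the query."""
        terms = set(tokenize(query))
        scores = [
            sum(c[t] * self.idf.get(t, 0.0) for t in terms) for c in self.counts
        ]
        ranked = sorted(range(len(scores)), key=lambda i: scores[i], reverse=True)
        return [self.passages[i] for i in ranked[:k] if scores[i] > 0]


def build_prompt(catalog: Catalog, question: str) -> str:
    """Place the retrieved passages, labeled by file, ahead of the question."""
    context = "\n".join(f"[{name}] {s}" for name, s in catalog.retrieve(question))
    return f"{context}\n\nQuestion: {question}"


# Made-up documents used only for illustration.
catalog = Catalog({
    "travel-policy": "Book flights two weeks ahead. Hotel refunds need a receipt.",
    "expense-faq": "Refunds are paid within ten days. Meals are capped per day.",
    "onboarding": "New hires get a laptop on day one.",
})

print(build_prompt(catalog, "How do hotel refunds work?"))
```

The question in this example names no file, yet the prompt draws on passages from two different documents. Indexing passages rather than whole files is one way to surface a detail buried in a long document.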

Getting started

These updates are just the beginning of making Claude an even better collaborator. In the coming weeks, we'll expand the range of available content sources and let Claude research topics in more depth.

Research is now available in early beta for Max, Team, and Enterprise plans in the United States, Japan, and Brazil. To use it, toggle on the Research setting in chat.

Web search, which launched in the United States in March, is now available in Brazil and Japan and is automatically enabled for paid plans in these regions. Claude for Work administrators must enable web search for their organization in settings.

The Google Workspace integration is available in beta to all paid users through profile settings. Team and Enterprise plan admins must enable Google Workspace access domain-wide before individual users can connect their accounts. Claude Enterprise plan admins can enable Google Docs cataloging for the entire organization.
