Run Claude Code sessions on your own compute

  • Product: Claude Code
  • Date: August 6, 2026
  • Reading time: 2 min

Now in public beta, self-hosted environments let you run Claude Code sessions on your own infrastructure. Start a session from the web, mobile, desktop, or a routine, and it runs inside your network, next to your internal services, toolchains, and security controls, rather than on Anthropic-hosted infrastructure.

For most enterprises, we strongly recommend our hosted offering: it is simpler to operate, with no infrastructure to run or maintain. Self-hosted environments are for teams whose network, tooling, or compliance requirements call for keeping agent execution on infrastructure they control. If you go this route, plan to dedicate engineers to setup and ongoing maintenance.

Why self-host

Organizations in our preview program adopted self-hosted environments for a few key reasons:

  • Network access: sessions run inside your network and can reach internal services, databases, and registries without exposing them to the public internet
  • Customizability: pre-install compilers, SDKs, and internal CLIs in your environment so every session starts ready to build
  • Compliance: source code and build artifacts stay on infrastructure you control
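
The network access and customizability benefits above both depend on the environment being set up correctly, so they are worth checking before sessions land on it. Here is a minimal preflight sketch, assuming you keep your own lists of required tools and internal endpoints. The function names, tool names, and hostname are hypothetical and are not part of Claude Code.

```python
import shutil
import socket

# Hypothetical examples: replace with your own toolchain and services.
REQUIRED_TOOLS = ["git", "gcc", "internal-cli"]
INTERNAL_ENDPOINTS = [("registry.internal.example", 443)]


def missing_tools(tools):
    """Return the tools that cannot be found on PATH."""
    return [tool for tool in tools if shutil.which(tool) is None]


def unreachable_endpoints(endpoints, timeout=3.0):
    """Return the (host, port) pairs that do not accept a TCP connection."""
    failed = []
    for host, port in endpoints:
        try:
            # Open and immediately close a connection; no data is sent.
            with socket.create_connection((host, port), timeout=timeout):
                pass
        except OSError:  # covers DNS failures, refusals, and timeouts
            failed.append((host, port))
    return failed


def preflight(tools, endpoints):
    """Return human-readable problems; an empty list means all checks passed."""
    problems = [f"missing tool: {tool}" for tool in missing_tools(tools)]
    problems += [
        f"unreachable: {host}:{port}"
        for host, port in unreachable_endpoints(endpoints)
    ]
    return problems
```

Calling preflight(REQUIRED_TOOLS, INTERNAL_ENDPOINTS) from inside the environment surfaces a missing compiler or a blocked registry before a developer hits it mid-session.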

Data stays on your infrastructure

Repository checkouts, build artifacts, secrets, and any files a session creates or modifies all stay on infrastructure you provision.

The conversation itself is sent to Anthropic for inference. That includes prompts, responses, and tool results, which can contain code that Claude reads. The session transcript is also stored, so a session can be picked up from any surface.
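
One way to picture this boundary is with a toy model: files stay where they are, but whatever a tool returns becomes part of the conversation. The sketch below assumes a simplified session with two invented tools. The Session class, its methods, and the file names are hypothetical illustrations, not Claude Code internals.

```python
from dataclasses import dataclass, field


@dataclass
class Session:
    """Hypothetical model of the data boundary, not a real API."""

    files: dict  # path -> contents; stays on your infrastructure
    conversation: list = field(default_factory=list)  # sent for inference

    def prompt(self, text):
        self.conversation.append(("prompt", text))

    def read_file(self, path):
        # The file stays in place, but its contents become a tool result.
        self.conversation.append(("tool_result", self.files[path]))

    def build(self):
        # The artifact is written locally; only the status text is returned.
        self.files["dist/app.bin"] = "<binary artifact>"
        self.conversation.append(("tool_result", "build succeeded"))

    def was_sent(self, text):
        """Report whether text appears anywhere in the conversation."""
        return any(text in body for _, body in self.conversation)


session = Session(files={"main.py": "print('hi')", ".env": "TOKEN=abc123"})
session.prompt("Build the app")
session.read_file("main.py")
session.build()

print(session.was_sent("print('hi')"))        # True
print(session.was_sent("TOKEN=abc123"))       # False
print(session.was_sent("<binary artifact>"))  # False
```

In this model the .env contents stay local only because no tool read them; a read_file(".env") call would place them in the conversation.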

How it works

With a self-hosted environment, you deploy a set of runners: long-lived processes that pick up sessions and start a Claude Code process for each one. Runners come in two modes:

  1. Fixed: you keep a set number of runners running, and sessions are distributed across them.
  2. On-demand: an orchestrator watches for queued sessions, starts runners as sessions arrive, and stops them when work finishes, so capacity tracks demand.
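
The two modes above can be seen as different answers to "how many runners should exist right now?" Here is a minimal sketch of that decision, in which on-demand mode boots one runner per session that is queued with no runner available, and runners are stopped when work finishes. All names are hypothetical.

```python
def desired_fixed(pool_size):
    """Fixed mode: the target ignores demand."""
    return pool_size


def desired_on_demand(queued, busy):
    """On-demand mode: one new runner per queued session, plus runners still working.

    queued counts sessions waiting with no runner available.
    """
    return queued + busy


def reconcile(desired, running, idle):
    """Return (runners_to_start, runners_to_stop)."""
    if desired >= running:
        return desired - running, 0
    # Stop only runners whose work has finished.
    return 0, min(running - desired, idle)


# Fixed pool of 4 with one runner down: start a replacement.
print(reconcile(desired_fixed(4), running=3, idle=0))           # (1, 0)
# Burst of work: 5 queued sessions need 5 new runners.
print(reconcile(desired_on_demand(5, 2), running=2, idle=0))    # (5, 0)
# Work drains to 1 busy runner: stop the 4 idle runners.
print(reconcile(desired_on_demand(0, 1), running=5, idle=4))    # (0, 4)
```

Under this sketch, fixed mode trades idle capacity for simplicity, while on-demand mode trades an extra component to operate for capacity that follows the queue.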

A runner can serve more than one session, but each session runs in its own checkout, so work stays isolated between developers and accounts. Sessions from every supported surface route to the same environment, so you set it up once and it works wherever your team starts a session.
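
To see why per-session checkouts keep work separate, here is a minimal sketch of one runner serving two sessions at once. It uses a directory copy in place of a real repository checkout and a short Python script in place of the Claude Code process. All names are hypothetical, and this is not the actual runner.

```python
import shutil
import subprocess
import sys
import tempfile
from concurrent.futures import ThreadPoolExecutor
from pathlib import Path

# Hypothetical stand-in for the per-session process: it appends the
# session ID to notes.txt in its working directory and prints the result.
SCRIPT = (
    "import sys, pathlib; p = pathlib.Path('notes.txt'); "
    "p.write_text(p.read_text() + '+' + sys.argv[1]); print(p.read_text())"
)


def run_session(session_id, repo_dir):
    """Run one session in a private copy of repo_dir and return its output."""
    with tempfile.TemporaryDirectory(prefix=f"{session_id}-") as tmp:
        checkout = Path(tmp) / "checkout"
        shutil.copytree(repo_dir, checkout)  # stand-in for a repo checkout
        result = subprocess.run(
            [sys.executable, "-c", SCRIPT, session_id],
            cwd=checkout, capture_output=True, text=True, check=True,
        )
        return result.stdout.strip()


def serve(session_ids, repo_dir, max_concurrent=2):
    """Run several sessions concurrently, one process and checkout each."""
    with ThreadPoolExecutor(max_workers=max_concurrent) as pool:
        futures = {s: pool.submit(run_session, s, repo_dir) for s in session_ids}
        return {s: future.result() for s, future in futures.items()}


with tempfile.TemporaryDirectory() as repo:
    notes = Path(repo) / "notes.txt"
    notes.write_text("base")
    outputs = serve(["s1", "s2"], repo)
    original = notes.read_text()

print(outputs)   # {'s1': 'base+s1', 's2': 'base+s2'}
print(original)  # base
```

Both sessions edit a file with the same name, yet neither sees the other's change and the source copy is untouched. In this sketch, separate directories isolate working files only; both processes still share the same user and host.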

Note: Self-hosted environments differ from Remote Control, which lets developers use a phone or browser to continue sessions running on their own machines. A Remote Control session is tied to the user who ran claude and ends when that machine stops running it. Self-hosted environments run sessions on shared infrastructure that your platform team operates, and any user can use them.

Getting started

Self-hosted environments are available in public beta to organizations on Claude Team and Enterprise plans. They are off by default and are not available to organizations using zero data retention (ZDR).

Plan for a platform, developer experience, or developer productivity team to own setup and ongoing operation. That includes building and maintaining the runner image, updating runners, and, if you use on-demand mode, running the orchestrator.

See the documentation to learn more. Share feedback via GitHub or through your Anthropic account team.

Self-hosted environments for Claude Code | Claude by Anthropic