Run Claude on premises via AWS AI Factories
Access Claude’s family of models in your own data center, on infrastructure built and operated by AWS.
Claude via AWS AI Factories is now available, allowing enterprises to run Claude in their own data centers on a dedicated deployment that AWS builds and operates.* Customers provide the data center space, power, and cooling, and AWS holds the deployment to the same security and operational standards as any AWS Region. Claude is served through Amazon Bedrock inside the AWS AI Factory. Inference runs entirely on AI infrastructure in the customer's own data center, so inputs and outputs stay on premises.
Built for regulated and sovereign workloads
Customers across industries want to run the most capable AI models in their own data centers. Some need dedicated compute, while others work in highly regulated industries or under strict data sovereignty laws that require keeping data on premises. Chip makers protecting sensitive IP, trading firms running proprietary strategies, and national agencies that need sovereign infrastructure for cyber defense could all benefit from running Claude on critical workloads. But standing up the necessary AI infrastructure takes specialized expertise and years of effort, and it adds ongoing operational complexity.
Claude via AWS AI Factories removes these barriers, so you can:
- Access Claude's latest models: Build agents and applications with Claude Opus, Claude Sonnet, and Claude Haiku models. Access to Claude Fable models will vary by geography. New models will be available in your AI Factory when they launch in AWS Regions, with the same Bedrock capabilities and APIs.
- Keep sensitive data on premises: Inference runs entirely on infrastructure in your data center, so prompts and outputs stay in your own environment. Anthropic’s Enterprise Frontier Safeguards (in public beta) will be available.
- Let AWS handle the infrastructure: AWS deploys and operates your AI infrastructure, and you and AWS jointly agree on the nationality and security clearance of its operators. Once live, your AI Factory connects to the AWS services, tools, and data pipelines you already use.
“At Akbank, we see significant potential for Claude running on AWS in our data centers to create value across our business by helping our teams resolve customer requests faster and better manage risk. Like other banks in Türkiye, Akbank operates under strict local regulations on where its systems and data must reside. We see AWS AI Factories as an important opportunity to build the sovereign infrastructure we need in Türkiye to help shape the future of AI-powered banking in our region.”
“Law firms in Brazil face strict professional confidentiality obligations and data protection rules, so many need sensitive client data to stay within their own data centers. At Forlex, we build AI for the legal sector, where our customers’ most confidential information has to stay under strict control. AWS’s expertise in deploying and operating AI Factories makes it a natural next step in our partnership, letting us scale with confidence and bring frontier AI like Claude to high-stakes legal work without compromising data sovereignty.”
Get started
Claude via AWS AI Factories is available in approved geographies. Contact your Anthropic account team about using it for workloads where regulatory, security, or data sovereignty rules require data to stay in your data center.
*Amazon is an investor in Anthropic.