Running an AI-native engineering org

At Code w/ Claude SF 2026, Director of Engineering for Claude Code and Claude Cowork Fiona Fung walked through how the team’s processes and structure changed once agentic coding became the default way of working.

For years, engineering bandwidth was the expensive part of building applications. Every process we used to have around software planning and shipping, first waterfall and then agile, was built around that cost.

I started my career in the early 2000s working on Visual Studio. In those days we shipped software on CD-ROMs with hard manufacturing deadlines. Once we could distribute software online, we moved toward shipping updates continuously. Now we’re changing the way we work again, this time around the time and people it takes to write software.

On the Claude Code team, writing code, writing tests, and refactoring rarely slow us down anymore. But the bottlenecks didn’t go away when agentic coding removed the need to type code. Verification, code review, and security took their place.

We can all generate a lot of code really fast now, but this also brings up new questions: Is this code correct? How is it maintained? And one of the top questions I get from fellow engineering leaders: “How are humans keeping up with how you’re doing code reviews?”

The processes that quietly stopped working

We all put processes in place for a reason: to close a gap or make something work better. But when that gap no longer exists and those processes become obsolete, they rarely go away on their own. When the Claude Code team made agentic coding our default way of working, a lot of our existing processes stopped working. Here are the norms we rewrote, and why.

Planning: shift roadmaps to just in time

The old norm was to spend a lot of time planning up front because coding time was expensive. When I first joined the Claude Code team, we wrote a pretty good six-month roadmap, and then, because of Claude Code, so many things changed that it was out of date by month three.

Engineering speed and throughput are different now, so the way we plan sprints has changed. I call it just-in-time (JIT) planning, almost like JIT compiling: how do you do just the right amount at the right time? Our planning ritual shifted away from design docs toward discussions in PRs or prototypes. The space moves fast, so we don’t do a lot of product reviews. Our process now is to prototype, get a lot of internal users on it, and start acting on their feedback.

Context gathering: ask Claude, not the author

When engineers wrote all the code themselves, the first step to answering most questions was to find the person who wrote it. Now that all our PRs are assisted by Claude, "Who made this change?" is no longer sufficient. Our new norm is to go a level deeper: what do you actually need to know? For instance: Are you looking for who caused a regression? An expert to answer a customer question? Or context on a decision? You ask Claude that question and consider whether Claude can answer it directly, with more data and context.

On the Claude Code team, no matter what that question is, our process is to also ask “Is there a way to automate it?” For example, having Claude summarize customer feedback channels every morning went from a ritual I did manually with my coffee to something I just have running automatically in the background.
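To make that concrete, here is a minimal sketch of what the core of a morning feedback digest might look like. It is not the team's actual setup: the message fields, the 24-hour window, the prompt wording, and the build_digest and summarize names are all hypothetical, and the call to Claude is left as a function you pass in.

```python
from collections import defaultdict
from datetime import datetime, timedelta


def build_digest(messages, now, summarize, window=timedelta(hours=24)):
    """Group recent feedback by channel and hand one prompt to `summarize`.

    Assumption: each message is a dict with hypothetical keys
    "channel", "text", and "sent_at" (a datetime).
    """
    by_channel = defaultdict(list)
    for message in messages:
        # Keep only messages that fall inside the window ending at `now`.
        if now - window <= message["sent_at"] <= now:
            by_channel[message["channel"]].append(message["text"])

    if not by_channel:
        # Skip the model call entirely when there is nothing new.
        return "No new feedback."

    sections = []
    for channel, texts in sorted(by_channel.items()):
        bullets = "\n".join(f"- {text}" for text in texts)
        sections.append(f"Channel: {channel}\n{bullets}")

    # Hypothetical prompt wording; tune it to what your team wants to see.
    prompt = "Summarize the main themes in this feedback.\n\n" + "\n\n".join(sections)
    return summarize(prompt)


# Made-up messages, with an identity function standing in for the model call.
now = datetime(2026, 1, 6, 8, 0)
messages = [
    {"channel": "support", "text": "Login is slow", "sent_at": datetime(2026, 1, 5, 20, 0)},
    {"channel": "forum", "text": "Old thread", "sent_at": datetime(2026, 1, 1, 9, 0)},
]
print(build_digest(messages, now, summarize=lambda prompt: prompt))
```

Swap in a real model call for summarize and run the script from whatever scheduler you already use, and the ritual runs itself.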

Code review: trust but verify

We use Code Review heavily. Claude handles style and linting, addresses PR feedback requests, catches and fixes bugs before a full commit, and adds tests. Where we still definitely want a human is wherever expertise is needed.

The new norm is human review where it matters. For legal review, I always want my legal partner weighing in on risk tolerance. For trust boundaries and security-sensitive code, I want the domain experts. Product managers and designers also need to be involved for their product sense and taste.

It’s important to continually evaluate, though, because the right balance of trust vs. verify will keep changing as the models improve. What you need humans for today might look different with the next model.
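One way to encode "human review where it matters" is to route PRs by the files they touch. The sketch below assumes a simple path-based scheme rather than describing how the team does it; the path patterns, reviewer group names, and the required_reviewers helper are all hypothetical.

```python
from fnmatch import fnmatchcase

# Hypothetical rules mapping path patterns to the humans who must review them.
# Note that "*" in fnmatch also matches "/", so nested paths are covered.
REVIEW_RULES = [
    ("legal/*", "legal"),
    ("LICENSE*", "legal"),
    ("src/auth/*", "security"),
    ("src/sandbox/*", "security"),
    ("src/ui/*", "product-design"),
]


def required_reviewers(changed_paths):
    """Return the sorted human reviewer groups a change needs, if any."""
    groups = {
        group
        for path in changed_paths
        for pattern, group in REVIEW_RULES
        if fnmatchcase(path, pattern)
    }
    return sorted(groups)


print(required_reviewers(["src/auth/token.py", "src/ui/button.tsx"]))
# ['product-design', 'security']
print(required_reviewers(["src/utils/strings.py"]))
# [] (no rule matched, so no expert group is required)
```

Keeping the rules as plain data makes them easy to revisit when a new model shifts the balance. A CODEOWNERS file on GitHub expresses a similar path-to-reviewer mapping.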

Team makeup: blurring roles

Claude and AI have reshaped roles across the team. Our PMs code a lot now, which is fun to see. With Claude, nontraditional coders can do more engineering, and engineers take on things like content and design, work that traditionally wasn’t on the technical side.

On the Claude Code engineering team, I’ve indexed heavily on two profiles. One is creative builders with product sense: the dreamers who are deeply curious and passionate about shipping products that solve problems. The other is engineers with deep systems expertise. For example, when I joined the team, I noticed we were missing experts with systems backgrounds, and we needed that expertise to build Claude Code on the Web and ensure we can run Claude everywhere.

What I index on less, on the other hand, is raw throughput; the models handle that. The more important question is where you still need human expertise, and that’s where I’d focus.

BeforeAfter
PlanningSix-month product roadmaps.Just-in-time (JIT) planning: prototype, put internal users on it, and act on their feedback.
Context gatheringFind the person who wrote the code and ask them.Ask Claude first. Then ask whether what you are asking about can be automated.
Code reviewHumans review everything.Claude handles style, bugs, and tests. Humans review where domain expertise is important.
Team makeupFixed roles: engineers write code, PMs plan, designers design.Roles blur: PMs prototype, engineers take on design and context. Hire for creative builders and deep systems expertise.

How we rolled out our new norms

As these norms changed, we mandated some aspects as team principles and let small sub-teams (pods) figure out others on their own. These core Claude Code team principles are non-negotiable “must dos”:

  • Relentlessly dogfood your product: Every Claude Code team member, including cross-functional partners, uses Claude Code (and also Claude Cowork). We’re always thinking of ways to get Claude to help us do our work faster and more efficiently.
  • Keep the team as flat as possible: When I joined Claude Code, I wanted every manager to start out as an individual contributor (IC), learn how to be an effective engineer on the team by shipping, and really live through and understand what it’s like to be an engineer at Anthropic. We have one overall team mission on Claude Code and Claude Cowork. Managers support pods of work while keeping the team agile so people can move to where the work is.
  • Don’t hesitate to kill processes that no longer work: Finally, we relentlessly question why we do things the way we do. When something doesn’t make sense anymore, team members have explicit permission to question and kill old processes.

Within these few rules, though, each pod has a lot of agency. They have room to adapt how they use Claude to do triage, how they run any planning rituals or standups, and which workflows get “Claudified” first.

How to know your new processes are sticking

Here are three numbers every engineering leader should start tracking now as they roll out changes.

  • Onboarding ramp time goes down: How soon can an engineer, a designer, or a PM start being effective? On our team this is much faster than a year ago, and engineers now ship real code within their first week.
  • PR cycle time goes down: This one's worth digging into because it can help you identify where your pipeline is struggling to scale. With so much more code being generated, build systems and continuous integration (CI) sometimes can't keep up.
  • Claude-assisted commits go up: For us, by default, every commit is Claude-assisted. I don't think I've seen a non-Claude-assisted commit in the last four months.

On the third bullet, don't confuse throughput with success. Throughput is one metric, but the real measure is progress on the problem you're trying to solve. With the right alignment, throughput can help you solve problems faster.
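If you want a starting point for tracking those three numbers, here is a rough sketch. The definitions are assumptions, not the team's: ramp time runs from start date to first merged PR, cycle time runs from PR opened to merged (split at the point CI finishes), and a commit counts as assisted if its message carries a co-author trailer naming Claude. The helper names are hypothetical and the sample data is made up for illustration.

```python
from datetime import datetime
from statistics import median

# Assumption: assisted commits carry this trailer; adjust to your convention.
ASSIST_MARKER = "co-authored-by: claude"


def median_hours(spans):
    """Median duration, in hours, of (start, end) datetime pairs."""
    return median((end - start).total_seconds() / 3600 for start, end in spans)


def assisted_share(commit_messages):
    """Fraction of commit messages containing the marker (case-insensitive)."""
    if not commit_messages:
        return 0.0
    hits = sum(ASSIST_MARKER in message.lower() for message in commit_messages)
    return hits / len(commit_messages)


# Made-up (start date, first merged PR) pairs for new hires.
ramp = [
    (datetime(2026, 1, 5), datetime(2026, 1, 8)),
    (datetime(2026, 1, 12), datetime(2026, 1, 17)),
]

# Made-up (opened, CI finished, merged) timestamps for PRs.
prs = [
    (datetime(2026, 2, 2, 9), datetime(2026, 2, 2, 10), datetime(2026, 2, 2, 15)),
    (datetime(2026, 2, 2, 9), datetime(2026, 2, 2, 12), datetime(2026, 2, 2, 13)),
    (datetime(2026, 2, 2, 9), datetime(2026, 2, 2, 11), datetime(2026, 2, 2, 19)),
]

# Made-up commit messages: three with the trailer, one without.
commits = ["Fix bug\n\nCo-Authored-By: Claude"] * 3 + ["Bump version"]

ramp_days = median_hours(ramp) / 24  # 4.0
cycle_hours = median_hours((opened, merged) for opened, _, merged in prs)  # 6.0
ci_hours = median_hours((opened, ci_done) for opened, ci_done, _ in prs)  # 2.0
share = assisted_share(commits)  # 0.75
print(ramp_days, cycle_hours, ci_hours, share)
```

Medians keep a few long-lived PRs from skewing the trend, and tracking CI time next to total cycle time hints at whether the build pipeline or the review queue is the part that isn't scaling.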

Getting started

If I were to leave you with one thing: pick your noisiest workflow. That could be your most expensive workflow, the one you dread, or the one your team doesn't look forward to. Then ask: is it still serving its purpose? If so, can you automate it?

I was once on a team that had an expensive weekly review, with a large number of people in a meeting room. I noticed everybody was on their laptops except when it was their turn to give a status report. They would pop their heads up, give their status, and go back down to their laptops. I asked one simple question: “Why are we having this meeting again? It seems like an expensive use of our time.” That one question made everyone realize it wasn’t needed. So we canceled it.

So, ask yourself: what's one piece of your engineering workflow that you might consider automating or even dropping altogether?
