Bringing Salesforce into Claude

Sellers can now research companies, prep for calls, review pipeline, and draft CRM updates with our new Salesforce in Claude plugin.

Today we are releasing Salesforce in Claude in beta, a plugin built with Salesforce that brings a seller’s accounts, opportunities, and pipeline into Claude under their existing Salesforce permissions. It includes 37 skills for the work account executives do daily, including account research, call prep, pipeline review, and CRM updates.

Sellers often spend hours a day on meeting prep and follow-up, manually assembling information scattered across Salesforce, email, call recordings, and Slack. With the new plugin, Claude does that administrative work and updates Salesforce once the seller approves.

The plugin also includes two connectors, so sellers can start using it as soon as an admin connects Salesforce and they sign in. With the Salesforce connector, Claude can read Salesforce data and act on it: summarize an account’s history, update opportunities, log calls, or create follow-up tasks. With the Slack connector, the skills can read and write deal-channel summaries and account-team threads. The first time a seller uses the plugin, a setup skill identifies their tools and connectors and creates a Claude Artifact tailored to their role and book of business.

How sellers can use Salesforce in Claude today

Start the day with a brief. Each morning, Claude delivers a personalized brief that includes the day’s meetings, deals closing soon, at-risk opportunities, and unread threads that need a reply. Once scheduled, the brief runs in the background and is available wherever the seller uses Claude, including on the go in the Claude app. From the brief, sellers can tell Claude to push a close date, change a stage, or add a follow-up task, and Claude makes the update in Salesforce. On Fridays, the brief wraps up the week and drafts an update for the seller’s manager.
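To make “closing soon” and “at-risk” concrete, here is a minimal sketch of how deals could be sorted into a brief. It is an illustration, not the plugin’s logic: the Deal fields, the build_brief helper, the 14-day and 21-day thresholds, and the sample deals are all hypothetical.

```python
from dataclasses import dataclass
from datetime import date, timedelta


@dataclass
class Deal:
    # Hypothetical fields, not Salesforce field names.
    name: str
    close_date: date
    last_activity: date


def build_brief(deals, today, closing_days=14, stale_days=21):
    """Hypothetical helper; both thresholds are assumptions."""
    horizon = today + timedelta(days=closing_days)
    # Closing soon: close date falls between today and the horizon.
    closing = sorted(
        (d for d in deals if today <= d.close_date <= horizon),
        key=lambda d: d.close_date,
    )
    # At risk (assumed rule): close date has passed or the deal has gone quiet.
    at_risk = [
        d for d in deals
        if d.close_date < today or (today - d.last_activity).days > stale_days
    ]
    return {
        "closing_soon": [d.name for d in closing],
        "at_risk": [d.name for d in at_risk],
        "weekly_wrap": today.weekday() == 4,  # Monday is 0, so 4 is Friday
    }


# Made-up sample data.
deals = [
    Deal("Deal A", date(2025, 1, 20), date(2025, 1, 8)),
    Deal("Deal B", date(2025, 3, 1), date(2024, 12, 1)),
    Deal("Deal C", date(2025, 1, 5), date(2025, 1, 9)),
]
brief = build_brief(deals, today=date(2025, 1, 10))
print(brief)
```

In this sample, Deal A is closing soon, Deal B is at risk because it has gone quiet, and Deal C is at risk because its close date has passed.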

Prep for a call. A seller can ask Claude to prep for their next meeting, and Claude builds the brief from Salesforce, Slack, and email: open opportunities and where each stands, what the account team discussed this week, unanswered threads, and questions still open from previous calls. If it finds stakeholders in those threads who aren’t in Salesforce yet, Claude adds them as contacts on the account.
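Spotting missing stakeholders amounts to comparing thread participants with existing contacts. This minimal sketch assumes matching is done by email address and account domain; that rule, the find_new_contacts helper, and the sample addresses are hypothetical, and the plugin may match differently.

```python
from email.utils import getaddresses


def find_new_contacts(headers, existing_emails, account_domain):
    """Hypothetical helper: thread participants not yet saved as contacts."""
    known = {email.lower() for email in existing_emails}
    suffix = "@" + account_domain.lower()
    new_contacts = {}
    # getaddresses parses raw To/From/Cc values into (name, address) pairs.
    for name, address in getaddresses(headers):
        address = address.lower()
        # Assumption: only addresses on the customer's domain are stakeholders.
        if address.endswith(suffix) and address not in known:
            new_contacts.setdefault(address, name)  # keep the first name seen
    return new_contacts


# Made-up sample data.
headers = [
    "Ana Ruiz <ana@example.com>, Bo Chen <Bo@example.com>",
    "Seller <me@vendor.example>, Bo Chen <bo@example.com>",
]
missing = find_new_contacts(headers, ["ana@example.com"], "example.com")
print(missing)  # {'bo@example.com': 'Bo Chen'}
```

Lowercasing the addresses keeps one person from appearing twice, and the domain check keeps the seller’s own teammates off the customer’s account.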

Review a deal and build the close plan. Pointed at an opportunity, Claude scores the deal against the team’s methodology, considering qualification gaps, stakeholders the seller hasn’t met, and factors putting the close date at risk. If the seller asks it to keep going, Claude drafts the business case and a dated mutual close plan, fills in the qualification fields, and adds the missing stakeholders as contact roles. All of this is saved to the opportunity once the seller approves it.
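One simple way to picture scoring against a methodology is a weighted checklist. This is a sketch under that assumption, not how Claude scores deals; the criteria, the weights, and the score_deal helper are hypothetical stand-ins for a team’s own methodology.

```python
# Hypothetical criteria and weights; a team would substitute its own.
WEIGHTS = {
    "economic_buyer_met": 3,
    "champion_identified": 3,
    "decision_process_known": 2,
    "pain_quantified": 2,
}


def score_deal(evidence, weights=WEIGHTS):
    """Hypothetical helper: return a 0-100 score and the unmet criteria."""
    earned = sum(w for criterion, w in weights.items() if evidence.get(criterion))
    score = round(100 * earned / sum(weights.values()))
    # A criterion with no evidence counts as a gap; list the heaviest first.
    gaps = sorted(
        (criterion for criterion in weights if not evidence.get(criterion)),
        key=lambda criterion: -weights[criterion],
    )
    return score, gaps


score, gaps = score_deal({"champion_identified": True, "pain_quantified": True})
print(score, gaps)  # 50 ['economic_buyer_met', 'decision_process_known']
```

Returning the gaps alongside the score matters because the gaps are what a close plan has to address.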

End every meeting with Salesforce updated. After each call, Claude turns the transcript or the seller’s notes into a follow-up email, a summary for the deal channel in Slack, and draft opportunity updates (such as next steps, stage, and close date) for the seller to review.

Review pipeline and share forecasts. A seller can ask for a pipeline view, and Claude builds an interactive dashboard that shows coverage by stage and the deals most likely to slip and why, with drill-down by account. From the dashboard, a seller can tell Claude to move a close date or change a stage, and Claude updates the record in Salesforce. Dashboards can be shared with leadership or the team, and Claude can draft the forecast narrative in the format leadership expects. Sales leaders can run the same views across the team.
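To show the arithmetic behind coverage by stage, this minimal sketch assumes coverage means open pipeline divided by remaining quota. That definition, the coverage_by_stage helper, the stage names, and the amounts are all assumptions, and a team’s dashboard may define coverage differently.

```python
from collections import defaultdict


def coverage_by_stage(open_deals, remaining_quota):
    """Hypothetical helper: open amount per stage / remaining quota."""
    if remaining_quota <= 0:
        raise ValueError("remaining_quota must be positive")
    totals = defaultdict(float)
    for stage, amount in open_deals:
        totals[stage] += amount  # sum the open pipeline in each stage
    return {stage: total / remaining_quota for stage, total in totals.items()}


# Made-up (stage, amount) pairs.
open_deals = [
    ("Discovery", 200_000),
    ("Discovery", 100_000),
    ("Proposal", 150_000),
    ("Negotiation", 50_000),
]
coverage = coverage_by_stage(open_deals, remaining_quota=200_000)
print(coverage)  # {'Discovery': 1.5, 'Proposal': 0.75, 'Negotiation': 0.25}
```

The total here is 2.5x, but most of it sits in the earliest stage, which a single overall number would hide.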

Built on an organization’s existing permissions

Salesforce remains the system of record. Sellers sign in with their Salesforce credentials, and Claude reads only what their permissions allow. By default, Claude asks the seller to approve each proposed change before it’s written. On Team and Enterprise plans, we don’t train our models on your data by default.
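The approve-before-write pattern can be sketched as two checks in front of every update. This is a minimal illustration, not the connector’s API: Change, apply_changes, editable_ids, and the approve callback are hypothetical, and an in-memory dictionary stands in for Salesforce.

```python
from dataclasses import dataclass


@dataclass(frozen=True)
class Change:
    # Hypothetical shape of a proposed update.
    record_id: str
    field: str
    value: str


def apply_changes(records, changes, editable_ids, approve):
    """Hypothetical helper: write only permitted, approved changes."""
    applied = []
    for change in changes:
        if change.record_id not in editable_ids:
            continue  # outside the seller's permissions, so never shown or written
        if not approve(change):
            continue  # the seller declined, so the record stays as it is
        records[change.record_id][change.field] = change.value
        applied.append(change)
    return applied


# Made-up records standing in for the system of record.
records = {
    "opp-1": {"stage": "Discovery", "close_date": "2025-01-31"},
    "opp-2": {"stage": "Proposal", "close_date": "2025-02-28"},
}
proposed = [
    Change("opp-1", "stage", "Proposal"),
    Change("opp-1", "close_date", "2025-02-14"),
    Change("opp-2", "stage", "Negotiation"),
]
# The lambda stands in for a seller who approves only stage changes.
applied = apply_changes(records, proposed, {"opp-1"}, lambda c: c.field == "stage")
print(len(applied))  # 1
```

Checking permissions first means the seller is only asked about changes that could actually be written.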

Admins connect Salesforce once for the organization and choose which groups get the plugin.

How sales teams use Salesforce in Claude

Anthropic customers GitLab, Siemens, and Legora have deployed Salesforce in Claude to their organizations, and 14,000 Salesforce sellers use it in their work. Here’s what they’ve told us:

“With Salesforce in Claude, our sellers turn live data into meeting briefings in seconds instead of hours. As our sales team grows, every new rep starts with a full picture of the law firms we serve.”
David Eckstein, Chief Financial Officer, Legora

“With Salesforce in Claude, sellers can start the day with the pipeline review already done and the account history already there. That time goes straight back into customer conversations.”
Alexa Vignone, President and Chief Revenue Officer, Salesforce

Getting started

Salesforce in Claude is available in beta on all paid Claude plans. The Salesforce MCP is available to install directly through the marketplace today. To install the plugin, admins can request access through AgentExchange and connect Salesforce once for their entire organization. For admins, we have a setup guide that explains how to turn the plugin on for an organization. For sales leaders, we have a guide to running an effective sales organization with Claude.
