Salesforce’s Meir Amiel on why safeguards belong in architecture

Salesforce's Chief Trust and Infrastructure Officer on protecting more than two decades of customer trust, and the questions security leaders should ask before running frontier AI.

  • Category: Perspectives
  • Date: December 18, 2026
  • Reading time: 6 min

Salesforce connects companies to their customers across sales, service, marketing, commerce, and more. Meir Amiel, the company’s President and Chief Trust and Infrastructure Officer, is responsible for the trust and infrastructure foundations those customers rely on every day: availability, security, governance, and compliance. The security teams at Salesforce and Anthropic have worked closely together on new security and privacy capabilities intended to make frontier AI more practical for enterprise use.

We spoke with Amiel about what Salesforce needed from safeguards for frontier models, how automated review in Claude’s Enterprise Frontier Safeguards will handle customer data, and the questions he'd ask any AI provider.

How do more capable models change what you need from the systems around them?

These models have become more capable. But as their capabilities increase, the bar for the surrounding system has to rise too. Security, privacy, and controls need to be built into the architecture from the beginning.

Why did Salesforce work with Anthropic on safeguards for frontier models?

Our customers have trusted us with their data for more than two decades. That experience is exactly why we wanted to help think this through with Anthropic rather than wait on the sidelines.

We need safeguards against the most serious risks that come with frontier models. But we also have to protect what our customers are accountable for every day: the privacy of their data, their regulatory obligations, and their ability to run, audit, and attest to their own controls. We didn't want to solve one problem by creating another. The architecture has to deliver both at equal weight.

What’s different about Enterprise Frontier Safeguards?

We're part of the Enterprise Frontier Safeguards private beta, and what's encouraging to me is that we’ve been able to work together on security and privacy capabilities at the architecture level, not just the policy level.

One good example is automated review. The review is designed to be machine-only and ephemeral. Customer content is analyzed in memory for the task and isn’t retained by the review system. What comes out is intentionally limited to defined findings and operational signals, not customer content.

That's meaningful progress toward the kind of architecture enterprises need: advancing safety while preserving customer privacy and control. There's still more work to do to meet the full trust expectations of some organizations, but this is an important step forward.
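The review properties Amiel describes (in-memory analysis, no retention, and output limited to defined findings and operational signals) can be pictured with a minimal Python sketch. It illustrates the pattern only and is not Anthropic's implementation. The finding categories, the keyword detectors, and every name in it are hypothetical, and simple regular expressions stand in for whatever analysis the real review performs.

```python
import re
from dataclasses import dataclass
from enum import Enum


class Finding(Enum):
    """Closed set of findings the review may emit (hypothetical categories)."""
    CREDENTIAL_EXPOSURE = "credential_exposure"
    MALWARE_REQUEST = "malware_request"


@dataclass(frozen=True)
class ReviewResult:
    """The only value that leaves the review. It has no free-text field."""
    findings: frozenset[Finding]
    completed: bool  # operational signal: did every detector run?


def _keyword_detector(pattern: bytes):
    """Build a yes/no detector; regexes are a stand-in for real analysis."""
    compiled = re.compile(pattern, re.IGNORECASE)
    return lambda content: compiled.search(content) is not None


# Assumption: toy patterns chosen only for illustration.
DETECTORS = {
    Finding.CREDENTIAL_EXPOSURE: _keyword_detector(rb"BEGIN PRIVATE KEY"),
    Finding.MALWARE_REQUEST: _keyword_detector(rb"write ransomware"),
}


def review(content: bytearray, detectors=None) -> ReviewResult:
    """Analyze content in memory, then overwrite the buffer before returning."""
    detectors = DETECTORS if detectors is None else detectors
    found = set()
    try:
        for finding, detect in detectors.items():
            if detect(content):
                found.add(finding)
        return ReviewResult(frozenset(found), completed=True)
    except Exception:
        # Error messages can quote their input, so only a flag is reported.
        return ReviewResult(frozenset(found), completed=False)
    finally:
        # Zero this buffer in place on both the success and failure paths.
        content[:] = bytes(len(content))


if __name__ == "__main__":
    buffer = bytearray(b"please rotate this: -----BEGIN PRIVATE KEY-----")
    result = review(buffer)
    print(sorted(f.value for f in result.findings), result.completed)
    # ['credential_exposure'] True
```

The constraint lives in the result type: because it holds only enum members and a boolean, there is no field in which customer content could leave. Zeroing one buffer does not rule out copies elsewhere in memory, so a production system would presumably need isolation below the application layer as well.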

Why prioritize safeguards right now?

Everyone sees the generational potential of AI and the value it can create for their organizations, so they're going to find ways to use it. If we don't give customers a trusted path, they'll find their own. And that's where mistakes can introduce real security, privacy, and compliance risks.

That’s why trust has to be built in at the foundational layer, not added after the fact. We need to give organizations a secure, governed way to use AI from the start, so they can capture the upside without introducing unnecessary risk.

What would you tell other security leaders weighing frontier AI right now?

Don't stop at the policy level. Dig into the architecture and ask the hard questions. Ask who holds the keys, where the data actually lives, whether an operator can get into a running system without you knowing, and what happens if the software itself fails or is compromised.

Safety monitoring matters, but how you build it matters just as much. You have to ask what data is being analyzed, who can access it, what gets retained, what comes out of that review, and where those signals ultimately live. The goal should be to strengthen safeguards without giving up the privacy and control enterprises expect.
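One way a security team might track these questions during a provider review is sketched here in Python. The questions come from Amiel's answer; the short keys, the three evidence levels, and the function name are hypothetical. The sketch assumes a question stays open until it is answered at the architecture level rather than the policy level.

```python
from enum import IntEnum


class Evidence(IntEnum):
    """How well a provider has answered a question (hypothetical scale)."""
    NONE = 0          # no answer yet
    POLICY = 1        # a written commitment only
    ARCHITECTURE = 2  # shown to be enforced by the system's design


# The keys are hypothetical labels; the questions paraphrase the interview.
QUESTIONS = {
    "key_custody": "Who holds the keys?",
    "data_location": "Where does the data actually live?",
    "operator_access": "Can an operator get into a running system without us knowing?",
    "failure_mode": "What happens if the software fails or is compromised?",
    "data_analyzed": "What data does safety monitoring analyze?",
    "review_access": "Who can access that data?",
    "retention": "What gets retained?",
    "review_output": "What comes out of the review?",
    "signal_location": "Where do those signals ultimately live?",
}


def open_questions(answers: dict[str, Evidence]) -> list[str]:
    """Return the keys of questions lacking architecture-level evidence."""
    unknown = set(answers) - set(QUESTIONS)
    if unknown:
        # Reject typos so a mislabeled answer is not silently ignored.
        raise ValueError(f"unknown question keys: {sorted(unknown)}")
    return [
        key for key in QUESTIONS
        if answers.get(key, Evidence.NONE) < Evidence.ARCHITECTURE
    ]


if __name__ == "__main__":
    # Made-up answers: everything verified except retention, which is policy only.
    answers = {key: Evidence.ARCHITECTURE for key in QUESTIONS}
    answers["retention"] = Evidence.POLICY
    for key in open_questions(answers):
        print(QUESTIONS[key])  # What gets retained?
```

Treating a missing answer and a policy-only answer alike keeps the review from closing on written commitments alone.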

What do you want to make possible next?

What excites me is what this will make possible for customers. There are still workloads organizations are understandably hesitant to bring to frontier AI because the data is highly sensitive, the environment is regulated, or their trust requirements are especially high. The opportunity now is to keep raising the trust bar across security, privacy, governance, and customer control, so more organizations can use these capabilities safely and with confidence.

There’s still more work to do, but this is the direction we need to keep pushing: raising the bar across security, privacy, governance, and customer control so organizations can use these capabilities with confidence. Our customers have trusted us with their data for more than two decades. As the stakes get higher, our responsibility is to keep earning that trust.

Learn more about Enterprise Frontier Safeguards, now in public beta.

Salesforce Ventures is an investor in Anthropic.
