How to scale agentic coding across your engineering organization
As agentic coding tools mature, technical leaders are wrestling with a practical challenge: moving beyond isolated experiments to organization-wide adoption.
The difference between successful and struggling implementations often comes down to execution. Teams that deploy agentic coding thoughtfully see meaningful improvements in development velocity and engineer satisfaction. Those that rush deployment without proper planning encounter resistance, inconsistent results, and difficulty demonstrating value.
Common patterns have emerged from work with engineering teams across industries. Successful adoption depends less on the specific tool and more on how you approach workflow changes, skill development, team dynamics, and success measurement.
Let’s dive in.
Understanding agentic coding capabilities
Agentic coding tools differ from basic code completion by understanding broader context and handling multi-step tasks. They can plan approaches and work through implementation details with less hand-holding than earlier AI coding assistants.
Common applications include:
Legacy system modernization: Development teams use these tools to help migrate older codebases to current platforms. Projects that might have taken years can move faster, though they still require careful oversight and testing to preserve business logic correctly.
Faster onboarding: New engineers can query codebases directly to understand architecture, dependencies, and implementation patterns. This complements traditional documentation and reduces the time before new hires contribute meaningfully.
Incident response assistance: SRE and DevOps teams build agents that help diagnose and address common operational issues. While human oversight remains important for complex problems, routine incidents can often be handled with less manual intervention.
Broader technical participation: Product managers can explore codebase constraints when writing requirements, and designers can create working prototypes from mockups. This doesn't replace engineering work but enables more informed collaboration across functions.
These are starting points, not an exhaustive list of what agentic coding can do.
Planning your expansion approach
Effective rollouts balance speed with learning. Rather than deploying to everyone on day one or running a lengthy pilot, successful organizations build expertise incrementally while maintaining momentum.
Start with super users
Begin with a pilot group of 20-50 developers who already use AI-assisted tools. This group serves multiple purposes: validating the technology against your codebase, identifying useful workflows, and developing the internal expertise that will help broader adoption.
Give your pilot group time to experiment with common use cases. Direct experience shows which customizations provide value and how well the tool integrates with your existing systems. Have them document the patterns they discover, both what works and what doesn't.
Practical pilot activities include:
- Creating custom slash commands for common tasks like database migrations or feature scaffolding
- Building CLAUDE.md files that capture coding standards and project-specific context
- Identifying repetitive workflows worth automating (boilerplate generation, test creation, dependency updates)
- Setting up a dedicated channel for troubleshooting and knowledge sharing
- Developing wrapper scripts for third-party tool authentication
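To make the first activity concrete, here is a minimal sketch of scaffolding a shared slash command. It assumes project commands are Markdown files under `.claude/commands/` and that `$ARGUMENTS` is replaced with whatever the user types after the command, so check the current Claude Code documentation for your version. The `write_slash_command` helper, the `new-migration` name, and the prompt text are hypothetical.

```python
import tempfile
from pathlib import Path

# Hypothetical prompt; adapt the steps to your team's migration workflow.
# Assumption: $ARGUMENTS is filled in with the text typed after the command.
MIGRATION_PROMPT = """\
Create a database migration for: $ARGUMENTS

1. Read the existing migrations and follow their naming convention.
2. Write both the upgrade step and the rollback step.
3. Run the test suite and report any failures before finishing.
"""


def write_slash_command(repo_root: Path, name: str, prompt: str) -> Path:
    """Hypothetical helper: save a prompt as .claude/commands/<name>.md."""
    # Assumption: this is where project-level commands are read from.
    commands_dir = repo_root / ".claude" / "commands"
    commands_dir.mkdir(parents=True, exist_ok=True)
    path = commands_dir / f"{name}.md"
    if path.exists():
        # Refuse to overwrite a command a teammate already wrote.
        raise FileExistsError(f"{path} already exists")
    path.write_text(prompt, encoding="utf-8")
    return path


if __name__ == "__main__":
    # Write into a throwaway directory so the demo touches no real repository.
    with tempfile.TemporaryDirectory() as tmp:
        created = write_slash_command(Path(tmp), "new-migration", MIGRATION_PROMPT)
        print(created.relative_to(tmp))
```

Committing the resulting file means the command is reviewed like any other change and reaches everyone who pulls the repository.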
The pilot phase should surface both opportunities and challenges before you expand access more broadly.
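Authentication for third-party tools is one challenge a pilot may run into early. One possible shape for a wrapper script is sketched here, assuming your organization has some helper command that prints a token to standard output and the tool reads that token from an environment variable. The function names and the `TOOL_API_TOKEN` variable are hypothetical, and the demo commands are stand-ins for real ones.

```python
import os
import subprocess
import sys


def fetch_token(helper_cmd: list[str]) -> str:
    """Hypothetical helper: run a credential command and return its output."""
    result = subprocess.run(helper_cmd, capture_output=True, text=True, check=True)
    token = result.stdout.strip()
    if not token:
        raise RuntimeError("credential helper returned an empty token")
    return token


def run_with_token(
    tool_cmd: list[str],
    helper_cmd: list[str],
    env_var: str = "TOOL_API_TOKEN",  # Hypothetical variable name.
) -> int:
    """Run the tool with the token set only in the child process environment."""
    env = {**os.environ, env_var: fetch_token(helper_cmd)}
    return subprocess.run(tool_cmd, env=env).returncode


if __name__ == "__main__":
    # Stand-in for a real credential helper: prints a fake token.
    helper = [sys.executable, "-c", "print('demo-token')"]
    # Stand-in for a real tool: exits 0 only if the variable is set.
    tool = [
        sys.executable,
        "-c",
        "import os, sys; sys.exit(0 if os.environ.get('TOOL_API_TOKEN') else 1)",
    ]
    print("exit code:", run_with_token(tool, helper))
```

Passing the token through the child's environment keeps it out of prompts and command-line arguments, as long as the wrapped tool does not print it.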
Launch with a hackathon
Once the pilot has produced working techniques, consider uniting your organization with a kickoff event rather than a phased rollout where teams wait for access. Your pilot users can share the techniques and prompts they've developed while everyone experiments together.
This format helps demonstrate capabilities in a low-stakes environment. Engineers who are skeptical about AI assistance often change their perspective after hands-on experience. The collaborative atmosphere also surfaces creative applications your pilot group may not have considered.
Keep the event accessible and energizing. Food helps with both attendance and morale.
Scale through internal expertise
As more people use the tools, your pilot group transitions to an advisory role. They can run workshops, create educational content, and serve as resources when others encounter challenges.
This approach tends to work better than external training programs because internal champions understand your specific environment and can provide relevant examples from actual projects. They speak your organization's language and know your particular pain points.
Using CLAUDE.md files effectively
CLAUDE.md files document repository conventions, environment setup, and project-specific behaviors. Their value grows when shared systematically across teams.
Create project-level files: Check a CLAUDE.md file into your repository root. This ensures everyone working on the project inherits the same configuration and context automatically.
Treat like documentation: Update CLAUDE.md files when architectural decisions change or new patterns emerge. Include these updates in pull requests alongside code changes.
Include in onboarding: Make reviewing the project's CLAUDE.md file part of your developer onboarding checklist. New team members should understand both the codebase and how to use Claude Code within that context.
Consider branch variations: For projects with significantly different patterns across branches, maintain branch-specific CLAUDE.md content that reflects each context.
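One way to back up the "treat like documentation" practice is a pull request check that reminds authors when architecture-related files change but CLAUDE.md does not. This is a rough sketch, assuming you can get the list of changed paths (for example from `git diff --name-only`). The function name and the watched paths are hypothetical.

```python
# Hypothetical paths whose changes often reflect an architectural decision.
WATCHED_PREFIXES = ("docs/adr/", "migrations/", "infra/")


def claude_md_reminder(
    changed_files: list[str],
    watched: tuple[str, ...] = WATCHED_PREFIXES,
) -> list[str]:
    """Return watched files that changed without a root CLAUDE.md update."""
    if "CLAUDE.md" in changed_files:
        return []  # The author already updated the shared context.
    return [path for path in changed_files if path.startswith(watched)]


if __name__ == "__main__":
    # Example paths for illustration only.
    changed = ["infra/queue.tf", "src/app.py"]
    for path in claude_md_reminder(changed):
        print(f"Reminder: {path} changed. Does CLAUDE.md need an update?")
```

A reminder is probably a better fit than a blocking check, since many changes to these paths won't affect the conventions CLAUDE.md describes.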
A typical project-level file might cover development environment requirements, testing and code standards, key architectural patterns, and current focus areas. This creates living documentation that keeps Claude Code aligned with your evolving practices.
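To give teams a consistent starting point, you could generate a skeleton covering those four areas and let each team edit it by hand. The sketch below is only an illustration: the `render_claude_md` helper, the project name, and every bullet are hypothetical placeholders to replace with your own conventions.

```python
# Hypothetical content: replace every bullet with your project's real rules.
SECTIONS = {
    "Development environment": [
        "Install dependencies with `make setup`.",
    ],
    "Testing and code standards": [
        "Run `make test` before proposing a change.",
        "Add a test for every bug fix.",
    ],
    "Key architectural patterns": [
        "Route database access through the repository layer.",
    ],
    "Current focus areas": [
        "Migrating the billing module off the legacy job runner.",
    ],
}


def render_claude_md(project: str, sections: dict[str, list[str]]) -> str:
    """Hypothetical helper: build Markdown with one heading per section."""
    lines = [f"# {project}"]
    for heading, bullets in sections.items():
        lines += ["", f"## {heading}"]
        lines += [f"- {item}" for item in bullets]
    return "\n".join(lines) + "\n"


if __name__ == "__main__":
    print(render_claude_md("example-service", SECTIONS))
```

Short, concrete bullets tend to be easier to keep current than long prose, which matters most for the focus areas section because it changes often.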
Measuring impact
Pilots need clear success criteria. "How do we measure ROI?" remains a central question for driving adoption beyond early enthusiasts.
Lines of code written captures activity but not necessarily value, so teams track several other indicators:
Sprint throughput: Teams with established DevOps practices can correlate adoption timing with changes in feature delivery speed.
Task completion time: Measure how long standard tasks take before and after implementation. This granular view shows where agentic coding provides the most value.
Migration velocity: Track time required to modernize legacy systems. Faster migrations free engineering resources for other priorities.
Developer satisfaction: Survey engineers about time spent on repetitive versus creative work. Job satisfaction matters for retention and productivity.
Onboarding duration: Measure how quickly new hires reach meaningful productivity. Shorter ramps reduce training costs and improve team capacity sooner.
Cross-functional efficiency: Track how often other teams need dedicated engineering support for prototyping and testing. Reduced dependencies can indicate broader technical capability.
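Of these indicators, task completion time is one of the easier ones to compute. Here is a small sketch, assuming you can export hours per completed task, grouped by task type, for the periods before and after adoption. The function name, task types, and numbers are hypothetical placeholders, not real results.

```python
from statistics import median


def time_saved(
    before: dict[str, list[float]],
    after: dict[str, list[float]],
) -> dict[str, float]:
    """Hypothetical helper: fractional drop in median hours per task type.

    Positive values mean the task got faster; negative values mean slower.
    """
    report = {}
    # Compare only task types that appear in both periods.
    for task in sorted(before.keys() & after.keys()):
        if not before[task] or not after[task]:
            continue  # No samples, so there is nothing to compare.
        baseline = median(before[task])
        report[task] = (baseline - median(after[task])) / baseline
    return report


if __name__ == "__main__":
    # Placeholder hours for illustration only.
    before = {"add endpoint": [6, 8, 10], "write tests": [4, 4, 5]}
    after = {"add endpoint": [4, 6, 7], "write tests": [2, 2, 3]}
    for task, saved in time_saved(before, after).items():
        print(f"{task}: {saved:.0%} less time")
```

The median keeps one unusually long task from dominating the result. A before-and-after comparison still shows correlation rather than cause, so read it alongside the other indicators.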
Claude Code includes Activity Metrics that track lines of code accepted, suggestion acceptance rates, daily active users and sessions, organization-wide and per-user spending, and individual developer metrics.
Sometimes the most persuasive measure is the simplest: concrete examples of tasks that now take a fraction of the previous time. When you can point to specific, meaningful efficiency gains, the value becomes self-evident.
Common adoption challenges
Several predictable issues emerge during agentic coding rollouts. Addressing them proactively improves outcomes:
Scope tasks appropriately
New users sometimes give agentic tools overly broad tasks without sufficient context, leading to frustrating results. Test-driven development provides helpful structure and clear success criteria.
Start by writing tests that define what success looks like: required functionality, edge cases, and error handling. Then implement features incrementally, writing just enough code to make one test pass at a time. For authentication, you might begin with basic login validation, then add password hashing, then session management.
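The first two authentication steps might end up looking like this minimal sketch, where each test was written before the code that satisfies it. All function names are hypothetical, and PBKDF2 from the standard library with 600,000 iterations is an assumption chosen to keep the example self-contained, not a security recommendation for your system.

```python
import hashlib
import hmac
import os


# Step 1 test: basic login validation.
def test_rejects_blank_credentials() -> None:
    assert not validate_login_input("   ", "secret")
    assert not validate_login_input("ada", "")
    assert validate_login_input("ada", "secret")


# Step 2 test: password hashing, added only after step 1 passed.
def test_hash_round_trip() -> None:
    salt, digest = hash_password("secret")
    assert verify_password("secret", salt, digest)
    assert not verify_password("wrong", salt, digest)


def validate_login_input(username: str, password: str) -> bool:
    """Hypothetical step 1 code: require a non-blank username and a password."""
    return bool(username.strip()) and bool(password)


def _derive(password: str, salt: bytes) -> bytes:
    # Assumption: PBKDF2-HMAC-SHA256 with 600,000 iterations.
    return hashlib.pbkdf2_hmac("sha256", password.encode("utf-8"), salt, 600_000)


def hash_password(password: str) -> tuple[bytes, bytes]:
    """Hypothetical step 2 code: return a random salt and the derived digest."""
    salt = os.urandom(16)
    return salt, _derive(password, salt)


def verify_password(password: str, salt: bytes, digest: bytes) -> bool:
    # compare_digest avoids leaking information through comparison timing.
    return hmac.compare_digest(_derive(password, salt), digest)


if __name__ == "__main__":
    test_rejects_blank_credentials()
    test_hash_round_trip()
    print("both steps pass")
```

Session management would follow the same rhythm: a new failing test first, then only the code that test requires.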
Run tests after each step and review the changes before proceeding. Claude Code can help analyze test results, but wait until current functionality works before expanding scope.
Add new requirements gradually by writing tests first, then implementing to pass them. This prevents scope creep and maintains quality.
Use focused commands like "write tests for user registration" followed by "implement the registration logic to pass these tests" rather than requesting everything at once.
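That loop of prompting, testing, and reviewing can be sketched as a small driver. It assumes three callbacks you would supply yourself: `send_prompt` passes a request to the tool, `tests_pass` runs your suite, and `approve` records a human review. These names and the `Step` type are hypothetical and are not part of Claude Code.

```python
from dataclasses import dataclass
from typing import Callable


@dataclass
class Step:
    """Hypothetical unit of work: one focused prompt."""

    prompt: str
    expect_pass: bool  # False right after writing new tests, True after implementing.


def run_steps(
    steps: list[Step],
    send_prompt: Callable[[str], None],
    tests_pass: Callable[[], bool],
    approve: Callable[[Step], bool],
) -> list[str]:
    """Run steps in order and return the prompts that completed."""
    completed = []
    for step in steps:
        send_prompt(step.prompt)
        if tests_pass() != step.expect_pass:
            break  # Unexpected test state: stop before expanding scope.
        if not approve(step):
            break  # The reviewer rejected the changes.
        completed.append(step.prompt)
    return completed


if __name__ == "__main__":
    plan = [
        Step("write tests for user registration", expect_pass=False),
        Step("implement the registration logic to pass these tests", expect_pass=True),
    ]
    # Stand-ins: the suite fails after step one and passes after step two.
    results = iter([False, True])
    done = run_steps(plan, print, lambda: next(results), lambda step: True)
    print(f"{len(done)} of {len(plan)} steps completed")
```

Expecting a failure after the test-writing step is deliberate: new tests that pass before any implementation exists are probably not checking the new behavior.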
Provide adequate context
Vague descriptions like "this isn't working" or "the button is too big" don't give the AI enough information to help effectively. Be specific:
- Share complete error information: full error messages, stack traces, and the specific action that triggered the issue. Copy terminal output or browser console errors directly into your session.
- Document your environment, including operating system, language versions, framework details, and relevant dependencies. The AI needs this context to provide accurate solutions.
- For UI issues, take screenshots and describe precisely what's wrong: "the login button extends 20 pixels beyond the container border on mobile screens" rather than "the button looks weird."
- Specify expected versus actual behavior clearly: "Expected: API returns 200 status with user data. Actual: Returns 401 with 'invalid token' message."
- Include relevant file contents, such as the specific code, configuration, or data related to your issue.
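Much of this context can be gathered automatically. As a sketch for a Python project, the hypothetical `build_report` helper below collects the action, expected and actual behavior, environment, stack trace, and file contents into text you can paste into a session. The layout and the demo error are assumptions for illustration.

```python
import platform
import traceback
from importlib.metadata import PackageNotFoundError, version
from pathlib import Path
from typing import Iterable


def package_version(name: str) -> str:
    """Return the installed version of a dependency, if there is one."""
    try:
        return version(name)
    except PackageNotFoundError:
        return "not installed"


def build_report(
    action: str,
    expected: str,
    actual: str,
    error: BaseException,
    packages: Iterable[str] = (),
    files: Iterable[Path] = (),
) -> str:
    """Hypothetical helper: assemble a paste-ready problem description."""
    trace = traceback.format_exception(type(error), error, error.__traceback__)
    parts = [
        f"Action: {action}",
        f"Expected: {expected}",
        f"Actual: {actual}",
        f"OS: {platform.platform()}",
        f"Python: {platform.python_version()}",
    ]
    parts += [f"Dependency {name}: {package_version(name)}" for name in packages]
    parts.append("Stack trace:\n" + "".join(trace))
    # Append the full text of each file named by the caller.
    parts += [f"File {path}:\n{path.read_text(encoding='utf-8')}" for path in files]
    return "\n".join(parts)


if __name__ == "__main__":
    try:
        int("abc")  # Stand-in for the code that failed.
    except ValueError as exc:
        print(build_report("submit user ID 'abc'", "validation message", "crash", exc))
```

Review the report before pasting it, since configuration files and stack traces can contain secrets.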
Develop effective prompting habits
Communicating clearly with AI tools takes practice. Many developers expect the tool to read their minds and get frustrated when results miss the mark.
Consider whether a colleague would understand your request. If not, anticipate the questions they'd ask and provide that information upfront.
Structure requests with high-level goals first, then add implementation details. "Build a REST API for user management" followed by specific endpoints and requirements works better than mixing everything together.
Use specific technical language instead of vague terms. "Optimize the database query to reduce response time from 2 seconds to under 500ms" beats "make it faster."
Show what success looks like with concrete examples. "Follow this existing API pattern [paste code]" or "Use this coding style [share guide]" provides clearer direction than abstract requirements.
Break complex work into sequential prompts: "Create the database schema," then "implement product catalog API," then "add shopping cart functionality." Each prompt should focus on one clear objective.
Start simple and refine iteratively. "Create a basic user login form" followed by "add input validation" then "implement password strength requirements" tends to work better than specifying everything at once.
Give specific feedback on output. "The error handling is too generic. Add specific validation for email format and password length" guides improvement better than "fix the validation."
Reference previous work explicitly when building on earlier steps: "Using the authentication middleware from earlier, now add role-based permissions."
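Several of these habits can be captured in a reusable template that puts the goal first and refuses requests with no measurable success criterion. This is one possible sketch: the `build_prompt` helper, its fields, and the sample endpoint and roles are hypothetical, and the wording is a starting point to adjust for your team.

```python
def build_prompt(
    goal: str,
    details: list[str],
    success: str,
    builds_on: str = "",
    example: str = "",
) -> str:
    """Hypothetical helper: goal first, then context, details, and success."""
    if not success.strip():
        raise ValueError("state what success looks like before sending")
    lines = [f"Goal: {goal}"]
    if builds_on:
        lines.append(f"Build on: {builds_on}")  # Reference earlier work explicitly.
    lines.append("Details:")
    lines += [f"- {item}" for item in details]
    if example:
        lines.append(f"Follow this example:\n{example}")  # Show a concrete pattern.
    lines.append(f"Done when: {success}")
    return "\n".join(lines)


if __name__ == "__main__":
    # Sample values for illustration only.
    print(build_prompt(
        goal="Add role-based permissions",
        details=["Support admin and member roles", "Protect DELETE /users"],
        success="members receive a 403 on DELETE /users and existing tests pass",
        builds_on="the authentication middleware from earlier",
    ))
```

Filling in the success line is often the useful part: if it is hard to write, the task may need to be split into smaller prompts.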
Moving forward
Agentic coding shifts software development from writing every line to guiding implementation. Organizations that see good results focus on building foundations rather than rushing deployment.
Start with a focused pilot group. Develop internal expertise. Build the infrastructure that supports success. Then expand deliberately through events like hackathons and internal champions.
The path from pilot to production requires patience and systematic planning. Organizations that invest in this foundation tend to see meaningful returns: faster development, higher engineer satisfaction, and capacity to tackle previously difficult projects.
FAQ
To start using Claude Code, set up an API key and follow the documentation, which walks you through making requests and handling responses.
Claude offers natural language understanding, context awareness, and the ability to generate coherent, contextually relevant text. It can be used for applications such as chatbots and content creation.
Agentic coding tools like Claude Code can work for extended periods while maintaining context and building on previous work. Rakuten's seven-hour autonomous refactoring session demonstrates sustained technical work without human intervention. How long a session runs depends on your task complexity and project requirements.
Claude Code fits into your existing development workflows through the terminal. You can adopt it gradually, starting with specific tasks like testing or documentation before expanding to complete feature development.