Operate Claude Managed Agents inside your security perimeter

Introducing self-hosted Claude Managed Agents. You can now run agents in your own environment, in your cloud or on-premises. You host the agents, credentials, and session history, and you choose where requests to Claude are sent.

  • Product: Claude Platform, Claude Managed Agents
  • Date: November 12, 2026
  • Reading time: 5 min

Self-hosted Claude Managed Agents is now available in private beta. Developers can build agents that work directly in their company's code and internal systems, and run those agents in their own environment.

Self-hosting is a new way to run Managed Agents, a suite of composable APIs for building and deploying autonomous agents. Managed Agents provides the agent harness, sandboxes, credential handling, and session history needed to get long-running agents into production.

Run your agent control plane in your own environment

We first launched Managed Agents as a hosted service on the Claude Platform, where Anthropic runs the infrastructure for you. We then added self-hosted sandboxes for teams that needed their code to stay in their own environment.

Since then, agents have become more capable and are taking on more critical work, like fixing broken builds, testing releases, triaging alerts, and working through bug backlogs. They run unattended on your code and need access to your internal systems. When agents have that level of access, some teams want the whole service in their own environment, not just the sandbox. Until now, that meant building the platform themselves.

With self-hosted Managed Agents, every part of the service, including the harness, sandboxes, credentials, and session history, runs in your own cloud or on-premises. You operate the Managed Agents server, its database, and the workers where agents run their shell and file tools. Model requests go where you choose: directly to Anthropic, to your cloud provider (Amazon Bedrock, Google's Agent Platform, or Microsoft Foundry), or to your own gateway. Your developers still build agents with the same core APIs as the hosted Managed Agents service.
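
One way to picture this layout is to list the components you operate and ask which of their hosts sit outside your network. The sketch below is a simplified model, not the product's configuration format: the Deployment class, its fields, and the corp.internal URLs are the example's own placeholders.

```python
from dataclasses import dataclass, replace
from urllib.parse import urlsplit


@dataclass(frozen=True)
class Deployment:
    """Hypothetical settings, not the real Managed Agents config schema."""

    server_url: str               # the Managed Agents server you operate
    database_url: str             # its database
    worker_urls: tuple[str, ...]  # workers that run shell and file tools
    model_url: str                # where requests to Claude are sent

    def external_hosts(self, internal_suffix: str) -> set[str]:
        """Return every configured host that is outside the internal domain."""
        urls = (self.server_url, self.database_url, *self.worker_urls, self.model_url)
        hosts = {urlsplit(url).hostname or "" for url in urls}
        return {host for host in hosts if not host.endswith(internal_suffix)}


# All *.corp.internal names are made-up placeholders.
direct = Deployment(
    server_url="https://agents.corp.internal",
    database_url="db://db.corp.internal/agents",
    worker_urls=("https://worker-1.corp.internal", "https://worker-2.corp.internal"),
    model_url="https://api.anthropic.com",
)

# The same layout, with model requests sent to your own gateway.
via_gateway = replace(direct, model_url="https://llm-gateway.corp.internal")

print(direct.external_hosts(".corp.internal"))       # {'api.anthropic.com'}
print(via_gateway.external_hosts(".corp.internal"))  # set()
```

In the gateway case, model traffic still has to reach Claude, but in this model the gateway becomes the single place where that outbound hop happens.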

Session history is stored in your own database. If your organization has zero data retention (ZDR) in place with Anthropic, it applies to these requests to Claude just as it does to any other Messages API call.
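
To make the storage side concrete, here is a minimal sketch of session history kept as ordered events in a database you control. SQLite, the SessionStore class, the table layout, and the event names are assumptions chosen to keep the example self-contained; they are not the schema Managed Agents uses.

```python
import json
import sqlite3


class SessionStore:
    """Hypothetical append-only store for session events."""

    def __init__(self, path: str = ":memory:") -> None:
        self.db = sqlite3.connect(path)
        # Assumed schema: one row per event, ordered by an increasing id.
        self.db.execute(
            "CREATE TABLE IF NOT EXISTS events ("
            " id INTEGER PRIMARY KEY AUTOINCREMENT,"
            " session_id TEXT NOT NULL,"
            " kind TEXT NOT NULL,"
            " payload TEXT NOT NULL)"
        )

    def append(self, session_id: str, kind: str, payload: dict) -> None:
        # The connection context manager commits on success and rolls back on error.
        with self.db:
            self.db.execute(
                "INSERT INTO events (session_id, kind, payload) VALUES (?, ?, ?)",
                (session_id, kind, json.dumps(payload)),
            )

    def history(self, session_id: str) -> list[tuple[str, dict]]:
        """Return one session's events in the order they were written."""
        rows = self.db.execute(
            "SELECT kind, payload FROM events WHERE session_id = ? ORDER BY id",
            (session_id,),
        )
        return [(kind, json.loads(payload)) for kind, payload in rows]


store = SessionStore()
store.append("s1", "tool_call", {"command": "make test"})
store.append("s2", "tool_call", {"command": "git status"})
store.append("s1", "tool_result", {"exit_code": 0})
print(store.history("s1"))
```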

Diagram 1: self-hosted Claude Managed Agents

Designed for agent security

When an agent works unattended in your code and systems, you can't rely on a person checking every step, so the limits have to be built into the system itself. That's why agent security starts with architecture, and why we designed Managed Agents around four principles. They apply whether Anthropic hosts everything, you host just the sandbox, or you host the whole service.

The brain and the hands are split

The harness (the brain) calls Claude, and the sandbox (the hands) runs the agent's code. The two are separate by design: the agent loop, session history, and vault secrets all stay outside the sandbox. This split also means an agent doesn't depend on a single sandbox surviving its whole run. Sandboxes start only when a tool needs one, and session history is kept as an event log that outlives them.
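
A toy version of this split might look like the following. The Harness, Sandbox, and SandboxLost classes, the event shapes, and the scripted stand-in for Claude are all hypothetical, and the sandbox here only pretends to run commands rather than isolating anything. The point is where the state lives.

```python
from typing import Callable, Optional


class SandboxLost(Exception):
    """Hypothetical error raised when a sandbox dies mid-run."""


class Sandbox:
    """The hands: a disposable stand-in that holds no history or secrets."""

    def __init__(self) -> None:
        self.alive = True

    def run(self, command: str) -> str:
        if not self.alive:
            raise SandboxLost(command)
        return f"ran: {command}"  # simulated output, nothing is executed


class Harness:
    """The brain: owns the agent loop and the event log."""

    def __init__(self, model: Callable[[list], dict]) -> None:
        self.model = model
        self.events: list[dict] = []
        self.sandbox: Optional[Sandbox] = None  # not started until a tool needs it
        self.sandboxes_started = 0

    def _start_sandbox(self) -> Sandbox:
        self.sandbox = Sandbox()
        self.sandboxes_started += 1
        return self.sandbox

    def call_tool(self, command: str) -> str:
        sandbox = self.sandbox or self._start_sandbox()
        try:
            return sandbox.run(command)
        except SandboxLost:
            # The log survives, so record the loss and retry in a fresh sandbox.
            self.events.append({"type": "sandbox_replaced"})
            return self._start_sandbox().run(command)

    def step(self) -> bool:
        """Run one turn of the loop; return False once the model is finished."""
        action = self.model(self.events)
        self.events.append(action)
        if action["type"] == "final":
            return False
        output = self.call_tool(action["command"])
        self.events.append({"type": "tool_result", "output": output})
        return True


def scripted_model(events: list) -> dict:
    """Stand-in for Claude: picks the next action from the event log alone."""
    commands = ["make lint", "make test"]
    done = sum(event["type"] == "tool_result" for event in events)
    if done < len(commands):
        return {"type": "tool_call", "command": commands[done]}
    return {"type": "final", "text": "done"}


harness = Harness(scripted_model)
harness.step()                 # the first tool call starts a sandbox
harness.sandbox.alive = False  # simulate the sandbox dying mid-run
while harness.step():
    pass
print(harness.sandboxes_started)  # 2
```

The sketch retries blindly. A production harness would also need to restore the working files and decide whether a command is safe to repeat.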

Credentials stay out of the sandbox

Vaults are designed to keep credentials out of the sandbox. For Model Context Protocol (MCP) tools and supported API calls, a proxy outside the sandbox adds the credential to the outgoing request. With self-hosted Managed Agents, you can also store credentials in your own secrets manager.
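
The general pattern can be sketched as a proxy step that binds each credential to a host and attaches it after the request leaves the sandbox. The CredentialProxy class, bearer-token authentication, the HTTPS-only rule, the hostnames, and the dictionary standing in for a secrets manager are assumptions, not details of the actual proxy.

```python
from typing import Callable
from urllib.parse import urlsplit
from urllib.request import Request


class CredentialProxy:
    """Hypothetical proxy logic that would run outside the sandbox."""

    def __init__(self, lookup: Callable[[str], str], bindings: dict[str, str]) -> None:
        self._lookup = lookup      # fetches a secret by name
        self._bindings = bindings  # maps a host to the secret it may receive

    def prepare(self, url: str, headers: dict[str, str]) -> Request:
        """Build the outbound request, adding the credential bound to its host."""
        parts = urlsplit(url)
        secret_name = self._bindings.get(parts.hostname or "")
        if parts.scheme != "https" or secret_name is None:
            raise PermissionError(f"no credential may be sent to {url}")

        # Drop any Authorization header the sandbox tried to supply itself.
        clean = {k: v for k, v in headers.items() if k.lower() != "authorization"}
        request = Request(url, headers=clean)
        # An unredirected header is not copied onto a redirected request.
        token = self._lookup(secret_name)
        request.add_unredirected_header("Authorization", f"Bearer {token}")
        return request


# Placeholder for a vault or your own secrets manager.
secrets_manager = {"tracker-token": "example-secret"}
proxy = CredentialProxy(
    lookup=secrets_manager.__getitem__,
    bindings={"tracker.example.com": "tracker-token"},
)

sandbox_headers = {"Accept": "application/json"}  # all the sandbox provides
outbound = proxy.prepare("https://tracker.example.com/issues", sandbox_headers)
print(outbound.has_header("Authorization"))  # True
print("Authorization" in sandbox_headers)    # False
```

Binding each secret to a host matters because it stops code in the sandbox from asking the proxy to send a token somewhere else.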

Network access can be limited

You can limit each environment to a list of allowed hosts, and requests to any other host are blocked. For an agent that fixes broken builds, that list might be just your git host and your package registry. When you host the sandbox yourself, you set the same limits in your own firewall.
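
As a rough illustration of the deny-by-default rule, the sketch below checks outbound URLs against an allowlist for that build-fixing agent. The hostnames, the is_allowed helper, and exact-match semantics are assumptions; real enforcement belongs at the network layer, such as your firewall, and not in code the agent can modify.

```python
from urllib.parse import urlsplit

# Hypothetical allowlist: a git host and a package registry.
ALLOWED_HOSTS = frozenset({"git.example.com", "packages.example.com"})


def is_allowed(url: str, allowed: frozenset[str] = ALLOWED_HOSTS) -> bool:
    """Allow a request only if its host exactly matches an allowlist entry."""
    # hostname is lowercased and excludes any port or user:password@ prefix.
    host = urlsplit(url).hostname
    if host is None:
        return False
    return host.rstrip(".") in allowed  # ignore a trailing DNS root dot


print(is_allowed("https://git.example.com/team/app.git"))       # True
print(is_allowed("https://git.example.com.evil.example.net/"))  # False
print(is_allowed("https://git.example.com@evil.example.net/"))  # False
```

Comparing the parsed host exactly, instead of checking a prefix or substring, is what rejects the two look-alike URLs.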

Every session leaves a full record

Managed Agents records every step an agent takes, including each tool call it makes and the result that comes back. You can export the record over OpenTelemetry to the monitoring tools you already use and review agent activity alongside the rest of your systems.

Get started

Self-hosted Claude Managed Agents is now available in private beta. Contact your Anthropic account team to request access, or read the docs to learn more.
