Self-service data analytics in Slack: how Anthropic deploys Claude Tag for ad-hoc questions

  • Product: Claude Tag
  • Authors: Clement Peng, Lily Zhao
  • Date: August 13, 2026
  • Reading time: 2 min

In our previous post, we described how we enabled Claude to answer data analytics questions with ~95% accuracy through three primary artifacts:

  • A governed semantic layer;
  • A set of skill files that encode our analytical conventions; and
  • An evaluation suite to measure performance.

That post focused on Claude Code (the primary development surface for our data scientists and data engineers) and on best practices for improving agentic accuracy.

This post discusses how the data team at Anthropic brings that foundation to where the rest of the company works: Slack. Our data analytics agent there is built on Claude Tag (public beta). Anyone can ask it data-related questions and receive answers backed by the same governed definitions analysts use.

[Figure: Fictional recreation of a Claude Tag conversation for illustrative purposes. Details, names, and tools are not real.]

Best practices for deploying a data analytics agent in Slack

Making an agent accurate and deploying it where non-analysts can use it turned out to be two quite different problems. We won’t rehash the accuracy recommendations from our prior post; they still apply here.

Instead, we’ll cover the five most important lessons we learned over the past year about deploying a data analytics agent in Slack, including how to think about distribution, permissions, freshness, and observability.

Refresh skills as often as you refresh your data models

You can teach Claude to do a task in line with your style and requirements by using a skill: a markdown file of natural-language instructions, plus supporting files Claude can reference when needed.

The single most important architectural decision we made was to treat skill files as served content, refreshed continuously, rather than something shipped once and forgotten.

Data models can change several times a day: a column gets renamed, a metric definition is corrected, or a table is deprecated. Every one of those changes needs to reach the relevant skill file quickly. If Claude is reading last Tuesday's copy of the skill, it gives last Tuesday's wrong answer with full confidence.
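
To make this kind of drift concrete, here is a minimal sketch of a check that compares a skill file against the current schema. It assumes skills cite columns as table.column in backticks; that convention, the function name, and the table and column names are all hypothetical and are not from our setup.

```python
import re

# Assumption: skills cite columns as `table.column` inside backticks.
REFERENCE = re.compile(r"`(\w+)\.(\w+)`")


def stale_references(skill_text: str, schema: dict[str, set[str]]) -> list[str]:
    """Return cited columns whose table or column is absent from the schema."""
    return sorted({
        f"{table}.{column}"
        for table, column in REFERENCE.findall(skill_text)
        if column not in schema.get(table, set())
    })


# Hypothetical schema after "signups" was renamed to "signup_count".
schema = {"signups_daily": {"day", "region", "signup_count"}}
skill = "Sum `signups_daily.signups` grouped by `signups_daily.region`."

print(stale_references(skill, schema))  # ['signups_daily.signups']
```

A check like this catches renamed columns and dropped tables, but not a corrected metric definition, where every name still resolves and only the meaning has changed.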

Stale answers are especially damaging in Slack because the data consumer is cut off from the context they need to judge the response. They aren’t looking at a dashboard with trend lines or related metrics that can guide their “sniff test.” They may receive just one or two data points, and if it's not data they look at regularly, they are likely to accept a confidently wrong answer.

To keep up with these changes, Claude Tag's runtime mounts our data repo's skills/ directory and re-reads it on every conversation. The skill files are just markdown on disk; the agent reads them the same way it would read any project file.
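
The re-read pattern can be sketched as a loader that is called at the start of each conversation and keeps no cache. This is an illustration of the idea, not Claude Tag's runtime: the function name, the file name, and the use of a content hash as a version are assumptions.

```python
import hashlib
import tempfile
from pathlib import Path


def load_skills(skills_dir: Path) -> dict[str, dict[str, str]]:
    """Read every markdown file from disk. Call once per conversation; do not cache."""
    skills = {}
    for path in sorted(skills_dir.rglob("*.md")):
        text = path.read_text(encoding="utf-8")
        # Assumption: a short content hash serves as the skill's version.
        version = hashlib.sha256(text.encode("utf-8")).hexdigest()[:12]
        skills[path.relative_to(skills_dir).as_posix()] = {
            "text": text,
            "version": version,
        }
    return skills


# A temporary directory stands in for the mounted skills/ directory.
with tempfile.TemporaryDirectory() as tmp:
    skills_dir = Path(tmp)
    skill_file = skills_dir / "warehouse.md"  # hypothetical file name

    skill_file.write_text("Use the signups column.", encoding="utf-8")
    first = load_skills(skills_dir)  # conversation 1

    skill_file.write_text("Use the signup_count column.", encoding="utf-8")
    second = load_skills(skills_dir)  # conversation 2 sees the edit

print(second["warehouse.md"]["text"])  # Use the signup_count column.
```

With no cache in the loader, freshness depends only on how quickly the mounted directory tracks the repo.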

Give the agent skills beyond knowing what to query

Our first instinct when deploying the agent on Claude Tag was to write a “knowledge skill,” which teaches Claude which tables to use and how our semantic layer is organized, and call it a day. We quickly found that this approach produces correct numbers but stops short of useful insights.

Most data consumers ask open-ended, ambiguous questions like "what's driving this dip?", "can you forecast where this lands at month-end?", or "show me this data as a funnel." Answering those requires the agent to know not just where the data is but how an analyst would work with it.

So alongside the knowledge skill, we mounted additional analytics (or runbook) skills, including:

  • Forecasting: when and how to fit a simple trend, seasonality assumptions, and when to refuse because a series is too short or too noisy.
  • Cohort and retention analysis: standard cohort definitions, the retention curve template reported to leadership, and any gotchas (left-censoring, survivorship) that trip up naive implementations.
  • Funnel analysis: the canonical stage definitions for key product funnels, so "where are users dropping off in onboarding?" is consistent across responses.
  • Charting: visualization conventions like which chart type to use for which question, color palettes, and when a table is clearer than a plot.
  • Analytical writing: how to structure a finding (TL;DR first, number, mechanism, caveat), and the level of hedging that’s appropriate given the degree of confidence.
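
As one example of what a runbook skill pins down, the forecasting convention above (fit a simple trend, refuse when the series is too short or too noisy) could look like the sketch below. It uses an ordinary least-squares line and ignores seasonality; both thresholds, the noise measure, and the function name are assumptions chosen for illustration.

```python
from math import sqrt
from statistics import mean
from typing import Optional

MIN_POINTS = 14            # assumed cutoff for "too short"
MAX_RELATIVE_ERROR = 0.10  # assumed cutoff for "too noisy"


def forecast_trend(series: list[float], steps_ahead: int) -> tuple[Optional[float], str]:
    """Extrapolate a least-squares line, or refuse and give the reason."""
    n = len(series)
    if n < MIN_POINTS:
        return None, f"refused: {n} points, need at least {MIN_POINTS}"

    xs = range(n)
    x_bar, y_bar = mean(xs), mean(series)
    sxx = sum((x - x_bar) ** 2 for x in xs)
    sxy = sum((x - x_bar) * (y - y_bar) for x, y in zip(xs, series))
    slope = sxy / sxx
    intercept = y_bar - slope * x_bar

    # Residual standard error, with n - 2 degrees of freedom for a fitted line.
    squared_error = sum((y - intercept - slope * x) ** 2 for x, y in zip(xs, series))
    residual_error = sqrt(squared_error / (n - 2))
    if residual_error > MAX_RELATIVE_ERROR * abs(y_bar):
        return None, "refused: too noisy around the trend"

    # The last observed point sits at x = n - 1.
    return intercept + slope * (n - 1 + steps_ahead), "ok"


steady = [100 + 2 * day for day in range(14)]  # made-up series
print(forecast_trend(steady, 7))  # (140.0, 'ok')
print(forecast_trend(steady[:5], 7))  # (None, 'refused: 5 points, need at least 14')
```

Returning the reason alongside the refusal gives the agent something specific to tell the person who asked.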

Your data team likely has these conventions already; they usually live in someone's head and are only occasionally documented. Writing them down as skills ensures Claude applies them as consistently as your data scientists would.
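
Funnels show why an unwritten convention matters. The sketch below assumes one possible rule, that a user counts at a stage only after appearing in every earlier stage; the rule, the stage names, and the user IDs are hypothetical.

```python
# Hypothetical canonical stages for an onboarding funnel.
ONBOARDING_STAGES = ["signed_up", "verified_email", "created_project"]


def funnel(users_by_stage: dict[str, set[str]], stages: list[str]) -> list[tuple[str, int, float]]:
    """Return (stage, users, conversion from the previous stage) for each stage."""
    rows = []
    previous = None
    for stage in stages:
        reached = users_by_stage.get(stage, set())
        if previous is None:
            current, rate = reached, 1.0
        else:
            # Assumed convention: keep only users counted at the previous stage.
            current = previous & reached
            rate = len(current) / len(previous) if previous else 0.0
        rows.append((stage, len(current), rate))
        previous = current
    return rows


users_by_stage = {
    "signed_up": {"u1", "u2", "u3", "u4"},
    "verified_email": {"u1", "u2", "u3"},
    "created_project": {"u1", "u4"},  # u4 skipped verification
}

for stage, count, rate in funnel(users_by_stage, ONBOARDING_STAGES):
    print(f"{stage}: {count} ({rate:.0%})")
# signed_up: 4 (100%)
# verified_email: 3 (75%)
# created_project: 1 (33%)
```

Counting u4 at the last stage would report two users instead of one. Either choice can be defended, but if the skill doesn't state it, two answers to the same question can disagree.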

Connect to business context, not just the warehouse

Even this combination of knowledge skills and runbook skills is not always enough to answer a question. When someone asks "why did sign-ups drop on Tuesday?", the answer often isn’t in the data model, but rather is frequently spread across Slack threads, incident trackers, release notes, and docs.

To account for these gaps, we wire Claude Tag into our internal knowledge index, which catalogs documents, discussions, and events across the company. When the agent sees a metric move, it can search that index for contemporaneous context: an incident opened that morning, a feature flag flipped, a competitor announcement someone shared in a channel.

The answer now would look like "sign-ups dropped 12% Tuesday: there was a payment-service incident open 9-11am that morning, and the dip is concentrated in the affected region."
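
One simple way to read "contemporaneous" is as a time-overlap filter over index entries. The sketch below assumes each entry has a start and end time and uses an in-memory list in place of a real index; the entry shape, the 12-hour lookback, the dates, and the titles are all hypothetical.

```python
from dataclasses import dataclass
from datetime import datetime, timedelta


@dataclass(frozen=True)
class IndexEntry:
    """Hypothetical shape of a knowledge-index record."""
    title: str
    start: datetime
    end: datetime  # equal to start for point-in-time events


def contemporaneous(
    entries: list[IndexEntry],
    window_start: datetime,
    window_end: datetime,
    lookback: timedelta = timedelta(hours=12),  # assumed: causes can precede the dip
) -> list[IndexEntry]:
    """Return entries overlapping the window (widened by lookback), oldest first."""
    earliest = window_start - lookback
    hits = [e for e in entries if e.start <= window_end and e.end >= earliest]
    return sorted(hits, key=lambda e: e.start)


index = [
    IndexEntry("payment-service incident", datetime(2026, 8, 11, 9), datetime(2026, 8, 11, 11)),
    IndexEntry("feature flag flipped", datetime(2026, 8, 10, 18), datetime(2026, 8, 10, 18)),
    IndexEntry("older release notes", datetime(2026, 8, 3, 10), datetime(2026, 8, 3, 10)),
]

found = contemporaneous(index, datetime(2026, 8, 11), datetime(2026, 8, 12))
print([e.title for e in found])  # ['feature flag flipped', 'payment-service incident']
```

Overlap in time only yields candidates. A follow-up query, such as checking whether the dip is concentrated in the affected region, is what supports one candidate over another.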

If your organization has a knowledge graph, internal search, or even just well-organized incident and changelog feeds, these are the highest-leverage sources you can connect after the warehouse itself. You can also let Claude Tag read key Slack channels for context.

Permission the service account deliberately

Claude Tag queries your warehouse as a service account, not as the human who asked the question. That's the right design (you don't want every Slack user to need direct warehouse credentials), but it means everyone who can mention the bot has the bot's data access. There is no per-user row-level security: anyone in the channel can ask about anything the service account can read.

We approach this in five ways, and we recommend taking it seriously because it’s easy to get wrong and hard to undo:

1. Scope the service account to governed data only. At Anthropic, Claude Tag's service account can read the semantic layer's output tables and the curated marts that feed them. It cannot read raw event streams, staging schemas, or anything in a personal sandbox. If a question requires data outside that boundary, the agent says so rather than guessing. That is also the right user experience because data outside the governed layer hasn't been validated.

2. Classify PII at the column level and deny the service account PII clearance. Governed data isn’t automatically PII-safe (e.g., a curated table can still carry an email address). We maintain a data catalog with column-level lineage, so every column’s origin and downstream flow are known. When new columns land, Claude scans them and flags likely PII candidates for human review. A human then applies the classification in the column’s metadata, and lineage propagates that label to derived tables. Because Claude Tag’s service account holds no PII clearance, the warehouse’s column-level access controls make PII columns invisible to the agent. It can query the table, but the sensitive columns simply aren’t readable.

3. Document the connection path in the skill itself. Our warehouse skill has a dedicated section on how the agent connects (via CLI, direct API, or an MCP server) and exactly how authentication works for each path. This prosaic detail makes the difference between the agent failing cleanly ("I can't reach the warehouse from this surface; here's why") and failing confusingly (a query that silently runs against the wrong project, or an auth prompt relayed somewhere it shouldn't be). When the connection mechanics are in the skill, the agent can explain its own constraints.

4. Treat Claude’s channel membership as an access grant. Adding Claude Tag to a Slack channel effectively grants that channel's members read access to whatever the agent can query. We made this explicit: a data-team member adds Claude to a channel, and the data team owns the list of channels.

5. Label every query. Every warehouse query Claude Tag runs carries labels identifying the surface, the conversation, and the requesting user (where Slack provides it). Labels don't enforce anything at query time, but they provide cost attribution and an audit trail (you can determine after the fact who asked the question that scanned 4 TB).
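
The label propagation in item 2 can be pictured as a graph traversal over column lineage. This is a minimal sketch, assuming lineage is available as a map from each column to the columns derived from it; the column names and helper functions are hypothetical, and the final filter only imitates what the warehouse's access controls enforce.

```python
from collections import deque


def propagate_pii(lineage: dict[str, list[str]], classified: set[str]) -> set[str]:
    """Breadth-first walk that labels every column downstream of a PII column."""
    labeled = set(classified)
    queue = deque(classified)
    while queue:
        for derived in lineage.get(queue.popleft(), []):
            if derived not in labeled:  # visit each column once
                labeled.add(derived)
                queue.append(derived)
    return labeled


def readable_columns(columns: list[str], pii: set[str]) -> list[str]:
    """Columns visible to an account with no PII clearance."""
    return [column for column in columns if column not in pii]


# Hypothetical lineage: source column -> columns derived from it.
lineage = {
    "staging.users.email": ["marts.users.email"],
    "marts.users.email": ["semantic.accounts.owner_email"],
    "staging.users.country": ["semantic.accounts.country"],
}

# A human classifies the source column once; the label flows downstream.
pii = propagate_pii(lineage, {"staging.users.email"})
accounts = ["semantic.accounts.country", "semantic.accounts.owner_email"]
print(readable_columns(accounts, pii))  # ['semantic.accounts.country']
```

This version is deliberately conservative: an aggregate derived from a PII column (a count of distinct emails, say) would also be labeled until a human decides otherwise.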

Our general posture is that a data analytics agent in Slack is a shared read replica of your governed warehouse, and we try to scope it as such.
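
Items 1, 4, and 5 can be combined into a small pre-flight step, sketched here under the assumption that the referenced tables are known before the query runs. The schema names, channel name, label keys, and function are hypothetical, and the in-code allowlists are our illustration rather than a Claude Tag feature.

```python
from typing import Optional

GOVERNED_SCHEMAS = {"semantic", "marts"}  # hypothetical governed layer
APPROVED_CHANNELS = {"data-questions"}    # hypothetical list owned by the data team


def prepare_query(
    tables: list[str],
    channel: str,
    conversation_id: str,
    user: Optional[str] = None,
) -> dict[str, str]:
    """Check channel and table scope, then return labels to attach to the query."""
    if channel not in APPROVED_CHANNELS:
        raise PermissionError(f"channel not approved: {channel}")

    # Assumption: tables are written as schema.table.
    outside = sorted(t for t in tables if t.split(".", 1)[0] not in GOVERNED_SCHEMAS)
    if outside:
        raise PermissionError(f"outside the governed layer: {', '.join(outside)}")

    labels = {"surface": "slack", "conversation": conversation_id}
    if user is not None:  # the requesting user is not always available
        labels["requesting_user"] = user
    return labels


print(prepare_query(["semantic.signups"], "data-questions", "c-123", "u-9"))
# {'surface': 'slack', 'conversation': 'c-123', 'requesting_user': 'u-9'}

try:
    prepare_query(["raw.events"], "data-questions", "c-123")
except PermissionError as error:
    print(error)  # outside the governed layer: raw.events
```

A check like this gives the agent a clear refusal to relay. The actual security boundary should remain the service account's grants in the warehouse.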

Instrument every answer

Determining whether the agent gave a sufficient answer is not something you can eyeball.

We log a structured event for every question Claude Tag handles. The event includes:

  • Which skill files were loaded and at what version;
  • Whether the user reacted with 👍/👎 or replied with a correction; and
  • Any open data quality warnings on the tables it touched. We also surface these warnings in the answer's footer, so a stale-data alert appears next to the number rather than staying invisible.
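
A minimal sketch of such an event and the warning footer might look like this. The field names, footer wording, and sample values are assumptions, not our production schema.

```python
import json
from dataclasses import asdict, dataclass, field
from typing import Optional


@dataclass
class AnswerEvent:
    """Hypothetical per-question log record."""
    conversation_id: str
    domain: str
    skill_versions: dict[str, str]   # skill file -> version loaded
    tables: list[str]
    reaction: Optional[str] = None   # "up", "down", or None
    corrected: bool = False          # user replied with a correction
    quality_warnings: list[str] = field(default_factory=list)


def render_answer(body: str, event: AnswerEvent) -> str:
    """Append open data quality warnings as a footer under the answer."""
    if not event.quality_warnings:
        return body
    footer = "\n".join(f"Data quality warning: {w}" for w in event.quality_warnings)
    return f"{body}\n\n{footer}"


event = AnswerEvent(
    conversation_id="c-123",
    domain="growth",
    skill_versions={"warehouse.md": "v1"},
    tables=["semantic.signups"],
    quality_warnings=["semantic.signups is stale"],
)

log_line = json.dumps(asdict(event))  # one JSON object per question
print(render_answer("Sign-ups dropped 12% on Tuesday.", event))
```

Reactions and corrections arrive after the answer is posted, so in practice those fields would be updated or joined in later using the conversation ID.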

This telemetry feeds two views. One tracks adoption: the fraction of agent queries that route through the governed layer rather than ad hoc SQL, broken out by surface and domain. The other tracks correctness, measured by the rate of 👎 reactions and corrections by domain; this is our online proxy for accuracy between eval runs.
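
Both views are grouped rates over the logged events, which can be sketched with one helper. The sketch assumes each event carries a single flag for whether it used the governed layer; the field names and the sample events are made up.

```python
from collections import defaultdict
from typing import Callable


def rate_by(events: list[dict], keys: tuple[str, ...], matches: Callable[[dict], bool]) -> dict:
    """Fraction of events satisfying `matches`, grouped by the given keys."""
    hits, totals = defaultdict(int), defaultdict(int)
    for event in events:
        group = tuple(event[key] for key in keys)
        totals[group] += 1
        if matches(event):
            hits[group] += 1
    return {group: hits[group] / total for group, total in totals.items()}


# Hypothetical events and field names.
FIELDS = ("surface", "domain", "governed", "reaction", "corrected")
events = [dict(zip(FIELDS, row)) for row in [
    ("slack", "growth", True, "up", False),
    ("slack", "growth", True, None, False),
    ("slack", "growth", True, "down", False),
    ("slack", "growth", False, None, True),
    ("slack", "revenue", True, "up", False),
]]

adoption = rate_by(events, ("surface", "domain"), lambda e: e["governed"])
negative = rate_by(events, ("domain",), lambda e: e["reaction"] == "down" or e["corrected"])

print(adoption)  # {('slack', 'growth'): 0.75, ('slack', 'revenue'): 1.0}
print(negative)  # {('growth',): 0.5, ('revenue',): 0.0}
```

The second rate only counts errors someone noticed and reported, which is why it works as a proxy rather than a replacement for evals.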

The adoption metric turned out to be the single most actionable number we tracked. When it dips for a domain, it almost always means either a skill file has drifted or a new class of questions has appeared that the semantic layer doesn't cover.

How this accelerates self-service analytics adoption

Claude Tag threads become the new meeting

Our most effective Claude Tag threads usually have multiple people in them, contributing ideas and context while Claude handles the legwork.

For example, a data team member asked Claude why a revenue dashboard was taking a few minutes longer than usual to load. Claude discovered that query results weren't being cached and that a bug was slowing their delivery to the page.

Claude notified the dashboard owner, who decided to fix the cache immediately and handle the bug separately.

The owner then asked which other dashboards had slowed, and it turned out dozens were affected by the same caching error. Claude wrote the caching fix, the data team member reviewed it, and all affected dashboards were back to full speed in less than an hour.

[Figure: Fictional recreation of a Claude Tag conversation for illustrative purposes. Incident details, names, and tools are not real.]

These threads are open, which helps in two ways. People reading along pick up context (what broke, why, how it got fixed) without anyone writing a summary for them. More importantly, they don't have to remain passive readers: anyone who knows something useful can jump in and contribute, the way the team members did in the example above.

So keep the agent in shared channels and keep the work in threads instead of DMs; the thread then doubles as a reviewable historical record.

Claude Tag handles repetitive tasks

A lot of data work is recurring: pipeline health checks, KPI monitoring, and so on. You can ask Claude to create loops that handle these tasks on a schedule or in response to unusual changes. Some data-specific examples we’ve implemented include:

  • Proactive readouts: Claude provides a summary before a weekly standup: what moved last week, how it compares to the week prior, and what’s worth noting.
  • Test monitoring: When we’re monitoring a launch or an experiment, Claude provides readouts multiple times a day. During one recent experiment, it noticed the settings had changed partway through and helped us fix the problem early.
  • Observability: Other loops monitor our pipelines and dashboards. If a pipeline fails, Claude starts investigating, drafts a fix, and pings the person on call. If a KPI moves unexpectedly, Claude proposes likely explanations (a holiday effect? an upstream data change?) and checks them before anyone opens a dashboard.
  • Triage: Another loop tracks our data questions channel. For each new question, it makes a call: answer it directly, start a deeper investigation, or bring in a human. By the time someone from the data team checks, most of the work is already done.
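
The KPI half of the observability loop has a simple shape: detect an unusual move, then test candidate explanations. The sketch below swaps in a fixed rule (more than three standard deviations from same-weekday history) and two lookup checks for steps Claude would reason through; the rule, names, dates, and values are all assumptions.

```python
from datetime import date
from statistics import mean, stdev
from typing import Callable, Optional


def explain_move(
    day: date,
    value: float,
    same_weekday_history: list[float],  # needs at least two values for stdev
    checks: dict[str, Callable[[date], bool]],
    threshold: float = 3.0,  # assumed cutoff, in standard deviations
) -> Optional[list[str]]:
    """Return None if the KPI looks normal, else the explanations whose check passed."""
    baseline = mean(same_weekday_history)
    spread = stdev(same_weekday_history)
    if abs(value - baseline) <= threshold * spread:
        return None
    return [name for name, check in checks.items() if check(day)]


# Hypothetical calendars standing in for real lookups.
holidays = {date(2026, 7, 3)}
upstream_changes = {date(2026, 8, 11)}
checks = {
    "holiday effect": lambda day: day in holidays,
    "upstream data change": lambda day: day in upstream_changes,
}

history = [1000, 1020, 980, 1010]  # made-up values for previous Tuesdays
print(explain_move(date(2026, 8, 11), 880, history, checks))  # ['upstream data change']
print(explain_move(date(2026, 8, 11), 995, history, checks))  # None
```

An empty list means the move is unusual and none of the checks explain it, which is a reasonable point to bring in a human.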

Claude can also help design the loop. Ask @Claude what repetitive jobs it’s seen in your channels and how it can help.

Stepping in when needed

You can allow Claude to be more proactive in any channel you choose, reading along and stepping in when help is needed. In one of our data channels over the last month, Claude Tag answered more than 75% of the questions people posted, typically within a minute or two, even without being mentioned.

For example, an Anthropic team member asked in a public channel whether a dashboard included a new usage category. Within 90 seconds, Claude explained how the data was defined, confirmed the new segment was missing, proposed a fix, and drafted a PR. A data scientist reviewed and approved it. Claude then merged the PR and refreshed the dashboard.

[Figure: Fictional recreation of a Claude Tag conversation for illustrative purposes. Incident details, names, and tools are not real.]

Getting started

If you've already done the work from our first post, the Slack deployment is mostly plumbing, though the order is important:

  1. Permissions first. Decide what the service account can read before you write a line of agent code. It's much easier to widen access later than to claw it back.
  2. Distribution second. Choose between mounting the repo and serving skills over MCP, then verify freshness end-to-end: change a skill file and confirm Claude Tag picks it up within your SLA.
  3. Telemetry from day one. You will not retroactively instrument month-old conversations. Log the structured event on the very first question.
  4. Knowledge index when you can. The warehouse answers what; your internal docs and incident feeds answer why. Wire them in as soon as the data path is stable.
  5. Analytics skills last. Create the data-access skill first and then let real questions inform which analyst skills (forecasting, cohorts, funnels) your co-workers actually need.
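
The freshness check in step 2 can be sketched as a canary test: write a unique marker into a skill file, then poll until the agent's view contains it. The function and its read_agent_view callback are hypothetical; in a real deployment the callback would have to fetch whatever skill text the agent actually loads, and the edit would go through your normal repo workflow.

```python
import tempfile
import time
import uuid
from pathlib import Path
from typing import Callable, Optional


def measure_freshness(
    skill_file: Path,
    read_agent_view: Callable[[], str],  # hypothetical hook into the agent's view
    sla_seconds: float,
    poll_seconds: float = 1.0,
) -> Optional[float]:
    """Return seconds until the edit is visible, or None if the SLA is missed."""
    original = skill_file.read_text(encoding="utf-8")
    canary = f"canary-{uuid.uuid4().hex}"
    start = time.monotonic()
    skill_file.write_text(f"{original}\n{canary}\n", encoding="utf-8")
    try:
        while True:
            seen = canary in read_agent_view()
            elapsed = time.monotonic() - start
            if elapsed > sla_seconds:
                return None
            if seen:
                return elapsed
            time.sleep(poll_seconds)
    finally:
        skill_file.write_text(original, encoding="utf-8")  # remove the canary


with tempfile.TemporaryDirectory() as tmp:
    skill = Path(tmp) / "warehouse.md"  # hypothetical file name
    skill.write_text("Use the governed tables.", encoding="utf-8")
    cached = skill.read_text(encoding="utf-8")

    # A reader that goes back to disk sees the edit; a cached copy never does.
    fresh = measure_freshness(skill, lambda: skill.read_text(encoding="utf-8"), 5.0, 0.05)
    stale = measure_freshness(skill, lambda: cached, 0.2, 0.05)
    restored = skill.read_text(encoding="utf-8")

print(fresh is not None, stale)  # True None
```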

This article was written by Clement Peng and Lily Zhao, members of Anthropic's Data Science and Data Engineering team, with contributions from Josh Cherry and Michael Segner.
