Introducing Claude Whiteboards, Claude Sheets, and Claude Data

Now you can brainstorm on whiteboards, build sheets, and share data directly in Claude.

  • Product: Claude apps
  • Date: November 10, 2026
  • Reading time: 6 min

Today we’re launching Claude Whiteboards and Claude Sheets in beta, and Claude Dashboards becomes generally available as Claude Data. Whiteboards is a shared board where your team brainstorms with Claude, Sheets is a spreadsheet Claude builds and edits with you, and Claude Data adds data stories, certified queries, and live sharing. All three are available on all paid plans.

Until now, working with Claude on a project often meant moving the output to another tool, where Claude couldn’t follow progress and changes live. Now your documents, boards, sheets, and dashboards can stay in Claude, where your team can keep editing them together. When you’re ready, you can bring the outputs directly into our partners’ tools and continue working there.

Claude Whiteboards

Many people use Claude as a thought partner, but brainstorming with it has typically meant copy-pasting the results elsewhere before you could collaborate with your coworkers. Now you can talk through a messy plan out loud, and Claude can turn it into a board with a timeline, owners, and dates, so you and your team can collaborate in real time. In a retro meeting, for example, everyone can add their notes, and Claude can group them by theme and draft action items for each person. You can focus on any part of the board by dragging a box around it and asking Claude questions. When you’re done brainstorming, Claude can turn the board into a doc or deck, or bring it into tools like Lucid, Miro, or Vani by Zoho, where you can continue working on it with your team.

Claude Sheets

Claude can now generate spreadsheets with tabs, formulas, formatting, and drop-downs, often from a single prompt, such as a request for a campaign tracker or a hiring budget. It can edit cells directly, outlining each new edit so you can track changes. You can also share sheets with your team, so you, your teammates, and Claude can work on them together.

For now, sheets offer basic spreadsheet functionality, and we are working on adding more. When you need the full functionality of Excel, you can export your file to .xlsx or CSV, or use Claude for Excel. You can also continue working in partner tools, including Airtable, Asana, monday.com, and Smartsheet.

Claude Data

Claude Dashboards launched in beta in October, enabling teams to ask quick questions of their company’s data in tools like Amazon Redshift, BigQuery, and ClickHouse. Starting today, it’s generally available as Claude Data. We changed the name because companies use their data for more than dashboards, and the product now covers more of that work. Certified queries and live sharing are in beta. Here are some ways teams can use Claude Data:

  • Create certified definitions of metrics. Your data team can certify the queries everyone should use, so you don’t end up building or working from dashboards with conflicting data. Charts built on these metrics carry a "certified" badge.
  • Craft stories from data. Claude can draft data stories or narrated videos from your metrics for you to review before sharing.
  • Share current numbers with everyone. With live sharing, your colleagues can see up-to-date numbers when they open a shared dashboard, even if they don’t have access to the connectors that keep that data current. Viewers see the results of the queries you’ve approved, and can’t run others with your access.
  • Match your look and feel. Claude Data now supports design systems.
  • Get faster loading with caching. Previously, a dashboard reloaded its data every time it was opened. Now dashboards support caching, and you can set a refresh cadence for each one.
  • Track changes over time. Claude Data now has tracked changes, so you can see who has made edits and roll back to a specific version if needed.

Our partners for Claude Data include Amplitude, Mixpanel, Omni, PostHog, Sigma, and ThoughtSpot.

Work in your other tools, too

Starting today, interactive connectors can open as full apps beside your conversation or in full screen, so you can work in tools like Adobe, Atlassian, Box, and Notion yourself, or ask Claude to make changes with you.

Getting started

Claude Whiteboards, Sheets, and Data work on web, desktop, and mobile. Claude Data needs a data connector, such as a warehouse or CRM.

For admins: On Team plans, all three are on by default. On Enterprise plans, Claude Whiteboards and Sheets are off by default, and Claude Data turns on by default on November 20, 2026. You can change these anytime in Organization settings > Artifacts.
