Introducing Agent Skills
Update: We've added organization-wide management for skills and a directory featuring partner-built skills, and we've published Agent Skills as an open standard for cross-platform portability. (December 18, 2025)
Claude can now use Skills to improve how it performs specific tasks. Skills are folders that include instructions, scripts, and resources that Claude can load when needed.
Claude will only access a skill when it's relevant to the task at hand. When used, skills make Claude better at specialized tasks like working with Excel or following your organization's brand guidelines.
You've already seen Skills at work in Claude apps, where Claude uses them to create files like spreadsheets and presentations. Now, you can build your own skills and use them across Claude apps, Claude Code, and our API.
How Skills work
While working on tasks, Claude scans available skills to find relevant matches. When one matches, Claude loads only the information and files it needs, so it stays fast while drawing on specialized expertise.
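To make the scan-then-load idea concrete, here is a minimal sketch, not Claude's actual mechanism. It assumes each skill folder holds a SKILL.md that opens with simple name and description lines between --- markers. The helpers read_metadata and load_relevant and the two sample skills are hypothetical, and plain keyword overlap stands in for Claude's own judgment of relevance.

```python
import tempfile
from pathlib import Path


def read_metadata(skill_md: Path) -> dict:
    """Hypothetical helper: parse only the header (assumed 'key: value' lines)."""
    meta = {}
    with skill_md.open(encoding="utf-8") as f:
        if f.readline().strip() != "---":
            return meta  # no header, so nothing to match on
        for line in f:
            if line.strip() == "---":
                break  # stop before the instructions
            key, _, value = line.partition(":")
            meta[key.strip()] = value.strip()
    return meta


def load_relevant(skills_dir: Path, task: str) -> dict:
    """Hypothetical helper: return full text only for skills that match."""
    task_words = set(task.lower().split())
    loaded = {}
    for skill_md in sorted(skills_dir.glob("*/SKILL.md")):
        meta = read_metadata(skill_md)
        # Stand-in for model judgment: any shared word longer than 3 letters.
        words = {w for w in meta.get("description", "").lower().split() if len(w) > 3}
        if task_words & words:
            name = meta.get("name", skill_md.parent.name)
            loaded[name] = skill_md.read_text(encoding="utf-8")
    return loaded


# Demo with two made-up skills in a throwaway directory.
with tempfile.TemporaryDirectory() as tmp:
    samples = {"excel": "Build Excel spreadsheets", "brand": "Apply brand guidelines"}
    for name, description in samples.items():
        folder = Path(tmp) / name
        folder.mkdir()
        (folder / "SKILL.md").write_text(
            f"---\nname: {name}\ndescription: {description}\n---\nDetailed steps.\n",
            encoding="utf-8",
        )
    loaded = load_relevant(Path(tmp), "Make quarterly spreadsheets")

print(list(loaded))  # ['excel']
```

Every skill costs a short header to scan, but only the matching one has its full instructions loaded.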
Skills are:
- Composable: Skills stack together. Claude automatically identifies which skills are needed and coordinates their use.
- Portable: Skills use the same format everywhere. Build once, use across Claude apps, Claude Code, and the API.
- Efficient: Claude loads only what's needed, when it's needed.
- Powerful: Skills can include executable code for tasks where traditional programming is more reliable than token generation.
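As an illustration of that last point, a finance skill might bundle a small script like this one so that totals are computed rather than generated token by token. It's a sketch: the find_mismatches function, the column names, and the sample rows are all made up.

```python
import csv
import io
from decimal import Decimal


def find_mismatches(csv_text: str) -> list:
    """Hypothetical check: invoices where total != quantity * unit_price."""
    mismatches = []
    for row in csv.DictReader(io.StringIO(csv_text)):
        # Decimal avoids binary floating-point error in currency amounts.
        expected = Decimal(row["quantity"]) * Decimal(row["unit_price"])
        if expected != Decimal(row["total"]):
            mismatches.append(row["invoice"])
    return mismatches


# Made-up data: A-2 has transposed digits (7 * 4.35 is 30.45, not 30.54).
sample = (
    "invoice,quantity,unit_price,total\n"
    "A-1,3,19.99,59.97\n"
    "A-2,7,4.35,30.54\n"
)
print(find_mismatches(sample))  # ['A-2']
```

The same input always produces the same answer, which is what makes code a good fit for checks like this.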
Think of Skills as custom onboarding materials that let you package expertise, making Claude a specialist on what matters most to you. For a technical deep-dive on the Agent Skills design pattern, architecture, and development best practices, read our engineering blog.
Skills work with every Claude product
Claude apps
Skills are available to Pro, Max, Ultra, Team, and Enterprise users. We provide skills for common tasks like document creation, examples you can customize, and the ability to create your own custom skills.

Claude automatically invokes relevant skills based on your task, with no manual selection needed. You'll even see skills in Claude's chain of thought as it works.
Creating skills is simple. The "skill-creator" skill provides interactive guidance: Claude asks about your workflow, generates the folder structure, formats the SKILL.md file, and bundles the resources you need. No manual file editing required.
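If you're curious what the resulting folder might look like, this sketch builds one by hand. It is not what skill-creator runs. The scaffold_skill function is a hypothetical helper for illustration.

```python
import json
import tempfile
from pathlib import Path


def scaffold_skill(parent: Path, name: str, description: str, instructions: str) -> Path:
    """Hypothetical helper: create a skill folder with a SKILL.md file."""
    root = parent / name
    for subfolder in ("scripts", "references"):
        (root / subfolder).mkdir(parents=True)
    # Header fields; quoting keeps a colon in the description harmless.
    header = f"---\nname: {name}\ndescription: {json.dumps(description)}\n---\n"
    (root / "SKILL.md").write_text(header + "\n" + instructions + "\n", encoding="utf-8")
    return root


with tempfile.TemporaryDirectory() as tmp:
    skill = scaffold_skill(
        Path(tmp),
        "brand-guidelines",
        "Apply our brand colors and fonts to documents",
        "Use the fonts and colors listed in references/.",
    )
    layout = sorted(p.name for p in skill.iterdir())
    skill_text = (skill / "SKILL.md").read_text(encoding="utf-8")

print(layout)  # ['SKILL.md', 'references', 'scripts']
```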
Enable Skills in Settings. For Team and Enterprise users, admins must first enable Skills organization-wide.
Claude Developer Platform (API)
Agent Skills, which we often call simply Skills, can now be added to Messages API requests. The new /v1/skills endpoint gives developers programmatic control over custom skill versioning and management. Skills require the Code Execution Tool beta, which provides the secure environment they need to run.
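A Messages API request that pairs a skill with code execution might be assembled like the sketch below. The build_request function is hypothetical, and the key and model values are placeholders.

```python
import json
import urllib.request

API_URL = "https://api.anthropic.com/v1/messages"


def build_request(api_key: str, model: str, prompt: str, skill_id: str):
    """Hypothetical helper: build (but don't send) a request that uses one skill."""
    body = {
        "model": model,
        "max_tokens": 4096,
        # Attach an Anthropic-created skill.
        "container": {
            "skills": [{"type": "anthropic", "skill_id": skill_id, "version": "latest"}]
        },
        # Skills need code execution.
        "tools": [{"type": "code_execution_20250825", "name": "code_execution"}],
        "messages": [{"role": "user", "content": prompt}],
    }
    headers = {
        "x-api-key": api_key,
        "anthropic-version": "2026-10-21",
        "content-type": "application/json",
    }
    data = json.dumps(body).encode("utf-8")
    return urllib.request.Request(API_URL, data=data, headers=headers, method="POST")


# Placeholder credentials; nothing is sent over the network here.
request = build_request("YOUR_API_KEY", "YOUR_MODEL_ID", "Build a budget spreadsheet", "xlsx")
payload = json.loads(request.data)
print(payload["container"]["skills"][0]["skill_id"])  # xlsx
```

With a real key and model ID, passing the request to urllib.request.urlopen would send it.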
Use Anthropic-created skills to have Claude read and generate professional Excel spreadsheets with formulas, PowerPoint presentations, Word documents, and fillable PDFs. Developers can create custom Skills to extend Claude's capabilities for their specific use cases.
Developers can also easily create, view, and upgrade skill versions through the Claude Console.
Explore the documentation, our skills cookbook, or Anthropic Academy to learn more.
"Skills teaches Claude how to work with Box content. Users can transform stored files into PowerPoint presentations, Excel spreadsheets, and Word documents that follow their organization's standards, saving hours of effort."
"Canva plans to leverage Skills to customize agents and expand what they can do. This unlocks new ways to bring Canva deeper into agentic workflows, helping teams capture their unique context and create stunning, high-quality designs effortlessly."
"With Skills, Claude works seamlessly with Notion - taking users from questions to action faster. Less prompt wrangling on complex tasks, more predictable results."
"Skills streamline our management accounting and finance workflows. Claude processes multiple spreadsheets, catches critical anomalies, and generates reports using our procedures. What once took a day, we can now accomplish in an hour."
Claude Code
Skills extend Claude Code with your team's expertise and workflows. Install skills via plugins from the anthropics/skills marketplace, or manually by adding them to ~/.claude/skills, and Claude loads them automatically when relevant. You can share skills with your team through version control. The Claude Agent SDK provides the same Agent Skills support for building custom agents.
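A manual install can be as small as copying a folder. This sketch assumes each skill gets its own subfolder of ~/.claude/skills with SKILL.md at the top level; the install_skill function and the sample skill name are hypothetical.

```python
import shutil
import tempfile
from pathlib import Path

DEFAULT_SKILLS_DIR = Path.home() / ".claude" / "skills"


def install_skill(source: Path, skills_dir: Path = DEFAULT_SKILLS_DIR) -> Path:
    """Hypothetical helper: copy a skill folder into the skills directory."""
    if not (source / "SKILL.md").is_file():
        raise FileNotFoundError(f"{source} has no SKILL.md")
    target = skills_dir / source.resolve().name  # assumed: one subfolder per skill
    # copytree creates missing parents and raises if the target already exists.
    shutil.copytree(source, target)
    return target


# Demo in a throwaway directory so your real ~/.claude/skills is untouched.
with tempfile.TemporaryDirectory() as tmp:
    source = Path(tmp) / "repo" / "release-notes"
    source.mkdir(parents=True)
    (source / "SKILL.md").write_text("Placeholder instructions.\n", encoding="utf-8")
    target = install_skill(source, Path(tmp) / "skills")
    installed = (target.name, (target / "SKILL.md").is_file())

print(installed)  # ('release-notes', True)
```

Failing on an existing folder means a teammate's copy from version control won't silently overwrite your local edits.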
Getting started
- Claude apps: User Guide & Help Center
- API developers: Documentation
- Claude Code: Documentation
- Example Skills to customize: GitHub repository
What's next
We're working toward simplified skill creation workflows and enterprise-wide deployment capabilities, making it easier for organizations to distribute skills across teams.
Keep in mind that this feature lets Claude execute code. That's powerful, but it means you should be mindful about which skills you use: stick to trusted sources to keep your data safe. Learn more.