Skills explained: How Skills compare to prompts, Projects, MCP, and subagents

Skills are an increasingly powerful tool for creating custom AI workflows and agents, but where do they fit in the Claude stack? We explain which tool to use when, and how they all work together.

  • Product: Claude apps, Claude Platform
  • Date: March 5, 2026
  • Reading time: 16 min

Since we introduced Skills, there's been interest in how the components of Claude's agentic ecosystem work together.

Whether you're building workflows in Claude Code, creating enterprise solutions with the API, or getting more done on Claude.ai, knowing which tool to reach for, and when, can change how you work with Claude.

This guide breaks down each building block, explains when to use it, and shows you how to combine the blocks into agentic workflows.

Understanding your agentic building blocks

What are Skills?

Skills are folders containing instructions, scripts, and resources that Claude discovers and loads dynamically when they're relevant to a task. Think of them as specialized training manuals that give Claude expertise in specific domains, from working with Excel spreadsheets to following your organization's brand guidelines.

How Skills work: When Claude encounters a task, it scans the available Skills for relevant matches. Skills use progressive disclosure: each Skill's metadata loads first (~100 tokens), giving Claude just enough information to judge whether the Skill is relevant. The full instructions (<5k tokens) load when it is, and bundled files or scripts load only as required.
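To make the three loading levels concrete, here is a minimal sketch of progressive disclosure. The Skill class, the build_context helper, and the sample Skills are hypothetical, and simple keyword overlap stands in for Claude's own judgment about relevance.

```python
from dataclasses import dataclass, field


@dataclass
class Skill:
    """Hypothetical model of a Skill, one field group per loading level."""
    name: str
    description: str      # level 1: metadata, always loaded
    instructions: str     # level 2: loaded when the Skill matches the task
    resources: dict = field(default_factory=dict)  # level 3: loaded on demand


def keywords(text):
    # Ignore very short words so "a" or "the" never counts as a match.
    return {w for w in text.lower().split() if len(w) > 3}


def build_context(skills, task, needed_files=()):
    # Level 1: every Skill contributes only its name and description.
    context = [f"{s.name}: {s.description}" for s in skills]
    for skill in skills:
        # Assumption: keyword overlap approximates the relevance check.
        if keywords(task) & keywords(skill.description):
            context.append(skill.instructions)  # level 2
            # Level 3: pull in only the bundled files the task asks for.
            context.extend(skill.resources[f] for f in needed_files
                           if f in skill.resources)
    return context


skills = [
    Skill("excel", "Build Excel spreadsheets", "Use named ranges.",
          {"formulas.md": "SUMIFS examples"}),
    Skill("brand", "Apply brand guidelines", "Use the company palette."),
]
print(build_context(skills, "Make an Excel budget"))
```

The brand Skill costs only its one-line description here, and formulas.md stays out of the context until it is explicitly needed.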

When to use Skills: Choose Skills when you need Claude to perform specialized tasks consistently and efficiently. They're ideal for:

  • Organizational workflows: Brand guidelines, compliance procedures, document templates
  • Domain expertise: Excel formulas, PDF manipulation, data analysis
  • Personal preferences: Note-taking systems, coding patterns, research methods

Example: Create a brand guidelines Skill that includes your company's color palette, typography rules, and layout specifications. When Claude creates presentations or documents, it automatically applies these standards without you needing to explain them each time.
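As a rough sketch of what that folder could look like on disk, the script below writes a SKILL.md file with name and description frontmatter, plus one bundled reference file. The Skill name, color, fonts, layout values, and the layout.md file are all placeholder assumptions.

```python
import tempfile
from pathlib import Path

# The frontmatter is the metadata Claude scans; the body is the instructions.
# All brand values below are hypothetical placeholders.
SKILL_MD = """\
---
name: brand-guidelines
description: Apply company colors, typography, and layout rules to presentations and documents.
---

# Brand guidelines

- Primary color: #1A3C5E
- Headings: sans-serif, bold
- Body text: serif, regular
- For slide grids and margins, read layout.md
"""

# A bundled file that is only worth reading when layout details matter.
LAYOUT_MD = "Use a 12-column grid with equal left and right margins.\n"


def create_skill(root: Path) -> Path:
    """Write the Skill folder under root and return its path."""
    folder = root / "brand-guidelines"
    folder.mkdir(parents=True, exist_ok=True)
    (folder / "SKILL.md").write_text(SKILL_MD, encoding="utf-8")
    (folder / "layout.md").write_text(LAYOUT_MD, encoding="utf-8")
    return folder


with tempfile.TemporaryDirectory() as tmp:
    files = sorted(p.name for p in create_skill(Path(tmp)).iterdir())
print(files)  # ['SKILL.md', 'layout.md']
```

The description is worth the most care, since it's what Claude reads when deciding whether the Skill applies.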

Learn more about Skills and check out our growing Skills library.

What are prompts?

Prompts are the natural-language instructions you give Claude during a conversation. They're ephemeral, conversational, and reactive: you provide context and direction in the moment.

When to use prompts: Use prompts for:

  • One-off requests: "Summarize this article"
  • Conversational refinement: "Make that tone more professional"
  • Immediate context: "Analyze this data and identify trends"
  • Ad-hoc instructions: "Format this as a bulleted list"

Example:

Please conduct a comprehensive security review of this code. I'm looking for:

1. Common vulnerabilities including:

  • Injection flaws (SQL, command, XSS, etc.)
  • Authentication and authorization issues
  • Sensitive data exposure
  • Security misconfigurations
  • Broken access control
  • Cryptographic failures
  • Input validation problems
  • Error handling and logging issues

2. For each issue you find, please provide:

  • Severity level (Critical/High/Medium/Low)
  • Location in the code (line numbers or function names)
  • Explanation of why it's a security risk and how it could be exploited
  • Specific fix recommendation with code examples where possible
  • Best practice guidance to prevent similar issues

3. Code context: [Describe what the code does, the language/framework, and the environment it runs in - e.g., "This is a Node.js REST API that handles user authentication and processes payment data"]

4. Additional considerations:

  • Are there any OWASP Top 10 vulnerabilities present?
  • Does the code follow security best practices for [specific framework/language]?
  • Are there any dependencies with known vulnerabilities?

Please prioritize findings by severity and potential impact.

Pro-tip: Prompts are your primary way of interacting with Claude, but they don't persist across conversations. For repeated workflows or specialized knowledge, consider capturing prompts as Skills or project instructions.

When to use a Skill instead: If you find yourself typing the same prompt repeatedly across multiple conversations, it's time to create a Skill. Transform recurring instructions like "review this code for security vulnerabilities using OWASP standards" or "format this analysis with executive summary, key findings, and recommendations" into Skills. This saves you from re-explaining procedures each time and ensures consistent execution.
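One way to apply that rule of thumb is to count how many separate conversations repeat the same prompt. This is a minimal sketch assuming you keep your own log of (conversation ID, prompt) pairs; the log format, the skill_candidates helper, and the threshold of three are hypothetical.

```python
from collections import defaultdict


def skill_candidates(history, min_conversations=3):
    """Return prompts seen in at least min_conversations distinct chats."""
    seen = defaultdict(set)
    for conversation_id, prompt in history:
        # Normalize case and whitespace so trivial variants count as one prompt.
        key = " ".join(prompt.lower().split())
        seen[key].add(conversation_id)
    return sorted(p for p, ids in seen.items() if len(ids) >= min_conversations)


# Hypothetical prompt log.
history = [
    (1, "Review this code using OWASP standards"),
    (2, "review this code  using OWASP standards"),
    (3, "Review this code using OWASP standards"),
    (3, "Summarize this article"),
]
print(skill_candidates(history))  # ['review this code using owasp standards']
```

Counting distinct conversations rather than raw repeats separates recurring procedures from back-and-forth refinement inside a single chat.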

Check out our prompt library, prompting best practices, or our smart prompt maker to get started.

What are Projects?

Available on all paid Claude plans, Projects are self-contained workspaces with their own chat histories and knowledge bases. Each project includes a 200K-token context window, and you can upload documents, provide context, and set custom instructions that apply to all conversations within that project.

How Projects work: Everything you upload to a project's knowledge base becomes available across all chats within that project, and Claude draws on it automatically to give more informed, relevant responses. When project knowledge approaches the context limit, Claude automatically enables Retrieval Augmented Generation (RAG) mode, which retrieves relevant content instead of loading everything and expands capacity by up to 10x.

When to use Projects: Choose Projects when you need:

  • Persistent context: Background knowledge that should inform every conversation
  • Workspace organization: Separate contexts for different initiatives
  • Team collaboration: Shared knowledge and conversation history (on Team and Enterprise plans)
  • Custom instructions: Project-specific tone, perspective, or approach

Example: Create a "Q4 Product Launch" project containing market research, competitor analysis, and product specifications. Every chat in this project has access to this knowledge without you needing to re-upload or re-explain the context.

When to use a Skill instead: Projects give Claude persistent context for a specific body of work, such as your company's codebase, a research initiative, or an ongoing client engagement. Skills teach Claude how to do something. A Project might contain all the background on your product launch, while a Skill could teach Claude your team's writing standards or code review process. If you find yourself copying the same instructions across multiple Projects, that's a signal to create a Skill instead.

Learn more about Projects. In Claude Code, projects now work differently.

What are subagents?

Subagents are specialized AI assistants with their own context windows, custom system prompts, and specific tool permissions. Available in Claude Code and the Claude Agent SDK, subagents handle discrete tasks independently and return results to the main agent.

How subagents work: Each subagent has its own configuration, in which you define what it does, how it approaches problems, and which tools it can access. Claude automatically delegates tasks to a matching subagent based on its description, or you can request a specific subagent by name.
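The two delegation paths (explicit request and description match) can be sketched as follows. The agent descriptions and the choose_subagent helper are hypothetical, and keyword scoring is a stand-in for the model's own decision, not how Claude Code implements it.

```python
import re

# Hypothetical registry mapping subagent names to their descriptions.
AGENTS = {
    "code-reviewer": "Review code for quality and security issues",
    "test-generator": "Write unit tests for new functions",
}


def keywords(text):
    return {w for w in re.findall(r"[a-z]+", text.lower()) if len(w) > 3}


def choose_subagent(request):
    # An explicit mention of a subagent's name takes priority.
    for name in AGENTS:
        if name in request.lower():
            return name
    # Otherwise pick the description with the most keywords in common.
    scores = {name: len(keywords(request) & keywords(desc))
              for name, desc in AGENTS.items()}
    best = max(scores, key=scores.get)
    # None means the main agent keeps the task.
    return best if scores[best] > 0 else None


print(choose_subagent("Check this code for security holes"))  # code-reviewer
print(choose_subagent("Use the test-generator on my code"))   # test-generator
print(choose_subagent("Plan a trip"))                         # None
```

The takeaway carries over to real configurations: a specific description makes automatic delegation more reliable.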

When to use subagents: Use subagents for:

  • Task specialization: Code review, test generation, security audits
  • Context management: Keep the main conversation focused while offloading specialized work
  • Parallel processing: Multiple subagents can work on different aspects simultaneously
  • Tool restriction: Limit specific subagents to safe operations (e.g., read-only access)

Example:

Create a code-reviewer subagent with access to the Read, Grep, and Glob tools but not Write or Edit. When you modify code, Claude automatically delegates the quality and security review to this subagent. Because it can't write or edit files, the review carries no risk of unintended code changes.

When to use a Skill instead: If multiple agents or conversations need the same expertise, like security review procedures or data analysis methods, create a Skill rather than building that knowledge into individual subagents. Skills are portable and reusable, while subagents are purpose-built for specific workflows. Use Skills to teach expertise that any agent can apply; use subagents when you need independent task execution with specific tool permissions and context isolation.
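A minimal sketch of that read-only reviewer is shown below: it renders a definition with YAML frontmatter and models the tools line as an allowlist. The description text, system prompt, and both helper functions are hypothetical; in practice Claude Code enforces the tool restriction itself.

```python
def render_subagent(name, description, tools, prompt):
    """Build a subagent definition: YAML frontmatter plus a system prompt."""
    return (f"---\nname: {name}\ndescription: {description}\n"
            f"tools: {', '.join(tools)}\n---\n{prompt}\n")


def is_allowed(tool, allowed_tools):
    # Allowlist semantics: anything not listed is denied.
    return tool in allowed_tools


READ_ONLY = ["Read", "Grep", "Glob"]  # no Write or Edit
definition = render_subagent(
    "code-reviewer",
    "Review code for quality and security after changes.",  # hypothetical text
    READ_ONLY,
    "You review code and report issues. You never modify files.",
)
print(definition)
print(is_allowed("Grep", READ_ONLY), is_allowed("Edit", READ_ONLY))  # True False
```

In Claude Code, a project-level definition like this would typically be saved as .claude/agents/code-reviewer.md.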

Learn more about subagents.

What is MCP?

MCP creates a universal connection layer between AI applications and your existing tools and data sources.

The Model Context Protocol (MCP) is an open standard for connecting AI assistants to the external systems where data lives: content repositories, business tools, databases, and development environments.

How MCP works: MCP provides a standardized way to connect Claude to your tools and data sources. Instead of building custom integrations for each data source, you build against a single protocol. MCP servers expose data and capabilities; MCP clients (like Claude) connect to these servers.
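To show what building against a single protocol means, here is a toy in-process exchange using MCP's JSON-RPC 2.0 messages tools/list and tools/call. It's a simplified sketch that skips the initialization handshake and transport; the search_docs tool, its data, and the handle function are hypothetical.

```python
import json

DOCS = {"roadmap": "Q4 launch plan"}  # hypothetical data behind the server

TOOLS = [{
    "name": "search_docs",  # hypothetical tool
    "description": "Look up a document by key",
    "inputSchema": {
        "type": "object",
        "properties": {"key": {"type": "string"}},
        "required": ["key"],
    },
}]


def handle(raw):
    """Server side: take one JSON-RPC request string, return a response string."""
    req = json.loads(raw)
    reply = {"jsonrpc": "2.0", "id": req["id"]}
    if req["method"] == "tools/list":
        reply["result"] = {"tools": TOOLS}
    elif req["method"] == "tools/call":
        # Only one tool exists here, so the tool name is not dispatched on.
        key = req["params"]["arguments"]["key"]
        text = DOCS.get(key, "not found")
        reply["result"] = {"content": [{"type": "text", "text": text}]}
    else:
        reply["error"] = {"code": -32601, "message": "Method not found"}
    return json.dumps(reply)


def call(method, params=None, request_id=1):
    """Client side: send a request and decode the response."""
    msg = {"jsonrpc": "2.0", "id": request_id, "method": method,
           "params": params or {}}
    return json.loads(handle(json.dumps(msg)))


listed = call("tools/list")
answer = call("tools/call",
              {"name": "search_docs", "arguments": {"key": "roadmap"}}, 2)
print(answer["result"]["content"][0]["text"])  # Q4 launch plan
```

The client never needs to know what sits behind the server. It discovers tools and calls them the same way whether the backend is a drive, a database, or an internal system.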

When to use MCP: Choose MCP when you need Claude to:

  • Access external data: Google Drive, Slack, GitHub, databases
  • Use business tools: CRM systems, project management platforms
  • Connect to development environments: Local files, IDEs, version control
  • Integrate with custom systems: Your proprietary tools and data sources

Example: Connect Claude to your company's Google Drive via MCP. Claude can then search documents, read files, and reference internal knowledge without manual uploads. The connection persists, so Claude sees updated files automatically.

When to use a Skill instead: MCP connects Claude to data; Skills teach Claude what to do with that data. If you're explaining how to use a tool or follow a procedure, like "when querying our database, always filter by date range first" or "format Excel reports with these specific formulas," that's a Skill. If you need Claude to access the database or Excel files in the first place, that's MCP. Use both together: MCP for connectivity, Skills for procedural knowledge.
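The database example separates cleanly into those two roles. In this sketch an in-memory SQLite table stands in for what an MCP server would expose, and a small function stands in for a script a Skill might bundle; the table, its rows, and both function names are hypothetical.

```python
import sqlite3

# Hypothetical database with made-up rows.
conn = sqlite3.connect(":memory:")
conn.execute("CREATE TABLE orders (day TEXT, region TEXT, amount REAL)")
conn.executemany("INSERT INTO orders VALUES (?, ?, ?)", [
    ("2026-01-05", "EU", 100.0),
    ("2026-02-10", "EU", 250.0),
    ("2026-02-12", "US", 80.0),
])


def run_query(sql, params):
    """Connectivity (the MCP role): run a query, with no opinion on its shape."""
    return conn.execute(sql, params).fetchall()


def regional_total(start, end, region):
    """Procedure (the Skill role): never query without a date range."""
    if not (start and end):
        raise ValueError("a date range is required")
    sql = """
        WITH in_range AS (SELECT * FROM orders WHERE day BETWEEN ? AND ?)
        SELECT COALESCE(SUM(amount), 0) FROM in_range WHERE region = ?
    """
    return run_query(sql, (start, end, region))[0][0]


print(regional_total("2026-02-01", "2026-02-28", "EU"))  # 250.0
```

Swapping the database changes only run_query, while changing the team's querying rule changes only regional_total.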

Learn more about MCP and check out documentation on how to build an MCP server.

How they work together

These building blocks are most useful in combination. Each serves a distinct purpose, so one workflow can draw on background knowledge, live data, reusable procedures, and delegated tasks at the same time.

Comparison: choosing the right tool

| Feature          | Skills                       | Prompts                       | Projects             | Subagents         | MCP                   |
|------------------|------------------------------|-------------------------------|----------------------|-------------------|-----------------------|
| What it provides | Procedural knowledge         | Moment-to-moment instructions | Background knowledge | Task delegation   | Tool connectivity     |
| Persistence      | Across conversations         | Single conversation           | Within project       | Across sessions   | Continuous connection |
| Contains         | Instructions + code + assets | Natural language              | Documents + context  | Full agent logic  | Tool definitions      |
| When it loads    | Dynamically, as needed       | Each turn                     | Always in project    | When invoked      | Always available      |
| Can include code | Yes                          | No                            | No                   | Yes               | Yes                   |
| Best for         | Specialized expertise        | Quick requests                | Centralized context  | Specialized tasks | Data access           |
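The comparison can also be read as a checklist, since one task often needs several building blocks at once. This is a loose sketch of that reading; the need labels and the recommend helper are hypothetical shorthand, not an official decision procedure.

```python
# Hypothetical need labels, each mapped to the block that serves it.
NEED_TO_TOOL = {
    "repeatable_procedure": "Skills",
    "shared_background": "Projects",
    "isolated_task": "Subagents",
    "external_data": "MCP",
}


def recommend(needs):
    """Return every block the task calls for, or Prompts if none apply."""
    tools = [tool for need, tool in NEED_TO_TOOL.items() if need in needs]
    return tools or ["Prompts"]


print(recommend({"external_data", "repeatable_procedure"}))  # ['Skills', 'MCP']
print(recommend(set()))                                      # ['Prompts']
```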

Example agentic workflow: research agent

Let's build a comprehensive research agent that combines multiple building blocks. This example shows how to assemble and activate an agent for competitive analysis.

Step 1: Set up your Project

Create a "Competitive Intelligence" project and upload:

  • Industry reports and market analyses
  • Competitor product documentation
  • Customer feedback from your CRM
  • Previous research summaries

Add project instructions:

Analyze competitors through the lens of our product strategy. Focus on differentiation opportunities and emerging market trends. Present findings with specific evidence and actionable recommendations.

Step 2: Connect data sources via MCP

Enable MCP servers for:

  • Google Drive (to access shared research documents)
  • GitHub (to review competitor open-source repositories)
  • Web search (for real-time market information)
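If you're working in Claude Code, these servers can be listed in a project-level .mcp.json file under an mcpServers key. The sketch below generates such a file's contents; the server names, the commands, and the --stdio argument are placeholders, so substitute whatever your chosen servers document.

```python
import json


def mcp_config(servers):
    """Map {name: [command, *args]} to an mcpServers-style config dict."""
    return {"mcpServers": {
        name: {"command": cmd[0], "args": cmd[1:]}
        for name, cmd in servers.items()
    }}


# Placeholder executables and arguments, not real packages or flags.
config = mcp_config({
    "google-drive": ["your-drive-server", "--stdio"],
    "github": ["your-github-server", "--stdio"],
    "web-search": ["your-search-server"],
})
print(json.dumps(config, indent=2))
```

Keep credentials out of this file if it's checked into version control.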

Step 3: Create specialized Skills

Create a "competitive-analysis" skill:

# My Company GDrive Navigation Skill

## Overview
Optimized search and retrieval strategy for Meridian Tech's Google Drive structure. Use this skill to efficiently locate internal documents, research, and strategic materials.

## Drive Organization

**Top-level structure:**
- `/Strategy & Planning/` - OKRs, quarterly plans, board decks
- `/Product/` - PRDs, roadmaps, technical specs
- `/Research/` - Market research, competitive intel, user studies
- `/Sales & Marketing/` - Case studies, pitch decks, campaign materials
- `/Customer Success/` - Implementation guides, success metrics
- `/Company Ops/` - Policies, org charts, team directories

**Naming conventions:**
- Format: `YYYY-MM-DD_DocumentName_vX`
- Final versions marked with `_FINAL`
- Drafts include `_DRAFT` or `_WIP`

## Search Best Practices

1. **Start broad, then filter** - Use folder context + keywords
2. **Target document owners** - Sales materials from Sales/, not root
3. **Check recency** - Prioritize documents from last 6 months for current strategy
4. **Look for "source of truth"** - Files with `_FINAL`, `_APPROVED`, or in `/Archives/Official/`

## Research Agent Workflow

1. Identify topic category (product, market, customer)
2. Search relevant folder with targeted keywords
3. Retrieve 3-5 most recent/relevant documents
4. Cross-reference with `/Strategy & Planning/` for context
5. Cite sources with file names and dates
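Because Skills can bundle scripts, the naming and recency rules above could be turned into a small ranking helper. This sketch assumes the status marker comes after the version number, treats six months as 183 days, and ranks recency ahead of status; the function and the file names are hypothetical.

```python
import re
from datetime import date, timedelta

# YYYY-MM-DD_DocumentName_vX, then an optional status and file extension.
# Assumption: the status marker follows the version number.
NAME = re.compile(r"^(\d{4}-\d{2}-\d{2})_(.+?)_v(\d+)"
                  r"(?:_(FINAL|APPROVED|DRAFT|WIP))?(?:\.\w+)?$")


def rank_documents(filenames, today, limit=5):
    """Order files by recency, source-of-truth status, date, then version."""
    cutoff = today - timedelta(days=183)  # about six months
    scored = []
    for filename in filenames:
        match = NAME.match(filename)
        if not match:
            continue  # skip files that ignore the naming convention
        created = date.fromisoformat(match.group(1))
        trusted = match.group(4) in ("FINAL", "APPROVED")
        key = (created >= cutoff, trusted, created, int(match.group(3)))
        scored.append((key, filename))
    scored.sort(reverse=True)
    return [filename for _, filename in scored[:limit]]


# Hypothetical search results.
files = [
    "2025-03-01_RivalBrief_v1_FINAL.pdf",
    "2026-02-20_RivalBrief_v3_DRAFT.pdf",
    "2026-02-01_RivalBrief_v2_FINAL.pdf",
    "notes.txt",
]
print(rank_documents(files, date(2026, 3, 5)))
```

With this ordering, a recent final version outranks a newer draft, and both outrank an old final version.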

Step 4: Configure subagents (Claude Code/SDK only)

Create specialized subagents:

market-researcher subagent:

name: market-researcher
description: Research market trends, industry reports, and competitive landscape data. Use proactively for competitive analysis.
tools: Read, Grep, Web-search
---
You are a market research analyst specializing in competitive intelligence.

When researching:
1. Identify authoritative sources (Gartner, Forrester, industry reports)
2. Gather quantitative data (market share, growth rates, funding)
3. Analyze qualitative insights (analyst opinions, customer reviews)
4. Synthesize trends and patterns

Present findings with citations and confidence levels.

technical-analyst subagent:

---
name: technical-analyst
description: Analyze technical architecture, implementation approaches, and engineering decisions. Use for technical competitive analysis.
tools: Read, Bash, Grep
---
You are a technical architect analyzing competitor technology choices.

When analyzing:
1. Review public repositories and technical documentation
2. Assess architecture patterns and technology stack
3. Evaluate scalability and performance approaches
4. Identify technical strengths and limitations

Focus on actionable technical insights that inform our product decisions.
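Before running definitions like these, it can help to check what each tools line really permits. The sketch below parses simple frontmatter and flags tools that can change files; the helpers are hypothetical, the parser handles only flat key: value lines, and the sample uses a shortened version of the technical-analyst text.

```python
# Bash is included because shell commands can modify files.
MUTATING_TOOLS = {"Write", "Edit", "Bash"}


def parse_definition(text):
    """Split a definition into frontmatter fields and the system prompt."""
    if not text.startswith("---\n"):
        raise ValueError("frontmatter must open with ---")
    _, front, prompt = text.split("---\n", 2)
    # Assumption: flat "key: value" lines only, not full YAML.
    fields = dict(line.split(": ", 1) for line in front.strip().splitlines())
    return fields, prompt.strip()


def mutating_tools(text):
    """List the granted tools that could change files."""
    fields, _ = parse_definition(text)
    granted = {tool.strip() for tool in fields["tools"].split(",")}
    return sorted(granted & MUTATING_TOOLS)


analyst = """\
---
name: technical-analyst
description: Analyze technical architecture.
tools: Read, Bash, Grep
---
You are a technical architect analyzing competitor technology choices.
"""
print(mutating_tools(analyst))  # ['Bash']
```

So the technical-analyst isn't read-only even without Write or Edit, which is worth knowing when it inspects third-party repositories.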

Step 5: Activate your research agent

Now ask Claude: "Analyze how our top three competitors are positioning their new AI features and identify gaps we can exploit."

Here's what happens:

  1. Project context loads: Claude accesses your uploaded research documents and follows project instructions
  2. MCP connections activate: Claude searches your Google Drive for recent competitor briefs and pulls GitHub data
  3. Skills engage: The competitive-analysis Skill provides the analytical framework
  4. Subagents execute (in Claude Code): The market-researcher gathers industry data while the technical-analyst reviews technical implementations
  5. Prompts refine: You provide conversational guidance: "Focus especially on enterprise customers in healthcare"
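The five steps above can be sketched as a small pipeline. Every function here is a hypothetical stub rather than a real SDK call, and Claude decides the actual order of operations at run time; the point is how each building block contributes to the brief that the subagents work from.

```python
from concurrent.futures import ThreadPoolExecutor

PROJECT_INSTRUCTIONS = "Focus on differentiation opportunities."
SKILL_FRAMEWORK = "Compare positioning, then list gaps."  # hypothetical text
SUBAGENTS = ["market-researcher", "technical-analyst"]


def mcp_fetch(source, question):
    # Stub for a tool call made over an MCP connection.
    return f"{source} results for: {question}"


def run_subagent(name, brief):
    # Stub: a real subagent would work in its own context and return findings.
    return f"{name} used {len(brief)} inputs"


def research(question, refinement=""):
    brief = [PROJECT_INSTRUCTIONS, question]                              # step 1
    brief += [mcp_fetch(s, question) for s in ("Google Drive", "GitHub")]  # step 2
    brief.append(SKILL_FRAMEWORK)                                         # step 3
    if refinement:
        brief.append(refinement)  # step 5: follow-up guidance on a later run
    with ThreadPoolExecutor() as pool:                                    # step 4
        # Each subagent gets its own copy of the brief and runs concurrently.
        futures = {n: pool.submit(run_subagent, n, list(brief)) for n in SUBAGENTS}
        return {n: f.result() for n, f in futures.items()}


first = research("How do competitors position their AI features?")
refined = research("How do competitors position their AI features?",
                   "Focus especially on enterprise customers in healthcare")
print(first["market-researcher"])    # market-researcher used 5 inputs
print(refined["technical-analyst"])  # technical-analyst used 6 inputs
```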

The result: A competitive analysis that draws on multiple data sources, follows your analytical framework, applies specialized expertise, and keeps its context throughout your research project.

Common questions

How do Skills work?

Skills use progressive disclosure to keep Claude efficient. When working on tasks, Claude first scans Skill metadata (descriptions and summaries) to identify relevant matches. If a Skill matches, Claude loads the full instructions. Finally, if the Skill includes executable code or reference files, those load only when needed.

This architecture means you can have many Skills available without overwhelming Claude's context window. Claude accesses exactly what it needs, when it needs it.
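A back-of-the-envelope calculation shows the size of the saving. It uses the ~100-token metadata figure and treats 5k tokens as the upper bound for instructions; the counts of 50 installed and 2 active Skills are assumptions, and bundled files are ignored.

```python
METADATA_TOKENS = 100       # approximate cost per Skill, always paid
INSTRUCTION_TOKENS = 5_000  # upper bound per Skill, paid only when loaded


def eager_cost(installed):
    """Tokens used if every Skill were loaded in full up front."""
    return installed * (METADATA_TOKENS + INSTRUCTION_TOKENS)


def progressive_cost(installed, active):
    """Tokens used when only the active Skills load their instructions."""
    return installed * METADATA_TOKENS + active * INSTRUCTION_TOKENS


# Hypothetical setup: 50 Skills installed, 2 relevant to the current task.
print(eager_cost(50))           # 255000
print(progressive_cost(50, 2))  # 15000
```

Under these assumptions, loading everything would exceed a 200K-token window, while progressive disclosure uses under a tenth of it.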

Skills vs. subagents: when to use what

Use Skills when: You want capabilities that any Claude instance can load and use. Skills are like training materials: they make Claude better at specific tasks across all conversations.

Use subagents when: You need self-contained, purpose-built agents that handle workflows independently. Subagents are like specialized employees with their own context and tool permissions.

Use them together when: You want subagents with specialized expertise. For example, a code-review subagent can use Skills for language-specific best practices, combining the independence of a subagent with the portable expertise of Skills.

Skills vs. prompts: when to use what

Use prompts when: You're giving one-time instructions, providing immediate context, or having a conversational back-and-forth. Prompts are reactive and ephemeral.

Use Skills when: You have procedures or expertise that you'll need repeatedly. Skills are proactive (Claude decides when to apply them) and persist across conversations.

Use them together when: A recurring task needs case-by-case direction. Let Skills supply the foundational expertise, then use prompts to add the specific context and refinement for each task.

Skills vs. Projects: when to use what

Use Projects when: You need background knowledge and context that should inform all conversations about a specific initiative. Projects provide static reference material that's always available within the project.

Use Skills when: You need procedural knowledge and executable code that activates only when relevant. Skills provide dynamic expertise that loads on demand, saving space in your context window.

Use them together when: You want both persistent context and specialized capabilities. For example, pair a "Product Development" project containing product specs and user research with Skills for creating technical documentation and analyzing user feedback data.

Key difference: Projects say "here's what you need to know." Skills say "here's how to do things." Projects provide a knowledge base you work within. Skills provide capabilities that work everywhere, in any conversation and any project.

Can subagents use Skills?

Yes. In Claude Code and the Agent SDK, subagents can access and use Skills just like the main agent, so a specialized subagent can draw on portable expertise instead of duplicating it in its own prompt.

For example, your python-developer subagent can use the pandas-analysis Skill to perform data transformations following your team's conventions, while your documentation-writer subagent uses the technical-writing Skill to format API documentation consistently.
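That pairing can be modeled as subagents that refer to a shared Skill library by name. This is a conceptual sketch only: the role prompts, the Skill text, and the compose_context helper are hypothetical and don't reflect how Claude Code wires the two together.

```python
# One shared library; each Skill's text is a hypothetical placeholder.
SKILLS = {
    "pandas-analysis": "Prefer method chaining and explicit dtypes.",
    "technical-writing": "Document parameters, return values, and errors.",
}

# Each subagent keeps its own role prompt and names the Skills it relies on.
SUBAGENTS = {
    "python-developer": ("You write Python.", ["pandas-analysis"]),
    "documentation-writer": ("You write API docs.", ["technical-writing"]),
}


def compose_context(agent):
    """Combine a subagent's role prompt with the Skills it references."""
    role, skill_names = SUBAGENTS[agent]
    return [role] + [SKILLS[name] for name in skill_names]


print(compose_context("python-developer"))
```

Because the subagents hold only references, updating a Skill once changes the behavior of every agent that uses it.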

Getting started

Ready to build with Skills? Here's how to start:

Claude.ai users:

  • Enable Skills in Settings → Features
  • Create your first project at claude.ai/projects
  • Try combining project knowledge with Skills for your next analysis task

API developers:

Claude Code users:
