Smart reports, surveys, and pooled group budgets for Claude Enterprise

In many organizations, members have identified the unique work that Claude can unlock. The next step is expanding that work to every team.

  • Product: Claude Enterprise
  • Date: October 28, 2026
  • Reading time: 3 min

Smart reports show what that work is and where it is happening. In-app surveys capture members’ feedback on how Claude enables them to do new work. Pooled group budgets let admins set one shared budget per team. All three are now generally available for Claude Enterprise.

Smart reports show how your teams work in Claude, and how to spread what’s working

Smart reports surface what a team gets done with Claude and what that work costs. They highlight the ambitious work your teams are doing and how Claude made it possible, then show how to turn that work into repeatable workflows so the rest of your organization can do it too.

Pick a team, a date range, and the products to include. Claude analyzes a sample of the team’s transcripts and groups the work into workstreams. For each workstream, the report shows the spend, the deliverables produced, and the most common points of friction, such as a missing connector or a failed tool call.
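
To picture that roll-up, here is a minimal sketch that assumes each sampled transcript has already been labeled with a workstream. The `Transcript` fields, the `summarize` helper, and the sample values are hypothetical; they illustrate the shape of the output, not how Claude builds a report.

```python
from collections import Counter
from dataclasses import dataclass, field


# Hypothetical record: one sampled transcript, already labeled with a workstream.
@dataclass
class Transcript:
    workstream: str
    cost_cents: int
    deliverables: list[str] = field(default_factory=list)
    friction: list[str] = field(default_factory=list)


def summarize(transcripts: list[Transcript], top_n: int = 2) -> dict[str, dict]:
    """Hypothetical helper: roll transcripts up into one row per workstream."""
    summary: dict[str, dict] = {}
    for t in transcripts:
        row = summary.setdefault(
            t.workstream,
            {"cost_cents": 0, "deliverables": [], "friction": Counter()},
        )
        row["cost_cents"] += t.cost_cents
        row["deliverables"].extend(t.deliverables)
        row["friction"].update(t.friction)
    # Keep only the most frequent friction points for each workstream.
    for row in summary.values():
        row["friction"] = row["friction"].most_common(top_n)
    return summary


# Made-up sample data, for illustration only.
sample = [
    Transcript("release notes", 120, ["changelog"], ["missing connector"]),
    Transcript("release notes", 80, ["announcement draft"],
               ["missing connector", "failed tool call"]),
    Transcript("code review", 300, ["review summary"]),
]
report = summarize(sample)
print(report["release notes"]["cost_cents"])  # 200
print(report["release notes"]["friction"])
# [('missing connector', 2), ('failed tool call', 1)]
```

Counting friction per workstream is what makes a recurring problem, like the missing connector in this sample, stand out from a one-off failure.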

Each report has one consolidated list of recommendations, including recurring workflows to turn into skills and rules to add to your code repository. Share any finding as an artifact with the people who can act on it. Reports also answer custom questions about model usage and cost, and admins can save their questions and custom insights as templates to reuse in future reports. If a spend limit is holding someone back, admins with billing permission can raise it from the report.

Owners can let team leads who aren’t admins run reports for their own groups, so the people closest to the work can act on the findings. Smart reports help admins understand adoption and inform investment planning, but they aren’t for evaluating individual performance or making employment decisions.

In-app surveys capture feedback

[Image: In-app survey editor with a text question and a multiple-choice question about time saved]

In-app surveys add the team's own perspective on that work. The default questions focus on value: the most valuable thing someone has done with Claude recently, how Claude changed the time that work took, which use of Claude a teammate should copy, and, if the team lost access tomorrow, what would break or slow down first. Admins can customize or remove questions and choose who receives a survey, when it runs, and where it appears. Members see it as a short card after a reply in the tool they’re already working in.

Responses appear on the survey page as they arrive, and admins can export them to a spreadsheet. In-app surveys can now be enabled for organizations that use customer-managed encryption keys. For organizations that set one retention period for all data, surveys and their responses are deleted on that schedule.

In-app surveys are treated as your data, so Anthropic accesses them only as necessary to operate the service.

Pooled group budgets put spend where the work happens

Pooled group budgets give a group one shared monthly budget, so people who use Claude heavily are less likely to hit an individual limit early in the month while others leave budget unspent. Member limits still work as a guardrail against unusually high individual use. Every request counts against both the group budget and the member limit, and a member stops at whichever runs out first.

When someone hits a limit, they can request more from inside Claude, and the request goes to admins for review. During setup, Claude Enterprise suggests an amount based on the group's recent usage, and admins with billing permission receive email alerts at 50%, 75%, 95%, and 100% of a budget.
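
The two limits and the alert thresholds can be sketched as follows. Only the "whichever runs out first" rule and the four percentages come from the description above. The `GroupBudget` class, its methods, and the amounts are hypothetical.

```python
from dataclasses import dataclass, field

ALERT_PERCENTS = (50, 75, 95, 100)  # alert thresholds for the group budget


# Hypothetical model of one group's month; not a real Claude API.
@dataclass
class GroupBudget:
    pool_cents: int                     # shared monthly budget for the group
    member_limit_cents: dict[str, int]  # each member's limit
    pool_spent: int = 0
    member_spent: dict[str, int] = field(default_factory=dict)

    def remaining(self, member: str) -> int:
        """Return the smaller of the two balances."""
        member_left = self.member_limit_cents[member] - self.member_spent.get(member, 0)
        pool_left = self.pool_cents - self.pool_spent
        return min(member_left, pool_left)

    def charge(self, member: str, cost: int) -> tuple[bool, list[int]]:
        """Return (allowed, thresholds newly crossed by this request)."""
        # A member stops at whichever limit runs out first.
        if self.remaining(member) <= 0:
            return False, []
        before = self.pool_spent
        # An allowed request counts against both the pool and the member limit.
        self.pool_spent += cost
        self.member_spent[member] = self.member_spent.get(member, 0) + cost
        alerts = [
            p for p in ALERT_PERCENTS
            if before * 100 < p * self.pool_cents <= self.pool_spent * 100
        ]
        return True, alerts


# Made-up amounts: a $1,000 pool with a $600 limit for each of two members.
team = GroupBudget(pool_cents=100_000, member_limit_cents={"ana": 60_000, "ben": 60_000})
results = [
    team.charge("ana", 60_000),  # (True, [50])
    team.charge("ana", 10_000),  # (False, []): ana's member limit is the cap
    team.charge("ben", 40_000),  # (True, [75, 95, 100])
    team.charge("ben", 1),       # (False, []): the shared pool is exhausted
]
print(results)
```

In this example, one member is stopped by the individual guardrail while the pool still has money, and another is stopped by the empty pool while still under their own limit.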

Getting started

Smart reports, in-app surveys, and pooled group budgets are generally available today for Claude Enterprise. Availability varies by configuration, including for organizations with a HIPAA configuration or customer-managed encryption keys. Visit the Help Center for eligibility and detailed setup steps.
