Steering Claude Code: when to use CLAUDE.md, skills, hooks, and subagents

  • Product: Claude Code
  • Date: June 18, 2026
  • Reading time: 5 min

Claude is built to work the way you work, and in Claude Code you can customize it.

There are seven methods for steering Claude's behavior: CLAUDE.md files, rules, skills, subagents, hooks, output styles, and appending to the system prompt.

Each method controls:

  • When an instruction loads into context;
  • Whether it persists through long sessions (compaction behavior); and
  • How much authority it carries.

The table below summarizes the key differences between the methods. The rest of the post adds detail and a decision framework for determining where each of your instructions belongs.

MethodWhen it's loadedCompaction behaviorContext costWhen to use
CLAUDE.md (root)Session start; stays in context for the entire sessionMemoized. Read once and cached for the session; cache cleared and re-read after compactionHigh. Every line costs tokens whether relevant or notBuild commands, directory layout, monorepo structure, coding conventions, team norms
CLAUDE.md (subdirectory)On-demand, when Claude reads a file under that subdirectoryLost until that subdirectory is touched againLow. Only consumes context when the relevant subdirectory is being worked onConventions specific to a subdirectory
RulesSession start (user-level rules) or only when matching files are touched (path-scoped)Re-injected on compactionMedium. Always-on unless path-scopedSpecific constraints or conventions (e.g., all API handlers must validate input with Zod)
SkillsName and description at session start; full body loads when the skill is invokedInvoked skills re-injected up to a shared budget; oldest dropped firstLow. Full body loads only when invoked; subject to a shared token budget across invoked skillsProcedural workflows (deploy or release checklists)
SubagentsName, description, and tool list at session start; body loads only when called via the Agent toolOnly the final message (summary plus metadata) returns to the main sessionLow. Zero cost in main context until called; runs in its own isolated context windowRunning work in parallel or side tasks that should run in isolation and return only a summary (deep search, log analysis, dependency audit)
HooksFire on lifecycle eventsBypass compaction entirelyLow. Configuration lives outside main context; some output may return (e.g., blocking errors)Deterministic automation: run linters, post to Slack on completion, block commands, back up chat history on PreCompact
Output stylesSession start; injected into the system promptNever compactedHigh. Occupies context window, but overwrites default system promptSignificant role changes (code assistant to general assistant)
Appending the system promptSession start; passed as a CLI flagNever compacted; applies only to that invocationModerate. Cached after first request in a sessionTone, response length, formatting preferences

The seven methods for delivering instructions

There are seven ways to customize Claude Code's behavior: CLAUDE.md files for always-on project context, rules for hard constraints, skills for reusable procedures, subagents for delegated work, hooks for deterministic automation, and output styles or system-prompt appends for global changes.

Each method trades context cost against authority. These methods shape how Claude behaves; two separate dials, the model and the effort level you choose, control how capable it is and how hard it works.

CLAUDE.md files

CLAUDE.md is a markdown file at the root of your project. It loads into context at session start and stays there for the entire session.

Build commands, directory layout, monorepo structure, coding conventions, and team norms all fit naturally here.

There are two types, and they load differently:

  • Always loaded: the root CLAUDE.md file, whether it's committed to a shared repository, saved locally for your personal project preferences, or both. These files load at session start and won't get lost or degraded across long sessions, because Claude Code re-reads them when it compacts the conversation.
  • On-demand: CLAUDE.md files in subdirectories below the folder where you started the session (the cwd). Each one loads when Claude reads a file within its directory. For example, app/api/CLAUDE.md loads when Claude reads a file under app/api, not at session start. These files share the compaction behavior of path-scoped rules: gone until that subdirectory is touched again.
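
The two loading behaviors can be sketched as a small model. This is an illustration of the rules described above, not Claude Code's implementation; the function name and file paths are hypothetical.

```python
from pathlib import PurePosixPath


def claude_md_in_context(existing: set[str], files_read: list[str]) -> set[str]:
    """Hypothetical model: which CLAUDE.md files are in context right now."""
    # The root file is always loaded (and re-read after compaction).
    loaded = {path for path in existing if path == "CLAUDE.md"}
    for file_path in files_read:
        # A nested file loads once Claude reads something under its directory.
        for directory in PurePosixPath(file_path).parents:
            candidate = str(directory / "CLAUDE.md")
            if candidate in existing:
                loaded.add(candidate)
    return loaded


# Hypothetical repository layout.
repo = {"CLAUDE.md", "app/api/CLAUDE.md", "app/web/CLAUDE.md"}

print(sorted(claude_md_in_context(repo, [])))
# ['CLAUDE.md']
print(sorted(claude_md_in_context(repo, ["app/api/users.ts"])))
# ['CLAUDE.md', 'app/api/CLAUDE.md']
```

In this model, compaction amounts to resetting files_read to an empty list: the root file survives and the nested ones wait for the next read.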

In a shared repository, CLAUDE.md grows the way any unowned config file does: every team appends its own instructions and nothing gets deleted. The cost compounds at scale.

Every line loads into every session for every engineer working in the repo, whether it's relevant to their task or not. This consumes tokens and dilutes adherence to the instructions that actually matter. As the file grows, push team-specific conventions into path-scoped rules and procedures into skills, where they load only when relevant.
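
A rough back-of-the-envelope estimate shows how this compounds. The symbols and numbers here are assumptions for illustration, not measurements: L is lines in the file, t is tokens per line, s is sessions per engineer per week, and e is engineers. The estimate counts one load per session and ignores caching and re-reads after compaction.

$$
T_{\text{week}} = L \cdot t \cdot s \cdot e
$$

With an assumed L = 600, t = 12, s = 10, and e = 50, that is 600 × 12 × 10 × 50 = 3,600,000 tokens per week. Trimming the file to 200 lines cuts the same estimate to 1,200,000.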

Tip: Keep CLAUDE.md under 200 lines, give it an owner, and review changes to it like code. The content should follow the same principles as any effective prompt: be explicit, explain the why behind constraints, and show examples.

Think of this file as giving Claude an overview of your codebase, or as an index pointing to other files where Claude can find more information as needed.
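
Here is a minimal sketch of an index-style CLAUDE.md, paired with a check you could run in CI to hold the 200-line guideline. The commands, directories, and document paths are hypothetical placeholders.

```python
MAX_LINES = 200  # The guideline from this post.

# Hypothetical project: every command and path below is a placeholder.
CLAUDE_MD = """\
# Project overview

## Commands
- Build: npm run build
- Test: npm test

## Layout
- app/api: HTTP handlers
- app/web: frontend

## Where to look
- Architecture decisions: docs/architecture.md
- Database schema notes: docs/schema.md
"""


def within_budget(text: str, limit: int = MAX_LINES) -> bool:
    """Return True when the file stays under the line limit."""
    return len(text.splitlines()) < limit


print(within_budget(CLAUDE_MD))  # True
```

Naming a document by path costs one line of context, while pasting its contents would cost every line in every session.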

In monorepos, give each team's directory its own CLAUDE.md so teams load only their own conventions. Developers can also use the claudeMdExcludes setting to skip files from teams whose code they never touch.
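
As a sketch, the snippet below builds a settings fragment that skips two teams' files. It assumes claudeMdExcludes takes a list of glob patterns, which you should confirm against the settings reference; the team directories and helper name are hypothetical.

```python
import json


def exclude_teams(settings: dict, team_dirs: list[str]) -> dict:
    """Hypothetical helper: return settings with extra CLAUDE.md exclusions."""
    # Assumption: claudeMdExcludes is a list of glob patterns.
    patterns = list(settings.get("claudeMdExcludes", []))
    for team in team_dirs:
        pattern = f"**/{team}/CLAUDE.md"
        if pattern not in patterns:  # Keep repeated runs from adding duplicates.
            patterns.append(pattern)
    return {**settings, "claudeMdExcludes": patterns}


# "mobile" and "data-platform" are hypothetical team directories.
settings = exclude_teams({}, ["mobile", "data-platform"])
print(json.dumps(settings, indent=2))
```

Because exclusions depend on what each developer works on, they likely belong in a personal settings file rather than the shared one.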

For standards that must apply to every repository in the organization, such as security policies or compliance requirements, you can deploy a centrally managed CLAUDE.md to developer machines via MDM or config management. Individual settings can't exclude it.

More on setting up CLAUDE.md in our blog post, CLAUDE.md files: Customizing Claude Code for your codebase.

Rules

Rules are markdown files in .claude/rules/ that give Claude specific constraints or conventions.

Unscoped rules behave like the root CLAUDE.md: they load at session start and are re-injected on compaction. This can waste tokens on instructions that aren't relevant to the task at hand.

Path-scoped rules add a paths field to the frontmatter, so the instructions load only when Claude touches a matching file.

For example, a rule scoped to src/api/** stays out of context during a docs-only session and loads only when Claude reads files under src/api/.

Here’s what that looks like:

---
paths:
  - "src/api/**"
  - "**/*.handler.ts"
---
All API handlers must validate input with Zod before processing.
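
To see which files would pull that rule into context, here is a minimal sketch of the matching. It assumes common glob semantics (* stays within one path segment, ** crosses segments); Claude Code's matcher may differ in edge cases, and the function names and sample paths are hypothetical.

```python
import re


def glob_to_regex(pattern: str) -> re.Pattern:
    """Hypothetical helper: translate * and ** globs (assumed semantics)."""
    parts, i = [], 0
    while i < len(pattern):
        if pattern.startswith("**/", i):
            parts.append("(?:.*/)?")  # Zero or more leading directories.
            i += 3
        elif pattern.startswith("**", i):
            parts.append(".*")  # Anything, including slashes.
            i += 2
        elif pattern[i] == "*":
            parts.append("[^/]*")  # Anything within one segment.
            i += 1
        else:
            parts.append(re.escape(pattern[i]))
            i += 1
    return re.compile("".join(parts))


def rule_loads(paths: list[str], file_read: str) -> bool:
    """A path-scoped rule loads when any of its patterns matches the file."""
    return any(glob_to_regex(p).fullmatch(file_read) for p in paths)


PATHS = ["src/api/**", "**/*.handler.ts"]
print(rule_loads(PATHS, "src/api/v1/users.ts"))    # True
print(rule_loads(PATHS, "jobs/email.handler.ts"))  # True
print(rule_loads(PATHS, "docs/intro.md"))          # False
```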

Tip: A file-specific constraint, like "migrations are append-only," fits best as a rule scoped with paths: frontmatter. Reach for a path-scoped rule over a nested CLAUDE.md file when the instruction covers a cross-cutting concern or a kind of file that appears in multiple (but not all) corners of the codebase.
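
As a sketch, the migrations constraint might be rendered like this. The migrations directory name, the rule wording, and the helper are hypothetical.

```python
def render_rule(paths: list[str], body: str) -> str:
    """Hypothetical helper: build the text of a path-scoped rule file."""
    globs = "".join(f'  - "{p}"\n' for p in paths)
    return f"---\npaths:\n{globs}---\n{body}\n"


# Assumption: migrations live in directories named "migrations" at any depth.
rule = render_rule(
    ["**/migrations/**"],
    "Migrations are append-only. Add a new migration instead of editing one.",
)
print(rule)  # Save the output as, say, .claude/rules/migrations.md.
```

One pattern covers every service that has migrations, whereas nested CLAUDE.md files would need a copy of the instruction in each directory.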

Skills

Skills live in .claude/skills/ as folders of instructions, scripts, and resources that Claude loads dynamically. Each skill has a SKILL.md file with a name, description, and body.

Only the name and description load at session start; the full body loads when Claude invokes the skill, either through a slash command (/code-review) or by auto-matching the task.
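
The sketch below shows a hypothetical SKILL.md and splits it the way this section describes: the cheap part that loads at session start and the body that waits for invocation. The skill name, its steps, and the simplified parser (flat key: value lines only, not full YAML) are assumptions.

```python
# Hypothetical file: .claude/skills/release-checklist/SKILL.md
SKILL_MD = """\
---
name: release-checklist
description: Walk through the release steps. Use when cutting a release.
---
1. Run the full test suite.
2. Update the changelog.
3. Tag the commit and push the tag.
"""


def split_skill(text: str) -> tuple[dict[str, str], str]:
    """Separate frontmatter from body (simplified parser, not full YAML)."""
    _, frontmatter, body = text.split("---\n", 2)
    meta = dict(line.split(": ", 1) for line in frontmatter.splitlines())
    return meta, body


at_session_start, on_invocation = split_skill(SKILL_MD)
print(at_session_start["name"])  # release-checklist
```

Since auto-matching has only the name and description to go on, it helps to say in the description when the skill applies, not just what it does.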

[Figure: Skills are triggered via your system prompt.]

For example, /code-review is a built-in skill that reviews your current diff and reports its findings without editing files. The skill defines the playbook so Claude follows the same structured approach every time you invoke it.

On compaction, Claude Code re-injects invoked skills up to a token budget shared across all of them. If you've invoked enough skills to exceed that budget, the oldest ones drop first.
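
One way to picture this policy is to fill the budget from the most recent skill backward. Claude Code keeps the first 5,000 tokens of each skill, and the re-injected skills share a combined budget of 25,000 tokens. This is a minimal sketch, not the actual algorithm; the skill names and token counts are sample data.

```python
def reinject(invoked: list[tuple[str, int]], budget: int) -> list[str]:
    """Hypothetical model: keep the newest skills that fit the shared budget.

    `invoked` holds (name, tokens) pairs ordered oldest to newest.
    """
    kept = []
    for name, tokens in reversed(invoked):
        tokens = min(tokens, 5000)  # Only the first 5,000 tokens of each skill are kept.
        if tokens > budget:
            break  # This skill and everything older is dropped.
        budget -= tokens
        kept.append(name)
    return kept[::-1]  # Restore oldest-to-newest order.


# Made-up token counts, for illustration only.
history = [("deploy", 6000), ("review", 8000), ("release", 5000), ("audit", 7000), ("migrate", 5500), ("lint", 9000)]
print(reinject(history, budget=25000))  # ['review', 'release', 'audit', 'migrate', 'lint']
```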

Tip: Instructions that are procedural, like deploy workflows, release checklists, or review processes, belong in a skill rather than in CLAUDE.md.

Claude Code ships with skills, but you can also write your own custom skills. Our complete guide to building skills for Claude shows you how.

Subagents

Subagents are markdown files in .claude/agents/ that define isolated assistants for specific side tasks. Each file uses YAML frontmatter (name, description, plus optional fields for model and tool access) followed by a body that becomes that subagent's system prompt.
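
A minimal sketch of such a file follows. The agent name and prompt are hypothetical, and the tools and model values are assumptions to check against the subagent documentation.

```python
import tempfile
from pathlib import Path

# Hypothetical subagent. The `tools` and `model` values are assumptions.
AGENT_MD = """\
---
name: log-analyst
description: Scans log files and reports likely root causes of failures.
tools: Read, Grep, Glob
model: sonnet
---
You analyze logs. Report the top errors with file and line references.
Keep the final summary short, and do not modify any files.
"""


def install_agent(repo: Path, name: str, text: str) -> Path:
    """Write the subagent definition under .claude/agents/."""
    target = repo / ".claude" / "agents" / f"{name}.md"
    target.parent.mkdir(parents=True, exist_ok=True)
    target.write_text(text, encoding="utf-8")
    return target


# A temporary directory stands in for a real repository.
path = install_agent(Path(tempfile.mkdtemp()), "log-analyst", AGENT_MD)
```

Limiting the tool list to read-only tools enforces "do not modify any files" more reliably than the prompt alone.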

Like skills, subagents load lazily: the name, description, and tool list load at session start, but the body doesn't. Claude calls a subagent via the Agent tool, passing in a prompt string.

[Figure: Claude Code's context window holds everything Claude knows about your session. An interactive timeline walks through what loads and when.]

Unlike a skill's body, a subagent's body never enters the parent conversation at all.

The subagent runs in its own fresh context window, and the only thing that returns to your main session is its final message (often the aggregated result of many subtasks) plus metadata.
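
A toy model makes the isolation concrete. Lists of strings stand in for context windows, a substring search stands in for the model's work, and metadata is omitted; all names and log lines are hypothetical.

```python
def run_subagent(system_prompt: str, task: str, log_lines: list[str]) -> str:
    """Hypothetical model: work in a private context, return one message."""
    context = [system_prompt, task]  # Fresh window, unseen by the parent.
    context.extend(log_lines)        # Intermediate results pile up here.
    errors = [line for line in context[2:] if "ERROR" in line]
    # The private context is discarded; only this string goes back.
    return f"{len(errors)} errors in {len(log_lines)} log lines"


logs = ["INFO ok"] * 998 + ["ERROR timeout"] * 2  # Made-up log data.
main_context = ["user: why did the nightly job fail?"]
main_context.append(run_subagent("You analyze logs.", "Find errors.", logs))

print(len(main_context))  # 2
print(main_context[-1])   # 2 errors in 1000 log lines
```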

This pattern scales: subagents can nest up to five levels deep, and dynamic workflows orchestrate tens to hundreds of background agents without requiring you to specify each detail of the subagent architecture. The orchestration plan and intermediate results live in script variables rather than in Claude’s context window, which enables scale without losing instructional fidelity.

Tip: Isolation is one of the main reasons to reach for a subagent instead of a skill. Use a subagent when a side task like a deep search, a log analysis pass, or a dependency audit would clutter your main conversation with intermediate results you won't reference again. Use a skill when you want the procedure to play out inside the main thread so you can see and steer each step.

Hooks

Hooks are user-defined commands, HTTP endpoints, or LLM prompts that fire on specific events in the Claude Code lifecycle, such as file edits, tool calls, or session start. They give you more deterministic control over Claude's behavior.

[Figure: A map of the events in a Claude Code session when a hook can fire.]

You register hooks in settings.json, managed policy settings, or skill/agent frontmatter.
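
As a sketch, here is the rough shape of a settings.json entry that runs a linter after edits. The PostToolUse event name, the matcher syntax, and the nesting are assumptions to verify against the hooks reference, and the lint command is a placeholder.

```python
import json

# Assumed schema: event name -> matcher groups -> handlers.
settings = {
    "hooks": {
        "PostToolUse": [
            {
                "matcher": "Edit|Write",  # Assumed pattern over tool names.
                "hooks": [
                    # "npm run lint" is a placeholder for your own command.
                    {"type": "command", "command": "npm run lint"}
                ],
            }
        ]
    }
}

print(json.dumps(settings, indent=2))  # Merge into .claude/settings.json.
```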

There are five types of hooks: command, http, mcp_tool, prompt, and agent. All of them trigger deterministically. The first three also execute deterministically, while prompt and agent hooks use Claude's judgment rather than fixed rules to determine the output.

Hooks have a low context cost because their configuration lives outside the main context window. Depending on the hook type, the harness either runs the handler directly (command, http, mcp_tool) or makes a model call in a separate window (prompt, agent).

Some hook output does reach the main context window. For example, a blocking hook's standard error is added to context so Claude knows why the call was denied.

Most hook output stays out of the main window unless the hook explicitly returns it. If you use the PreCompact event to back up your chat history to a file before compaction, Claude won't know which file holds the backup.

This makes hooks fundamentally different from CLAUDE.md, rules, and skills. You can learn more in our post on how to configure hooks.
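
A minimal sketch of such a PreCompact backup script follows. It assumes the hook receives JSON on stdin with session_id and transcript_path fields; the backup directory and the --hook switch are hypothetical choices for this script.

```python
import json
import shutil
import sys
from pathlib import Path


def backup_transcript(event: dict, backup_dir: Path) -> Path:
    """Copy the session transcript aside; a later run overwrites the copy."""
    backup_dir.mkdir(parents=True, exist_ok=True)
    # Assumed event fields: session_id and transcript_path.
    source = Path(event["transcript_path"]).expanduser()
    target = backup_dir / f"{event['session_id']}.jsonl"
    shutil.copyfile(source, target)
    return target


# Hypothetical switch: read stdin only when registered as "script.py --hook".
if "--hook" in sys.argv:
    # The returned path is discarded, so nothing reports it back to Claude.
    backup_transcript(json.load(sys.stdin), Path(".claude/backups"))
```

If you want Claude to find these backups later, a fixed directory that you mention in CLAUDE.md is one simple option.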

Tip: Use hooks for anything that should happen deterministically: running linters after edits, posting to Slack on completion, or blocking specific commands before they execute. A PreToolUse hook can inspect any tool call and exit with code 2 to deny it.
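
Here is a minimal sketch of a PreToolUse hook that denies force pushes. The stdin field names (tool_name, tool_input.command) are assumptions to check against the hooks reference; the blocked pattern and the --hook switch are hypothetical.

```python
import json
import re
import sys

# Hypothetical policy: deny "git push" with -f or any --force variant.
FORCE_PUSH = re.compile(r"\bgit\s+push\b.*\s(--force|-f)\b")


def decide(event: dict) -> tuple[int, str]:
    """Return (exit code, reason). Exit code 2 denies the tool call."""
    if event.get("tool_name") != "Bash":  # Assumed field and tool name.
        return 0, ""
    command = event.get("tool_input", {}).get("command", "")
    if FORCE_PUSH.search(command):
        return 2, "Force pushes are blocked. Open a pull request instead."
    return 0, ""


# Hypothetical switch: read stdin only when registered as "script.py --hook".
if "--hook" in sys.argv:
    code, reason = decide(json.load(sys.stdin))
    if reason:
        print(reason, file=sys.stderr)  # Claude sees this explanation.
    sys.exit(code)
```

A regex over shell text is easy to sidestep (aliases, wrapper scripts), so treat it as one layer rather than a complete safeguard.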

Automation like this costs little context because the harness runs it as code instead of loading it as instructions for Claude. Skills and hooks are also the building blocks of agent loops: repeating workflows that run until a stop condition is met.

Output styles

Output styles are files in .claude/output-styles/ that inject instructions into the system prompt. They never get compacted, load at the start of every session, and are cached after the first request within a session, meaning they have a moderate context cost.

Because they sit in the system prompt, output styles carry the highest instruction-following weight of any method we've covered so far, so use them judiciously.

A custom output style replaces the default one unless you set keep-coding-instructions: true in the style's frontmatter.

In Claude Code, that removes the instructions telling Claude it is helping users with software engineering tasks, along with other critical defaults such as:

  • How to scope changes;
  • When to add or omit code comments;
  • What to do about security concerns; and
  • Verification habits like running tests before declaring work complete.

By default, a custom output style drops all of this, and Claude Code becomes more of a general assistant than a software engineering assistant.
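
The sketch below renders a style file with and without that setting. The name and description fields are assumptions, and the style's wording and the helper are hypothetical.

```python
def render_style(name: str, description: str, body: str, keep_coding: bool) -> str:
    """Hypothetical helper: build the text of an output style file."""
    # Assumed frontmatter fields: name and description.
    lines = ["---", f"name: {name}", f"description: {description}"]
    if keep_coding:
        # Retains the default software engineering instructions.
        lines.append("keep-coding-instructions: true")
    lines += ["---", body, ""]
    return "\n".join(lines)


# Changes tone only, so it keeps the coding defaults.
terse = render_style("Terse", "Short answers", "Be brief.", keep_coding=True)
# Changes Claude's role, so it drops them on purpose.
editor = render_style("Editor", "Prose editing", "Edit prose.", keep_coding=False)
print(terse)  # Save as, say, .claude/output-styles/terse.md.
```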

Tip: Before writing a custom output style, check the built-in styles. Proactive, Explanatory, and Learning cover the most common needs (autonomy, teaching mode, collaborative coding) without you having to maintain a style file.

Appending the system prompt

An alternative to modifying output styles is the --append-system-prompt flag. Whereas a custom output style can cause large, unintended changes to Claude's behavior, the flag is purely additive: it leaves Claude's default role intact and adds your instructions to the original system prompt.

The flag is passed at invocation time and applies only to that invocation; it isn't persisted as a file across sessions.
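
A minimal sketch of a per-invocation call follows. It assumes the claude CLI is on your PATH and that -p runs a single non-interactive prompt; the prompt text and helper name are hypothetical.

```python
import shlex


def build_command(prompt: str, extra_instructions: str) -> list[str]:
    """Hypothetical helper: argv for one invocation with appended instructions."""
    # Assumption: -p runs the prompt non-interactively and prints the reply.
    return ["claude", "-p", prompt, "--append-system-prompt", extra_instructions]


argv = build_command("Summarize the open TODOs", "Answer in at most five bullets.")
print(shlex.join(argv))
# claude -p 'Summarize the open TODOs' --append-system-prompt 'Answer in at most five bullets.'
```

Passing argv to subprocess.run would execute it. The next claude invocation starts without the appended text unless you pass the flag again.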

Appending the system prompt can have a higher context cost compared to other methods of passing instructions. It increases input tokens, though prompt caching reduces this cost after the first request in a session. Instructing Claude to use a more verbose or longer style also increases output tokens.
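
A simplified cost model shows the effect of caching. All symbols are assumptions for illustration: T is appended tokens, n is requests in the session, p is the uncached price per input token, and w and r are the cache write and cache read multipliers. It also assumes the cache stays warm for the whole session.

$$
C_{\text{uncached}} = n\,T\,p, \qquad C_{\text{cached}} = T\,p\,\bigl(w + (n - 1)\,r\bigr)
$$

With assumed values n = 20, w = 1.25, and r = 0.1, the cached cost is 3.15 Tp versus 20 Tp uncached. Caching lowers the price, but the T tokens still take up room in the context window.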

Tip: Appending to the system prompt is best for adding specific coding standards, output formatting, or domain-specific knowledge. Adherence has diminishing returns: generally, the more instructions you append, the less strictly Claude follows them, particularly if any contradict each other.

When to use each method

If you recognize one of the following patterns, consider moving the instruction somewhere else:

"Every time X, always do Y" in CLAUDE.md. If the behavior should happen reliably, like running prettier after every edit or posting to Slack on completion, use a hook in settings.json instead. The model choosing to run a formatter is different from the formatter running automatically.
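
As a sketch, a script like this could run prettier on each edited file when registered as a command hook on a post-edit event. The stdin field tool_input.file_path is an assumption, prettier is assumed to be installed in the project, and the --hook switch is hypothetical.

```python
import json
import subprocess
import sys
from typing import Optional


def format_command(event: dict) -> Optional[list[str]]:
    """Return the prettier command for the edited file, or None if no file."""
    # Assumed event shape: the edited path is in tool_input.file_path.
    path = event.get("tool_input", {}).get("file_path")
    if not path:
        return None
    # --ignore-unknown skips file types prettier can't format.
    return ["npx", "prettier", "--write", "--ignore-unknown", path]


# Hypothetical switch: read stdin only when registered as "script.py --hook".
if "--hook" in sys.argv:
    command = format_command(json.load(sys.stdin))
    if command:
        subprocess.run(command, check=False)  # Ignore formatter failures.
```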

"Never do this" in CLAUDE.md. When something absolutely must not happen, an instruction is the wrong tool. Claude will follow the instruction most of the time, but it can miss a prompted rule under pressure, in a long session, in an ambiguous situation, or because of a prompt injection in a file it reads during the task. A real guardrail needs to be deterministic, and the enforcement methods are hooks and permissions. A PreToolUse hook can inspect a call and exit with code 2 to block it. Managed settings go further: they are admin-deployed, cannot be overridden by a user's local config, and are the only way to enforce a deterministic, organization-wide guardrail.
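
For the permissions route, here is a minimal sketch of deny rules that replace a line like "never read secrets." The permissions.deny key and the Read(...) rule syntax are assumptions to confirm in the settings reference, and the paths and helper are hypothetical.

```python
import json


def deny_reads(paths: list[str]) -> dict:
    """Hypothetical helper: build a settings fragment that denies file reads."""
    # Assumed syntax: each rule is written as Tool(specifier).
    return {"permissions": {"deny": [f"Read({p})" for p in paths]}}


policy = deny_reads(["./.env", "./secrets/**"])  # Placeholder paths.
print(json.dumps(policy, indent=2))
```

In project settings, anyone who can edit the file can remove these rules. Deploying the same fragment through managed settings is what makes it organization-wide.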

A 30-line procedure in CLAUDE.md. Procedures belong in skills. CLAUDE.md is for facts Claude should hold all the time: build commands, monorepo layout, team conventions. A deployment runbook or a security review checklist should live in .claude/skills/, where the body loads only when invoked.

An API-specific rule without paths. If a rule only applies to src/api/**, scoping it with paths: keeps it out of context during unrelated work. An unscoped rule is mechanically identical to putting the content in CLAUDE.md: always loaded, always costing tokens.

Writing personal preferences to a project-level CLAUDE.md file. All file-based methods have a user-level counterpart loaded for every Claude Code session regardless of which repo you’re in. Use local files for personal preferences (always use semantic commit messages). Keep project-level files for preferences that are team-wide but specific to a given codebase.
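
These five patterns can be condensed into a rough decision function. The flags and their order of precedence are one possible reading of the advice above, not an official rubric.

```python
from dataclasses import dataclass


@dataclass
class Instruction:
    """Hypothetical description of an instruction you want to place."""
    must_be_enforced: bool = False  # "Always do Y" or "never do this".
    is_procedure: bool = False      # Runbook or checklist.
    path_specific: bool = False     # Applies only to some files.
    personal: bool = False          # Your preference, not the team's.


def suggest_home(item: Instruction) -> str:
    """Assumed precedence: enforcement first, always-on context last."""
    if item.must_be_enforced:
        return "hook or permission rule"
    if item.is_procedure:
        return "skill"
    if item.path_specific:
        return "path-scoped rule"
    if item.personal:
        return "user-level file"
    return "project CLAUDE.md"


print(suggest_home(Instruction(is_procedure=True)))  # skill
```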

Getting started with Claude Code customization

You can find more tips and patterns for getting the most out of Claude Code, from configuring your environment to scaling across parallel sessions, in our best practices for Claude Code documentation.

Once you have a few of these working, you can bundle skills, subagents, hooks, and output styles as a plugin to share a coherent setup across teammates or projects.
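
As a starting point, this sketch scaffolds a plugin folder. The manifest location, its fields, and the directory names are assumptions to verify against the plugin documentation; the plugin name is hypothetical.

```python
import json
import tempfile
from pathlib import Path


def scaffold_plugin(parent: Path, name: str) -> Path:
    """Hypothetical helper: create an empty plugin layout (assumed structure)."""
    root = parent / name
    # Assumed component directories, plus one for the manifest.
    for folder in ("skills", "agents", "hooks", "output-styles", ".claude-plugin"):
        (root / folder).mkdir(parents=True, exist_ok=True)
    manifest = {"name": name, "version": "0.1.0"}  # Assumed fields.
    manifest_path = root / ".claude-plugin" / "plugin.json"
    manifest_path.write_text(json.dumps(manifest, indent=2), encoding="utf-8")
    return root


# A temporary directory stands in for wherever you keep the plugin.
plugin = scaffold_plugin(Path(tempfile.mkdtemp()), "team-setup")
```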

This article was written by Michael Segner, a member of Anthropic staff.
