Structured outputs on the Claude Developer Platform

Guarantee responses match your JSON schemas and tool definitions with structured outputs.

  • Product: Claude Platform
  • Date: November 14, 2025
  • Reading time: 4 min

Update: Now generally available (GA) natively on the Claude Developer Platform and in Amazon Bedrock for Claude Sonnet 4.5, Opus 4.5, and Haiku 4.5. GA adds support for more complex schemas. (Feb 4, 2026)

Update: Now available for Claude Haiku 4.5, both natively on the Claude Developer Platform and in Microsoft Foundry. (Dec 4, 2025)

The Claude Developer Platform now supports structured outputs for Claude Sonnet 4.5 and Opus 4.1. Launched in public beta, this feature ensures API responses always match the JSON schemas or tool definitions you specify.

Because Claude's responses conform to a schema you define, structured outputs eliminate schema-related parsing errors and failed tool calls, whether you're extracting data from images, orchestrating agents, or integrating with external APIs.

Building reliable applications

For developers running applications and agents in production, a single data formatting error can cause cascading failures. Structured outputs prevent this by guaranteeing that each response matches the exact structure you define, with no impact on model performance. This makes Claude dependable for use cases where accuracy is critical, including:

  • Data extraction, where downstream systems rely on consistent, error-free formats.
  • Multi-agent architectures, where performance and stability depend on agents exchanging messages in a consistent format.
  • Complex search tools, where multiple search fields must be filled in accurately and conform to specific patterns.
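
To make the search case concrete, here is a minimal sketch of a schema whose fields must follow specific patterns. The flight search fields and the `schema_violations` helper are hypothetical; the helper is a toy local check that shows the kinds of formatting errors a schema rules out. The `pattern` and `enum` keywords are standard JSON Schema, but whether a given keyword is supported by structured outputs is an assumption to confirm in the documentation.

```python
import re

# Hypothetical input schema for a flight search tool.
# Assumption: "pattern" and "enum" are among the supported schema keywords.
SEARCH_SCHEMA = {
    "type": "object",
    "properties": {
        "origin": {"type": "string", "pattern": "^[A-Z]{3}$"},
        "destination": {"type": "string", "pattern": "^[A-Z]{3}$"},
        "cabin": {"type": "string", "enum": ["economy", "business", "first"]},
    },
    "required": ["origin", "destination", "cabin"],
    "additionalProperties": False,
}


def schema_violations(args: dict, schema: dict) -> list:
    """Hypothetical toy checker for flat objects with string fields only."""
    problems = [f"missing: {key}" for key in schema["required"] if key not in args]
    for key, value in args.items():
        rule = schema["properties"].get(key)
        if rule is None:
            problems.append(f"unexpected: {key}")
        elif not isinstance(value, str):
            problems.append(f"not a string: {key}")
        elif "pattern" in rule and not re.search(rule["pattern"], value):
            problems.append(f"pattern mismatch: {key}")
        elif "enum" in rule and value not in rule["enum"]:
            problems.append(f"not in enum: {key}")
    return problems


# Conforming arguments produce no violations.
print(schema_violations(
    {"origin": "SFO", "destination": "JFK", "cabin": "economy"}, SEARCH_SCHEMA
))
# → []

# Plausible-looking but malformed arguments break three rules at once.
print(schema_violations({"origin": "San Francisco", "cabin": "coach"}, SEARCH_SCHEMA))
# → ['missing: destination', 'pattern mismatch: origin', 'not in enum: cabin']
```

The second call is the kind of input that would make a search backend fail even though a human reader could tell what was meant.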

You can use structured outputs in two ways: with JSON or with tools. For JSON, you provide your schema definition in the API request, and Claude's response matches it. For tools, you define your tool specifications, and Claude's tool calls conform to those definitions automatically.
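
The sketch below builds one request body for each approach so you can see where the schema goes; it does not send anything. The contact schema, the `save_contact` tool, and both helper functions are hypothetical.

```python
import json

MODEL = "claude-sonnet-4-5"

# Hypothetical schema shared by both examples.
CONTACT_SCHEMA = {
    "type": "object",
    "properties": {
        "name": {"type": "string"},
        "email": {"type": "string"},
    },
    "required": ["name", "email"],
    "additionalProperties": False,
}


def json_output_request(prompt: str, schema: dict) -> dict:
    """Hypothetical helper: the schema constrains the response itself."""
    return {
        "model": MODEL,
        "max_tokens": 1024,
        "messages": [{"role": "user", "content": prompt}],
        # Field name and shape for requesting JSON output.
        "output_config": {"format": {"type": "json_schema", "schema": schema}},
    }


def strict_tool_request(prompt: str, schema: dict) -> dict:
    """Hypothetical helper: the schema constrains the tool call's input."""
    return {
        "model": MODEL,
        "max_tokens": 1024,
        "messages": [{"role": "user", "content": prompt}],
        "tools": [
            {
                "name": "save_contact",  # hypothetical tool name
                "description": "Save a contact to the address book.",
                "input_schema": schema,
                # Flag that opts this tool into schema enforcement.
                "strict": True,
            }
        ],
    }


prompt = "Extract the contact: Ada Park, ada@example.com"
print(json.dumps(json_output_request(prompt, CONTACT_SCHEMA), indent=2))
print(json.dumps(strict_tool_request(prompt, CONTACT_SCHEMA), indent=2))
```

As a rule of thumb, the JSON form suits cases where the structured data is the final answer, and the tool form suits cases where the data is an argument to an action your code will run.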

The result is reliable output, fewer retries, and a simpler codebase that no longer needs failover logic or complex error handling for malformed responses.
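
As a rough before-and-after sketch, the code below compares a typical validate-and-retry loop with the parsing step that remains once the response is guaranteed to match the schema. All names are hypothetical, and `call_model` stands in for any function that returns the model's response text; the sample replies are made up for illustration.

```python
import json
from typing import Callable

REQUIRED_FIELDS = {"name", "email"}  # hypothetical schema requirements


def extract_with_retries(call_model: Callable[[], str], attempts: int = 3) -> dict:
    """Before: parse, validate, and call the model again on malformed output."""
    for _ in range(attempts):
        try:
            data = json.loads(call_model())
        except json.JSONDecodeError:
            continue  # not valid JSON, so try again
        if isinstance(data, dict) and REQUIRED_FIELDS.issubset(data):
            return data
    raise ValueError("no schema-conforming response")


def extract_structured(call_model: Callable[[], str]) -> dict:
    """After: assumes the response already conforms, so one parse is enough."""
    return json.loads(call_model())


GOOD = '{"name": "Ada Park", "email": "ada@example.com"}'

# Stub replies: invalid JSON, then a missing field, then a conforming object.
replies = iter(["Sure! Here is the contact:", '{"name": "Ada Park"}', GOOD])
print(extract_with_retries(lambda: next(replies)))  # succeeds on the third call
print(extract_structured(lambda: GOOD))  # succeeds on the first call
```

The guarantee covers the format of the response, so it is still sensible to handle problems unrelated to the schema, such as network errors or a response cut off by the token limit.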

Customer Spotlight: OpenRouter

OpenRouter provides 4M+ developers access to all major AI models through a single, unified interface.

“Structured outputs have become a really valuable part of the agentic AI stack. Agents constantly ingest and produce structured data, so Anthropic’s structured outputs close a real gap for developers. Agent workflows run reliably, every time, and teams can focus on their customers rather than debugging tool calls,” said Chris Clark, COO, OpenRouter.

Getting started

Structured outputs launched in public beta for Sonnet 4.5 and Opus 4.1 on the Claude Developer Platform; see the updates at the top of this post for current availability, including Haiku 4.5. Explore our documentation for supported JSON schema types, implementation examples, and best practices.
