How and when to use subagents in Claude Code

A practical guide to Claude Code subagents: when they help, how to direct them, and the signals that tell you delegation is worth it.

  • Product: Claude Code
  • Date: April 7, 2026
  • Reading time: 17 min

Claude Code handles complex, multi-step projects well, but long sessions accumulate weight. Every file read, every tangent explored, every half-finished thought stays in the context window, slowing responses and driving up token costs.

Consider building a new feature in a large TypeScript monorepo. The main work is the implementation, but side tasks keep appearing: trace how an existing service handles auth, find the shared util for date formatting, check whether the design system already has a component close to what you need. None of these need the full project context, and running them inside the main session adds noise. What if you could run them in parallel?

Enter subagents. A subagent is an isolated Claude instance with its own context window. It takes a task, does the work, and returns only the result. Think of subagents as the browser tabs of a Claude Code session: a place to chase a tangent without losing the main thread.

In this article, we discuss when it makes sense to use subagents, how to invoke them, and when the overhead isn't worth it.

What is a subagent?

Subagents are self-contained agents that operate with their own context windows. When Claude spawns a subagent, that assistant works independently to read files, explore code, or make changes. When it completes its task, the subagent returns only the relevant results to the main conversation.

Each subagent starts fresh, unburdened by the history of the conversation or invoked skills. Multiple subagents can run in parallel, and each can have different permissions: a research subagent might have read-only access, while an implementation subagent gets full editing capabilities.

Claude Code ships with several built-in subagent types, including:

  • General-purpose agents for complex multi-step tasks
  • Plan agents that research codebases before presenting implementation strategies
  • Explore agents optimized for fast, read-only code search

Claude Code often spawns subagents on its own to handle assigned tasks. It's also possible to direct that behavior explicitly and to define reusable specialists that Claude delegates to automatically. Knowing when to reach for subagents is what makes the feature useful.

When should you use subagents?

Certain categories of work clearly benefit from subagent delegation, and each comes with a signal you can learn to recognize.

Research-heavy tasks

When understanding how something works is a prerequisite to changing it, a subagent can explore the codebase and return a summary rather than dumping dozens of files into the conversation.

The signal: Gathering context requires reading dozens of files.

The benefit: The main conversation stays clean, and synthesized findings arrive instead of raw content.

Multiple independent tasks

When fixing errors across several files, updating patterns in multiple components, or making changes that don't depend on each other, parallel subagents complete the task faster.

The signal: Sub-tasks have no dependencies between them.

The benefit: Three subagents working simultaneously generally finish sooner than one session working through the same sub-tasks in sequence.

Fresh perspective needed

When the goal is an unbiased review of an implementation, a subagent provides a clean slate because it doesn't inherit the assumptions, context, or blind spots of the main conversation.

The signal: Verification is needed without conversation history influencing the analysis.

The benefit: Cleaner, more objective feedback.

Pro-tip: The /clear command also resets context and conversation history, providing a similarly unbiased slate, but at the cost of losing that history entirely. A subagent achieves the same fresh perspective while the main conversation stays intact.

Verification before committing

Before changes are finalized, an independent subagent can verify that the implementation isn't overfitting to tests or missing edge cases.

The signal: A second opinion is warranted before committing code.

The benefit: Catches issues that familiarity with the code might obscure.

Pipeline workflows

When a task has distinct phases (e.g., design, then implement, then test), each stage benefits from focused attention.

The signal: Sequential stages with clear handoffs.

The benefit: Each subagent concentrates on its phase, without context from other stages creating noise.

Pro-tip: A task that requires exploring ten or more files, or involves three or more independent pieces of work, is a strong signal to direct Claude toward subagents.

How to direct subagent usage

Several methods exist for invoking subagents, ranging from simple conversation to automated workflows. The right starting point depends on the workflow, and sophistication can be layered on as patterns emerge.

Conversational invocation

The most flexible approach is simply asking Claude to use subagents in conversation. This works across all Claude Code interfaces: terminal, VS Code, JetBrains, the web, and desktop applications.

Natural language patterns that reliably invoke subagents include:

  • "Use a subagent to explore how authentication works in this codebase"
  • "Have a separate agent review this code for security issues"
  • "Research this in parallel. Check the API routes, database models, and frontend components simultaneously"
  • "Spin up subagents to fix these TypeScript errors across the different packages"

Being explicit matters. Specify the scope, request parallel execution when tasks are independent, and describe the desired output.

Here's an effective prompt structure:
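
The version below is a minimal sketch, wrapped in a small shell function so it can be reused. The function name, directories, and research topics are hypothetical placeholders; the structure is the part worth copying.

```shell
# Prints a three-task research prompt.
# Hypothetical: the function name, paths, and topics are placeholders.
parallel_research_prompt() {
  cat <<'EOF'
Use three subagents in parallel. These tasks are independent:
1. Explore src/api/ and list how each route checks authentication.
2. Explore src/models/ and describe how users and sessions are stored.
3. Explore src/components/ and find where the login state is read.
Have each subagent return a short summary with file paths and open questions, not raw file contents.
EOF
}

parallel_research_prompt
```

Paste the output into a session, or start one with claude "$(parallel_research_prompt)".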

This prompt works because it clearly defines three independent tasks, explicitly requests parallel execution, and specifies the output format. Claude understands the intent and spawns appropriate subagents.

Tips for effective conversational invocation include:

  • Scope tasks clearly. "Explore how payments work" beats "explore everything."
  • Request parallelization explicitly. Say "these can run in parallel" or "work on all three simultaneously."
  • Specify what should be returned. Ask for summaries, specific findings, or recommendations; naming the output format helps Claude deliver it.
  • Ask for fresh context when unbiased analysis matters. "Use a subagent that does not see our previous discussion" ensures clean evaluation.

Pro-tip: When a subagent is taking a while, Ctrl+B sends it to the background. The conversation can continue while it runs, and results surface automatically when it finishes. The /tasks command shows anything running in the background.

Custom subagents

When the same kind of subagent keeps getting requested (a security reviewer, a test writer, a docs proofreader), it can be defined once as a custom subagent.

Claude then delegates to it automatically whenever a task matches its description, no prompting required.

Custom subagents live as markdown files in .claude/agents/ (project-level, shared with the team) or ~/.claude/agents/ (user-level, available across all projects). Each one gets its own system prompt, tool permissions, and optionally its own model.

The easiest way to create one is the /agents command, which walks through setup interactively and can generate a first draft from a description. The file can also be written by hand, for example:
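
This minimal sketch writes a project-level security-reviewer. The tool list, model choice, and system prompt wording are assumptions for illustration, so check the field names against the subagents docs before relying on them.

```shell
# Creates a project-level custom subagent.
# Assumed: the tools, model, and prompt text are illustrative choices.
mkdir -p .claude/agents
cat > .claude/agents/security-reviewer.md <<'EOF'
---
name: security-reviewer
description: Reviews code for security issues before commits. Use when changes are staged or a security review is requested.
tools: Read, Grep, Glob, Bash
model: sonnet
---

You are a security reviewer. Run git diff --cached to see the staged changes.
Look for injection risks, missing authorization checks, and hardcoded secrets.
Do not modify any files.
Report each finding with its file path, severity, and a suggested fix.
EOF
```

The frontmatter carries the configuration and the body becomes the system prompt. Leaving out the editing tools narrows what the agent can do, though Bash (included here to run git diff) can still write files, so drop it if the agent must be strictly read-only.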

With this in place, Claude routes matching work to the subagent automatically. It can also be invoked by name: "Have the security-reviewer look at the staged changes."

Custom subagents work best when:

  • A specialist should be available for Claude to delegate to automatically when a task matches
  • The work benefits from a tightly scoped system prompt and restricted tools
  • The configuration should be shared across a team or reused across projects

Pro-tip: The description field is what Claude uses to decide when to delegate. Be specific about the trigger conditions, not just the capability. "Reviews code for security issues before commits" routes better than "security expert."

For the full configuration reference, including permission modes and how project and user subagents interact, see our Claude Code subagents docs.

CLAUDE.md instructions

Custom subagents define who the specialists are. CLAUDE.md files define the rules for when Claude should reach for them. If every code review should go through a read-only subagent, or every architecture question should trigger a research pass first, CLAUDE.md is where that policy lives. Claude reads it at the start of every conversation, so the behavior stays consistent across sessions and teammates without anyone needing to remember to ask.

CLAUDE.md is a good fit for subagent instructions when:

  • Code reviews should always use read-only subagents
  • The project has specific research patterns Claude should follow
  • Consistent behavior is needed across team members and sessions

Here’s an example of a simple CLAUDE.md file that triggers a subagent given specific conditions:
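
This is a minimal sketch that appends a review policy to the project's CLAUDE.md. The section title and the wording of each rule are assumptions; CLAUDE.md is free-form markdown, so adapt them to your team's conventions.

```shell
# Appends (rather than overwrites) so existing CLAUDE.md content survives.
# Assumed: the heading and rules below are illustrative wording.
cat >> CLAUDE.md <<'EOF'

## Code review policy

When asked to review code:
- Delegate the review to a read-only subagent.
- Give it the changed files and the requirements, not our prior discussion.
- Have it return findings grouped by severity, with file paths.
- Do not edit any files until the findings have been discussed.
EOF
```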

With the above CLAUDE.md file, every code review request automatically uses the defined pattern, eliminating the need to specify it each time.

For more on CLAUDE.md files, see Customizing Claude Code for your codebase: setting up a CLAUDE.md file and our Claude Code CLAUDE.md file docs.

Skills

For complex multi-step workflows that run repeatedly, skills provide a reusable interface. Define a skill once in .claude/skills/, then invoke it with /skill-name or let Claude load it automatically when a task matches its description.

Skills differ from CLAUDE.md files in scope. CLAUDE.md files are always loaded and shape every interaction. A skill is loaded on demand, either because it was invoked explicitly or because Claude matched the current task to the skill's description field. That makes skills the right place for workflows that should be available but not applied to every prompt.

Skills fit well when:

  • Certain actions get run regularly
  • Different team members need access to the same complex operation
  • Standardizing how certain tasks are performed across the team matters

Here’s an example of a deep-review skill for comprehensive code review:
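
The sketch below is one way such a skill might look. The three review areas (security, performance, test coverage) and the report format are assumptions; swap in whatever your reviews actually need.

```shell
# Creates the deep-review skill definition.
# Assumed: the three review areas and the report format are illustrative.
mkdir -p .claude/skills/deep-review
cat > .claude/skills/deep-review/SKILL.md <<'EOF'
---
name: deep-review
description: Comprehensive code review of staged changes before commits. Use when a thorough review is requested or a commit is being prepared.
---

Run git diff --cached to collect the staged changes, then launch three subagents in parallel:

1. Security: injection risks, authorization gaps, exposed secrets.
2. Performance: redundant queries, blocking calls, avoidable allocations.
3. Test coverage: untested branches and missing edge cases.

No subagent should edit files. Merge their findings into one report, sorted by severity.
EOF
```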

Once the skill is defined, /deep-review triggers a three-part subagent analysis on demand. Because the description mentions reviewing staged changes before commits, Claude can also reach for this skill automatically when that context comes up.

A skill is a directory, not a single file. Alongside SKILL.md, it can hold templates Claude fills in, example outputs showing the expected format, or scripts Claude executes as part of the workflow. The legacy .claude/commands/ format was a single flat file, so everything had to live in the prompt itself.
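
As a rough sketch, the commands below scaffold that layout for deep-review. Only SKILL.md is a fixed name; the templates, examples, and scripts folders and the files inside them are hypothetical.

```shell
# Scaffolds a skill directory with supporting files.
# Hypothetical: every name except SKILL.md is a placeholder.
skill=.claude/skills/deep-review
mkdir -p "$skill/templates" "$skill/examples" "$skill/scripts"

# touch leaves the contents of existing files unchanged.
touch "$skill/SKILL.md" "$skill/templates/report.md" "$skill/examples/sample-report.md"

# A helper script that lists the paths of staged files.
cat > "$skill/scripts/list-staged.sh" <<'EOF'
#!/bin/sh
git diff --cached --name-only
EOF
chmod +x "$skill/scripts/list-staged.sh"

# Show the resulting files.
find "$skill" -type f | sort
```

Mention the supporting files by path inside SKILL.md so Claude knows when to read or run them.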

For more on using skills with Claude Code, see our Claude Code skills docs.

Hooks

Hooks are user-defined shell commands, HTTP endpoints, or LLM prompts that execute automatically at specific points in Claude Code's lifecycle. Because they fire on events, hooks can automate subagent workflows without manual invocation.

Hooks are the right tool when:

  • Every commit should be reviewed automatically before it's created
  • Security checks should run without anyone remembering to ask
  • CI-like quality gates belong in the local development process

Here is an example of a Stop hook that blocks Claude from ending its turn until the tests pass:
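
This minimal sketch registers the hook, assuming project-level settings in .claude/settings.json and the CLAUDE_PROJECT_DIR variable for locating the script. Confirm both against the hooks docs for your version.

```shell
# Registers a Stop hook that runs check-tests.sh.
# Assumed: project settings live in .claude/settings.json and
# Claude Code sets CLAUDE_PROJECT_DIR when it runs the hook.
mkdir -p .claude
if [ -e .claude/settings.json ]; then
  # Avoid overwriting existing settings.
  echo "settings.json already exists; merge the hooks block by hand" >&2
else
  cat > .claude/settings.json <<'EOF'
{
  "hooks": {
    "Stop": [
      {
        "hooks": [
          {
            "type": "command",
            "command": "\"$CLAUDE_PROJECT_DIR\"/.claude/hooks/check-tests.sh"
          }
        ]
      }
    ]
  }
}
EOF
fi
```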

And the script at .claude/hooks/check-tests.sh:
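
The sketch below assumes the hook receives its event as JSON on stdin and that npm test runs the suite. TEST_CMD is a hypothetical override, and the grep check is a dependency-free stand-in for a real JSON parser such as jq.

```shell
# Writes the hook script and marks it executable.
mkdir -p .claude/hooks
cat > .claude/hooks/check-tests.sh <<'EOF'
#!/bin/sh
# Assumed: the Stop event arrives as JSON on stdin.
input=$(cat)

# Loop guard: let Claude stop if a previous block is already in effect.
if printf '%s' "$input" | grep -Eq '"stop_hook_active"[[:space:]]*:[[:space:]]*true'; then
  exit 0
fi

# Run from the project root when CLAUDE_PROJECT_DIR is set.
cd "${CLAUDE_PROJECT_DIR:-.}" || exit 0

# Hypothetical: TEST_CMD overrides the assumed default, npm test.
# Test output is discarded so stdout contains only the JSON decision.
if ! sh -c "${TEST_CMD:-npm test}" >/dev/null 2>&1; then
  printf '%s\n' '{"decision": "block", "reason": "Tests are failing. Run the suite, fix the failures, then finish."}'
fi
exit 0
EOF
chmod +x .claude/hooks/check-tests.sh
```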

When Claude finishes its turn, the Stop event fires and the script runs the test suite. If tests fail, it returns JSON with decision: "block" and a reason. Claude Code reads that, prevents Claude from stopping, and feeds the reason back into the conversation as an instruction to keep working. The stop_hook_active guard at the top prevents infinite loops: if Claude is already continuing because of a previous stop-hook block, the script lets it exit.

Hooks represent the most automated approach to subagent orchestration. Conversational invocation or CLAUDE.md instructions are the better starting point; hooks come later, as workflows mature.

For complete hooks configuration, see Claude Code power user customization: how to configure hooks or our Claude Code hooks docs.

Practical patterns for using subagents

The following patterns show how to direct subagents in common scenarios.

Research before implementing

When adding a feature to unfamiliar code, delegating research to a subagent first keeps the implementation discussion informed rather than exploratory, for example:
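
A minimal sketch of such a prompt, parameterized by feature. The function name, the questions, and the rate limiting example are hypothetical.

```shell
# Prints a research-first prompt for the feature named in $1.
# Hypothetical: the function name and questions are placeholders.
research_first_prompt() {
  feature=$1
  cat <<EOF
Before we implement $feature, use a subagent to research the codebase.
Have it find related existing code, shared utilities we can reuse, and the conventions nearby modules follow.
It should return a one-page summary with file paths and make no edits.
Wait for that summary before proposing a design.
EOF
}

research_first_prompt "rate limiting"
```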

A synthesized summary arrives instead of twenty files of raw context, and the implementation discussion starts from a solid foundation.

Parallel modifications

When the same pattern needs updating across multiple files, parallel subagents finish faster and maintain focus, for example:
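
One way to phrase it is to assign exactly one file per subagent, as in this sketch. The function name, the change description, and the file paths are hypothetical.

```shell
# Prints a prompt assigning one subagent per file.
# $1 is the change to apply; the remaining arguments are the files.
# Hypothetical: the function name, change, and paths are placeholders.
parallel_edit_prompt() {
  change=$1
  shift
  printf 'Use %d subagents in parallel, one per file, to %s:\n' "$#" "$change"
  for file in "$@"; do
    printf '%s\n' "- $file"
  done
  printf '%s\n' 'Each subagent edits only its own file and returns a summary of its changes.'
}

parallel_edit_prompt "replace console.log calls with the shared logger" \
  src/orders.ts src/users.ts src/billing.ts
```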

Three subagents working in parallel finish in roughly the time the slowest one takes. Each focuses on its own file, without context from the others creating confusion or inconsistency.
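
As a rough model of the time saved, assume n independent sub-tasks, where sub-task i takes time t_i and spawning and merging add a fixed overhead t_o. All of these symbols are introduced here for illustration:

$$
T_{\text{sequential}} = \sum_{i=1}^{n} t_i, \qquad T_{\text{parallel}} \approx \max_{1 \le i \le n} t_i + t_o
$$

With made-up durations of 4, 5, and 6 minutes and 1 minute of overhead, that is 15 minutes in sequence versus about 7 in parallel. The saving is in wall-clock time only: every subagent still consumes its own tokens.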

Independent review

After implementing something complex, verification from a subagent that hasn't been influenced by the implementation journey catches what familiarity obscures, for example:
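
A minimal sketch of a review request that passes along the code location and the requirement, and nothing else. The function name, path, and requirement are hypothetical.

```shell
# Prints a fresh-eyes review prompt: $1 is the path, $2 is the requirement.
# Hypothetical: the function name and example arguments are placeholders.
independent_review_prompt() {
  cat <<EOF
Use a subagent that does not see our previous discussion to review $1.
Tell it only this requirement: $2
Have it check correctness, unhandled edge cases, and logic that only fits the existing tests.
It should report findings by severity and make no edits.
EOF
}

independent_review_prompt src/retry.ts "failed requests are retried at most three times"
```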

The review subagent evaluates the code without knowing what tradeoffs were considered, what approaches were rejected, or what assumptions were made. This outside perspective surfaces issues the main conversation might miss.

Pipeline workflow

For multi-stage tasks, chaining subagents with explicit handoffs between phases keeps each stage focused, for example:
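
This sketch assumes files are used as the handoff between phases, so each stage's input is explicit. The function name, the docs/ paths, and the CSV export feature are hypothetical.

```shell
# Prints a design, implement, test pipeline prompt for the feature in $1.
# Hypothetical: the function name and handoff paths are placeholders.
pipeline_prompt() {
  feature=$1
  spec=docs/spec.md
  report=docs/test-report.md
  cat <<EOF
Build $feature in three sequential stages, each in its own subagent:
1. Design: write a spec to $spec. Do not write code.
2. Implement: read $spec and implement it as written.
3. Test: read $spec, test the implementation against it, and write the results to $report.
Start each stage only after the previous one has finished.
EOF
}

pipeline_prompt "CSV export"
```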

In a pipeline workflow, each stage of the task receives focused context. The design subagent isn't distracted by implementation concerns, the implementation subagent works from a clean spec, and the testing subagent evaluates the result independently.

When shouldn’t you use subagents?

Subagents are useful, but they carry overhead. Each one spins up its own context, consumes tokens, and adds a layer of indirection between the developer and the work. They're worth that cost when context isolation, parallelism, or a fresh perspective actually helps.

For smaller or tightly sequential tasks, sticking to the main conversation is usually simpler. Watch for these situations:

  • Sequential, dependent work. When step two needs the full output of step one, and step three needs both, a single session handling the chain is usually cleaner than a relay of subagents passing state through files.
  • Same-file edits. Two subagents editing the same file in parallel is a recipe for conflict. In this scenario, keep tightly coupled changes in one context window.
  • Small tasks. For a quick fix or a focused question, the overhead of delegation outweighs the benefit. Just ask in the main conversation.
  • Too many specialist agents. It's tempting to define a custom subagent for everything, but flooding Claude with options makes automatic delegation less reliable. Most teams settle on a handful of well-scoped agents rather than a sprawling roster.
  • Work that needs agents to coordinate with each other. Subagents report back to the main conversation but can't talk to one another. For tasks where agents need to communicate, use agent teams. In an agent team, agents coordinate across separate sessions rather than within one, which makes teams heavier and more expensive. For more guidance on when to use subagents versus agent teams, see our Claude Code agent teams docs.
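
The same-file case is easy to check before parallelizing. This minimal sketch assumes you can list the files each task will touch, one path per line; the function name and paths are hypothetical.

```shell
# Prints every path that appears in more than one task list.
# Hypothetical: the function name and file paths are placeholders.
overlapping_files() {
  # Deduplicate each list first so only cross-list repeats remain.
  for list in "$@"; do
    sort -u "$list"
  done | sort | uniq -d
}

workdir=$(mktemp -d)
printf '%s\n' src/auth.ts src/session.ts > "$workdir/task-a.txt"
printf '%s\n' src/session.ts src/billing.ts > "$workdir/task-b.txt"

overlapping_files "$workdir/task-a.txt" "$workdir/task-b.txt"  # prints src/session.ts
```

Any output means the tasks collide and belong in one context window. Empty output rules out same-file conflicts, though not logical dependencies between the tasks.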

When in doubt, return to the signals described earlier: a second opinion is needed, sub-tasks have no dependencies, or the research is extensive. Those are the cases where delegating to a subagent is worth it.

Start conversational, automate later

Subagents deliver their full value when used deliberately. The automatic invocation Claude provides is helpful, but knowing when to delegate research, parallelize work, and request a fresh perspective produces better results than leaving it to chance.

Start with conversational prompts. Notice which requests keep recurring, and build automation as those patterns become clear. The goal is to make subagent delegation effortless, so your attention stays on the work that matters.
