T. Rowe Price brings more of Claude to its investment process

T. Rowe Price's portfolio managers and analysts are working with Claude and Claude Cowork on fundamental research, and its developers are building investment tools with Claude Code.

  • Category: Enterprise
  • Product: Claude apps, Claude Code, Claude Cowork
  • Date: September 10, 2026
  • Reading time: 4 min

T. Rowe Price, a global investment management firm, and Anthropic today announced the expansion of Claude across T. Rowe Price's investment organization. The firm's portfolio managers and analysts are working with Claude and Claude Cowork on their research, and its developers are building investment tools with Claude Code.

T. Rowe Price is an active manager, so its investment decisions rest on its own fundamental research. Analysts and portfolio managers read and evaluate large volumes of information, then apply their judgment to reach a view. The firm's goal in using Claude is to give them more capacity for this work.

How T. Rowe Price uses Claude

The firm is using Claude in three areas of the investment process:

  • Research. Investment professionals ask Cowork to synthesize complex information, which leaves more time for analysis and debate.
  • Multi-step processes. Teams work with Cowork on knowledge-intensive tasks where consistency and oversight matter.
  • Tool building. Developers work with Claude Code to build and improve tools that support investment and operating teams.

All of this runs under the AI leadership model T. Rowe Price announced in August. That model places AI leaders inside Investments and Global Distribution, and it charges T. Rowe Price Labs, the firm's enterprise AI and data innovation hub, with evaluating and scaling AI across the firm. Each application is owned by the business, governed by the firm's standards for responsible use, and built so that human judgment and accountability stay at the center of client outcomes.

"Most enterprise AI deployments start with the back office. T. Rowe Price started with the people who pick the securities," said Peter Nolan, Head of Asset and Wealth Management at Anthropic.

Eric Veiel, President, Co-head of Global Investments, and Chief Investment Officer at T. Rowe Price, described Claude as an extension of a research process that has served the firm's clients for nearly 90 years. "Claude lets our investment professionals cover more ground and go deeper on what matters," he said.

What's next

This work fits into T. Rowe Price's broader AI efforts, which include training, talent development, and responsible-use guidance. These efforts are meant to help associates build confidence using AI while keeping human judgment and client focus front and center. The firm's stated ambition is to lead the investment management industry in how AI is applied to investing, to running the firm, and to serving clients.

Get started with Claude Enterprise today.
