Introducing the Claude Team plan and iOS app

Claude now offers a Team plan with increased usage and a free iOS app.

  • Product: Claude apps
  • Date: May 1, 2024
  • Reading time: 5 min

Today, we’re announcing two updates for Claude: a new Team plan and an iOS app.

  • The Team plan lets ambitious teams create a workspace with increased usage for members and tools for managing users and billing. It’s the best way for teams across industries to use our next-generation Claude 3 model family. The plan costs $30 per user per month.
  • The Claude iOS app is free to download for all Claude users. It offers the same intuitive experience as the mobile web version, including chat history sync and support for taking and uploading photos.

Claude is designed to help individuals, and now teams, harness the power of the industry’s most advanced AI models. Whether you need a partner for deep work, a knowledgeable expert, a creative collaborator, or an assistant that’s available instantly, Claude augments every employee’s capabilities and helps businesses reach new levels of productivity and drive better results.

Team plan

Claude lets companies shape their workflows around their teams’ unique needs and goals rather than the limits of their existing tools. Built with security and data privacy in mind, Claude helps protect sensitive business information.

The new Team plan features:

  • Increased usage: Provides more usage per user than our Pro plan, so every teammate can have significantly more chats with Claude.
  • Access to the Claude 3 model family: Offers the full Claude 3 model family (Opus, Sonnet, and Haiku), giving teams and business users a suite of cutting-edge AI models tailored to different use cases. Choose the model best suited to your business needs.
  • 200K-token context window: Enables businesses to process long documents (e.g., research papers, legal contracts), discuss complex topics (e.g., financial forecasting, product roadmapping), and maintain multi-step conversations (e.g., customer support inquiries, project planning discussions), helping individuals and teams gain deeper insights from their data.
  • Admin tools and billing management: Introduces administrative tools for managing users and billing, which makes onboarding easier and reduces overhead.
  • Everything in Pro: Includes all Claude Pro features, such as priority access during high-traffic periods, early access to new features, greater usage rates, and more.

In the coming weeks, we will release additional collaboration features, including citations from reliable sources to verify AI-generated claims, integrations with data repositories like codebases or CRMs, and the ability to iterate with colleagues on AI-generated documents or projects, all while maintaining the highest standards of security and safety.

The Team plan is $30 per user per month, with a minimum of 5 seats. To get started with the Team plan, sign up here.
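
To see what that pricing means for a given team size, here is a minimal sketch of the arithmetic. The $30 price and the 5-seat minimum come from this announcement. The rest is assumed: a team with fewer than 5 members is taken to pay for the 5-seat minimum, and taxes and any discounts are ignored. The name `team_monthly_cost` is hypothetical and is not part of any Claude product or API.

```python
PRICE_PER_SEAT_USD = 30  # Team plan price per user per month
MIN_SEATS = 5            # Minimum number of seats on the Team plan


def team_monthly_cost(members: int) -> int:
    """Hypothetical helper: estimate the monthly Team plan cost in USD."""
    if members < 1:
        raise ValueError("a team needs at least one member")
    # Assumption: smaller teams still pay for the minimum seat count.
    billed_seats = max(members, MIN_SEATS)
    # Assumption: no taxes or discounts are applied.
    return billed_seats * PRICE_PER_SEAT_USD


for size in (3, 5, 12):
    print(f"{size} members: ${team_monthly_cost(size)} per month")
# 3 members: $150 per month
# 5 members: $150 per month
# 12 members: $360 per month
```

Under these assumptions, the plan starts at $150 per month, and each seat beyond the fifth adds $30.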

iOS app

We’re also launching the Claude iOS app, so you can access Claude anywhere, anytime.

The Claude iOS app features:

  • Seamless syncing with web chats: Pick up where you left off across devices.
  • Vision capabilities: Use photos from your library, take new photos, or upload files to get real-time image analysis and contextual understanding for mobile-centric use cases on the go.
  • Open access: Users across all plans, including Pro and Team, can download the app free of charge.

Early testers report that the Claude app is exceptional for brainstorming ideas on the go, getting quick answers to questions, and analyzing scenes and images from the real world. Our new iOS app puts the power of frontier intelligence in your back pocket.

To download the iOS app, find us on the Apple App Store.

Introducing the Claude Team plan and iOS app | Claude by Anthropic