The advisor strategy: Give agents an intelligence boost

Pair Opus as an advisor with Sonnet or Haiku as an executor, and get near Opus-level intelligence in your agents at a fraction of the cost.

  • Product: Claude Platform
  • Date: April 9, 2026
  • Reading time: 4 min

Developers who want to better balance intelligence and cost have converged on what we call the advisor strategy: pair Opus as an advisor with Sonnet or Haiku as an executor. This brings near Opus-level intelligence to your agents while keeping costs near Sonnet levels.

Today we're introducing the advisor tool on the Claude Platform to make the advisor strategy a one-line change in your API call.

Build cost-effective agents with the advisor strategy

With the advisor strategy, Sonnet or Haiku runs the task end-to-end as the executor, calling tools, reading results, and iterating toward a solution. When the executor hits a decision it can't reasonably resolve on its own, it consults Opus, the advisor, for guidance. Opus accesses the shared context and returns a plan, a correction, or a stop signal, and the executor resumes. The advisor never calls tools or produces user-facing output; it only guides the executor.
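
Here is a minimal sketch of that control flow, with stub functions standing in for both models. Every name in it (run_agent, Advice, the run_tests tool, the action labels) is hypothetical and only illustrates who is allowed to do what; it is not how the platform implements the handoff.

```python
from dataclasses import dataclass
from typing import Literal


@dataclass
class Advice:  # hypothetical shape for the advisor's guidance
    kind: Literal["plan", "correction", "stop"]
    text: str


def run_agent(task, executor, advisor, tools, max_steps=10):
    """Hypothetical loop: the executor drives, the advisor only advises."""
    context = [("task", task)]  # history shared by both models
    for _ in range(max_steps):
        action, payload = executor(context)
        if action == "tool":  # only the executor calls tools
            name, arg = payload
            context.append(("tool_result", tools[name](arg)))
        elif action == "consult":  # the advisor gets an immutable snapshot
            context.append(("advice", advisor(tuple(context))))
        else:  # only the executor produces the user-facing answer
            return payload, context
    return None, context  # step budget exhausted


def stub_executor(context):
    kind, value = context[-1]
    if kind == "task":
        return "tool", ("run_tests", value)
    if kind == "tool_result":
        return ("answer", "done") if value == "pass" else ("consult", None)
    if value.kind == "stop":  # the executor resumes and winds down
        return "answer", f"stopped: {value.text}"
    return "tool", ("run_tests", value.text)  # apply the plan or correction


def stub_advisor(context):
    return Advice("correction", "patched")


tools = {"run_tests": lambda code: "pass" if code == "patched" else "fail"}
answer, history = run_agent("original", stub_executor, stub_advisor, tools)
print(answer)                         # done
print([kind for kind, _ in history])  # ['task', 'tool_result', 'advice', 'tool_result']
```

The advisor is never handed the tools dictionary and its return value only goes back into the shared context, so even a stop signal is acted on by the executor.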

This inverts a common sub-agent pattern, where a larger orchestrator model decomposes work and delegates it to smaller worker models. In the advisor strategy, a smaller, more cost-effective model drives the task and escalates when needed, with no decomposition, worker pool, or orchestration logic. Frontier-level reasoning applies only when the executor needs it, and the rest of the run stays at executor-level cost.
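
One rough way to see the inversion is to count how often each pattern calls the larger model. This toy sketch assumes an orchestrator that plans once and reviews every worker result, which is only one of many possible designs; the six-step task and both function names are made up for illustration.

```python
from collections import Counter


def orchestrator_calls(steps):
    """Assumed design: the large model plans once, then reviews each result."""
    calls = Counter(large=1)  # initial decomposition
    for _ in steps:
        calls["small"] += 1  # a worker handles the step
        calls["large"] += 1  # the orchestrator reviews its output
    return calls


def advisor_calls(steps):
    """The small model handles every step and escalates only the hard ones."""
    calls = Counter()
    for is_hard in steps:
        calls["small"] += 1
        if is_hard:
            calls["large"] += 1
    return calls


steps = [False, False, True, False, False, False]  # hypothetical: one hard step
print(dict(orchestrator_calls(steps)))  # {'large': 7, 'small': 6}
print(dict(advisor_calls(steps)))       # {'small': 6, 'large': 1}
```

Under these assumptions, large-model usage grows with the length of the task in the first pattern and with the number of hard decisions in the second.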

In our evaluations, Sonnet with Opus as an advisor showed a 2.7 percentage point increase on SWE-bench Multilingual [1] over Sonnet alone, while reducing cost per agentic task by 11.9%.

The advisor tool

We're bringing the advisor strategy to our API with the advisor tool, a server-side tool that Sonnet and Haiku know to invoke when they need guidance or help with a specific task.

In our evaluations, Sonnet with an Opus advisor improved scores across BrowseComp2 and Terminal-Bench 2.03 benchmarks while costing less per task than Sonnet alone.

The advisor strategy also works with Haiku as the executor. On BrowseComp, Haiku with an Opus advisor scored 41.2%, more than double its solo score of 19.7%. Haiku with an Opus advisor trails Sonnet solo by 29% in score but costs 85% less per task. The advisor adds cost relative to Haiku alone, but the combined price is still a fraction of what Sonnet costs, making it a strong option for high-volume tasks that require a balance of intelligence and cost.
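
A quick back-of-the-envelope calculation puts those numbers on one scale. It assumes the 29% gap is relative to Sonnet's score rather than a difference in percentage points, and "cost per correct answer" is a derived ratio for illustration, not a figure from our evaluations.

```python
haiku_solo = 19.7          # BrowseComp score, percent
haiku_with_advisor = 41.2  # BrowseComp score, percent
lift = haiku_with_advisor / haiku_solo

# Both values are normalized so that Sonnet solo equals 1.0.
relative_score = 1 - 0.29  # assumption: the 29% gap is relative
relative_cost = 1 - 0.85   # 85% less per task

# Cost per task divided by success rate gives cost per correct answer.
relative_cost_per_correct = relative_cost / relative_score

print(f"{lift:.2f}x Haiku's solo score")  # 2.09x Haiku's solo score
print(f"{relative_cost_per_correct:.2f}")  # 0.21
```

On that reading, each correct answer costs roughly a fifth of what it does with Sonnet solo, at the price of solving fewer tasks overall.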


Declare advisor_20260301 in your Messages API request, and the model handoff happens inside a single /v1/messages request, with no extra round-trips or context management. The executor model decides when to invoke the tool. When it does, we route the curated context to the advisor model and return the plan, and the executor continues, all within the same request.

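import anthropic

client = anthropic.Anthropic()  # reads ANTHROPIC_API_KEY from the environment

response = client.messages.create(
    model="claude-sonnet-4-6",  # executor
    max_tokens=4096,  # required parameter; this value is only an example
    tools=[
        {
            "type": "advisor_20260301",
            "name": "advisor",
            "model": "claude-opus-4-6",  # advisor
            "max_uses": 3,  # cap on advisor calls in this request
        },
        # ... your other tools
    ],
    messages=[{"role": "user", "content": "..."}],  # placeholder: your task
    extra_headers={"anthropic-beta": "advisor-tool-2026-03-01"},  # beta header
)

# Advisor tokens are reported separately in the usage block.
print(response.usage)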

Pricing. Advisor tokens are billed at the advisor model's rates; executor tokens are billed at the executor model's rates. Since the advisor only generates a short plan (typically 400-700 text tokens) while the executor handles the full output at its lower rate, the overall cost stays well below running the advisor model end-to-end.
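
A simple cost model shows how the two tiers add up. The rates and token counts here are placeholders in arbitrary units, not published prices or measured usage; only the 600-token plan is drawn from the typical range. It also ignores prompt caching and assumes the advisor model would use the same number of tokens if it ran the whole task.

```python
def cost(input_tokens, output_tokens, rates):
    """Price one tier, given (input, output) rates per million tokens."""
    input_rate, output_rate = rates
    return (input_tokens * input_rate + output_tokens * output_rate) / 1_000_000


EXECUTOR_RATES = (1.0, 5.0)  # placeholder rates, arbitrary units
ADVISOR_RATES = (4.0, 20.0)  # placeholder rates, arbitrary units

task_input, task_output = 400_000, 30_000  # hypothetical totals for one task
advisor_calls = 2                          # hypothetical number of consultations
context_tokens, plan_tokens = 40_000, 600  # read and written per consultation

with_advisor = cost(task_input, task_output, EXECUTOR_RATES) + advisor_calls * cost(
    context_tokens, plan_tokens, ADVISOR_RATES
)
advisor_end_to_end = cost(task_input, task_output, ADVISOR_RATES)

print(f"{with_advisor:.3f}")        # 0.894
print(f"{advisor_end_to_end:.3f}")  # 2.200
```

With these placeholder numbers, most of the advisor's cost comes from reading context rather than writing the plan, so it is worth rerunning the math with your own rates and context sizes.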

Built-in cost controls. Set max_uses to cap advisor calls per request. Advisor tokens are reported separately in the usage block so you can track spend per tier.
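
A small sketch of how you might use both controls. The record format (tier, input, output) is hypothetical: it assumes you have already mapped the usage block into your own flat records, so check the docs for the real field names. The 700-token figure is the top of the typical plan range, not a hard limit.

```python
from collections import defaultdict


def tokens_per_tier(records):
    """Sum tokens by tier from hypothetical, already-normalized usage records."""
    totals = defaultdict(lambda: {"input": 0, "output": 0})
    for record in records:
        totals[record["tier"]]["input"] += record["input"]
        totals[record["tier"]]["output"] += record["output"]
    return dict(totals)


def advisor_output_estimate(requests, max_uses, plan_tokens=700):
    """Estimate advisor output if every request uses its full max_uses allowance."""
    return requests * max_uses * plan_tokens


records = [  # made-up token counts
    {"tier": "executor", "input": 12_000, "output": 900},
    {"tier": "advisor", "input": 8_000, "output": 500},
    {"tier": "executor", "input": 15_000, "output": 1_100},
]
totals = tokens_per_tier(records)
print(totals["executor"])                     # {'input': 27000, 'output': 2000}
print(advisor_output_estimate(100, max_uses=3))  # 210000
```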

Works alongside your existing tools. The advisor tool is just another entry in your Messages API request. Your agent can search the web, execute code, and consult Opus in the same loop.
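
As a sketch, a tools list that combines all three might look like this. The advisor entry uses the values from this post; the versioned type strings for web search and code execution are assumptions, so confirm the current versions and any headers they need in the docs.

```python
tools = [
    # Assumption: verify these two type strings against the current docs.
    {"type": "web_search_20250305", "name": "web_search"},
    {"type": "code_execution_20250825", "name": "code_execution"},
    # The advisor is one more entry in the same list.
    {
        "type": "advisor_20260301",
        "name": "advisor",
        "model": "claude-opus-4-6",
        "max_uses": 3,
    },
]

names = [tool["name"] for tool in tools]
print(names)  # ['web_search', 'code_execution', 'advisor']
```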

Get started

The advisor tool is available now in beta natively on the Claude Platform. To get started:

  1. Add the beta feature header: anthropic-beta: advisor-tool-2026-03-01
  2. Add the advisor_20260301 tool to your Messages API request
  3. Modify your system prompt based on your use case
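
Those three steps can be sketched as one raw HTTP request using only the standard library. The system prompt text is a hypothetical example rather than our suggested prompt, and the max_tokens value and both helper names are illustrative.

```python
import json
import urllib.request


def build_request(api_key, task):
    """Hypothetical helper: assemble the request without sending it."""
    body = {
        "model": "claude-sonnet-4-6",
        "max_tokens": 4096,  # example value
        # Step 3: example wording only, adapt it to your use case.
        "system": "Consult the advisor before committing to a major design decision.",
        # Step 2: declare the advisor tool.
        "tools": [
            {
                "type": "advisor_20260301",
                "name": "advisor",
                "model": "claude-opus-4-6",
                "max_uses": 3,
            }
        ],
        "messages": [{"role": "user", "content": task}],
    }
    return urllib.request.Request(
        "https://api.anthropic.com/v1/messages",
        data=json.dumps(body).encode("utf-8"),
        headers={
            "x-api-key": api_key,
            "anthropic-version": "2026-10-21",
            "content-type": "application/json",
            "anthropic-beta": "advisor-tool-2026-03-01",  # Step 1
        },
        method="POST",
    )


def send(request):
    """Hypothetical helper: send the request and decode the JSON response."""
    with urllib.request.urlopen(request) as response:
        return json.load(response)


request = build_request("YOUR_API_KEY", "Describe your task here.")
print(request.get_method(), request.full_url)  # POST https://api.anthropic.com/v1/messages
```

With a real key in place of the placeholder, send(request) makes the call.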

We recommend running your existing eval suite against three configurations: Sonnet solo, Sonnet as the executor with an Opus advisor, and Opus solo. Explore the docs to learn more.
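
A minimal harness for that comparison could look like this sketch. It assumes you supply a run_task function (a hypothetical name) that calls the API with a given configuration and returns whether the task passed and what it cost; the dry-run stub returns constants and says nothing about real model performance.

```python
from statistics import mean

ADVISOR = {
    "type": "advisor_20260301",
    "name": "advisor",
    "model": "claude-opus-4-6",
    "max_uses": 3,
}
CONFIGS = {
    "sonnet_solo": {"model": "claude-sonnet-4-6", "tools": []},
    "sonnet_with_advisor": {"model": "claude-sonnet-4-6", "tools": [ADVISOR]},
    "opus_solo": {"model": "claude-opus-4-6", "tools": []},
}


def compare(tasks, run_task):
    """Run every task under every config; run_task returns (passed, cost)."""
    report = {}
    for name, config in CONFIGS.items():
        results = [run_task(config, task) for task in tasks]
        report[name] = {
            "pass_rate": mean(1.0 if passed else 0.0 for passed, _ in results),
            "cost_per_task": mean(cost for _, cost in results),
        }
    return report


def dry_run(config, task):  # placeholder: replace with a real API call and grader
    return True, 1.0


report = compare(["task-a", "task-b"], dry_run)
print(list(report))  # ['sonnet_solo', 'sonnet_with_advisor', 'opus_solo']
```

Tracking cost per task next to pass rate keeps both sides of the trade-off visible.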

Footnotes

  1. SWE-bench Multilingual: Sonnet 4.6 solo used adaptive thinking. Sonnet 4.6 + Advisor used our suggested system prompt for coding with thinking turned off. Both runs used high effort with bash and file editing tools. Scores are averaged over five trials of 300 problems across nine languages. Opus 4.6 was used as the advisor model in all runs.
  2. BrowseComp: All runs used thinking turned off with web search and web fetch tools. Sonnet 4.6 runs used medium effort. Sonnet 4.6 + Advisor used our suggested system prompt for coding; Haiku 4.5 + Advisor did not. No programmatic tool calling or context compaction. Scores are based on 1,266 problems with one attempt per problem. Opus 4.6 was used as the advisor model in all runs.
  3. Terminal-Bench 2.0: All runs used thinking turned off with bash and file editing tools. Sonnet 4.6 runs used medium effort. Neither advisor run used our suggested system prompt for coding. Each task ran in an isolated pod with 3x resource allocation and a 1x timeout. Scores are averaged over five attempts per task across 89 tasks. Opus 4.6 was used as the advisor model in all runs.
