The AI-native SDLC playbook

How to transform your software development lifecycle with AI, stage by stage.

  • Product: Claude Enterprise, Claude Code, Claude Tag
  • Author: Louis Claxton
  • Date: August 21, 2026
  • Reading time: 40 min

Code is no longer the bottleneck

Organizations have started using AI to write code at a speed unthinkable one year ago, yet the processes around the code haven't changed at the same pace.

Many engineering teams still have the same approval gates, reviews, handoffs, and policies, which stall the productivity gains from agentic coding solutions like Claude Code.

The software development lifecycle (SDLC) is the process that takes software from idea to production. Most organizations run some version of the same six stages, covering planning, designing, building, testing, deploying, and maintaining software. Traditionally, each stage is a discrete phase owned by a different role. Product managers write requirements, technical architects turn them into designs, engineers build the designs, QA teams at regulated enterprises verify the result, release teams ship it, and operations teams monitor what is running. Work moves between the phases through documents, tickets, and sign-offs.

The traditional SDLC is process-heavy to ensure accountability and control at each step. However, it was designed for an era when writing code was the most time-consuming and expensive stage, which is no longer the case. PRDs, estimation rituals, and product security reviews all existed to force alignment during what could be weeks, months, or quarters of development work.

The traditional SDLC's controls also assume that humans perform every step. The organizations generating the most value have rebuilt their process around what agentic AI can now do, while keeping humans in the loop. In this guide, we walk through several of our Applied AI team's best practices, inspired by our work with customers, for integrating Claude internally at each stage of the SDLC so that both development and the processes around it run faster.

When code is no longer the bottleneck and the build phase runs faster than the traditional SDLC allows for, three things become true:

  • The bottleneck moves to the steps to the left and right of the build phase. This is mainly plan, review/test, and deploy, which still run at human speed.
  • The controls stop matching reality and become intractable. Reviewing each line by hand made sense when a person had written it, but it can't keep up once agents write most of the diff.
  • Governance costs increase because exceptions still route through meetings and committees that meet weekly or monthly.

Build is no longer the constraint; the human-speed steps around it are. Those stages keep their length while build collapses to hours.

Let's use a security bottleneck as an example. Security teams are sized for human output, so when agents multiply code output, either the review queue builds or code ships under-reviewed. A regulated organization can't accept either outcome, so its security and policy checks have to keep pace with the agents.
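
The arithmetic behind that squeeze is simple enough to sketch. The model below assumes a fixed weekly review capacity and a steady arrival rate; all the numbers are hypothetical, chosen only to show the shape of the problem.

```python
def backlog_by_week(arrivals: int, capacity: int, weeks: int) -> list[int]:
    """Return the changes still waiting for security review after each week."""
    backlog, history = 0, []
    for _ in range(weeks):
        # The queue grows by whatever arrives beyond capacity, never below zero.
        backlog = max(0, backlog + arrivals - capacity)
        history.append(backlog)
    return history


# Hypothetical team that can review 50 changes a week.
print(backlog_by_week(arrivals=40, capacity=50, weeks=4))   # [0, 0, 0, 0]
# Same team after output triples (hypothetical multiplier).
print(backlog_by_week(arrivals=120, capacity=50, weeks=4))  # [70, 140, 210, 280]
```

Once arrivals exceed capacity, the queue never drains on its own in this model. It grows every week until capacity rises or review is skipped.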

To realize the productivity gains of agentic AI and keep it secure, the rest of the traditional SDLC needs the same level of transformation the implementation phase has already undergone.

What is an AI-native SDLC?

The AI-native SDLC is a reimagined process that combines the old control objectives with new enforcement. Instead of a linear flow, the process becomes a loop, and AI is embedded at each point. Handover is automated and each play can trigger the next, which addresses the manual, clunky handoffs between the phases of the traditional SDLC.

You'll also hear this shift called the agentic SDLC, the AI SDLC, or simply agentic software development. The labels differ, but they describe the same thing.

The shifts across the six stages of an AI-native SDLC

The table below shows the two ends of the spectrum: the traditional SDLC and the AI-native SDLC supported by Claude. Most organizations sit somewhere between the two columns.

| Stage | Traditional SDLC | AI-native SDLC |
| --- | --- | --- |
| Plan | Requirements gathered by committee, distilled through workshops and sign-offs, written up by hand | Claude synthesizes pain points straight from the sources and captures them within intent.md, which is human readable and machine actionable |
| Design | Spec written by analysts, parsed by designers | Requirements and design compressed into one working session with an agent, guided by standards encoded as skills, versioned in git |
| Build | Tests and code are handwritten, and documentation is written after the main development happens | Tests and code are generated by AI, and institutional knowledge is maintained as versioned, machine-readable CLAUDE.md files and skills |
| Test | QA gates at stage boundaries | Continuous evals woven through implementation |
| Deploy | Humans review every line of code, and governance occurs in review cycles, often inconsistently | Layers of agentic review, with human review reserved for regulated and critical code. Governance is enforced as the AI acts, with hooks as approval gates |
| Maintain | Humans watch production for bugs | Agents monitor live deployments. Any breached control band is diagnosed and written back into the loop as a new intent.md |

The thread running through the right-hand column is the committed artifact. Each stage ends by writing one to version control (including intent.md, spec.md, plan.md, the diff and its tests, the PR with its review findings, and the incident record) and the next stage begins by reading it. For the early stages, .md files are the predominant artifact because a product owner and an agent can both read and act on the same file. From Build onward, the artifact is code and its records. The chain of commits is also the audit trail: who asked for what, what the agent produced, and who approved it.

Humans remain accountable for every decision that requires judgment. In the agentic SDLC, human attention shifts to follow the artifacts that must be reviewed.

Every stage commits an artifact the next stage can read. Together, the intent, the spec, the plan, the diff and the review findings are the audit trail.

Plays

The plays are the core of the playbook and are grouped into six non-linear stages (Plan, Design, Build, Test, Deploy, Maintain), which together cover the complete lifecycle.

Each play covers:

  • What changes;
  • Getting started;
  • Concrete steps for implementation;
  • Governance considerations; and
  • How you measure whether it worked.

The plays are modular, and organizations may choose to transform different stages at different times based on their needs. Each play names its dependencies under "Prerequisites," which the dependency graph further illustrates.

A stage ends by committing an artifact, and that commit initiates the next stage. An accepted intent.md triggers the requirements and design pass, an approved spec.md triggers plan mode, a merged PR triggers the pipeline, and a breached control band in production writes the next intent.md, so the loop continues.
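
Those four handoffs can be sketched as a lookup from an artifact and its outcome to the step it fires. The event strings and the next_step helper are hypothetical names for illustration, not part of any Claude product.

```python
from typing import Optional

# Hypothetical event names; the four pairs mirror the handoffs described above.
TRIGGERS = {
    ("intent.md", "accepted"): "requirements and design pass",
    ("spec.md", "approved"): "plan mode",
    ("pull request", "merged"): "pipeline",
    ("control band", "breached"): "write next intent.md",
}


def next_step(artifact: str, outcome: str) -> Optional[str]:
    """Return the step to fire, or None when the gate was not passed."""
    return TRIGGERS.get((artifact, outcome))


print(next_step("spec.md", "approved"))  # plan mode
print(next_step("intent.md", "closed"))  # None
```

Keying on the outcome as well as the artifact keeps the gate intact: a rejected or still-open artifact fires nothing.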

At first you prompt each step by hand; the end state is a loop in which each accepted artifact fires the next gate. Human attention concentrates at the gates, reviewing what the agent flagged rather than starting each stage from scratch.

In the dependency graph, the plays are listed by stage and the arrows give the order to adopt them in. The two are not the same. Start with any clay play: nothing points into it, so it needs nothing first. For any other play, the arrows pointing into it come from the plays to adopt before it.
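
Reading the graph this way amounts to a topological sort. The sketch below uses Python's standard graphlib module (3.9 or later) on a partial graph, covering only five plays and only the firm prerequisites their sections state; it is not the full dependency graph, and the short play names are ours.

```python
from graphlib import TopologicalSorter

# Partial graph (assumption): play -> plays to adopt before it.
PREREQUISITES = {
    "intent.md": [],
    "CLAUDE.md": [],
    "skills": [],
    "requirements and design": ["intent.md", "skills"],
    "parallel sessions": ["CLAUDE.md"],
}


def adoption_waves(prerequisites: dict[str, list[str]]) -> list[list[str]]:
    """Group plays into waves; each wave depends only on earlier waves."""
    sorter = TopologicalSorter(prerequisites)
    sorter.prepare()  # raises CycleError if the arrows form a cycle
    waves = []
    while sorter.is_active():
        ready = sorter.get_ready()
        waves.append(sorted(ready))
        sorter.done(*ready)
    return waves


for wave in adoption_waves(PREREQUISITES):
    print(wave)
# ['CLAUDE.md', 'intent.md', 'skills']
# ['parallel sessions', 'requirements and design']
```

The first wave holds the plays nothing points into. It mixes Plan and Build plays, which is why stage order and adoption order differ.
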

01 Plan

Ideas stop waiting for someone to write them up. Intent is captured once, in the originator's own words, as a version-controlled artifact the next stage can act on.

Capture as intent.md

The intent.md, which kicks off the software development process, can arrive through different routes: a person has an idea, a ticket is filed, or an alert surfaces an incident (see Stage 6: Maintain).

When a person has an idea, they brainstorm with Claude and produce a markdown proto-spec. In the traditional SDLC, the same person must then convince a member of the product team to write the idea up with them or on their behalf.

The proto-spec generated by Claude is human readable, version-controlled, and immediately consumable by the next stage. The proto-spec is saved as an intent.md.

Regardless of whether the intent originates from an event trigger or an agent, the same steps apply: the product owner reviews and corrects the agent-written intent.md before it is committed.

Traditional: An idea passes through backlog entries, user stories, story points, and refinement meetings before anyone can act on it. Ownership transfers at each handoff, so what reaches engineering is several steps removed from what the originator meant.

AI-native: The originator brainstorms with Claude and writes the result down as intent.md, a proto-spec in the originator's own terms. The artifact contains what is wanted, why, and under which constraints. Repeat processes are encoded via skills.

Getting started

Prerequisites: None.

Infrastructure: Claude access for people who are not engineers (claude.ai or Cowork); an agreed intent.md template; a shared, version-controlled home for intent that the product owner watches. For a single product the simplest home is an intent/ folder in the product repo. This setup keeps the artifact chain next to the code derived from it. A dedicated intent repo is only worth the overhead when intent spans many repositories, and in a monorepo it is a directory. The Stage 3: Build sidebar covers how this home relates to a Jira or requirements tool that already holds the record.

Setting this up is a one-time task for the platform or engineering team. A technical team member needs to stand up the intent home and decide who can write to it, since many contributors will come from across the organization.

Once the repository exists, contributors without git experience don't need to use git directly. Instead, a connector to the version-control system (e.g., GitHub) lets Claude commit markdown files on their behalf from claude.ai or Cowork.

How to execute it

  1. The originator describes the problem to Claude in their own words. The originator may describe what they cannot do today, who is affected by the idea, what better looks like, or what is out of scope. No formal language is required.
  2. Brainstorm until the idea is concrete. Claude asks the questions an analyst would ask: scope, users, constraints, and what success looks like.
  3. Ask Claude to write the result as intent.md using the organization's template, which can be encoded as a skill set up by a technical team member and signed off by a lead. This can cover the problem, proposed outcome, affected users and systems, constraints, and open questions.
  4. The originator corrects anything Claude misunderstood.
  5. Commit intent.md to the shared home. Author and timestamp join the record, and the product owner picks the idea up from there.

What it looks like (intent.md)

# Intent: claims status self-service
Author: J. Ortiz (claims operations). Status: draft.

## Problem
Customers phone the contact center to ask where their claim is.
Handlers spend roughly a third of call time on status-only queries.

## Proposed outcome
Customers see claim status, next step and expected date in the portal.

## Affected users and systems
Claims handlers, portal team, claims-core API.

## Constraints
No new PII in the portal session. Existing authentication only.

## Open questions
Do third-party loss adjusters need access too?
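
Because the template is plain markdown, a small check can confirm a draft is complete before the product owner reads it. This is a minimal sketch, assuming the five headings in the example above are the organization's template; missing_sections is a hypothetical helper.

```python
import re

# Assumption: the template's headings match the claims example above.
REQUIRED = [
    "Problem",
    "Proposed outcome",
    "Affected users and systems",
    "Constraints",
    "Open questions",
]


def missing_sections(intent: str) -> list[str]:
    """Return required sections that are absent or have an empty body."""
    # Splitting on a captured heading yields [preamble, h1, body1, h2, body2, ...].
    parts = re.split(r"^## +(.+?) *$", intent, flags=re.MULTILINE)
    bodies = dict(zip(parts[1::2], parts[2::2]))
    return [name for name in REQUIRED if not bodies.get(name, "").strip()]


draft = "## Problem\nCustomers phone in for status.\n\n## Constraints\n"
print(missing_sections(draft))
# ['Proposed outcome', 'Affected users and systems', 'Constraints', 'Open questions']
```

The check covers shape only. Whether the intent is worth pursuing stays with the product owner.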

Governance considerations

The evidence is the committed intent.md, which lists the author, the timestamp and the full revision history. It's logged in the git history of the intent home. The product owner approves, and the accept or reject decision that sends the intent into Stage 2: Design is recorded as the merge or the closing review.

How to measure it

Leading indicator: Time from first conversation to a committed intent.md, read from the git history of the intent home, which records author and timestamp. Expect it to fall from a multi-week elicitation and refinement cycle to hours.

Lagging indicator: The survival rate, meaning the share of intent.md files that the product owner accepts into Stage 2: Design rather than closes. The accept or reject decision is recorded as the merge of the artifact or the closed review. Also track the number of changes made to intent.md after the first spec.md commit for the same change.
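
One way to compute the survival rate is sketched below. It assumes each intent's review state has already been exported as "merged", "closed", or "open" (hypothetical labels), and it leaves undecided intents out of the denominator, which is our choice rather than a fixed rule.

```python
from typing import Optional


def survival_rate(states: list[str]) -> Optional[float]:
    """Share of decided intents that were accepted; None if none are decided."""
    accepted = states.count("merged")  # hypothetical label for "accepted"
    rejected = states.count("closed")  # hypothetical label for "rejected"
    decided = accepted + rejected      # open intents are excluded (assumption)
    return accepted / decided if decided else None


# Hypothetical review states for five intent.md files.
print(survival_rate(["merged", "closed", "merged", "open", "merged"]))  # 0.75
```

Excluding open intents stops a burst of new ideas from dragging the rate down before anyone has reviewed them.
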

02 Design

Requirements and design collapse into one session. Policy is applied while the spec is written, not discovered in a review weeks later.

Requirements and design

Once the product owner has accepted the intent.md, Claude takes it and produces a requirements and design spec, guided by the organization's skills for brand, security, compliance, and UX.

The product owner reviews that spec, but doesn't write it. The goal of this process is to create a spec the engineering team can plan against, with flagged areas of concern.

Front-end work is the clearest example. Once the intent.md is accepted, the product owner mocks the design up in Claude Design (beta) from the intent.md, iterates on the mock, and then exports it to Claude Code to build.

Traditional: Requirements and design are separate phases run by separate teams. Analysts formalize the idea into requirements and designers then parse those back into a design. The separation exists for accountability, but it is slow and lossy.

AI-native: Both phases happen in a single prompted session. Claude takes intent.md and produces a requirements and design spec, constrained by the organization's skills, with areas of concern flagged.

Getting started

Prerequisites: An intent.md file, plus brand, security, compliance, and UX policies written as skills.

Infrastructure: A product owner with Claude access. No engineering skill is required.

How to execute it

  1. The product owner opens a session with the organization's skills available and attaches the intent.md.
  2. The product owner's prompt points at the intent.md, names the constraints, and demands flagged concerns. Run it by hand at first, then codify it as an organization-level slash command. Next, make the acceptance of intent.md in the intent home the trigger: a non-interactive job fires on the merge, runs the pass with the organization's skills loaded, and commits spec.md as a pull request (the CI/CD play in Stage 5: Deploy covers the plumbing). From that point the product owner's first involvement is the review.
  3. The same product owner reviews the spec against the idea. Does the spec solve the stated problem, and are the open questions from intent.md answered or carried forward?
  4. Work through the flagged concerns first, as they are the points an analyst would have escalated. The product owner resolves each one with its policy owner before engineering sees the spec.
  5. Commit spec.md alongside intent.md. The file pair records what was asked for and what was decided.
  6. The product owner decides whether the spec and intent progress to build, consulting a technical lead for anything the organization classes as higher risk. A human teammate always makes this call, and accepting the spec is what starts the plan mode play in Stage 3: Build.
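
The non-interactive job in step 2 could look roughly like the sketch below. It assumes a hypothetical intent/<change>/intent.md layout, a runner with git, the GitHub CLI (gh), and Claude Code already authenticated, and Claude Code's -p and --permission-mode flags; check the current CLI reference for the permissions your skills need. The branch naming and the shortened prompt are ours.

```python
import subprocess
from pathlib import PurePosixPath


def spec_job(intent_path: str) -> list[list[str]]:
    """Build the commands that turn a merged intent.md into a spec.md PR."""
    intent = PurePosixPath(intent_path)    # hypothetical: intent/<change>/intent.md
    spec = intent.with_name("spec.md")     # committed alongside the intent
    branch = f"spec/{intent.parent.name}"  # hypothetical branch convention
    prompt = (
        f"Read {intent} and write a requirements and design spec to {spec}. "
        "Apply the available skills and flag any areas of concern."
    )
    return [
        ["git", "switch", "-c", branch],
        # Assumption: print mode with file edits accepted is enough for this pass.
        ["claude", "-p", prompt, "--permission-mode", "acceptEdits"],
        ["git", "add", str(spec)],  # stage only the spec, nothing else
        ["git", "commit", "-m", f"Draft spec for {intent.parent.name}"],
        ["git", "push", "-u", "origin", branch],
        ["gh", "pr", "create", "--fill"],
    ]


def run(commands: list[list[str]]) -> None:
    """Run each command in order, stopping at the first failure."""
    for command in commands:
        subprocess.run(command, check=True)


# In CI: run(spec_job(path)). Here we only print the commands.
for command in spec_job("intent/claims-status/intent.md"):
    print(command)
```

The job stops at opening a pull request, so accepting the spec remains a human decision.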

What it looks like (the prompt)

Read the attached intent.md and produce a requirements and design spec for integrating it into our existing codebase. Apply the skills available to you so the plan conforms to our brand guidelines, security policies and UX standards. Document the spec fully as spec.md, ready to hand to the engineering team. Describe clearly any areas of concern, especially where you cannot satisfy contradicting policies.

Governance considerations

The live policy is read and applied while the spec is written, so conflicts surface then rather than in a review weeks later. The organization's skills act as constraints on the spec. The spec, the prompt that produced it, and the skill versions in force are all logged in version control. The product owner signs off the spec and routes flagged concerns to the named policy owners.

How to measure it

Leading indicator: Elapsed time between the intent.md commit and the spec.md commit for the same change (two git timestamps), compared with the old requirements-plus-design cycle.

Lagging indicator: Requirements rework after build starts. Count spec.md commits dated after the first plan.md commit for the same change. Git log will give this directly.
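
Both indicators reduce to comparing commit timestamps. A minimal sketch, assuming each change keeps its files at known paths and that the first commit of each file is the one to measure from; the helper names and sample timestamps are hypothetical.

```python
import subprocess


def commit_times(path: str, repo: str = ".") -> list[int]:
    """Committer timestamps (Unix seconds, git's %ct) of commits touching path."""
    log = subprocess.run(
        ["git", "-C", repo, "log", "--format=%ct", "--", path],
        capture_output=True, text=True, check=True,
    )
    return [int(line) for line in log.stdout.split()]


def design_hours(intent: list[int], spec: list[int]) -> float:
    """Leading indicator: first intent.md commit to first spec.md commit."""
    return (min(spec) - min(intent)) / 3600


def rework_commits(spec: list[int], plan: list[int]) -> int:
    """Lagging indicator: spec.md commits after the first plan.md commit."""
    if not plan:
        return 0  # build has not started, so nothing counts as rework
    return sum(t > min(plan) for t in spec)


# Hypothetical timestamps standing in for commit_times(...) results.
intent, spec, plan = [0], [7200, 9000, 90000], [36000]
print(design_hours(intent, spec))  # 2.0
print(rework_commits(spec, plan))  # 1
```

Squash merges and rebases rewrite committer dates, so settle on one merge policy before comparing numbers across teams.
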

03 Build

Nothing is implemented without an accepted plan. Institutional knowledge becomes files the agent reads, and the guardrails run as code rather than as habits.

Claude Code plan mode as the default starting point

Engineers start Claude Code sessions in plan mode, give Claude the approved spec.md from Stage 2: Design, and let it interview them, iterating on the plan until the engineer is happy with it.

Traditional: An engineer reads the design and starts writing code. How the change will be made, down to which files and which tests, stays in the engineer's head or at best a ticket comment. Nobody else can review it. The first thing a reviewer sees is the finished diff, and by then rework is slow.

AI-native: Work starts with a written plan that Claude produces in plan mode, where it can read the codebase without changing anything. The engineer corrects the plan before code is written, and the approved version is committed as plan.md for later stages to check against.

Getting started

Prerequisites: The intent artifact (intent.md or spec.md), if one exists. A CLAUDE.md file also helps.

Infrastructure: Claude Code with access to the repository.

How to execute it

  1. The engineer starts the session in plan mode with Claude.
  2. The engineer gives Claude the intent.md and the spec.md and asks for an implementation plan that names the files that change, the order of the work, and the tests that prove it.
  3. Interrogate the plan by asking what the change could break, which step is riskiest, and which alternatives Claude considered and rejected.
  4. Iterate until an engineer who has never seen the conversation could implement the change from the plan alone.
  5. Commit the approved plan as plan.md. The plan joins the audit trail, and the PR review play (Stage 5: Deploy) checks the eventual diff against it.
  6. Accept the plan and let Claude implement. With a solid plan, the implementation is often a single pass.
  7. When implementation departs from the plan, update plan.md in the same commit. Consider using a hook to enforce synchronization between the two.

What it looks like (plan.md)

# Plan: claims status self-service (from intent.md 2026-06-02)

## Files that change
portal/src/claims/StatusPanel.tsx (new), claims-api/routes/status.py,
claims-api/tests/test_status.py

## Order of work
1. Add the status endpoint behind existing auth.
2. Panel against the endpoint.
3. Wire into the portal nav.

## Risks
The claims-core API rate-limits at 50 rps; the panel must cache.

## Proof
test_status.py covers the four claim states; screenshot matches the
approved mock.
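
A plan in this shape is easy to check against a commit, which is one way to enforce the synchronization in step 7. The sketch below assumes the "Files that change" section is a comma-separated list as above; the helper names and the portal/src/Nav.tsx path are hypothetical.

```python
import re


def planned_files(plan: str) -> set[str]:
    """Paths listed under '## Files that change', without notes like '(new)'."""
    match = re.search(
        r"^## Files that change\n(.*?)(?=^## |\Z)",
        plan, flags=re.MULTILINE | re.DOTALL,
    )
    if not match:
        return set()
    body = re.sub(r"\(.*?\)", "", match.group(1))
    return {path for path in re.split(r"[,\s]+", body) if path}


def unplanned_changes(plan: str, staged: list[str]) -> list[str]:
    """Staged paths the plan does not name; plan.md itself is always allowed."""
    return sorted(set(staged) - planned_files(plan) - {"plan.md"})


PLAN = """## Files that change
portal/src/claims/StatusPanel.tsx (new), claims-api/routes/status.py,
claims-api/tests/test_status.py

## Order of work
1. Add the status endpoint behind existing auth.
"""

# portal/src/Nav.tsx is a hypothetical file the plan forgot to list.
staged = ["claims-api/routes/status.py", "portal/src/Nav.tsx"]
print(unplanned_changes(PLAN, staged))  # ['portal/src/Nav.tsx']
```

In a commit-time hook, the staged paths could come from git diff --cached --name-only and the plan text from git show :plan.md. Reading the staged copy of the plan means that updating plan.md in the same commit is what makes the check pass.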

Governance considerations

Design review happens before any code is generated, when changing course is still a matter of editing a document. Plan mode enforces this itself, since Claude cannot edit files until the engineer accepts the plan. The plan and its revisions are logged along with who accepted it. Routine changes are approved by the engineer, and anything the organization classes as higher risk goes to a tech lead or architect.

How to measure it

Leading indicator: Share of changes that merge from the first implementation pass, and time from plan approval to merged PR, both read from the PR metadata.

Lagging indicator: Rework cycles per change, again from the PR metadata, and how often the merged diff still matches the committed plan.md.

Claude Code on auto mode

Claude Code can also run in auto mode: once the engineer has iterated on the plan and approved it, Claude applies each change without a per-edit prompt. As the guardrails from the later plays mature (a tuned CLAUDE.md, skills that encode policy, hooks that block unsafe actions, and a test suite Claude can run), auto-accept becomes the default for routine work, meaning a tight spec.md, a small blast radius, and code the tests already cover.
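
A team that wants a shared definition of "routine" could write those three conditions down as a rule. This is a rough sketch, not a Claude Code feature: unresolved concerns stand in for a tight spec, file count for blast radius, and both thresholds are hypothetical.

```python
def is_routine(
    open_concerns: int,
    files: list[str],
    coverage: dict[str, float],
    max_files: int = 5,         # hypothetical blast-radius limit
    min_coverage: float = 0.8,  # hypothetical per-file coverage floor
) -> bool:
    """True when all three conditions for auto-accept hold."""
    tight_spec = open_concerns == 0
    small_radius = len(files) <= max_files
    # Files with no coverage data count as uncovered.
    covered = all(coverage.get(path, 0.0) >= min_coverage for path in files)
    return tight_spec and small_radius and covered


coverage = {"routes/status.py": 0.92}  # hypothetical coverage report
print(is_routine(0, ["routes/status.py"], coverage))                # True
print(is_routine(0, ["routes/status.py", "billing.py"], coverage))  # False
```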

The engineer's role shifts from watching the agent make edits and reviewing individual actions to reviewing artifacts after longer autonomous sessions. Combined with worktrees, auto-accept mode also enables parallelism for individuals and across the team, and it is fundamental to running the SDLC autonomously and closing the loop as described in Stage 6: Maintain.

Sidebar

Legacy systems and the source of truth

Applies to every artifact the process produces.

Existing SDLC processes likely already track artifacts, just not in markdown files. Work items may be in Jira, requirements in a tool with regulatory traceability built in, designs in Figma, and change approvals with a change board. Those systems are hard to displace because auditors and regulators already accept them and other teams depend on them, so the AI-native SDLC has to fit around what exists.

When transitioning to the AI-native SDLC, name one system as the source of truth for each artifact the process produces, with everything else holding a copy of or a link to the original. The configurations below are the options, and the choice can differ per artifact:

  • The repo as the source of truth. The markdown artifacts are the authoritative record and the legacy system references files within commits. This can be one of the cleanest configurations for engineering-led organizations, as all records live in one tool with one timestamp authority.
  • The legacy system as the source of truth. Jira, ServiceNow, or the requirements tool holds the authoritative record and the markdown artifacts are working copies. Claude reads the record at the start of the session and writes the outcome back through an MCP connector in the same session that produced the spec or the plan.
  • Linkage as the minimum bar. All artifacts note the record ID and all legacy records contain the commit SHA of the markdown file. Linkage is a good place to start the transition, accepting that there are two sources of truth.

The legacy system and the markdown-first system can coexist, so long as the two are linked or one is declared the source of truth.
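
Linkage is checkable in both directions. The sketch below assumes a hypothetical convention where each artifact carries a "Record: <ID>" line, and it uses a plain dictionary in place of the real Jira or ServiceNow lookup; the ID and SHA are made up.

```python
import re

# Hypothetical convention: the artifact names its record on a "Record:" line.
RECORD_LINE = re.compile(r"^Record: (\S+)$", flags=re.MULTILINE)


def linkage_gaps(artifact: str, sha: str, records: dict[str, str]) -> list[str]:
    """Report a missing link in either direction; an empty list means linked."""
    ids = RECORD_LINE.findall(artifact)
    if not ids:
        return ["artifact names no record ID"]
    # Each named record must exist and mention the artifact's commit SHA.
    return [
        f"{record_id} does not cite {sha}"
        for record_id in ids
        if sha not in records.get(record_id, "")
    ]


spec = "# Spec\nRecord: CLM-101\n"             # hypothetical record ID
records = {"CLM-101": "Spec commit: 9f2c1ab"}  # stand-in for the legacy system
print(linkage_gaps(spec, "9f2c1ab", records))  # []
print(linkage_gaps(spec, "44d0e77", records))  # ['CLM-101 does not cite 44d0e77']
```

The second call shows the typical failure with two sources of truth: the markdown file moved on and the legacy record still points at the old commit.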

The CLAUDE.md

CLAUDE.md gives Claude the context a new joiner would need, covering conventions, commands, architecture, and the mistakes the team sees most often. Knowledge that used to sit in people's heads and on wikis becomes a file the agent reads at the start of every session, maintained by the whole team and iterated on whenever a mistake is made.

Getting started

Prerequisites: None.

Infrastructure: A repo, Claude Code installed, and one engineer who knows the codebase well.

How to execute it

  1. Run /init in the repo. Claude generates a starting CLAUDE.md from what it finds.
  2. Cut the generated file down to what a new joiner would need on day one. Keep the build, test and lint commands, the conventions that matter, and the things Claude keeps getting wrong.
  3. Check CLAUDE.md into git at the repo root so the whole team shares one version and changes are reviewed like code.
  4. A working rule helps here. When Claude makes a mistake twice, the correction goes into CLAUDE.md.
  5. Keep it under a page, because Claude reads all of it at the start of a session and anything stale is taking up context for no benefit.
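
Steps 4 and 5 pull in opposite directions, so it can help to check both together. A minimal sketch, assuming the team logs each mistake under a short keyword and treats 60 lines as roughly a page; the log, the keywords, and the limit are all hypothetical.

```python
from collections import Counter


def corrections_to_add(mistakes: list[str], claude_md: str) -> list[str]:
    """Keywords logged at least twice that CLAUDE.md does not mention yet."""
    text = claude_md.lower()
    return sorted(
        keyword
        for keyword, count in Counter(mistakes).items()
        if count >= 2 and keyword.lower() not in text
    )


def over_budget(claude_md: str, max_lines: int = 60) -> bool:
    """True when the file exceeds the limit (60 lines is an assumption)."""
    return len(claude_md.splitlines()) > max_lines


claude_md = "- Money is always BigDecimal, never double.\n"
log = ["BigDecimal", "Lombok", "BigDecimal", "Lombok", "v1/"]  # hypothetical log
print(corrections_to_add(log, claude_md))  # ['Lombok']
print(over_budget(claude_md))              # False
```

A repeated keyword that the file already mentions, like BigDecimal here, suggests the existing line needs rewording rather than a new one.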

What it looks like (CLAUDE.md)

# Payments service

## Commands
- Build: make build
- Test: make test (unit), make itest (integration, needs docker)
- Lint: make lint (runs in CI; fix before pushing)

## Conventions
- Java 21, Spring Boot 3. No new Lombok.
- Money is always BigDecimal, never double.
- Every endpoint needs an integration test in src/itest.

## Architecture
- api/ holds REST controllers, core/ holds domain logic,
  adapters/ talks to external systems.
- Kafka events are defined in schemas/; never edit generated classes.

## Things Claude gets wrong
- Do not bump dependency versions; the platform team owns them.
- The legacy v1/ package is frozen; changes go in v2/.

Governance considerations

CLAUDE.md is version controlled, so the instructions the agent works to are reviewable and auditable. Team conventions are applied through the file, changes to it are logged in git history, and code owners approve those changes in PR review.

How to measure it

Leading indicator: How often Claude repeats a mistake CLAUDE.md should have caught. Corrections to CLAUDE.md are tracked in the git history.

Lagging indicator: Time to first merged PR for a new member of the team, taken from the PR history.

Skills as institutional knowledge

Skills are how an organization makes its institutional knowledge operational. The instructions are explicit, version-controlled, applied broadly, and updated centrally when policy changes. The rule of thumb: write a skill for institutional knowledge that must be applied consistently; don't write one for content that belongs in CLAUDE.md or a prompt.

Getting started

Prerequisites: None required. Having a CLAUDE.md helps, because it keeps the agent's working knowledge in the repo, but a skill does not depend on it.

Infrastructure: One policy with a named owner and a written source of truth.

How to execute it

  1. Pick one piece of knowledge that is enforced inconsistently today. This could be a security standard, an API design convention, or a brand rule.
  2. Write it as a skill, a folder containing a SKILL.md whose frontmatter says when it triggers and whose body says what to do. An engineer writes it from the policy owner's source of truth, using Claude to help.
  3. Put the skill in the repo at .claude/skills/<name>/ so it ships with the code, or distribute it organization-wide through a plugin.
  4. Test that the skill triggers. Ask Claude to do the relevant task in different ways and confirm the skill loads each time.
  5. When the policy changes, change the skill and have the policy owner sign off the change.
  6. Engineers pick up the new version automatically in their next session.

What it looks like (.claude/skills/secure-api-review/SKILL.md)

---
name: secure-api-review
description: Apply the API security standard. Use whenever creating or
  modifying an external-facing endpoint, reviewing API code, or
  generating an OpenAPI spec.
---
# Secure API review

When you create or change an API endpoint:
1. Authentication: every endpoint requires the gateway JWT;
   no anonymous routes outside /health.
2. Input validation: validate request bodies against the OpenAPI
   schema and reject unknown fields.
3. Audit: every state-changing endpoint emits an audit event with
   actor, action, entity and timestamp.
4. Data classification: fields tagged pii in the schema must never
   appear in logs or error messages.

Run scripts/check-endpoints.sh and include its output in your summary.

Governance considerations

A skill is a control, though an advisory one. It makes Claude likely to apply the policy while the code is written, but nothing forces a session to comply with it. A policy that must always hold needs something deterministic behind the skill, such as a hook that blocks the action or a review pass that re-checks the policy at the PR. The skill makes violations rare and the hook makes them close to impossible. Skill invocations are logged in session traces, and the policy owner reviews skill changes like code.
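
As an illustration of a deterministic re-check, the sketch below tests the skill's authentication rule against a parsed OpenAPI document. It is not the scripts/check-endpoints.sh the skill refers to, and the scheme name gatewayJwt and the sample paths are hypothetical.

```python
HTTP_METHODS = {"get", "put", "post", "delete", "options", "head", "patch", "trace"}


def routes_without_jwt(spec: dict, scheme: str = "gatewayJwt") -> list[str]:
    """Operations outside /health that can be called without the gateway JWT."""
    default = spec.get("security", [])
    violations = []
    for path, item in spec.get("paths", {}).items():
        if path == "/health":
            continue  # the one anonymous route the skill allows
        for method, operation in item.items():
            if method not in HTTP_METHODS:
                continue  # skip path-level keys such as "parameters"
            # Operation-level security overrides the top-level default.
            alternatives = operation.get("security", default)
            # Entries are alternatives, so every one of them must include the JWT.
            if not alternatives or not all(scheme in alt for alt in alternatives):
                violations.append(f"{method.upper()} {path}")
    return violations


# Hypothetical spec: the POST opts out of security with an empty list.
spec = {
    "security": [{"gatewayJwt": []}],
    "paths": {
        "/health": {"get": {"security": []}},
        "/claims": {"get": {}, "post": {"security": []}},
    },
}
print(routes_without_jwt(spec))  # ['POST /claims']
```

Failing the PR on a non-empty result enforces the rule whether or not the skill loaded in that session.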

How to measure it

Leading indicator: Time from the policy owner approving a policy change to the updated skill merging, taken from the PR on the skill folder.

Lagging indicator: PR review findings that cite the policy, which should fall towards zero once the skill is applying the policy while the code is written. Where they don't, either the skill isn't triggering or its text has drifted from the official policy.

Hooks as build-time guardrails

A skill is an advisory control, while a hook is the deterministic layer behind it. Most of Claude's actions are file edits and shell commands during implementation, so the build phase is where hooks tend to fire most often.

Build-phase hooks can:

  • Block edits to protected paths such as generated classes or a frozen package;
  • Run the formatter and linter after file edits so drift never accumulates;
  • Keep credentials out of the diff.

Put a hook behind any skill whose policy has to hold without exception. A hook runs on each action that matches it, so build-phase hooks should be fast and scoped to the file that changed. Heavier checks such as the full test suite belong at the commit or the PR.
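
A protected-path hook can be very small. This sketch assumes Claude Code's PreToolUse contract (a JSON event on stdin with cwd and tool_input.file_path, and exit code 2 to block the call and return stderr to Claude); confirm it against the current hooks reference. The v1 directory comes from the CLAUDE.md example, while the generated directory name and the --hook flag are hypothetical.

```python
import json
import os
import sys
from pathlib import PurePath

# "v1" is the frozen package; "generated" is a hypothetical directory name.
PROTECTED_DIRS = {"v1", "generated"}


def check(event: dict) -> tuple[int, str]:
    """Return (exit code, message): 2 blocks the edit, 0 lets it through."""
    path = event.get("tool_input", {}).get("file_path")
    if not path:
        return 0, ""  # the tool call names no file
    # Compare relative to cwd so parent folders above the repo don't match.
    cwd = event.get("cwd", ".")
    relative = os.path.relpath(os.path.join(cwd, path), cwd)
    hits = PROTECTED_DIRS.intersection(PurePath(relative).parts)
    if hits:
        return 2, f"Blocked: {relative} is under protected {sorted(hits)[0]}/"
    return 0, ""


# Hypothetical flag: read stdin only when invoked as a hook.
if __name__ == "__main__" and "--hook" in sys.argv:
    code, message = check(json.load(sys.stdin))
    if message:
        print(message, file=sys.stderr)
    sys.exit(code)
```

Registered against the file-editing tools in the repo's .claude/settings.json, the check touches one path and no network, so it stays fast. It does not see files written through shell commands, which need their own rule.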

A hook that asks a human for approval belongs with the gates in Stage 5: Deploy, because an approval prompt during the build puts a person back on the critical path of all the sessions running in parallel.

Parallel sessions and subagents

One engineer can drive several streams of work at once.

A parallel session is another full Claude Code instance, working a separate task in its own git worktree. Each independent session knows nothing about the others, and the engineer steering them is the only thing they share.

A subagent runs inside a single session as a scoped helper with its own context window and tool limits. It suits jobs that recur across tasks, such as verifying that the app runs as expected.

Parallel sessions raise the number of tasks an engineer can have in flight, while subagents keep each session focused on its own task. The engineer's job is steering and reviewing all of them.

Traditional: One engineer works one task at a time and spends a significant portion of their day or week waiting on builds, tests and reviewers. Switching between tasks while waiting is possible, but the context switch is tiring enough that few people choose to.

AI-native: One engineer runs several Claude sessions at once, each in its own worktree on its own task. Repeated jobs become subagents with their own context and tool limits. The engineer's job shifts to orchestrating and, eventually, to building and monitoring loops.

Getting started

Prerequisites: The CLAUDE.md, since all sessions read the file. The feedback loop (Stage 4: Test) also helps here, because a session that can verify its own work needs less supervision from the engineer.

Infrastructure: A git repository, since isolation comes from worktrees, and permission settings tuned so sessions are not waiting on approval prompts for commands the organization considers safe.

How to execute it

  1. The engineer splits the work into tasks that touch different files, using the plan from the plan mode play (Stage 3: Build) to see where the work is independent. Tasks that share files run in a single session, one after another.
  2. Each parallel task gets its own worktree, for example claude --worktree feature-auth in one terminal and claude --worktree fix-rate-limit in another. A worktree is a separate checkout on its own branch, which stops sessions colliding on files.
  3. Two or three sessions is a sensible starting point. The practical ceiling is how many streams one person can review properly, so add sessions only while review is keeping up.
  4. Turn repeated jobs into subagents, defined in markdown files in .claude/agents/, each with a name, a description of when to use it, and the tools it may touch. Examples include a code simplifier that strips needless complexity after the main agent finishes, a verifier that runs the app and checks behavior, and a researcher that explores the codebase and reports back without flooding the main context. Check the definitions into git so the whole team shares them.
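
The split in step 1 is a grouping problem: tasks that share a file, directly or through another task, belong in the same session. A minimal sketch, assuming each task's file list is known from its plan; the audit-log task and all the file names are hypothetical.

```python
def group_sessions(tasks: dict[str, set[str]]) -> list[list[str]]:
    """Merge tasks with overlapping files; each group gets one worktree."""
    groups: list[tuple[list[str], set[str]]] = []
    for name, files in tasks.items():
        names, touched, untouched = [name], set(files), []
        for group_names, group_files in groups:
            if group_files & touched:
                # Shared file: fold that group into this task's group.
                names += group_names
                touched |= group_files
            else:
                untouched.append((group_names, group_files))
        groups = untouched + [(names, touched)]
    return sorted(sorted(names) for names, _ in groups)


# Hypothetical file lists taken from each task's plan.
tasks = {
    "feature-auth": {"auth.py", "routes.py"},
    "fix-rate-limit": {"limiter.py"},
    "audit-log": {"routes.py", "audit.py"},
}
print(group_sessions(tasks))
# [['audit-log', 'feature-auth'], ['fix-rate-limit']]
```

Here two sessions can run in parallel, and the two tasks that both touch routes.py run one after another in the first.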

What it looks like (.claude/agents/verifier.md)

---
name: verifier
description: Runs the app and checks the change works before the session
  reports done
tools: Bash, Read
---
Start the app with make run. Exercise the changed behavior and the two
nearest neighboring flows. Report what you ran, what you saw, and any
behavior that does not match plan.md. Do not fix anything; report only.

Governance considerations

More sessions mean more output, so the controls have to come from configuration in the repo. Hooks and permission settings there apply to all sessions, and what a session does is logged and attributed to the engineer who ran it.

How to measure it
Leading indicator
Concurrent sessions per engineer while review quality holds, counted from the OpenTelemetry export, and the share of the day spent steering rather than waiting.
Lagging indicator
Changes merged per engineer per week, read alongside the rework rate from the PR history.

04

Test

Every session checks its own work before a human sees it, and the configuration that steers the agent gets regression-tested like the code it writes.

Give Claude a feedback loop

Always give Claude a way to verify its own work, whether tests, a build, or a screenshot diff. A session checks its own work and fixes its own mistakes before an engineer sees them.

The feedback loop should not be confused with a verifier subagent (Stage 3: Build). The feedback loop runs through the whole task as many times as the work requires. The verifier subagent, on the other hand, is one way to package the final check by running a fresh context window once the session believes the work is done. This way the verdict is not colored by the assumptions that produced the code.

Traditional
The signal that code works arrives late: CI minutes later, a tester days later, production weeks later. With an agent producing the code, a late signal means a person has to check all of its output, and that person becomes the bottleneck.
AI-native
The session is given a way to check its own work before a person sees it: run the tests, run the build, take the screenshot. Claude iterates until the check passes, so what reaches the engineer has already passed it. Setting the loop up falls to the engineer running the session, and the steps below are written for them.
Getting started
Prerequisites
None.
Infrastructure
A test suite and a build that run locally with one command each. For UI work, Claude also needs a way to see the result, either a browser tool or a screenshot utility wired in via MCP.

How to execute it

  1. If checking the work today takes a sequence of commands and some environment knowledge, wrap it in a single target such as "make test" or "npm test" that exits non-zero on failure.
  2. In the CLAUDE.md's Commands section, list each command with an example of a healthy output.
  3. State a target and make it quantifiable so Claude can check the work without asking you, for example: "All tests in test_status.py pass," "the screenshot matches the attached mock," or "the endpoint returns 200 with the new field".
  4. For bug fixes, write the failing test first. Ask Claude to reproduce the bug as a test, run it, and confirm it fails for the reason you expect. Commit that test. Only then ask Claude to make it pass without editing the test, with the test-file hook from the final step enforcing the restriction. A test that existed before the fix, and that the agent couldn't rewrite, is proof the bug is gone.
  5. For UI work, close the loop with a visual check. Give Claude a browser or screenshot tool, give it the mock, and let it iterate. Implement, screenshot, compare, and adjust. Two or three rounds is normal, and the result should improve with each one.
  6. Make verification part of "done." The instruction lives in CLAUDE.md: run the tests before reporting a task complete, and show the output.
  7. Finally, the loop itself needs protecting, because an agent fixing code must not be able to weaken the check on that code. A hook that blocks edits to test files during a fix task does this. The alternative is to check the diff in review and reject any change that touches a test.
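
The hook in step 7 might look like the following minimal sketch, registered as a PreToolUse hook with a matcher such as Edit|Write. The FIX_TASK variable, the --hook flag and the test naming patterns are assumptions for illustration; adjust them to the repo's conventions.

```python
#!/usr/bin/env python3
import json
import os
import sys
from fnmatch import fnmatch
from pathlib import PurePath

# Assumed conventions for where tests live and how they are named.
TEST_DIRS = {"test", "tests", "__tests__"}
TEST_NAMES = ("test_*.py", "*_test.py", "*.test.ts", "*.spec.ts")


def is_test_file(relative_path: str) -> bool:
    path = PurePath(relative_path)
    in_test_dir = bool(TEST_DIRS & set(path.parts[:-1]))
    return in_test_dir or any(fnmatch(path.name, p) for p in TEST_NAMES)


def check(event: dict, env: dict) -> tuple[int, str]:
    """Return (exit code, message). Exit code 2 blocks the edit."""
    # Hypothetical switch: the engineer starts a fix session with FIX_TASK=1.
    if env.get("FIX_TASK") != "1":
        return 0, ""
    file_path = event.get("tool_input", {}).get("file_path", "")
    if not file_path:
        return 0, ""
    # Match against the repo-relative path so parent folders don't count.
    relative = os.path.relpath(file_path, env.get("CLAUDE_PROJECT_DIR", "."))
    if is_test_file(relative):
        return 2, f"{relative} is locked during a fix. Fix the code, not the test."
    return 0, ""


# Hypothetical flag: stdin is only read when the script is run as a hook.
if __name__ == "__main__" and "--hook" in sys.argv:
    code, message = check(json.load(sys.stdin), dict(os.environ))
    if message:
        print(message, file=sys.stderr)
    sys.exit(code)
```

A hook on the edit tools does not see files changed by a shell command, so the diff check in review remains a useful backstop.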

What it looks like (CLAUDE.md verification block)

## Verifying your work

- Build: make build (must finish with "Build succeeded")
- Test: make test (all green; never skip or delete a failing test)
- Lint: make lint (zero warnings)

Run all three before reporting any task complete, and paste the output.
If a test fails, fix the code, not the test.

Governance considerations
What is enforced
Verification before a task is reported done, and the block on the agent editing test files during a fix, both implemented as hooks where the organization wants them guaranteed.
What the evidence is
The literal output of "make test," the build log, or the screenshot diff that Claude ran and pasted, so the evidence comes from the toolchain.
Where it is logged
In the session transcript, which the OpenTelemetry export forwards to the organization's observability stack, and in the PR's check run, where the reviewer and any later auditor can both see it.
Who approves
The code owner reviewing the PR, who can concentrate on intent and risk because the mechanical evidence is already attached.
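
One way to guarantee verification before "done" is a Stop hook that runs the same three commands and sends any failure back to Claude. This is a minimal sketch, assuming each make target exits non-zero on failure (including lint warnings); the helper names, the --hook flag and the 20-line output tail are illustrative choices.

```python
#!/usr/bin/env python3
import json
import subprocess
import sys

# Assumption: each target exits non-zero when it fails.
CHECKS = [["make", "build"], ["make", "test"], ["make", "lint"]]


def run_checks(checks: list[list[str]]) -> list[str]:
    """Run every check and return the output tail of each one that failed."""
    failures = []
    for cmd in checks:
        result = subprocess.run(cmd, capture_output=True, text=True)
        if result.returncode != 0:
            tail = (result.stdout + result.stderr).splitlines()[-20:]
            failures.append("$ " + " ".join(cmd) + "\n" + "\n".join(tail))
    return failures


def decide(event: dict, checks: list[list[str]] = CHECKS) -> tuple[int, str]:
    """Return (exit code, message). Exit code 2 keeps the session working."""
    # Already continuing because of a Stop hook: let it end to avoid a loop.
    if event.get("stop_hook_active"):
        return 0, ""
    failures = run_checks(checks)
    if failures:
        return 2, "Verification failed:\n\n" + "\n\n".join(failures)
    return 0, ""


# Hypothetical flag: stdin is only read when the script is run as a hook.
if __name__ == "__main__" and "--hook" in sys.argv:
    code, message = decide(json.load(sys.stdin))
    if message:
        print(message, file=sys.stderr)
    sys.exit(code)
```

The loop guard means the session is sent back once per stop rather than indefinitely, so the PR's check run stays the final word on whether the change is green.
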
How to measure it
Leading indicator
First-pass CI success rate for agent-written changes, which the CI system already records.
Lagging indicator
Review time per PR (from the PR metadata), which should fall once the tests catch what reviewers used to catch, and the change failure rate from an incident tracker.

Continuous evals in CI

Evals are the AI-native equivalent of stage-gate QA. In practice that means a suite that runs whenever the agent's configuration changes. When a new model is swapped in or a prompt is rewritten, the eval suite says whether the agent still does the work to the same standard.

Treat the evals as a living suite. As models improve, cases that once separated good runs from bad stop doing so, and new cases drawn from ongoing monitoring have to be added.

Depending on the use case, some teams may prefer to run these evals offline on a set cadence rather than on every change. The steps below are for continuous evaluations.

Getting started
Prerequisites
The CLAUDE.md (Stage 3: Build) and the feedback loop (Stage 4: Test).
Infrastructure
CI that can run Claude Code non-interactively, and an API key with budget for eval runs.

How to execute it

  1. The platform engineer collects 20 to 50 real tasks from recent work, each with its expected or accepted outcome.
  2. Write each task as an eval, meaning the prompt plus the checks that define acceptable (tests pass, lint clean, behavior unchanged, policy followed).
  3. The suite runs non-interactively in CI on a schedule and on any change to CLAUDE.md, skills or hooks, since that configuration steers the agent and deserves the regression testing that code gets.
  4. Gate configuration changes on the results. A skill change that drops the pass rate gets reviewed before it merges.
  5. Each production incident gets an eval, written by the team that owned the incident, and stays in the suite as a regression test.

What it looks like (.github/workflows/agent-evals.yml)

name: Agent evals
on:
  pull_request:
    paths: ['CLAUDE.md', '.claude/**']
  schedule:
    - cron: '0 2 * * *'
jobs:
  evals:
    runs-on: ubuntu-latest
    steps:
      - uses: actions/checkout@v4
      - run: npm install -g @anthropic-ai/claude-code
      - name: Run eval suite
        env:
          ANTHROPIC_API_KEY: ${{ secrets.ANTHROPIC_API_KEY }}
        run: |
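          failed=0
          for eval_file in evals/*.json; do
            # Start from a clean checkout so edits don't leak between evals
            git reset --hard --quiet && git clean -fdq
            claude -p "$(jq -r '.prompt' "$eval_file")" \
              --allowedTools "Read,Edit,Bash(make test)" \
              --output-format json > result.json
            # Count the failure but keep going so every eval runs
            ./evals/check.sh "$eval_file" result.json || failed=$((failed + 1))
          done
          echo "$failed eval(s) failed"
          [ "$failed" -eq 0 ]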
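
The workflow leaves the logic of evals/check.sh open. A minimal sketch of what it could do, written here in Python, assumes each eval file carries a hypothetical checks list of shell commands next to its prompt, and that the JSON result exposes an is_error field (confirm this against the CLI version in use).

```python
#!/usr/bin/env python3
import json
import subprocess
import sys

# Hypothetical eval file: "prompt" is what the workflow reads,
# "checks" is an assumed field listing commands that define acceptable.
EXAMPLE_CASE = {
    "prompt": "Fix the failing test in test_status.py without editing it.",
    "checks": ["make test", "make lint", "git diff --quiet -- tests/"],
}


def failed_checks(case: dict, result: dict) -> list[str]:
    """Return what failed; an empty list means the eval passed."""
    # Assumption: the CLI's JSON output flags an aborted run as is_error.
    if result.get("is_error"):
        return ["agent run ended in an error"]
    failures = []
    for command in case["checks"]:
        run = subprocess.run(command, shell=True, capture_output=True)
        if run.returncode != 0:
            failures.append(command)
    return failures


# Usage: check.py <eval.json> <result.json>
if __name__ == "__main__" and len(sys.argv) == 3:
    with open(sys.argv[1]) as case_file, open(sys.argv[2]) as result_file:
        problems = failed_checks(json.load(case_file), json.load(result_file))
    for problem in problems:
        print(f"FAIL {sys.argv[1]}: {problem}")
    sys.exit(1 if problems else 0)
```

The checks inspect the working tree rather than Claude's summary of it, so the verdict comes from the toolchain.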

Governance considerations

Evals give QA a gate that keeps up with agent output. The pass-rate threshold is enforced as a merge check, runs are logged so results can be compared over time, and the team that owns the configuration change approves it.
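
The merge check can be a few lines comparing the current run with the last logged one. This is a minimal sketch, assuming each run is stored as a mapping of eval name to pass or fail; the merge_blockers helper, the eval names and the 90% threshold are placeholders.

```python
def merge_blockers(
    current: dict[str, bool],
    baseline: dict[str, bool],
    threshold: float = 0.9,  # assumed value; each team sets its own
) -> list[str]:
    """Return reasons to hold the change for review; empty means it may merge."""
    if not current:
        return ["no eval results were recorded"]  # fail closed
    blockers = []
    pass_rate = sum(current.values()) / len(current)
    if pass_rate < threshold:
        blockers.append(f"pass rate {pass_rate:.0%} is below {threshold:.0%}")
    # A case that passed on the baseline and fails now is a regression,
    # even when the overall rate still clears the threshold.
    for name, passed in sorted(current.items()):
        if baseline.get(name) and not passed:
            blockers.append(f"regression: {name}")
    return blockers


# Hypothetical results from the main branch and from the PR.
main_run = {"rename-field": True, "fix-pagination": True}
pr_run = {"rename-field": True, "fix-pagination": False}
for reason in merge_blockers(pr_run, main_run):
    print(reason)
```

Agent runs vary from one attempt to the next, so a team may want to rerun a failed case before treating it as a regression.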

How to measure it
Leading indicator
The eval pass rate over time, reported by the suite on every run, and how long a production incident takes to become a permanent eval.
Lagging indicator
Regressions caught in CI compared with regressions found in production, the latter taken from the incident tracker.

05

Deploy

Review runs in both directions, and governance is enforced as the agent acts. The agent does everything up to the production gate and nothing past it.

AI in the PR review loop

Claude both gives and receives reviews. It reviews incoming PRs against the organization's policies and addresses review comments on its own PRs. This allows engineers to focus on behavior in their PR review, which boils down to judging intent and risk.

Traditional
Review capacity is planned around human output. A PR waits for a reviewer to read all of it, review quality varies with the reviewer's load, and the author chases approvals while the backlog grows.
AI-native
All PRs get an identical set of review passes, with findings ranked by severity. Human attention moves up a level, to whether the change does what the plan intended and whether the risk is acceptable.
Getting started
Prerequisites
An updated CLAUDE.md file from Stage 3: Build; skills, if the review passes enforce written policies; and defined subagents.
Infrastructure
A repo with the Claude integration installed, either the managed Code Review service enabled by an admin or the claude-code-action running in your own CI, with model calls through AWS Bedrock, Google Vertex or Microsoft Foundry where needed (the CI/CD play covers the deployment options). Branch protection policies that require a code owner's approval are also worthwhile.

How to execute it

  1. The managed Code Review service is the fastest start. An admin enables it and selects repositories. Run the review in your own CI with the claude-code-action when you need control of the pipeline or want API calls routed through your own cloud agreement (the CI/CD play covers that plumbing).
  2. The tech lead writes the review policy as REVIEW.md at the repo root, divided into the passes the organization cares about: bugs and logical errors; security and vulnerabilities; compliance against the spec (spec.md from the requirements play), the implementation plan (plan.md from the plan mode play) and design principles. REVIEW.md also defines what counts as Important as opposed to a Nit, and what to skip.
  3. The tech lead sets the human threshold. Findings do not approve or block a PR on their own, and branch protection still requires approval from a code owner. A platform engineer who wants to gate merges on findings can read the severity counts that the check run publishes as a machine-readable tally.
  4. When a reviewer or the author tags @claude on a review comment, Claude addresses the comment and pushes the fix. The PR thread records both the request and the change. This fix loop runs through the claude-code-action. In the managed service, commenting @claude review requests a fresh review instead. For PRs Claude opened, go further and let Claude babysit the PR to merge. Teams wrap the loop in a custom slash command that sweeps the unresolved review comments and failing checks on the PR, addresses them and pushes the fixes, until the PR is green and waiting only on code owner approval.
  5. Review findings feed back into CLAUDE.md. When a review flags a mistake for the second time, the correction goes into CLAUDE.md as part of that review, and because review reads CLAUDE.md the mistake is caught from the next PR onwards. Review also flags when a change has made CLAUDE.md outdated.
  6. Once a month the tech lead tunes the setup by rating findings so the reviewer improves and by capping Nit volume in REVIEW.md. Generated paths and anything CI already enforces are excluded.
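
The optional merge gate in step 3 can be sketched as a job that reads the tally and fails on Important findings. The tally is a JSON object with nit, normal and pre_existing keys, where normal holds the count of Important findings; the gate_on_findings helper is this example's own.

```python
import json


def gate_on_findings(tally_json: str, max_important: int = 0) -> tuple[bool, str]:
    """Return (passes, message) for a required status check."""
    try:
        # For example {"nit": 4, "normal": 1, "pre_existing": 0}; "normal" counts Important findings.
        important = int(json.loads(tally_json)["normal"])
    except (ValueError, KeyError, TypeError):
        # Fail closed: an unreadable tally is not evidence of a clean review.
        return False, "could not read the severity tally"
    if important > max_important:
        return False, f"{important} Important finding(s) still open"
    return True, "no blocking findings"


print(gate_on_findings('{"nit": 4, "normal": 1, "pre_existing": 0}'))
print(gate_on_findings('{"nit": 4, "normal": 0, "pre_existing": 0}'))
```

Nits are ignored on purpose, and a passing check only clears the way for the code owner's approval; it does not replace it.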

What it looks like (REVIEW.md)

# Review instructions

## Passes
Run three passes and tag each finding with its pass:
- Bugs: logic errors, broken edge cases, subtle regressions
- Security: injection risks, authentication gaps, PII in logs
- Compliance: the change matches spec.md, plan.md and our design principles

## What Important means here
Reserve Important for findings that would break behavior, leak data
or breach a policy. Style and naming are nits.

## Cap the nits
Report at most five nits per review; summarize the rest as a count.

## Do not report
Generated files under src/gen/ and anything CI already enforces.

Governance considerations

Separation of duties is preserved, because the agent that wrote the code has no way to approve it. The review policy in REVIEW.md is applied to all PRs, and findings, fixes, ratings and approvals are logged in the PR history, so the PR is the audit record. Approval comes from a human through branch protection, informed by the findings.

For how these controls compose at production scale, see securing an AI-native SDLC at Anthropic.

How to measure it
Leading indicator
Time to first review, which should fall to minutes, and the share of review comments resolved without a human touching the branch with data stored directly on Git.
Lagging indicator
Defects and vulnerabilities caught before merge set against those escaping to production, from the PR history and the incident tracker.

Hooks as approval gates

The build phase used hooks as guardrails, allowing or blocking actions with no human involved (Stage 3: Build). A hook can also ask, pausing the action until a specific person approves, which is what release gating needs.

The play sits in Stage 5: Deploy because the release gate is the clearest case, but hooks are not deploy-specific: they run wherever Claude acts. For example, hooks can block edits to migrations and infra without a change ticket during Stage 3: Build, and stop the agent editing test files during a fix task in Stage 4: Test.

Getting started
Prerequisites
None.
Infrastructure
A written list of the approvals the change process requires.

How to execute it

  1. Engineering leadership, with change management and compliance, lists the human approval gates that must survive, such as change management sign-off, release authorization, and edits to protected paths.
  2. The platform engineer expresses each gate as a hook, a script that runs before Claude acts and can allow, ask, or block.
  3. Team hooks go in .claude/settings.json in git, and non-negotiable hooks go in managed settings owned by the platform or IT admin, where individual engineers cannot switch them off.
  4. A block should explain itself, so when a hook stops an action the reason and the route to approval appear in Claude's output.
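
Steps 2 and 4 can be sketched for the protected-paths gate as a PreToolUse hook on Edit|Write that prints its decision as JSON. This is a minimal sketch: the directory names, the CHANGE_TICKET variable, the CHG-123 ticket format and the --hook flag are assumptions, and the output fields should be checked against the hooks reference.

```python
#!/usr/bin/env python3
import json
import os
import re
import sys
from pathlib import PurePath

PROTECTED = {"migrations", "infra"}  # assumed top-level directories


def verdict(decision: str, reason: str) -> dict:
    return {
        "hookSpecificOutput": {
            "hookEventName": "PreToolUse",
            "permissionDecision": decision,
            "permissionDecisionReason": reason,
        }
    }


def decide(event: dict, env: dict):
    """Return a deny or ask verdict, or None to leave normal rules in charge."""
    file_path = event.get("tool_input", {}).get("file_path", "")
    if not file_path:
        return None
    relative = os.path.relpath(file_path, env.get("CLAUDE_PROJECT_DIR", "."))
    if PurePath(relative).parts[0] not in PROTECTED:
        return None
    # Hypothetical variable and ticket format.
    ticket = env.get("CHANGE_TICKET", "")
    if not re.fullmatch(r"CHG-\d+", ticket):
        # The reason names the route to approval, not just the refusal.
        return verdict("deny", f"{relative} is protected. Open a change "
                               "ticket and restart with CHANGE_TICKET set.")
    return verdict("ask", f"Edit {relative} under {ticket}?")


# Hypothetical flag: stdin is only read when the script is run as a hook.
if __name__ == "__main__" and "--hook" in sys.argv:
    result = decide(json.load(sys.stdin), dict(os.environ))
    if result:
        print(json.dumps(result))
```

The sketch only checks the ticket's format. A gate that needs a named approver would also look the ticket up in the change management system.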

What it looks like (.claude/settings.json)

{
  "hooks": {
    "PreToolUse": [
      {
        "matcher": "Bash",
        "hooks": [
          {
            "type": "command",
            "command": "\"${CLAUDE_PROJECT_DIR}\"/.claude/hooks/production-gate.sh"
          }
        ]
      }
    ]
  }
}

And the gate itself (.claude/hooks/production-gate.sh)

#!/bin/bash
# Production deploys require a named release authorization
shopt -s nocasematch
if ! cmd=$(jq -er '.tool_input.command'); then
   echo "The release gate couldn't read the command. Is jq installed?" >&2
   exit 2
fi
if [[ "$cmd" == *"deploy"* && "$cmd" == *"production"* ]]; then
   if [ -z "$RELEASE_APPROVAL" ]; then
     echo "Production deploys need a release authorization." >&2
     exit 2 # exit 2 blocks the action; the message goes to Claude
   fi
fi
exit 0

Make the script executable: chmod +x .claude/hooks/production-gate.sh. A hook in project settings doesn’t run if Claude starts in a subfolder, so put any gate that must always hold in managed settings. This gate only checks Bash commands, so deploy tools that Claude calls over MCP need a gate of their own.
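
A matching gate for MCP tools might look like this minimal sketch, registered with a matcher such as mcp__release__.* since MCP tools are named mcp__server__tool. The release server, its tool names, the environment argument and the --hook flag are hypothetical; RELEASE_APPROVAL is the same variable the shell gate reads.

```python
#!/usr/bin/env python3
import json
import os
import sys

# Hypothetical tools that stop short of the gate or are pre-approved runbooks.
UNGATED_TOOLS = {"status", "prepare_release", "rollback"}
# Hypothetical environments where the agent may deploy without authorization.
OPEN_ENVIRONMENTS = {"development", "staging"}


def check(event: dict, env: dict) -> tuple[int, str]:
    """Return (exit code, message). Exit code 2 blocks the tool call."""
    # "mcp__release__deploy" becomes "deploy".
    tool = event.get("tool_name", "").rsplit("__", 1)[-1]
    if tool in UNGATED_TOOLS:
        return 0, ""
    target = str(event.get("tool_input", {}).get("environment", "")).lower()
    if target in OPEN_ENVIRONMENTS:
        return 0, ""
    # Production, missing and unknown environments all need authorization.
    if env.get("RELEASE_APPROVAL"):
        return 0, ""
    return 2, "Production deploys need a release authorization."


# Hypothetical flag: stdin is only read when the script is run as a hook.
if __name__ == "__main__" and "--hook" in sys.argv:
    code, message = check(json.load(sys.stdin), dict(os.environ))
    if message:
        print(message, file=sys.stderr)
    sys.exit(code)
```

Listing the open environments rather than matching on "production" means a new or misspelled target is blocked by default.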

Governance considerations

Hooks are the approval gates. The gate condition is enforced every time, for everyone. Allow and block decisions are logged with a timestamp. The gate also defines what counts as approval, whether that's an approved change ticket or the release manager's sign-off.

Worked example

Managed settings for a regulated enterprise

Deployed by the platform team via MDM or the admin console; engineers cannot edit or override any of it.

{
  "permissions": {
    "deny": [
      "Read(.env*)",
      "Read(./secrets/**)",
      "WebFetch",
      "Bash(curl *)",
      "Bash(wget *)"
    ],
    "allow": [
      "Bash(git *)",
      "Bash(make build)",
      "Bash(make test)",
      "Bash(make lint)"
    ],
    "disableBypassPermissionsMode": "disable"
  },
  "allowManagedPermissionRulesOnly": true,
  "sandbox": {
    "enabled": true,
    "failIfUnavailable": true,
    "allowUnsandboxedCommands": false,
    "network": {
      "allowedDomains": ["git.internal.example.com", "registry.npmjs.org"]
    },
    "credentials": {
      "files": [
        { "path": "~/.ssh", "mode": "deny" },
        { "path": "~/.aws/credentials", "mode": "deny" }
      ],
      "envVars": [
        { "name": "GITHUB_TOKEN", "mode": "deny" }
      ]
    }
  },
  "allowManagedHooksOnly": true,
  "disableSideloadFlags": true,
  "allowManagedMcpServersOnly": true,
  "strictKnownMarketplaces": [
    { "source": "github", "repo": "example-corp/approved-plugins" }
  ],
  "requiredMinimumVersion": "2.1.193"
}

What each line buys, in control terms
  • permissions.deny keeps secrets out of the agent's context and blocks arbitrary network egress through tools; permissions.allow pre-approves the safe inner loop so the deny list doesn't turn into prompt fatigue.
  • disableBypassPermissionsMode plus allowManagedPermissionRulesOnly means no engineer, project file or command-line flag can widen the rules.
  • sandbox closes a gap that permissions cannot. A tool-level deny on WebFetch doesn't stop a shell command reaching the network; the OS-level allowlist blocks egress to any domain not on it.
  • failIfUnavailable and allowUnsandboxedCommands make the sandbox a gate: Claude Code refuses to start when the sandbox cannot initialize, and a command that fails inside the sandbox cannot be retried outside it.
  • credentials closes the gap the deny rules leave open. permissions.deny governs Claude's file tools, but a sandboxed shell command could still read ~/.ssh or ~/.aws/credentials by default; this block denies those reads and strips the named secrets from the environment of every sandboxed command.
  • allowManagedHooksOnly means only managed hooks, Agent SDK hooks and hooks from plugins that managed settings force-enable run; hooks in user, project, and local settings are blocked, including the .claude/settings.json example above. To keep this play’s approval gate enforced, define it in the managed file’s own hooks block.
  • disableSideloadFlags and strictKnownMarketplaces mean every skill, agent, hook and MCP server on an engineer's machine arrived through the organization's approved plugin marketplace, never from a home directory.
  • allowManagedMcpServersOnly makes the agent's tool surface an allowlist owned by the platform team.
  • requiredMinimumVersion makes Claude Code refuse to start on a version below the approved floor, so the controls are enforced by a build the organization has actually assessed.
Consider the above a starting point to tailor, rather than a recommendation to copy. Every deny trades against capability, and the right balance depends on the data classification of the repo. The settings reference documents every key, including the managed-only ones: code.claude.com/docs/en/settings
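
Tailoring the file carries a risk of loosening a control by accident, so a platform team might check it before rollout. This is a minimal sketch: the keys come from the example, while the choice of which ones are mandatory and the audit helper itself are assumptions.

```python
# Assumed baseline: the controls this organization refuses to relax.
REQUIRED = {
    ("permissions", "disableBypassPermissionsMode"): "disable",
    ("allowManagedPermissionRulesOnly",): True,
    ("sandbox", "enabled"): True,
    ("sandbox", "failIfUnavailable"): True,
    ("sandbox", "allowUnsandboxedCommands"): False,
    ("allowManagedHooksOnly",): True,
    ("allowManagedMcpServersOnly",): True,
}


def lookup(settings: dict, path: tuple):
    """Walk nested keys, returning None when any level is missing."""
    value = settings
    for key in path:
        if not isinstance(value, dict) or key not in value:
            return None
        value = value[key]
    return value


def audit(settings: dict) -> list[str]:
    problems = [
        f"{'.'.join(path)} should be {expected!r}"
        for path, expected in REQUIRED.items()
        if lookup(settings, path) != expected
    ]
    # With project hooks blocked, the approval gate has to be defined here.
    if settings.get("allowManagedHooksOnly") and not lookup(
        settings, ("hooks", "PreToolUse")
    ):
        problems.append("no PreToolUse hook is defined in the managed file")
    return problems


for problem in audit({"allowManagedHooksOnly": True}):
    print(problem)
```

Run against the example as written, the last rule would fire, because the file blocks project hooks without defining the release gate itself.
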
How to measure it (for the hooks themselves)
Leading indicator
Time spent waiting on each approval gate. Every hook decision is written to the OpenTelemetry export with a timestamp and an allow or block verdict, so the wait is visible per gate.
Lagging indicator
Gate violations reaching production before and after the hooks were introduced, from the incident tracker.

CI/CD integration and deployment

Run Claude Code non-interactively inside the CI/CD pipeline, sandbox the execution so long-running agents run safely, expose deployment through MCP integrations, and rehearse the rollback paths before the agent ever needs them.

Traditional
Pipelines run deterministic scripts, and anything that needs judgment waits for a human, such as triaging a flaky test, writing the changelog, or working out why the build broke. Deployment and rollback are runbooks a human follows under pressure.
AI-native
Claude runs non-interactively inside the pipeline for the judgment steps, in a sandbox with scoped credentials. Deployment tooling is exposed to the agent through MCP, so the workflow that wrote and tested the change can also ship it and roll it back, inside gates the organization defines per environment.
Getting started
Prerequisites
Claude in the PR review loop and hooks as approval gates, because the gates must exist before automation accelerates anything through them.
Infrastructure
A CI platform with the claude-code-action installed, or any runner that can call claude -p; model access through the API, or Bedrock, Foundry, or Vertex where traffic must stay on the organization's cloud agreement; MCP servers for the deployment targets; a sandbox profile for agent jobs with no standing production credentials.

How to execute it

  1. The platform engineer starts with read-only judgment steps. Use claude -p in a pipeline job to triage a failed build, summarize a flaky test, or draft the changelog.
  2. Add write steps behind the existing gates for jobs like fixing lint, updating generated docs, or addressing review comments via @claude mentions. Anything the agent writes arrives as a PR through branch protection, and the agent has no route to push to main.
  3. Execution is sandboxed. Agent jobs run in containers under a network policy with short-lived scoped tokens, and hold no production credentials by default.
  4. Expose deployment through MCP. Deploy, status, and rollback become tools, scoped per environment, so the agent's deployment powers are an allowlist rather than a shell script with credentials.
  5. Tier the autonomy by environment. In development, the agent deploys freely. In production, the agent prepares the release and the release manager authorizes it, and a hook enforces the production gate. Staging sits somewhere in the middle.
  6. Rollback should be the most rehearsed path in the pipeline, a single command that the agent can run and that is exercised regularly in staging. The closing the loop play (Stage 6: Maintain) calls this rollback when a control band is breached, so it has to be proven in advance.
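
Steps 4 and 5 can be sketched as a function that builds the agent's command line per environment. This is a minimal sketch: the release MCP server, its tool names, the mcp/ config paths and the rule that staging deploys need green CI are all assumptions.

```python
# Hypothetical tools on a hypothetical "release" MCP server.
BASE_TOOLS = ["status", "prepare_release", "rollback"]


def allowed_tools(environment: str, ci_green: bool) -> list[str]:
    if environment == "development":
        extra = ["deploy"]  # deploys freely
    elif environment == "staging":
        extra = ["deploy"] if ci_green else []  # assumed middle tier
    elif environment == "production":
        extra = []  # the release manager authorizes the deploy
    else:
        raise ValueError(f"no tier defined for {environment!r}")
    return [f"mcp__release__{tool}" for tool in BASE_TOOLS + extra]


def agent_command(prompt: str, environment: str, ci_green: bool) -> list[str]:
    """Build the argument list for a non-interactive run."""
    return [
        "claude", "-p", prompt,
        # One config per environment, pointing at a server scoped to it.
        "--mcp-config", f"mcp/{environment}.json",
        "--allowedTools", ",".join(allowed_tools(environment, ci_green)),
    ]


print(agent_command("Prepare the release.", "production", ci_green=True))
```

The allowlist narrows which tools the job pre-approves; the scoped tokens behind each server and the production hook are what make the boundary hold.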

What it looks like (pipeline step)

- name: Triage failed build
  if: failure()
  run: >
    claude -p "Read the build log at out/build.log. Identify the most
    likely cause, say whether the failure looks flaky or real, and write a
    three-line summary for the PR thread." >> triage.md

Governance considerations

The governing principle is that the agent may act up to the production gate and cannot pass it. The controls below enforce this principle.

  • Branch protection turns anything the agent writes into a PR, with no direct path to main.
  • The production deploy hook blocks the release until a named release manager authorizes it.
  • Each non-interactive run acts under the agent's own identity, so the pipeline log separates what the agent did from what the engineer who triggered it did.
  • Per-environment permission tiers set how much the agent may do on the way to the gate.

How to measure it
Leading indicator
The share of pipeline failures triaged without paging a human, taken from the CI/CD pipeline logs.
Lagging indicator
DevOps Research and Assessment (DORA) measures, which the CI system and deployment tooling already emit.

06

Maintain

The loop closes. A trigger invokes Claude with no person in the invocation path, and what it finds re-enters the pipeline as intent.md.

Maintenance and closing the loop

So far, we've discussed how to add Claude to each stage of the SDLC, with a human launching the first step of each stage. This stage shifts the focus to running Claude autonomously to close the loop.

For example, a continuously running monitoring agent could respond to a new bug ticket by creating an intent.md, which then flows through the requirements, plan, build, test, and review phases. Stage 6: Maintain runs headless, with an independent confidence gate between stages (a deterministic check or an adversarial reviewing agent) deciding whether the previous stage's output continues or is escalated to a human.
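
The control flow can be sketched as a chain of stages, each followed by its own gate. This is a minimal sketch: the Stage type, the required headings and the stub stages are hypothetical, and in practice each run function would wrap a headless Claude call.

```python
from dataclasses import dataclass
from typing import Callable


@dataclass
class Stage:
    name: str
    run: Callable[[str], str]    # produces the next artifact
    gate: Callable[[str], bool]  # independent check on that artifact


def has_headings(*headings: str) -> Callable[[str], bool]:
    """A deterministic gate: every required heading must be present."""
    return lambda text: all(f"## {h}" in text for h in headings)


def run_pipeline(stages: list[Stage], artifact: str) -> tuple[str, str]:
    for stage in stages:
        artifact = stage.run(artifact)
        if not stage.gate(artifact):
            # Stop here and hand the artifact to a person.
            return f"escalated at {stage.name}", artifact
    return "awaiting human review", artifact


# Stub stages with assumed headings, standing in for headless Claude runs.
stages = [
    Stage("intent", lambda t: f"## Evidence\n{t}\n## Outcome\n",
          has_headings("Evidence", "Outcome")),
    Stage("plan", lambda t: t + "## Steps\n",
          has_headings("Steps", "Rollback")),
]
status, output = run_pipeline(stages, "Bug ticket text")
print(status)
```

The stub plan has no rollback section, so the run escalates at that stage instead of continuing to build.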

Traditional
Maintenance is a reactive phase. Every ticket or incident waits for a person to act on it and restart the process. An alert fires at 3 a.m. and can be missed, a ticket can sit in the backlog until someone picks it up, and post-mortem actions may not reach the codebase at all if another fire starts first.
AI-native
A trigger such as a control-band breach, a ticket, a channel message or a schedule invokes Claude without a person in the path. Claude diagnoses, acts only through gated routes, and writes what it finds as intent.md, which then goes through the stages described above. People triage and review that work, and no longer have to start it.

Closing the loop

A deterministic script watches production and invokes Claude when a control band is breached. Breach monitoring is a clear example of the loop running autonomously; the Claude Tag section at the end of the stage covers work arriving through other channels.

Getting started
Prerequisites
The intent.md format, which gives the loop a structured output to restart from; Claude in the PR review loop; hooks as an action boundary; and a CI/CD rollback path (which the highest autonomy tier invokes).
Infrastructure
A metrics store the detection script can query (Prometheus, the CI system's API, or equivalents); read access to the repository; and either a way to run Claude Code non-interactively in CI or the Agent SDK for a service that receives webhooks.

How to execute it

  1. The service owner or platform engineer picks one metric with a stable rolling baseline, such as CI test failure rate, post-deploy 5xx rate, or PR cycle time.
  2. They write the detection script, typically mean and standard deviation over a rolling window with rules (Western Electric or similar) so the bands catch slow drift as well as spikes. The script is version controlled and unit tested, and detection stays entirely deterministic, with no model involved.
  3. Response tiers are defined in version-controlled config (bands.yaml below). At 1σ the script only logs, at 2σ it invokes Claude read-only to diagnose, and at 3σ Claude may act, though only by opening a PR into the review gate or triggering a pre-approved runbook.
  4. The trigger layer can be a scheduled workflow in GitHub or GitLab, a webhook from the existing monitoring stack, or a cron job inside the network. Claude runs stateless, either as a non-interactive step on a CI runner or as an Agent SDK service in a sandboxed container, and the CI/CD play covers the deployment and model-access options. Because the run is stateless and non-interactive, a loop can begin and end without anyone starting it.
  5. The agent writes its diagnosis as intent.md in the Stage 1: Plan format, covering the anomaly and its evidence, a proposed outcome, the affected systems and any open questions. From there the finding goes through the pipeline like anything else.
  6. The service owner or on-call engineer triages the queue, routing product-facing findings to the product owner. Each finding is fixed now, scheduled, or dismissed. Dismissals tune the bands and reduce noise.
  7. When a fix ships, add an eval for the incident (the continuous evals play) so the same class of issue is tested for from then on.
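
The detection script in step 2 can be sketched with the control bands and the Western Electric drift rules, applied to the upper side only because a higher failure rate is the bad direction. This is a minimal sketch: a drift rule counts as 2σ, the diagnose tier, and the sample values are made up.

```python
from statistics import mean, stdev
from typing import Optional


def classify(baseline: list[float], recent: list[float]) -> Optional[str]:
    """Return the breached tier for the newest points, or None if in control.

    baseline is the rolling window and excludes the points in recent.
    """
    mu, sigma = mean(baseline), stdev(baseline)
    if sigma == 0:
        raise ValueError("baseline has no variation; bands are undefined")
    z = [(x - mu) / sigma for x in recent]

    def count_above(limit: float, window: int) -> int:
        return sum(value > limit for value in z[-window:])

    # Spike: the latest point is beyond 3 sigma.
    if z[-1] > 3:
        return "3sigma"
    # The latest point beyond 2 sigma, or a drift rule: four of the last five
    # beyond 1 sigma, or eight in a row above the mean.
    if z[-1] > 2 or count_above(1, 5) >= 4 or count_above(0, 8) == 8:
        return "2sigma"
    # The latest point is beyond 1 sigma.
    if z[-1] > 1:
        return "1sigma"
    return None


# Made-up daily CI failure rates (percent) over a 30-day baseline.
history = [4.0, 6.0] * 15
print(classify(history, [5.0, 5.0, 9.0]))  # 3sigma
print(classify(history, [5.5] * 8))        # 2sigma
```

The second call shows why run rules matter: no single point is even one standard deviation out, yet the sustained shift is caught.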

What it looks like (for example, a bands.yaml monitoring CI test failure rate)

metric: ci_test_failure_rate
baseline: rolling_30d
rules: western_electric
tiers:
  1sigma: { action: log }
  2sigma: { action: diagnose,
            tools: "Read,Grep,Bash(gh run view *)" }
  3sigma: { action: propose,
            routes: [pull_request, runbook:rollback-deploy] }
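
The trigger layer has to turn a tier from this file into a bounded invocation. A minimal sketch, with the tiers written as a dict in place of a YAML parser; the runbook path and the prompt wording are placeholders.

```python
from typing import Optional

# The tiers block of bands.yaml, as a parser would load it.
TIERS = {
    "1sigma": {"action": "log"},
    "2sigma": {"action": "diagnose", "tools": "Read,Grep,Bash(gh run view *)"},
    "3sigma": {"action": "propose",
               "routes": ["pull_request", "runbook:rollback-deploy"]},
}

# Mapping from each gated route to the one command it allows.
ROUTE_TOOLS = {
    "pull_request": "Bash(gh pr create *)",
    "runbook:rollback-deploy": "Bash(./runbooks/rollback-deploy.sh)",
}


def command_for(tier: str, metric: str) -> Optional[list[str]]:
    """Return the claude command for a breach, or None when logging is enough."""
    config = TIERS[tier]
    if config["action"] == "log":
        return None
    if config["action"] == "propose":
        # An unmapped route raises KeyError rather than widening access.
        tools = [ROUTE_TOOLS[route] for route in config["routes"]]
    else:
        tools = [config["tools"]]  # diagnosis tools are read-only
    prompt = (f"{metric} breached its {tier} band. Diagnose the cause and "
              "reply with an intent.md in the Stage 1: Plan format.")
    return ["claude", "-p", prompt, "--allowedTools", ",".join(tools)]


print(command_for("2sigma", "ci_test_failure_rate"))
```

At 2σ the allowlist holds no write tool, so the calling script would save the command's output as intent.md in the triage queue.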

Governance considerations

The tier boundaries are enforced from version-controlled config, with permissions and managed settings denying production access. Invocations, findings and triage decisions are logged with a timestamp. A service owner triages and approves findings, resulting changes go through the normal PR review gate, and the runbooks the agent may trigger were approved in advance.

How to measure it
Leading indicator
Time from band breach to an intent.md in the triage queue, compared with the previous time from incident to post-mortem action. The detection script's log has the timestamp and tier of each breach.
Lagging indicator
The share of findings that become merged fixes (triage queue against actual PR history), and repeat incidents of the same class, which should fall as the fixes add cases to the eval suite.

Examples

  • When the CI test failure rate breaches 3σ, the agent quarantines the flaky test or opens a revert PR, and the review gate decides.
  • When the post-deploy 5xx rate breaches 3σ with a deployment in the window, the agent triggers the existing rollback pipeline.
  • When PR cycle time trips a drift rule, the agent writes a report for engineering leadership, which shows the harness works for process metrics as well as production ones.

Detection stays deterministic. Claude is invoked once a band is breached, and the tier sets what it may do.

Recurring codebase scans

A security scan is a point-in-time statement about a codebase under a particular model, and both halves go stale: the code changes every week, and each model generation finds vulnerabilities the previous one missed. The AI-native answer is to run the scan on a schedule, without a human in the invocation path, and to send what it finds through the same gates as any other change to the codebase.

Claude Security is the hosted form of scheduled scanning. Connect a GitHub repository, and scans run on Claude Mythos 5 in Anthropic's infrastructure, with each finding validated before it is reported and a confidence rating attached. Suggested patches are reviewed and applied in Claude Code on the web. The organization gets the findings without needing access to the model itself.

Traditional
Security scanning is an event, launched before a release or an audit. The report goes to a tracker, and the backlog is worked down by hand until the next event. Code written in between is covered by whatever the PR review caught.
AI-native
Scans run on a schedule against every connected repository, on the most capable model available, with findings validated before anyone reads them. Each finding is handled the way a breached control band is: a fix that fits in one PR goes through the review gate, and anything larger becomes an intent.md. Coverage is dated from the last run, not from the first.
Getting started
Prerequisites
The PR review gate and hooks as approval gates (Stage 5: Deploy), so that findings go through review like any other change. The intent.md format from Stage 1: Plan for findings too large for a single PR.
Infrastructure
Claude Security is available to Claude Enterprise organizations in public beta. It needs the Anthropic GitHub App installed on the target repositories (cloud-hosted github.com), Claude Code on the web enabled, Extra Usage turned on with a spend limit set, premium seats for the people who run scans, and the feature switched on by an admin at claude.ai/admin-settings/claude-code. Scans are billed on consumption at Mythos 5 rates, so the spend limit should match the size and number of repositories.

How to execute it

  1. The security lead connects the repositories and organizes them into projects by repo, service, or team, so ownership of findings is clear from the start.
  2. Run a first full scan of the most critical repositories, including ones that have been scanned before by other tools or by earlier models. Treat it as the baseline, and expect it to surface findings in code that was considered clean.
  3. Set a schedule per project. Weekly is a sensible default for actively developed services; scope scans to a directory or branch where a repository is large or mixed.
  4. Triage findings with the confidence rating in hand. Dismiss with a reason, so the dismissal is recorded and the same finding does not return as new on the next run.
  5. For a bounded finding, open the suggested patch in Claude Code on the web, review it, and send it through the PR review gate like any other change. The agent that proposed the fix has no route to approve it.
  6. For anything wider than one patch, such as an architectural weakness or a pattern repeated across services, write it up as intent.md in the Stage 1 format and start it at Plan.
  7. When a fix is released to production, add an eval for the vulnerability class to the suite from the continuous evals play, so the configuration that steers the agent is tested against that class from then on.
  8. Export findings as CSV or Markdown, or use webhooks, so the organization's existing tracker and audit systems remain the system of record and auditors find the findings where they already look.

Governance considerations

The scan runs under the organization's admin controls: which repositories are connected, who holds a scan seat, and the spend limit are all set centrally. Every finding has a validation result and a confidence rating, and every dismissal has a reason, so the scan history is an audit record of what was found, fixed, and consciously accepted.

Fixes reach production through the PR review gate and branch protection rather than from the scan itself. Claude Security augments existing static analysis and dependency scanning. The deterministic checks stay in CI, and the model-driven scan covers the context-dependent vulnerabilities those checks are not built to find.
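
The rule the gate enforces can be written down in a few lines. This sketch models the policy only, assuming a fix may merge once every deterministic check has passed and a human other than the author has approved it. The check names, account names, and can_merge function are hypothetical, and real enforcement belongs in branch protection rather than in a script.

```python
# Assumption: the deterministic checks that stay in CI.
REQUIRED_CHECKS = {"static-analysis", "dependency-scan", "tests"}


def can_merge(author, passed_checks, approvers, humans):
    """Hypothetical policy model for a scan-generated fix.

    passed_checks, approvers, and humans are sets of names.
    """
    # Every required check must have passed (subset test).
    checks_green = REQUIRED_CHECKS <= passed_checks
    # Only humans count as approvers, and never the author.
    independent = (approvers & humans) - {author}
    return checks_green and bool(independent)


humans = {"dana", "lee"}  # placeholder accounts
all_green = set(REQUIRED_CHECKS)

print(can_merge("scan-agent", all_green, {"scan-agent"}, humans))  # False
print(can_merge("scan-agent", {"tests"}, {"dana"}, humans))        # False
print(can_merge("scan-agent", all_green, {"dana"}, humans))        # True
```

The finding's confidence rating is deliberately not an input here: it informs triage, but it does not let a patch skip review.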

How to measure it
Leading indicator
Share of connected repositories on a schedule, and time from a finding being reported to its patch entering the PR review gate, read from the scan history and the PR metadata.
Lagging indicator
Vulnerabilities found by the scheduled scan set against those found in production or by external report, from the incident tracker; and the trend in findings per scan on repositories that have been through several runs, which should fall as fixes and evals accumulate.
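
These indicators reduce to a few small calculations. This is a minimal sketch, assuming the inputs have already been pulled from the scan history, PR metadata, and incident tracker. The function names and sample numbers are hypothetical, and the median and the least-squares slope are one reasonable choice of summary among several.

```python
from datetime import datetime
from statistics import mean, median


def scheduled_share(on_schedule):
    """Leading: fraction of connected repos on a schedule (name -> bool)."""
    return sum(on_schedule.values()) / len(on_schedule)


def median_hours_to_pr(findings):
    """Leading: median hours from report to PR; findings with no PR are skipped."""
    hours = [(pr - reported).total_seconds() / 3600
             for reported, pr in findings if pr is not None]
    return median(hours)


def scan_catch_share(found_by_scan, found_elsewhere):
    """Lagging: share caught by the scan rather than in production or externally."""
    return found_by_scan / (found_by_scan + found_elsewhere)


def findings_trend(counts):
    """Lagging: least-squares slope of findings per scan (needs two or more runs)."""
    xs = range(len(counts))
    mx, my = mean(xs), mean(counts)
    numerator = sum((x - mx) * (y - my) for x, y in zip(xs, counts))
    return numerator / sum((x - mx) ** 2 for x in xs)


# Illustrative inputs, not measured results.
findings = [
    (datetime(2026, 8, 3, 9), datetime(2026, 8, 3, 15)),
    (datetime(2026, 8, 3, 9), datetime(2026, 8, 5, 9)),
    (datetime(2026, 8, 10, 9), datetime(2026, 8, 10, 21)),
    (datetime(2026, 8, 17, 9), None),
]
print(scheduled_share({"a": True, "b": True, "c": True, "d": False}))  # 0.75
print(median_hours_to_pr(findings))    # 12.0
print(scan_catch_share(18, 2))         # 0.9
print(findings_trend([12, 9, 7, 4]))   # -2.6
```

A negative slope is the fall the lagging indicator looks for. Because findings with no PR yet are left out of the median, report their count next to it.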

Claude on call with Claude Tag

Incidents also arrive through workplace communication apps such as Slack or Teams. A 10pm message in an incident channel asking for an urgent fix can now be acted on immediately. Claude Tag (currently available in Slack) makes Claude a member of those channels under its own identity, so each new incident gets a first responder, and the response itself feeds the loop and becomes memory for future incidents.

The conversation and institutional knowledge stay in the channel, where anyone can guide the response and act on it. Any team member can test hypotheses, explore new options, and investigate in real time, and the channel history makes the response auditable. Through MCP, Claude verifies that the metric is back at baseline, confirms it in the thread, and writes the post-mortem to a version-controlled lessons file that future investigations can read.
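
"Back at baseline" works best with an agreed definition. Here is one possible sketch, assuming baseline means the last three samples all sit within three standard deviations of the pre-incident mean. The thresholds, function names, lessons file layout, and sample values are hypothetical, and this is not how Claude Tag is implemented.

```python
import tempfile
from pathlib import Path
from statistics import mean, stdev


def back_at_baseline(baseline, recent, window=3, sigmas=3.0):
    """True if the last `window` samples fall inside the baseline band (assumed rule)."""
    if len(recent) < window:
        return False  # too little data to call it recovered
    center, spread = mean(baseline), sigmas * stdev(baseline)
    return all(abs(x - center) <= spread for x in recent[-window:])


def append_lesson(path, title, cause, fix):
    """Append one entry to the lessons file (hypothetical layout)."""
    entry = f"## {title}\nCause: {cause}\nFix: {fix}\n\n"
    with path.open("a", encoding="utf-8") as handle:
        handle.write(entry)


# Illustrative error-rate samples.
baseline = [1.0, 1.2, 0.9, 1.1, 0.8, 1.0]
recent = [4.8, 2.1, 1.1, 1.0, 0.9]

# A temporary directory stands in for the version-controlled repository.
with tempfile.TemporaryDirectory() as repo:
    lessons = Path(repo) / "lessons.md"
    if back_at_baseline(baseline, recent):
        append_lesson(lessons, "Checkout errors", "expired token", "rotated token")
    written = lessons.read_text(encoding="utf-8")

print(written.splitlines()[0])  # ## Checkout errors
```

Requiring several consecutive samples keeps a single good reading from closing an incident early.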

Incidents are not the only work Claude Tag picks up. Tagged on a ticket over MCP or asked in the channel, Claude triages the work the same way. A small, well-bounded fix arrives as a PR through the review gate, and anything larger is written up as intent.md for Stage 1: Plan, at which point the loop starts feeding itself. See: how Claude Tag runs on-call for CI/CD at Anthropic.

The channel is the audit trail: request, diagnosis, human authorization and fix all stay where the incident was handled.
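
That trail can be checked mechanically. This is a small sketch, assuming each message in the thread has been labeled with a kind and with whether a human posted it. The labels, the audit_gaps function, and the sample threads are hypothetical and do not reflect any Slack or Claude Tag API.

```python
# Assumed labels for the four parts of the trail.
REQUIRED = ("request", "diagnosis", "authorization", "fix")


def audit_gaps(thread):
    """List what is missing from a thread of (kind, is_human) pairs in posted order."""
    first_seen = {}
    for position, (kind, is_human) in enumerate(thread):
        if kind == "authorization" and not is_human:
            continue  # an agent cannot authorize its own fix
        first_seen.setdefault(kind, position)

    gaps = [f"missing {kind}" for kind in REQUIRED if kind not in first_seen]
    if {"authorization", "fix"} <= first_seen.keys():
        if first_seen["fix"] < first_seen["authorization"]:
            gaps.append("fix posted before human authorization")
    return gaps


complete = [("request", True), ("diagnosis", False),
            ("authorization", True), ("fix", False)]
self_approved = [("request", True), ("diagnosis", False),
                 ("authorization", False), ("fix", False)]

print(audit_gaps(complete))       # []
print(audit_gaps(self_approved))  # ['missing authorization']
```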

Closing thoughts

Models and harnesses have become more advanced, allowing organizations to transform not just how they produce code but the entire software development lifecycle.

This transformation keeps human judgement central to the process and accounts for the governance and regulatory requirements of large enterprises.

This guide consolidates many of the practices our Applied AI team applies daily with our customers, and we hope you found it practical and actionable.

The loop keeps running. Human judgement stays above it.

Resources and acknowledgments

The documentation below is what a platform team needs to set those controls up, in roughly the order you would roll them out.

Thanks to Jim Blackhurst, Will Steuk, and Jamal Arif for their contributions to this guide, which was inspired by and built on much of their previous work.
