The Claude Cowork product guide

We share how to get started with Claude Cowork, including the workflows, habits, and plugins that turn your ideas into polished deliverables.

  • Product: Claude Cowork
  • Date: June 5, 2026
  • Reading time: 3 min

Most AI tools are conversational. You ask a question, you get an answer, and the work of turning that answer into something useful—a deck, a doc, a spreadsheet, an email—is still manual.

Claude Cowork, our new knowledge work agent, lets you delegate this work to Claude so you can focus on the more strategic and creative problems occupying your time. Running in the Claude desktop app, Claude Cowork reads and writes local files, works across connected apps like Slack and Google Drive, and carries multi-step tasks through to real deliverables, with citations back to the actual files and messages. You describe the goal, desired outcome, and cadence; Claude lays out the steps and does the work, keeping you in the loop every step of the way.

To help you get started, we put together a practical product guide for Claude Cowork. We share:

  • What makes Claude Cowork different from conversational AI tools, plus its core capabilities, including local file access, subagents, long-running work, and scheduled tasks
  • A product matrix for deciding which tool to use when: chat for conversational drafting, Claude Code for coding, and Claude Cowork for cross-app knowledge work
  • Setup and system requirements, the permissions model, and what to try first
  • Seven common Claude Cowork workflows, including research briefs, meeting prep, and recurring reports
  • How to use plugins for specific kinds of knowledge work, like marketing and product management

Check it out here.

Get started with Claude Cowork today.

The Claude Cowork product guide | Claude by Anthropic