The founder's playbook: Building an AI-native startup

We share how founders are using AI at every stage of the startup journey, with practical exercises, frameworks, and prompts for using Claude.

  • Product: Claude Cowork, Claude Platform, Claude Code, Claude apps
  • Date: May 14, 2026
  • Reading time: 3 min

AI is reshaping how startups are built. Founders who have never written a line of code are shipping production applications, reaching revenue before scaling headcount, and building tools to automate their most tedious workflows. The founder's role is shifting from individual contributor to orchestrator, which frees founders to focus on the work only they can do.

We put together a practical playbook for building an AI-native startup. It remaps the four core stages of the startup lifecycle (Idea, MVP, Launch, and Scale) to what's possible in 2026, and lays out the goals, exit criteria, common failure modes, and AI-powered exercises for each one.

In this playbook, we share:

  • How to validate a problem hypothesis, map a competitive landscape, and run customer discovery with AI
  • Architecture, scope, and security practices that keep AI-generated MVP codebases from accruing technical debt
  • A measurement framework for distinguishing genuine product-market fit from early hype
  • A Launch-stage operating system that replaces founder attention with agentic workflows
  • A product matrix showing when and how to use Chat, Claude Cowork, and Claude Code at each stage of the startup journey
  • Founder stories from Ambral, Anything, Carta Healthcare, HumanLayer, Vulcan Technologies, and more

We wrote these best practices for founders deciding how to architect their companies around AI from day one, and for the early operators helping them get there.

Check it out here.
