The full Claude Desktop experience on AWS, Google Cloud, and Microsoft Foundry

  • Product: Claude Enterprise
  • Date: June 22, 2026
  • Reading time: 4 min

Organizations that use Claude Desktop through AWS, Google Cloud, and Microsoft Foundry now get the full Desktop experience: chat, Claude Cowork, and Claude Code, all in one app.

IT teams can now keep inference inside their own environment across products and deploy Claude Desktop organization-wide with per-user SSO, MDM policy templates, an offline installer option, and a Microsoft 365 (M365) connector that can run entirely on the device.

Inference runs on your cloud in the regions you configure, and conversation history is stored locally. You control which endpoints data connectors can reach and what aggregated telemetry Anthropic receives.
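
To make endpoint control concrete, here is a minimal sketch of one way an allowlist check could work, assuming exact hostname matching over HTTPS. The function name, the host list, and the matching rule are all hypothetical illustrations, not Claude Desktop's actual configuration or enforcement logic.

```python
from urllib.parse import urlsplit

# Assumption: hypothetical list of hosts an admin has approved for connectors.
ALLOWED_HOSTS = frozenset({"graph.microsoft.com", "wiki.example.com"})


def connector_may_reach(url: str, allowed: frozenset = ALLOWED_HOSTS) -> bool:
    """Hypothetical helper: allow only HTTPS URLs whose host is on the list."""
    parts = urlsplit(url)
    # .hostname is lowercased and excludes any port or user@ prefix.
    return parts.scheme == "https" and parts.hostname in allowed


print(connector_may_reach("https://wiki.example.com/page"))  # True
print(connector_may_reach("https://wiki.example.com.attacker.test/"))  # False
```

Comparing the parsed hostname, rather than a string prefix, is what rejects lookalike URLs such as the second one.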

One surface for the entire organization

Until today, customers using Claude Desktop through AWS, Google Cloud, and Microsoft Foundry had access only to Claude Cowork and Claude Code. Now one deployment covers every role, and each surface has its own policy key, so you decide who gets what, and when.

Chat is for quick answers and thinking through a problem. Claude Cowork is for the work your people would rather hand off: Claude researches across approved sources, works with the files already on the device, builds the deliverable, and surfaces the results when it’s done. Claude Code is for engineers who want agentic coding without living in a terminal.

Deployment controls

Deploying Claude Desktop organization-wide means working within the systems you already have.

Sign in like any work app. Employees sign in with the work account they use for everything else, through IAM Identity Center, Workforce Identity Federation, Microsoft Entra ID, or any OIDC provider such as Okta. There are no shared keys to rotate and no cloud credentials on end-user machines.
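
One common way for a desktop app to sign users in without a shared secret is the OIDC authorization code flow with PKCE (RFC 7636). The sketch below only shows the first step of that general pattern, and the function names, URLs, and client ID are hypothetical.

```python
import base64
import hashlib
import secrets
from urllib.parse import urlencode


def s256_challenge(verifier: str) -> str:
    """PKCE S256: unpadded base64url encoding of SHA-256(verifier)."""
    digest = hashlib.sha256(verifier.encode("ascii")).digest()
    return base64.urlsafe_b64encode(digest).rstrip(b"=").decode("ascii")


def start_sign_in(authorize_url: str, client_id: str, redirect_uri: str):
    """Hypothetical helper: return the browser URL plus values to keep locally."""
    verifier = secrets.token_urlsafe(64)  # fresh random value per sign-in
    state = secrets.token_urlsafe(16)  # compared on redirect to block forgery
    query = urlencode({
        "response_type": "code",
        "client_id": client_id,
        "redirect_uri": redirect_uri,
        "scope": "openid profile",
        "state": state,
        "code_challenge": s256_challenge(verifier),
        "code_challenge_method": "S256",
    })
    return f"{authorize_url}?{query}", verifier, state


# Placeholder provider URL, client ID, and loopback redirect.
url, verifier, state = start_sign_in(
    "https://idp.example.com/authorize", "example-client", "http://127.0.0.1:8400/cb"
)
```

In this pattern the verifier is generated per sign-in and sent only when exchanging the code for tokens, so there is no long-lived key to distribute or rotate.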

Deploy like any app you already manage. Export policy templates from the setup UI and push them through Intune, GPO, or Jamf. An offline installer covers air-gapped environments.

Know it works before anyone sees it. Test every connector, confirm which Claude models your provider serves, and verify the connection, all before rollout. A model guard keeps requests routed to Claude, including in GovCloud, even if a setting is misconfigured.

Start small, expand as adoption grows. Chat, Claude Cowork, and Claude Code each have their own policy key, so you can give chat and Claude Cowork to non-technical teams, give Claude Code to engineering, and broaden access as teams adopt each surface. Your hard-deny rules apply across every tab.
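
A small model shows how per-surface keys and hard-deny rules could combine. It is a sketch; the group, surface, and action names are hypothetical and do not correspond to real policy keys.

```python
# Hypothetical group-to-surface grants for a phased rollout.
SURFACES_BY_GROUP = {
    "non_technical": {"chat", "cowork"},
    "engineering": {"code"},
}

# Hypothetical actions blocked no matter which surface asks.
HARD_DENY = {"upload_to_personal_drive"}


def is_allowed(group: str, surface: str, action: str) -> bool:
    """Hypothetical check: hard-deny wins, then the surface must be granted."""
    if action in HARD_DENY:
        return False
    return surface in SURFACES_BY_GROUP.get(group, set())


print(is_allowed("engineering", "chat", "ask_question"))  # False

# Broaden access later by granting one more surface.
SURFACES_BY_GROUP["engineering"].add("chat")
print(is_allowed("engineering", "chat", "ask_question"))  # True
```

Because the deny check ignores the surface, granting a new tab never reopens a blocked action in this model.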

Bring Claude to where the work lives. A Microsoft 365 connector gives Claude access to mail and documents through your own Entra app, with tenant allowlisting and beta support for GCC High/DoD endpoints. For the strictest residency requirements, use our local connector, which keeps the connection between the device and Microsoft.
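
Tenant allowlisting can be pictured as a lookup on the tenant ID (`tid`) claim that Entra ID puts in its tokens. The sketch below assumes the token has already been validated and that each approved tenant maps to one Microsoft cloud. The Graph hosts are Microsoft's published endpoints; the tenant IDs, the mapping, and the function are hypothetical, not the connector's implementation.

```python
# Microsoft Graph base URLs for the global, GCC High, and DoD clouds.
GRAPH_HOSTS = {
    "global": "https://graph.microsoft.com",
    "gcc_high": "https://graph.microsoft.us",
    "dod": "https://dod-graph.microsoft.us",
}

# Assumption: placeholder tenant IDs mapped to the cloud each one lives in.
ALLOWED_TENANTS = {
    "00000000-0000-0000-0000-000000000001": "global",
    "00000000-0000-0000-0000-000000000002": "gcc_high",
}


def graph_host_for(validated_claims: dict) -> str:
    """Hypothetical helper: pick the Graph host, or reject unlisted tenants."""
    cloud = ALLOWED_TENANTS.get(validated_claims.get("tid"))
    if cloud is None:
        raise PermissionError("tenant is not on the allowlist")
    return GRAPH_HOSTS[cloud]


host = graph_host_for({"tid": "00000000-0000-0000-0000-000000000002"})
print(host)  # https://graph.microsoft.us
```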

"We rolled out Claude Desktop fast through our existing cloud environment, no separate vendor contract. Our own LLM Gateway let one team deploy it to hundreds of users worldwide, with no heavy infrastructure build-out." - Sarang Oh, Analytics/AI Team Leader, Hanwha Solutions

Getting started

For admins, the deployment guide walks through SSO, policy templates, and pre-rollout validation. Or contact your account team and we'll help you plan the rollout.
