The path to an AI-native SDLC: where and how to start

The prerequisites and three steps for getting started: agree on targets, find your biggest bottleneck, and fix it with one team.

  • Product: Claude Code
  • Authors: Louis Claxton, Reshmi Krishna, Bernard Park
  • Date: December 17, 2026
  • Reading time: 16 min

The most popular article on Claude.com, the AI-native SDLC playbook, lays out a comprehensive and practical blueprint for what an enterprise software development lifecycle looks like when each stage (plan, design, build, test, deploy, maintain) is fully enabled by AI. The goal is to ensure acceleration at one stage isn't bottlenecked by another.

Animated diagram of work flowing through the six SDLC stages. Code is written in minutes at Build, then waits for days at Deploy, held up by review queues, change boards, and release windows.

Speeding up one stage isn't enough. AI-assisted coding gets more work moving, but it backs up at code review and release evidence.

The playbook draws on our experience at Anthropic, which moves fast, and on our work with large, regulated enterprises undergoing ambitious transformations. Governance and auditability were essential to each step.

Since its publication, two things have prompted us to expand on its guidance:

  1. We've worked with more teams, spanning different levels of maturity, tech debt, and budget, and different organizational structures.
  2. We've launched Claude Ship and made significant updates to Claude Security, which provide additional options that teams can adopt to streamline their processes from build to maintain.

The original article and the free Claude Academy course remain the best places to understand the final state. This article goes deeper into the question we've heard most often from technical and business leaders on this topic: "How do we get started?"

We'll cover the prerequisites for this evolution and the three steps you can take to decide where to start, so you can show meaningful progress and keep building on it.

Diagram of three steps from first use of Claude Code to an AI-native SDLC. Before you begin: make it a team habit. Step 1: agree on your target. Step 2: find your bottleneck. Step 3: fix the bottleneck you picked. After the first change ships, clear one bottleneck, then find the next.

You don't have to change everything at once. Find the stage where work waits the longest, fix it with one team, then move to the next one. Let's start with the prerequisites.

Before you begin: the prerequisites

You are ready for Step 1 when these statements are true for at least one team:

1. The team uses Claude Code on real work every week. In other words, the build phase starts first. If you are rolling Claude Code out for the first time, make setup easy. Stripe deployed Claude Code to 1,370 engineers with a zero-configuration setup that worked immediately on every developer's machine.

2. Agents can read and check your codebase and ticket systems. Start with a repo where it's easier for Claude to act with full context, such as one with a corrected and merged repo map and a short, shared CLAUDE.md. Make sure you can track all sessions there so you can produce evals to iterate on downstream. Claude should also be able to connect to the tools your coding team uses, whether internal tools or third-party plugins.

You'll also want to review how different features work with your stack. For example, Code Review is part of Claude Ship, which needs GitHub repositories and a Claude Team or Enterprise plan. Claude Ship isn't available with Zero Data Retention, the HIPAA configuration or customer-managed encryption keys. Find out if your teams use Claude directly or through a cloud provider. Identify what must stay in your network. Some features depend on the provider, so decide this before you choose tools.

Animated diagram of Claude Ship. Code Review finds issues on a PR, PR Steward (beta) pushes fixes, and Claude Approvals (beta) approves under team policy until the PR is ready to merge.

3. Claude Code sessions export telemetry to a system you already monitor. You can see usage, cost and tool failures for each team. This data helps you identify bottlenecks, build the business case, and quickly catch technical issues.

4. You set limits on what agents can reach before you give them more autonomy. Claude Code's sandbox limits where shell commands can write and which sites they can reach. In our internal use, the sandbox cut permission prompts by 84%. Anthropic's engineers code on remote virtual machines (VMs), where agents can reach only an approved list of destinations. The enterprise guide to securing coding agents covers best practices in detail.

5. Your technical setup supports the work. Tests and the build run with one command, so Claude can check its own work. If you repeat a code check by hand, make it a verification skill. Claude can query at least one internal system through a tool your team designed, such as an MCP server. This gives Claude internal knowledge of your stack, company, and domain.

6. A directly responsible individual (DRI) or a specific team owns the rollout, and a senior leader has agreed to champion the overall initiative.
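
Prerequisites 3 and 4 mostly come down to configuration. Here is a minimal sketch that builds a Claude Code settings fragment for both, assuming you export over OpenTelemetry (OTLP). The team name, endpoint, domains and the team_settings helper are hypothetical, and you should check the setting keys against the current Claude Code documentation for your version.

```python
import json


def team_settings(team: str, otlp_endpoint: str, allowed_domains: list[str]) -> dict:
    """Hypothetical helper: settings fragment for telemetry and sandboxing."""
    return {
        # Prerequisite 3: send metrics and events to a collector you already monitor.
        "env": {
            "CLAUDE_CODE_ENABLE_TELEMETRY": "1",
            "OTEL_METRICS_EXPORTER": "otlp",
            "OTEL_LOGS_EXPORTER": "otlp",
            "OTEL_EXPORTER_OTLP_PROTOCOL": "grpc",
            "OTEL_EXPORTER_OTLP_ENDPOINT": otlp_endpoint,
            # Tag the data so usage, cost and failures can be split by team.
            "OTEL_RESOURCE_ATTRIBUTES": f"team.id={team}",
        },
        # Prerequisite 4: turn on the sandbox and list approved destinations.
        # Assumption: verify these key names against your Claude Code version.
        "sandbox": {
            "enabled": True,
            "network": {"allowedDomains": sorted(set(allowed_domains))},
        },
    }


if __name__ == "__main__":
    # All values below are placeholders.
    settings = team_settings(
        "payments",
        "http://otel.example.internal:4317",
        ["github.com", "pypi.org"],
    )
    print(json.dumps(settings, indent=2))
```

Generating the fragment per team keeps the shared parts identical while the team tag and domain list vary.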

Step 1: Agree on your overall targets

Engineering, security, product and release must agree on the same targets and desired outcomes, or teams can end up working at cross purposes. You can also set stage-specific goals, but overall targets keep effort and scope focused.

Set goals you can measure

Pick one number for speed and one for quality. The first identifies the bottleneck, and the second ensures that extra speed doesn't come at the expense of the final output's integrity.

The Claude Code team's target was for most PRs to merge with at most one person involved (including the author), without an increase in reverts or incidents.

From June to September, merged PRs to the Claude Code codebase more than doubled while the share we had to revert fell by more than 40%.

Intercom used slightly different speed and quality metrics: merged PRs averaged across everyone in R&D, and downtime from breaking code changes.
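
Both kinds of number can usually be computed from PR history. This is a small sketch of one way to do it, modeled on the Claude Code team's target. The MergedPR record, its fields and the sample PRs are hypothetical.

```python
from dataclasses import dataclass


@dataclass(frozen=True)
class MergedPR:
    """Hypothetical record exported from PR history."""
    people: frozenset[str]  # humans who authored, reviewed or approved the PR
    reverted: bool


def targets(prs: list[MergedPR]) -> dict:
    """Return speed and quality numbers for one period."""
    if not prs:
        raise ValueError("need at least one merged PR")
    total = len(prs)
    return {
        "merged": total,
        # Speed: share of PRs with at most one person involved, author included.
        "low_touch_share": sum(len(pr.people) <= 1 for pr in prs) / total,
        # Quality: share of merged PRs that were later reverted.
        "revert_rate": sum(pr.reverted for pr in prs) / total,
    }


if __name__ == "__main__":
    sample = [  # made-up data for illustration
        MergedPR(frozenset({"ana"}), reverted=False),
        MergedPR(frozenset(), reverted=False),
        MergedPR(frozenset({"ana", "ben"}), reverted=True),
        MergedPR(frozenset({"ben"}), reverted=False),
    ]
    print(targets(sample))
    # {'merged': 4, 'low_touch_share': 0.75, 'revert_rate': 0.25}
```

Reporting reverts as a rate rather than a count keeps the quality number comparable when PR volume grows.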

Set your risk levels

Each organization measures and tolerates risk differently. Setting risk levels is essential because, like a quality target, it constrains which bottlenecks you can remove.

Ask a senior engineer and your control owner to sort recent changes into three lists, with a rationale for each: exploration, routine, and critical. Ideally, base these decisions on industry regulations, the scope of a change's impact, and data on past incidents, issues, reverts, and fix-forwards.

At the risk of stating the obvious, the bottlenecks will remain unless the team moves more changes toward fewer human approvals. This should be the stated goal. A common misconception is that it means the enterprise takes on more risk.

It doesn't have to. Giving every change the same level of review is what keeps the bottleneck in place. Instead, focus reviewers on the changes that carry the most risk, and lighten review on lower-risk changes as your data supports it.

Getting there starts with stronger safeguards. Put guardrails in place to monitor changes, and use AI to reduce the burden on reviewers (e.g. with code review) before you reduce approvals.

As described in "Our PRs doubled every 45 days. Here's how code review kept up," the Claude Code team used a classifier to identify risky changes based on the team's description of the product and its risks (you can use Claude Approvals, currently in beta, for this). They also made design choices that isolate risk in smaller components, such as starting to reduce the Claude Code CLI's startup path.

Diagram of three risk tiers for a team's code, from lower to higher risk. Exploration, such as prototypes and throwaway scripts: people review the output. Routine, such as small, well-tested changes: people review test results and findings. Critical, such as payments and authentication: people review every step, spec to release.
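
A team can write its first version of these tiers as plain rules. The sketch below uses simple path matching, which is a stand-in and not the classifier the Claude Code team used. The directory patterns, the 200-line limit and the risk_tier function are all assumptions to replace with your own lists.

```python
from fnmatch import fnmatchcase

# Hypothetical patterns and limit; derive yours from the three sorted lists.
CRITICAL = ("payments/*", "auth/*")
EXPLORATION = ("prototypes/*", "scratch/*")
MAX_ROUTINE_LINES = 200


def matches(path: str, patterns: tuple[str, ...]) -> bool:
    # In fnmatch, "*" also matches "/", so nested files are covered.
    return any(fnmatchcase(path, pattern) for pattern in patterns)


def risk_tier(paths: list[str], lines_changed: int, well_tested: bool) -> str:
    """Assign a change to exploration, routine or critical."""
    # One critical file is enough to make the whole change critical.
    if any(matches(path, CRITICAL) for path in paths):
        return "critical"
    # Exploration only applies when every file is throwaway work.
    if paths and all(matches(path, EXPLORATION) for path in paths):
        return "exploration"
    if lines_changed <= MAX_ROUTINE_LINES and well_tested:
        return "routine"
    # Anything the rules can't place gets the strictest review.
    return "critical"


if __name__ == "__main__":
    print(risk_tier(["auth/session.py"], 5, True))  # critical
    print(risk_tier(["web/banner.py"], 40, True))   # routine
```

Defaulting to critical means a gap in the rules costs review time rather than letting a risky change through.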

Build a small eval set

Evals are test cases that define correct results for your team. Look for them in your repos. We built our reviewer's eval set from past PRs that caused incidents, with their reverts and fix-forwards. Engineers who knew the code confirmed each bug. /eval-builder (beta) can help you build one from your own PRs. Start with:

  • Incidents, reverts and fix-forwards
  • Bugs that review missed
  • Review comments that found real problems

If you save session transcripts, point Claude at them and ask how engineers actually used the skill or workflow you want to evaluate. It can pull out the tasks people gave it, where they corrected it, and which models, settings, and costs were involved. The corrections make good test cases.

Use a small sample as your first eval set. Test Claude's work against your own code and reviewers. Keep this step short.
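
A first eval set can be as simple as a list of confirmed bugs and a check for whether the reviewer flags each one. This minimal sketch assumes each bug has a file and line, and that a finding within five lines counts as a catch. EvalCase, grade and the review callback are hypothetical names, unrelated to /eval-builder's format.

```python
from dataclasses import dataclass
from typing import Callable

Finding = tuple[str, int]  # (file, line) reported by the reviewer


@dataclass(frozen=True)
class EvalCase:
    """Hypothetical case: a bug an engineer confirmed in a past PR."""
    pr_id: str
    file: str
    line: int


def caught(case: EvalCase, findings: list[Finding], tolerance: int = 5) -> bool:
    # Assumption: a finding near the known bug in the same file counts.
    return any(
        file == case.file and abs(line - case.line) <= tolerance
        for file, line in findings
    )


def grade(
    cases: list[EvalCase], review: Callable[[str], list[Finding]]
) -> tuple[float, list[str]]:
    """Return the share of known bugs caught and the PRs that were missed."""
    missed = [c.pr_id for c in cases if not caught(c, review(c.pr_id))]
    return 1 - len(missed) / len(cases), missed


if __name__ == "__main__":
    cases = [EvalCase("pr-a", "cart.py", 42), EvalCase("pr-b", "tax.py", 10)]
    canned = {"pr-a": [("cart.py", 44)], "pr-b": []}  # stand-in for a reviewer
    print(grade(cases, canned.__getitem__))  # (0.5, ['pr-b'])
```

This measures only how many known bugs are caught. It doesn't measure noise, so also sample the reviewer's other comments by hand.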

Assign your owners

Most organizations need:

  • An executive sponsor for engineering, security and assurance. This person is the DRI for priorities and agrees to one approach for all teams.
  • A product owner for the specs and the intent. The intent states what to build.
  • A tech lead who writes the review policy.
  • A security lead, from the start. Claude Code's security tools run in addition to your current scanners. If you can't use our managed products, the practices still apply. You can run /security-review and the open-source security review GitHub Action yourself.
  • A platform engineer and a release or change manager who build and run the approval gates.

Step 2: Find your bottleneck

At the end of this step, you should have identified one bottleneck with an owner and a baseline.

Map your current state and find your longest wait

Map the path the team's work takes from idea to production. Gather the last one to three months of data for each stage.

| Stage           | Measure the time from…                                       | Data source                          |
|-----------------|--------------------------------------------------------------|--------------------------------------|
| Plan            | Request created → requirements approved                      | Tracker                              |
| Design          | Requirements approved → spec approved                        | Tracker or design docs               |
| Build and test  | Ready to build → PR ready for review                         | Tracker and PR history               |
| Deploy: CI      | CI triggered → final result, including queue time and reruns | CI history                           |
| Deploy: review  | PR ready for review → required approvals complete            | PR history                           |
| Deploy: release | PR merged → live in production                               | PR history and deployment logs       |
| Maintain        | Problem detected → fix live in production                    | Incident tracker and deployment logs |

Identify the stage with the longest wait. Make sure it has a willing owner with time reserved each week.

Chart asking which stage to fix first. Of one change's 20 days, 15 were spent waiting: Plan 2 days, Design 2 days, Build no wait, Test 1 day, Deploy review 7 days (the longest wait), and Deploy release 3 days. A second column shows how much agents do at each stage on a crawl, walk, run scale, with Deploy review moving up one level.
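
Once the timestamps are exported, finding the longest stage is a short calculation. This sketch takes the median elapsed time per stage, assuming each change is a set of named ISO timestamps. The event names are hypothetical, and the sample dates are made up to mirror the chart.

```python
from datetime import datetime
from statistics import median

# Hypothetical event names for the start and end of each stage.
STAGES = {
    "Plan": ("request_created", "requirements_approved"),
    "Design": ("requirements_approved", "spec_approved"),
    "Build and test": ("ready_to_build", "pr_ready"),
    "Deploy: CI": ("ci_triggered", "ci_finished"),
    "Deploy: review": ("pr_ready", "approvals_complete"),
    "Deploy: release": ("pr_merged", "live"),
    "Maintain": ("problem_detected", "fix_live"),
}


def days_between(start: str, end: str) -> float:
    delta = datetime.fromisoformat(end) - datetime.fromisoformat(start)
    return delta.total_seconds() / 86400


def stage_medians(changes: list[dict[str, str]]) -> dict[str, float]:
    """Median days per stage, skipping changes that lack either timestamp."""
    medians = {}
    for stage, (start, end) in STAGES.items():
        days = [days_between(c[start], c[end]) for c in changes
                if start in c and end in c]
        if days:
            medians[stage] = median(days)
    return medians


def longest_stage(changes: list[dict[str, str]]) -> tuple[str, float]:
    return max(stage_medians(changes).items(), key=lambda item: item[1])


if __name__ == "__main__":
    change = {  # made-up dates
        "request_created": "2026-01-05", "requirements_approved": "2026-01-07",
        "spec_approved": "2026-01-09", "pr_ready": "2026-01-15",
        "approvals_complete": "2026-01-22", "pr_merged": "2026-01-22",
        "live": "2026-01-25",
    }
    print(longest_stage([change]))  # ('Deploy: review', 7.0)
```

The median keeps one stalled change from deciding the result. Elapsed time includes active work as well as waiting, so confirm with the stage's owner that the time is mostly spent in a queue.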

Then determine your current maturity level and the end state you want. Generally:

  • Crawl: People prompt
  • Walk: People approve
  • Run: People set limits and/or policies

Diagnose the issue and plan your AI-native solution

Diagram of who does what in an AI-native SDLC. Claude drafts the intent, writes the spec, plans then writes code, runs tests and fixes failures, reviews every PR, and diagnoses incidents. A person accepts the intent, signs off the spec, approves the plan, checks the results, approves the PR and release, and decides what to fix. Production issues feed back into planning.

The implementation details of each stage and solution can be found in the AI-native SDLC playbook, but at a high level:

Plan

Common issues: Ideas, including those from customers and the field, lose context or stall before product owners can decide on them.

Suggested progression:

  • Crawl: A product owner works with Claude to draft a PRD.
  • Walk: A person asks Claude to draft intent.md using a governed skill. The product owner accepts or closes it.
  • Run: Your product organization defines what an intent looks like and distributes the definition as a plugin. Claude drafts intent.md automatically as the product owner brings in business context and requirements. The file is merged into the feature branch of the git repository, where Claude Code references it as a source of truth.

Design

Common issues: Time and detail are lost between the plan and design stages. Security, compliance, brand or UX assessments are lengthy, and issues still arise later in the process. Teams spend too long debating how something should work before they have anything to try.

Suggested progression:

  • Crawl: An engineer works with Claude to produce a design doc. Security, compliance, and privacy impact assessments are separate.
  • Walk: Claude uses the accepted intent.md as a trigger to write one spec.md covering requirements and design. Claude applies policies maintained by security, compliance and privacy teams as it writes the spec.
  • Run: For Claude Code, we now plan more in PRs and prototypes and less in design docs. Many internal users try the prototypes, and we act on their feedback. If Claude rates a launch low risk, the team can approve its own project security review.

Build

Common issues: Engineers have to guide and approve each step, so they can only manage a few tasks at once. Code quality and consistency vary.

Suggested progression:

  • Crawl: An engineer agrees on the approach with Claude before any code is written, including which files will change and which tests to run. They review each edit and command as Claude works.
  • Walk: Claude builds from spec.md in auto mode using shared skills, hooks, and a well-maintained CLAUDE.md.
  • Run: Engineers run several sessions at once, each in its own environment within the limits you set, with a clear definition of done.

Test

Common issues: Defects are found late, so people have to check Claude's work multiple times.

Suggested progression:

  • Crawl: Engineers run some checks before opening a PR, but not consistently or systematically.
  • Walk: CLAUDE.md tells Claude to run the build, tests and lint before saying the work is done. Claude fixes any problems and shows the results. Engineers step in if Claude gets stuck or needs a decision.
  • Run: Before a PR opens, Claude also uses verification loops with skills like /code-review to find bugs and /verify to check that the change works in the app. Evals use real tasks to show whether changes to Claude's setup make its work better or worse.

Deploy

Common issues: CI is slow because it runs more tests than necessary or jobs wait for available machines. There are more PRs than people can review.

Suggested progression:

  • Crawl: CI runs the same tests on every PR. An engineer reviews their peer's PR manually and with Claude. Authors revise, then ask for another review.
  • Walk: Claude helps diagnose CI failures and reviews every PR using the team's REVIEW.md. Engineers run a slash command like /ship to open a PR and have Claude work on review comments and failed checks. A code owner approves every PR. A hook blocks Claude's Bash deploy commands until a release manager approves.
  • Run: Teams use test impact analysis to choose which tests to run on each PR. PR Steward (beta) works on review feedback and failed CI checks. Claude Approvals (beta) uses rules and risk levels set by the team to decide who needs to approve each change and when Claude can approve it.

Maintain

Common issues: Urgent incidents wait for someone to respond. New vulnerabilities are found between scans.

Suggested progression:

  • Crawl: People respond to alerts and incidents as they come in. Security scans run before releases or audits.
  • Walk: When a metric goes outside its normal range, a script starts Claude with read-only access. Claude investigates and writes an intent.md, then the service owner or on-call engineer decides whether to fix the problem now, schedule it or dismiss it. Claude Security (beta) scans code regularly, checks its findings and suggests patches for people to review.
  • Run: For serious problems, Claude can open a PR for review or start a pre-approved runbook. Claude Tag is the first to respond to incidents in Slack. People guide it and authorize its actions. Teams add an eval for each incident they fix and each type of vulnerability they find.
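
The Maintain stage's Walk step is small enough to sketch. This version assumes "outside its normal range" means more than three standard deviations from recent history, and it calls the claude CLI in print mode with read tools allowed and write tools denied. The threshold, prompt and function names are assumptions; check the flags against your CLI version.

```python
import subprocess
from pathlib import Path
from statistics import mean, stdev


def out_of_range(history: list[float], latest: float, sigmas: float = 3.0) -> bool:
    # Assumption: a three-sigma band around recent values defines "normal".
    return abs(latest - mean(history)) > sigmas * stdev(history)


def investigation_command(metric: str, latest: float) -> list[str]:
    prompt = (
        f"The metric {metric} is at {latest}, outside its normal range. "
        "Investigate this repo and reply with the contents of an intent.md."
    )
    # Allow read tools and deny tools that run commands or change files.
    return [
        "claude", "-p", prompt,
        "--allowedTools", "Read,Grep,Glob",
        "--disallowedTools", "Bash,Edit,Write,NotebookEdit",
    ]


def investigate(metric: str, history: list[float], latest: float,
                out: Path = Path("intent.md"), run=subprocess.run) -> bool:
    """Start an investigation if needed; return True when a draft was saved."""
    if not out_of_range(history, latest):
        return False
    result = run(investigation_command(metric, latest),
                 capture_output=True, text=True, check=True)
    # The script saves the draft, so Claude itself needs no write access.
    out.write_text(result.stdout, encoding="utf-8")
    return True
```

The script stops at a draft. The service owner or on-call engineer still decides what happens next.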

Step 3: Fix the bottleneck you picked

Apply the solution you chose to one real change using your own code and controls. At the end of this step, the change is in production and you can compare results to your baseline.

Prepare for the new process

One option is a workshop where your team builds a feature together. Start these items early, because some take longer than the workshop:

Check this list together two days before the workshop. If documents or test cases are missing, change the use case. You won't have time to create them during the workshop.

Run the change

Follow the progression in Step 2 for the stage you picked. Prompt each step by hand, then automate the steps that work reliably. Write a policy as a skill before you enforce it. Use a hook for each rule that has no exceptions.
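
As an example of a rule with no exceptions, here is a minimal sketch of a hook that blocks deploy commands until a release manager approves. It assumes a PreToolUse hook that receives the tool call as JSON on stdin and blocks it by exiting with code 2. The deploy patterns, the approval file and the --hook flag are hypothetical.

```python
import json
import re
import sys
from pathlib import Path

# Hypothetical deploy commands; list the ones your team actually uses.
DEPLOY = re.compile(r"\b(kubectl\s+apply|terraform\s+apply|deploy\.sh)\b")
# Hypothetical marker the release manager creates, outside Claude's write access.
APPROVAL_FILE = Path("/var/run/release/approved")


def should_block(event: dict, approved: bool) -> bool:
    """True for an unapproved Bash call that looks like a deploy."""
    if event.get("tool_name") != "Bash":
        return False
    command = event.get("tool_input", {}).get("command", "")
    return bool(DEPLOY.search(command)) and not approved


def main() -> int:
    event = json.load(sys.stdin)
    if should_block(event, APPROVAL_FILE.exists()):
        # Exit code 2 blocks the call, and stderr is shown to Claude.
        print("Deploys need release manager approval.", file=sys.stderr)
        return 2
    return 0


# The flag makes the script read stdin only when it is run as the hook.
if __name__ == "__main__" and "--hook" in sys.argv:
    sys.exit(main())
```

Register the script, with its --hook flag, as a PreToolUse hook for the Bash tool. Pattern matching can miss reworded commands, so treat it as one layer and keep production credentials out of the session as well.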

Diagram of three ways to test an agent before you automate. By hand: you prompt each step, until it catches your past bugs. In shadow: Claude reviews without acting, until it misses nothing serious your reviewers catch. Automated: Claude reviews before you approve, and you pause if reverts rise.

Run a new agent in shadow mode first:

  1. Grade it on your eval set.
  2. Let it assess live changes without taking action.
  3. Compare its output with your team's decisions.

At Anthropic, new AI reviewers start in shadow mode, and people approve their comments until they trust the reviewer. Claude Approvals (beta) has an observe-only mode for the same purpose. Shadow mode can continue after your first change ships. Run the eval set again when you change a rule, a skill or the model.
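
The comparison step can be scored with a few set operations. This sketch applies the exit test for shadow mode, that the agent misses nothing serious your reviewers catch. It assumes someone labels issues with shared IDs so the two sets can be matched. The ShadowResult record and the 30-change minimum are hypothetical.

```python
from dataclasses import dataclass


@dataclass(frozen=True)
class ShadowResult:
    """Hypothetical record of one live change assessed in shadow mode."""
    change: str
    human_serious: frozenset[str]  # serious issues your reviewers caught
    agent_found: frozenset[str]    # issues the agent flagged without acting


def shadow_report(results: list[ShadowResult], min_changes: int = 30) -> dict:
    # Serious issues people caught that the agent did not flag, by change.
    missed = {
        r.change: sorted(r.human_serious - r.agent_found)
        for r in results
        if r.human_serious - r.agent_found
    }
    # Findings outside the serious list: possibly real bugs, possibly noise.
    extra = sum(len(r.agent_found - r.human_serious) for r in results)
    return {
        "missed": missed,
        "extra_findings": extra,
        # Assumption: require a minimum sample before trusting a clean record.
        "ready": len(results) >= min_changes and not missed,
    }


if __name__ == "__main__":
    results = [  # made-up data
        ShadowResult("c1", frozenset({"race"}), frozenset({"race", "typo"})),
        ShadowResult("c2", frozenset({"leak"}), frozenset()),
    ]
    print(shadow_report(results, min_changes=2))
    # {'missed': {'c2': ['leak']}, 'extra_findings': 1, 'ready': False}
```

Each missed issue is also a good candidate for a new eval case.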

Compare and expand

Compare your results to the baseline and record the gaps. Then add more teams if you hit your speed target while keeping reverts flat.

Two-by-two grid for checking whether the pilot worked after 30 days live. Ships in 15 days with revert rate not up: roll out to more teams. Ships in 15 days with revert rate up: add tests for missed bugs. Takes longer with revert rate not up: recheck the bottleneck. Takes longer with revert rate up: back to shadow mode.
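
The grid reduces to two yes-or-no questions. This sketch encodes it, using the grid's 15 days as the default speed target and treating any rise over the baseline revert rate as "up". The next_step function and its parameter names are hypothetical.

```python
def next_step(days_to_ship: float, revert_rate: float,
              baseline_revert_rate: float, target_days: float = 15) -> str:
    """Hypothetical helper: map pilot results to one of the four outcomes."""
    fast = days_to_ship <= target_days
    # Assumption: no tolerance band; any increase counts as "up".
    reverts_up = revert_rate > baseline_revert_rate
    if fast and not reverts_up:
        return "roll out to more teams"
    if fast:
        return "add tests for missed bugs"
    if not reverts_up:
        return "recheck the bottleneck"
    return "back to shadow mode"


if __name__ == "__main__":
    # Made-up pilot results.
    print(next_step(14, 0.02, 0.03))  # roll out to more teams
```

With few merged changes, one revert can swing the rate, so a small team may want to agree on a tolerance band in advance.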

Share the standard from your first teams. When they agree on a framework, leaders should support it and help new teams adopt it. Without one standard, teams use different methods.

Use the same intent format, review policy and approval gates for all teams. Inside those limits, teams choose how they work and propose changes to the standard.

Record what you learned where the whole company can use it. To do this, move private laptop setups into shared skills, plugins and managed settings.

Give shared plugins clear owners. We suggest two or three engineers from different teams, who approve the content and keep it current. At minimum, give one person authority over settings and plugins. Managed settings can install the plugins for everyone.
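
One way to do that is to register an internal marketplace and enable its plugins in managed settings. This sketch generates that fragment, assuming the marketplace lives in a GitHub repository. The marketplace, repository and plugin names are hypothetical, and the keys are worth checking against the current settings documentation.

```python
import json


def plugin_settings(marketplace: str, repo: str, plugins: list[str]) -> dict:
    """Hypothetical helper: managed-settings fragment for shared plugins."""
    return {
        # Tell Claude Code where the internal marketplace lives.
        "extraKnownMarketplaces": {
            marketplace: {"source": {"source": "github", "repo": repo}},
        },
        # Plugins are keyed as "plugin-name@marketplace-name".
        "enabledPlugins": {
            f"{name}@{marketplace}": True for name in sorted(plugins)
        },
    }


if __name__ == "__main__":
    # Placeholder names for illustration.
    fragment = plugin_settings(
        "example-tools",
        "example-org/claude-plugins",
        ["intent-format", "review-policy"],
    )
    print(json.dumps(fragment, indent=2))
```

Keeping the plugin list in a reviewed repository gives its owners one place to approve changes.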

Your reward for all this hard work? A new bottleneck.

After you fix one bottleneck, a new one often appears. Our Deputy CISO writes that, in his experience, test and CI is the most painful bottleneck for engineering teams that make this change.

That doesn't mean your work was for naught. Each bottleneck you clear brings you one step closer to an AI-native SDLC.

Acknowledgements

Thanks to Andrei Korchagin, Bernard Park, Morgan Westlee Lunt, Tom Deaney and Akshay Surve for reviewing and contributing to this guide.


Addendum: frequent questions

We already track work in other tools. Do we have to move everything to markdown in git?

No. You can use your current tools and markdown together. For each artifact, such as a spec or a ticket, choose one source of truth and link the two copies. Start with a link from each record to its commit.
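
If commit messages already mention ticket IDs, git history holds most of those links. This minimal sketch collects them, assuming IDs look like KEY-123. The project key, the function names and the sample log are hypothetical, and posting the links back depends on your tracker's API.

```python
import re
import subprocess
from collections import defaultdict


def read_log(repo: str) -> str:
    # One line per commit: full hash, a tab, then the subject.
    return subprocess.run(
        ["git", "-C", repo, "log", "--format=%H%x09%s"],
        capture_output=True, text=True, check=True,
    ).stdout


def commits_by_ticket(log: str, project_key: str) -> dict[str, list[str]]:
    """Map each ticket ID to the commits whose subject mentions it."""
    # Assumption: IDs look like KEY-123. A fixed key avoids matches like UTF-8.
    pattern = re.compile(rf"\b{re.escape(project_key)}-\d+\b")
    links = defaultdict(list)
    for line in log.splitlines():
        commit, _, subject = line.partition("\t")
        for ticket in sorted(set(pattern.findall(subject))):
            links[ticket].append(commit)
    return dict(links)


if __name__ == "__main__":
    sample = "aaa111\tPAY-12 add refund spec\nbbb222\tFix UTF-8 bug\n"  # made up
    print(commits_by_ticket(sample, "PAY"))  # {'PAY-12': ['aaa111']}
```

Tickets that never appear in the result are the records still missing a link.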

Will we ever stop reading code?

For some code, probably. Few engineers read assembly today, and some source code can go the same way. There is no one-size-fits-all answer, so each organization and team should decide based on its needs.

How do we make our codebase easy for agents to read and check?

Agents need two things. They need context about your code, and they need deterministic checks, such as tests and lint rules, that show if their work is correct. Pick the approach for your type of codebase.

For modern apps that your team changes often, ask Claude to read the repo and draft the map. The repo owner corrects and merges it for use in later steps. The map should include:

  • The main areas of the code
  • How to build and test each area
  • The team's conventions
  • Common problems for new engineers

A map may not be enough for legacy apps and monorepos. Keep current technical and non-technical documentation where Claude can access it, such as a wiki. This can include:

  • API documentation
  • Business rules and logic
  • How key workflows run

Also measure how long your test command takes. If yours takes more than about two minutes, find a faster subset for the area you plan to change.
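
A quick way to find that subset is to list candidate commands from broadest to narrowest and keep the first one that finishes in time. In this sketch the 120-second budget comes from the two-minute guideline, while the function name and any example commands are assumptions.

```python
import subprocess
import time
from typing import Optional


def pick_check(candidates: list[list[str]],
               budget_seconds: float = 120.0) -> Optional[tuple[list[str], float]]:
    """Hypothetical helper: first command that finishes within the budget.

    Order candidates from broadest to narrowest. Only duration is measured;
    a failing test run still counts as finishing.
    """
    for command in candidates:
        start = time.monotonic()
        try:
            subprocess.run(command, capture_output=True, timeout=budget_seconds)
        except subprocess.TimeoutExpired:
            continue  # too slow: the process is killed, so try a narrower one
        return command, time.monotonic() - start
    return None  # nothing fits the budget
```

For example, in a hypothetical pytest project, pick_check([["pytest"], ["pytest", "tests/billing"]]) falls back to the billing tests when the full suite is too slow. Record the chosen command in CLAUDE.md so Claude runs it.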

Our codebase is decades old. Where do we start?

This is the hardest case we see. Don't start on your most fragile system. Start with a small task, such as test coverage, on-call triage or one migration. Our guide to preparing for AI-driven code modernization covers the larger job.

We have one very large monorepo. Will Claude Code work on it?

Yes, but a larger repo needs more careful setup:

  • Start with one package or subsystem. Launch Claude from that directory, so it loads the local CLAUDE.md and the shared root file.
  • Give each area its own test and lint commands.
  • Prevent reads of generated and vendored code.
  • Add a code intelligence plugin, so Claude can find symbols without a file scan.
  • If a change crosses packages, plan it first and keep it in one session.
  • Give the shared setup one owner.

The large codebase guide has the settings. Our post on large codebases covers rollout and ownership.
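
To prevent reads of generated and vendored code, one option is to add deny rules to the project's Claude Code settings. This sketch merges Read rules into existing settings, assuming gitignore-style path patterns. The directory names and the add_read_denials helper are hypothetical.

```python
import copy
import json


def add_read_denials(settings: dict, directories: list[str]) -> dict:
    """Hypothetical helper: return a copy of settings with Read deny rules added."""
    updated = copy.deepcopy(settings)  # leave the caller's settings untouched
    deny = updated.setdefault("permissions", {}).setdefault("deny", [])
    for directory in directories:
        # Assumption: "**/" matches the directory at any depth.
        rule = f"Read(**/{directory}/**)"
        if rule not in deny:
            deny.append(rule)
    return updated


if __name__ == "__main__":
    existing = {"permissions": {"deny": ["Read(./.env)"]}}
    # Placeholder directory names.
    print(json.dumps(add_read_denials(existing, ["vendor", "generated"]), indent=2))
```

These rules target Claude's file-reading tools and may not cover shell commands, so treat them as a way to save context rather than as a security boundary.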

Our work is in many repos and tools. How does Claude find what it needs?

Before you adjust review, connect Claude to the systems that a change uses:

  1. Take one real change. List each place that has information about it, such as repos, the tracker and design documents.
  2. Let Claude query each place under your current access rules.
  3. Test Claude with questions your senior engineers can answer. If an answer is wrong, fix the tool or remove the old document.
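
Step 3 is easy to repeat if you save the questions along with the facts a correct answer must contain. This rough sketch uses keyword matching as a simple stand-in for human grading. The questions, facts and ask callback are hypothetical; ask would wrap however you query Claude.

```python
from typing import Callable


def failed_questions(questions: dict[str, list[str]],
                     ask: Callable[[str], str]) -> dict[str, list[str]]:
    """Return each question whose answer lacks a required fact, with the gaps."""
    failures = {}
    for question, required in questions.items():
        answer = ask(question).lower()
        # Assumption: a case-insensitive substring match is close enough.
        missing = [fact for fact in required if fact.lower() not in answer]
        if missing:
            failures[question] = missing
    return failures


if __name__ == "__main__":
    questions = {"Which service sends invoices?": ["billing-worker"]}  # made up
    print(failed_questions(questions, lambda q: "The mailer service does."))
    # {'Which service sends invoices?': ['billing-worker']}
```

Have an engineer read each failure to decide whether the tool or an outdated document caused it.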

What if one change spans several services and teams?

Give the spec one owner. Each team writes a sub-spec that links to the spec and states the team's responsibility. Compare the sub-specs for gaps and overlaps before the build starts. The playbook suggests a dedicated intent repo only when intent spans many repos.
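
The comparison is mechanical if requirements carry IDs. This minimal sketch assumes the spec numbers its requirements and each sub-spec lists the IDs its team claims. The IDs, team names and function name are hypothetical.

```python
from collections import defaultdict


def compare_sub_specs(spec_ids: set[str], sub_specs: dict[str, set[str]]) -> dict:
    """Hypothetical helper: find gaps, overlaps and stray IDs across sub-specs."""
    owners = defaultdict(list)
    for team, claimed in sorted(sub_specs.items()):
        for requirement in claimed:
            owners[requirement].append(team)
    return {
        # In the spec, but no team claims it.
        "gaps": sorted(spec_ids - set(owners)),
        # Claimed by more than one team.
        "overlaps": {r: t for r, t in sorted(owners.items()) if len(t) > 1},
        # Claimed by a team, but not in the spec.
        "unknown": sorted(set(owners) - spec_ids),
    }


if __name__ == "__main__":
    report = compare_sub_specs(  # made-up requirements and teams
        {"R1", "R2", "R3", "R4"},
        {"checkout": {"R1", "R2"}, "billing": {"R2", "R3"}},
    )
    print(report)
    # {'gaps': ['R4'], 'overlaps': {'R2': ['billing', 'checkout']}, 'unknown': []}
```

An overlap isn't always a mistake, but the spec's owner should confirm who is responsible for which part.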
