Think through hard problems in voice mode

Starting today, voice mode runs on Claude Opus, Claude Sonnet, and Claude Haiku, works with the tools you’ve connected (like Gmail and Slack), and speaks many more languages.

  • Product: Claude apps
  • Date: July 23, 2026
  • Reading time: 4 min

Some problems you can’t type your way through. Voice mode is for rehearsing an important pitch meeting, deciding between multiple offers, reviewing your own process out loud, or brainstorming new ideas.

A sounding board that keeps up

After we added hands-free conversation earlier this year, people started using voice mode for more than quick questions. They began working through real business problems across longer sessions, out loud rather than through text. But until now, voice mode ran only on our Claude Haiku model, which we chose for speed. It kept conversations quick, but not always deep.

Claude Opus and Sonnet, models designed for hard problem-solving, are now available in voice mode. You can switch models mid-conversation from the model picker. Voice mode uses the fastest version of whichever model you’ve selected, so the conversation runs smoothly. It defaults to the last model you used in text chat, so you can move between voice and text without starting over.

With more capable models, you can talk through a half-formed idea and work out what you actually think. Claude asks follow-up questions and builds on your thinking rather than handing you an answer. Voice mode is turn-based: Claude listens, pauses to think, and then responds.

A few things to try:

  • Practice for an important conversation and ask Claude for feedback on your communication style.
  • Talk through a client pitch and ask Claude to find gaps in your logic.
  • Brainstorm ideas for your product roadmap and ask Claude to validate them with competitive research.
  • Ask Claude to help you evaluate a few different hypotheses for why your last video went viral.

From talking to doing

When you’ve decided what to do, ask Claude to do it. Here are some examples of what you can get done in your connected tools:

  • Running late? Ask Claude to push a meeting on your Google Calendar by 30 minutes.
  • Turn a conversation about a client pitch into a one-pager in Canva.
  • Ask Claude to summarize the emails you’ve received today and draft responses to the most critical ones.

Claude will ask for permission before using one of your connected tools. You can connect a new tool in Settings > Connectors on the Claude mobile, desktop, or web apps.

Converse in many more languages

With many more languages now available in voice mode on every plan, you can talk with Claude in the language you think in and switch languages mid-conversation. Available languages include:

  • English
  • French
  • German
  • Hindi
  • Indonesian
  • Italian
  • Japanese
  • Korean
  • Portuguese (Brazilian)
  • Spanish (Latin America)
  • Spanish (Spain)

Claude doesn’t automatically detect your language. To switch from English, tell Claude out loud which language you want, or select it from the language picker in voice settings.

You’ll need to set your language specifically for voice mode, as your previous language settings won’t carry over.

Getting started

The latest update to voice mode is available in beta to all chat users on mobile, desktop, and web, but it works best from your phone. On the Free plan, you get Claude Haiku, one connected tool, and all available languages. On paid plans, you get access to more models and all your connected tools. Voice conversations count toward your regular usage limits.

Try voice mode in the Claude mobile app by tapping the sound wave icon, or download the app to get started.
