Token-saving updates on the Anthropic API

Claude now offers cache-aware rate limits, simplified prompt caching, and token-efficient tool use to help developers increase throughput and cut costs.

  • Product: Claude Platform
  • Date: March 13, 2025
  • Reading time: 6 min

We've made several updates to the Anthropic API that let developers significantly increase throughput and reduce token usage with Claude 3.7 Sonnet: cache-aware rate limits, simpler prompt caching, and token-efficient tool use.

Together, these updates will help you process more requests within your existing rate limits and reduce costs with minimal code changes.

Increase your throughput with prompt caching

Prompt caching allows developers to store and reuse frequently accessed context between API calls. This lets Claude maintain knowledge of large documents, instructions, or examples without sending the same information with each request—reducing costs by up to 90% and latency by up to 85% for long prompts. We’ve released two improvements to prompt caching for Claude 3.7 Sonnet that work together to help you scale more efficiently.
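As a quick refresher, here is a minimal sketch of a cacheable request: stable context goes first and ends with a cache breakpoint, and the part that changes goes last. The model ID and the cache_control field shape are assumptions based on the Messages API, so check them against the current documentation. The helper function, document, and questions are hypothetical.

```python
import json


def build_cached_request(document: str, question: str) -> dict:
    """Hypothetical helper: build a request body whose system prompt is cacheable."""
    return {
        "model": "claude-3-7-sonnet-20250219",  # assumed model ID
        "max_tokens": 1024,
        "system": [
            {"type": "text", "text": "Answer questions using the document below."},
            {
                "type": "text",
                "text": document,
                # Assumed breakpoint syntax: marks the end of the cacheable prefix.
                "cache_control": {"type": "ephemeral"},
            },
        ],
        # The question changes per call, so it sits after the breakpoint.
        "messages": [{"role": "user", "content": question}],
    }


manual = "Placeholder product manual text. " * 500  # stands in for a long document
first = build_cached_request(manual, "How do I reset the device?")
second = build_cached_request(manual, "What does the warranty cover?")

# A cache hit needs an identical prefix; only the question differs here.
same_prefix = json.dumps(first["system"]) == json.dumps(second["system"])
print(same_prefix)  # True
```

Note that the full document is still included in both requests. The savings come from the second call reading the prefix from cache rather than processing it again.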

Cache-aware rate limits

Prompt cache read tokens no longer count against your Input Tokens Per Minute (ITPM) limit for Claude 3.7 Sonnet on the Anthropic API. The more of each prompt you serve from cache, the more requests fit within your existing ITPM limit. Your Output Tokens Per Minute (OTPM) limit remains the same.
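A rough back-of-the-envelope sketch shows why this matters. It assumes that uncached input and cache writes still count toward ITPM, and that usage is reported under the field names below. The limit, token counts, and helper function are hypothetical.

```python
def requests_per_minute(itpm_limit: int, usage: dict, cache_aware: bool) -> int:
    """Hypothetical helper: how many identical requests fit in one minute of ITPM."""
    # Assumption: uncached input and cache writes always count toward ITPM.
    counted = usage["input_tokens"] + usage["cache_creation_input_tokens"]
    if not cache_aware:
        # Previous behavior: cache reads counted too.
        counted += usage["cache_read_input_tokens"]
    return itpm_limit // counted


ITPM_LIMIT = 80_000  # hypothetical limit

# Hypothetical 20,000-token prompt, 90% of it served from a warm cache.
usage = {
    "input_tokens": 2_000,
    "cache_creation_input_tokens": 0,
    "cache_read_input_tokens": 18_000,
}

before = requests_per_minute(ITPM_LIMIT, usage, cache_aware=False)
after = requests_per_minute(ITPM_LIMIT, usage, cache_aware=True)
print(before, after)  # 4 40
```

In general, if a fraction h of your input tokens are cache reads, ITPM headroom grows by a factor of 1 / (1 - h). Other limits, such as OTPM, can still cap real throughput first.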

[Figure: A bar chart showing additional throughput with cache-aware ITPM.]

Cache-aware limits make Claude 3.7 Sonnet especially well suited to applications that need both extensive context and high throughput, such as:

  • Document analysis platforms that need to maintain large knowledge bases in context
  • Coding assistants that reference extensive codebases
  • Customer support systems that leverage detailed product documentation

Cache-aware ITPM limits are available for Claude 3.7 Sonnet on the Anthropic API.

Simpler cache management

We've updated prompt caching to be easier to use. Now, when you set a cache breakpoint, Claude automatically reads from your longest previously cached prefix.

You no longer need to track and specify which cached segments to use, because the API identifies and reuses the longest matching cached content for you. This reduces your bookkeeping and means more of each prompt can be read from cache instead of processed as new input.
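To build intuition for longest-prefix lookup, here is a toy simulation of a growing conversation with a single breakpoint at the end of each request. It is an illustration only, not how the service is implemented: the class and its methods are hypothetical, and it ignores expiry, minimum prompt lengths, and any limit on how far back the lookup searches.

```python
class ToyPrefixCache:
    """Hypothetical model of longest-prefix cache reads (not the real service)."""

    def __init__(self) -> None:
        self._prefixes: set[tuple[str, ...]] = set()

    def process(self, blocks: list[str]) -> int:
        """Return how many leading blocks were read from cache."""
        hit = 0
        # Walk backward from the breakpoint; the first match is the longest one.
        for end in range(len(blocks), 0, -1):
            if tuple(blocks[:end]) in self._prefixes:
                hit = end
                break
        # Assumption: the breakpoint is on the last block, so cache the whole prompt.
        self._prefixes.add(tuple(blocks))
        return hit


cache = ToyPrefixCache()
turn_1 = ["system prompt", "codebase", "user: question 1"]
turn_2 = turn_1 + ["assistant: answer 1", "user: question 2"]
edited = ["revised system prompt"] + turn_2[1:]

hits = [cache.process(turn_1), cache.process(turn_2), cache.process(edited)]
print(hits)  # [0, 3, 0]
```

The second turn reuses all three blocks cached by the first without pointing at them explicitly. Changing the very first block breaks every stored prefix, which is why stable content belongs at the start of the prompt.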

[Figure: A comparison of prompt caching with and without automatic use of the longest cached prefix.]

This feature is available on the Anthropic API and Google Cloud’s Vertex AI. Explore our documentation to learn more.

Token-efficient tool use

Claude can already interact with external client-side tools and functions, so you can equip it with your own custom tools for jobs like extracting structured data from unstructured text or automating simple tasks via APIs. With this update, Claude 3.7 Sonnet can call those tools in a token-efficient manner, reducing output token consumption by up to 70%. On average, early users have seen a reduction of 14%.

To enable it, add the beta header token-efficient-tools-2025-02-19 to a tool use request with Claude 3.7 Sonnet. If you use the SDK, make the call through the beta interface, anthropic.beta.messages.
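The sketch below shows one way to attach the header over plain HTTP using only the standard library. The header value comes from this post; the endpoint URL, header names, API version, model ID, and tool schema shape are assumptions based on the Messages API. The record_contact tool and the helper function are hypothetical.

```python
import json
import os
import urllib.request

BETA = "token-efficient-tools-2025-02-19"


def build_tool_request(api_key: str, text: str) -> urllib.request.Request:
    """Hypothetical helper: build a tool use request with the beta enabled."""
    body = {
        "model": "claude-3-7-sonnet-20250219",  # assumed model ID
        "max_tokens": 1024,
        "tools": [{
            "name": "record_contact",  # hypothetical extraction tool
            "description": "Record a person's name and email address.",
            "input_schema": {
                "type": "object",
                "properties": {
                    "name": {"type": "string"},
                    "email": {"type": "string"},
                },
                "required": ["name", "email"],
            },
        }],
        "messages": [{"role": "user", "content": text}],
    }
    return urllib.request.Request(
        "https://api.anthropic.com/v1/messages",  # assumed endpoint
        data=json.dumps(body).encode("utf-8"),
        headers={  # assumed header names and API version
            "x-api-key": api_key,
            "anthropic-version": "2023-06-01",
            "anthropic-beta": BETA,  # the only line the feature adds
            "content-type": "application/json",
        },
        method="POST",
    )


api_key = os.environ.get("ANTHROPIC_API_KEY")
request = build_tool_request(api_key or "placeholder", "Save Ada, ada@example.com")

# Only send the request when a real key is configured.
if api_key:
    with urllib.request.urlopen(request) as response:
        print(json.load(response)["usage"])
```

The tool definition itself is unchanged, so a simple way to measure the effect on your workload is to send the same request with and without the header and compare the reported output tokens.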

Token-efficient tool use is currently available in beta on the Anthropic API, Amazon Bedrock, and Google Cloud’s Vertex AI.

text_editor tool

We've also introduced a text_editor tool, designed for applications where users collaborate with Claude on documents. With it, Claude can make targeted edits to specific portions of source code, documents, or research reports instead of regenerating the whole text. This reduces token consumption and latency while increasing accuracy.

To add it to your application, include the tool in your API requests, carry out the edits Claude asks for, and return the results.
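Here is a minimal sketch of the handling side, covering just two commands against an in-memory store. The tool type and name, the view and str_replace commands with their parameters, and the tool_result shape are assumptions to verify against the documentation. The store, file path, tool use ID, and handler function are hypothetical.

```python
# Assumed tool declaration to pass in the request's "tools" list.
TEXT_EDITOR_TOOL = {"type": "text_editor_20250124", "name": "str_replace_editor"}


def handle_editor_call(block: dict, files: dict[str, str]) -> dict:
    """Hypothetical handler: apply one tool_use block, return a tool_result block."""
    args = block["input"]
    result = {"type": "tool_result", "tool_use_id": block["id"]}

    def fail(message: str) -> dict:
        # Reporting the error lets Claude retry with a corrected call.
        return {**result, "content": message, "is_error": True}

    path = args["path"]
    if path not in files:
        return fail(f"File not found: {path}")

    if args["command"] == "view":
        return {**result, "content": files[path]}

    if args["command"] == "str_replace":
        matches = files[path].count(args["old_str"])
        if matches != 1:
            # Refuse missing or ambiguous targets rather than guess.
            return fail(f"Expected exactly 1 match, found {matches}")
        files[path] = files[path].replace(args["old_str"], args["new_str"])
        return {**result, "content": "Edit applied."}

    return fail(f"Unsupported command: {args['command']}")


files = {"report.md": "Revenue grew in Q3.\nCosts fell in Q4.\n"}  # hypothetical store
call = {  # hand-written stand-in for a tool_use block from Claude
    "type": "tool_use",
    "id": "toolu_example",
    "name": TEXT_EDITOR_TOOL["name"],
    "input": {
        "command": "str_replace",
        "path": "report.md",
        "old_str": "grew in Q3",
        "new_str": "grew in Q4",
    },
}
outcome = handle_editor_call(call, files)
print(outcome["content"])  # Edit applied.
```

Claude only has to output the old and new snippets, not the full file, which is where the token savings come from. A handler that touches a real file system should also validate paths and keep backups.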

The text_editor tool is available on the Anthropic API, Amazon Bedrock, and Google Cloud's Vertex AI. See our documentation to get started.

Customer spotlight: Cognition

Early users like Cognition are using these updates to improve token efficiency and response quality. Cognition is an applied AI lab and the maker of Devin, a collaborative AI teammate that helps ambitious engineering teams achieve more.

“Prompt caching allows us to provide more context about the codebase to get higher quality results while reducing cost and latency. With cache-aware ITPM limits, we are further optimizing our prompt caching usage to increase our throughput and get more out of our existing rate limits,” said Scott Wu, Co-founder and CEO at Cognition.

Get started now

These features are available today to all Anthropic API customers, and you can adopt them with minimal code changes:

  1. Take advantage of cache-aware rate limits: Use prompt caching with Claude 3.7 Sonnet.
  2. Implement token-efficient tool use: Add the beta header token-efficient-tools-2025-02-19 to your requests and start saving tokens.
  3. Try the text_editor tool: Integrate it into your applications for more efficient document editing workflows.
