Claude 3.5 Haiku on AWS Trainium2 and model distillation in Amazon Bedrock

We're bringing faster inference to Claude 3.5 Haiku through AWS Trainium2 optimization and enabling model distillation in Amazon Bedrock to help you achieve frontier-level performance at lower costs.

  • Product: Claude Enterprise
  • Date: December 3, 2024
  • Reading time: 5 min

As part of our expanded collaboration with AWS, we’ve begun optimizing Claude models to run on AWS Trainium2, the company’s most advanced AI chip.

To preview what’s possible with Trainium2, Claude 3.5 Haiku now supports latency-optimized inference in Amazon Bedrock, making the model significantly faster without compromising accuracy.

We’re also adding support for model distillation in Amazon Bedrock, bringing the intelligence of larger Claude models to our faster and more cost-effective models.

Next-gen models on Trainium2

We are collaborating with AWS to build Project Rainier, an EC2 UltraCluster of Trn2 UltraServers containing hundreds of thousands of Trainium2 chips. This cluster will deliver more than five times the computing power (measured in exaflops) used to train our current generation of leading AI models.

Trainium2 enables us to offer faster models in Amazon Bedrock, starting with Claude 3.5 Haiku, which now supports latency-optimized inference in public preview. With latency optimization enabled, Claude 3.5 Haiku can deliver up to 60% faster inference, making it an ideal choice for use cases ranging from code completions to real-time content moderation and chatbots.
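
As a rough way to translate that figure into response time, here is a back-of-the-envelope calculation. It assumes "60% faster" means a 1.6x higher token generation rate, which is only one possible reading of the claim. The symbols are introduced for illustration: N is the number of output tokens, r is the standard generation rate, and t is generation time.

```latex
% Assumption: "60% faster" is read as a 1.6x generation rate (best case).
t_{\text{standard}} = \frac{N}{r}, \qquad
t_{\text{optimized}} = \frac{N}{1.6\,r} = 0.625\, t_{\text{standard}}
```

Under that reading, a hypothetical response that takes 4.0 seconds to generate would take about 2.5 seconds in the best case.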

This faster version of Claude 3.5 Haiku, powered by Trainium2, is available in the US East (Ohio) Region via cross-region inference and is offered at $1 per million input tokens and $5 per million output tokens.
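
Here is a minimal sketch of how a request might opt in to the faster version using boto3 and the Bedrock Converse API. The inference profile ID, the `us-east-2` region code, and the `performanceConfig` setting are assumptions to verify against the current AWS documentation, and `build_request` and `ask` are hypothetical helpers.

```python
# Assumptions: the profile ID, region code, and performanceConfig values
# below should be checked against current Amazon Bedrock documentation.
MODEL_ID = "us.anthropic.claude-3-5-haiku-20241022-v1:0"  # cross-region profile
REGION = "us-east-2"  # US East (Ohio)


def build_request(prompt: str, optimized: bool = True) -> dict:
    """Hypothetical helper: assemble keyword arguments for a Converse call."""
    return {
        "modelId": MODEL_ID,
        "messages": [{"role": "user", "content": [{"text": prompt}]}],
        "inferenceConfig": {"maxTokens": 256},
        # Select latency-optimized or standard inference per request.
        "performanceConfig": {"latency": "optimized" if optimized else "standard"},
    }


def ask(prompt: str) -> str:
    """Hypothetical helper: send the request and return the reply text."""
    import boto3  # imported lazily; needs AWS credentials and model access

    client = boto3.client("bedrock-runtime", region_name=REGION)
    response = client.converse(**build_request(prompt))
    return response["output"]["message"]["content"][0]["text"]
```

Keeping the latency setting as a per-request flag would let an application reserve the faster tier for interactive traffic and use standard inference elsewhere.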

Amazon Bedrock Model Distillation

We’re also enabling customers to get frontier performance from Claude 3 Haiku, our most cost-effective model from the previous generation. With distillation, Claude 3 Haiku can achieve significant performance gains, reaching accuracy comparable to Claude 3.5 Sonnet on specific tasks at the same price and speed as our most cost-effective model.

Distillation transfers knowledge from a "teacher" model (Claude 3.5 Sonnet) to a "student" model (Claude 3 Haiku), enabling customers to run sophisticated tasks like retrieval-augmented generation (RAG) and data analysis at a fraction of the cost.

Unlike traditional fine-tuning, which requires developers to manually craft training examples and continuously adjust parameters, Amazon Bedrock Model Distillation automates the entire process by:

  1. Generating synthetic training data from Claude 3.5 Sonnet
  2. Training and evaluating Claude 3 Haiku
  3. Hosting the final distilled model for inference
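
The shape of these steps can be sketched with a toy example of training a student on a teacher's outputs. This is not how Amazon Bedrock implements distillation: the teacher is a keyword rule standing in for Claude 3.5 Sonnet, the student is a word-count classifier standing in for Claude 3 Haiku, and hosting is reduced to a quality gate. All names, prompts, and the 0.9 threshold are hypothetical.

```python
from collections import Counter, defaultdict
from itertools import product


def teacher(prompt: str) -> str:
    """Hypothetical stand-in for the large model: routes a support ticket."""
    billing_terms = {"refund", "invoice", "charge"}
    return "billing" if billing_terms & set(prompt.split()) else "technical"


def synthesize() -> list:
    """Step 1: generate prompts and label them with the teacher's responses."""
    openers = ["help with", "question about", "problem with"]
    topics = ["refund", "invoice", "charge", "login", "crash", "timeout"]
    prompts = [f"{o} my {t}" for o, t in product(openers, topics)]
    return [(p, teacher(p)) for p in prompts]


def train_student(examples: list):
    """Step 2a: fit a small model using only the teacher-labeled examples."""
    prior = Counter(label for _, label in examples)
    counts = defaultdict(Counter)
    for prompt, label in examples:
        for word in prompt.split():
            counts[word][label] += 1

    def student(prompt: str) -> str:
        votes = prior.copy()  # overall label counts cover unseen words
        for word in prompt.split():
            votes.update(counts.get(word, {}))
        return votes.most_common(1)[0][0]

    return student


data = synthesize()
train, holdout = data[:12], data[12:]  # hold out the "problem with" prompts
student = train_student(train)

# Step 2b: measure how often the student matches the teacher on held-out prompts.
agreement = sum(student(p) == label for p, label in holdout) / len(holdout)

# Step 3 (simplified): release the student only if it clears the assumed bar.
deployed = student if agreement >= 0.9 else None
print(agreement)  # 1.0
```

The student never sees the teacher's rule, only its answers, which is why the coverage of the synthetic prompts matters so much.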

Amazon Bedrock Model Distillation automatically applies a range of data synthesis methods, from generating similar prompts to creating new, high-quality responses based on your example prompt-response pairs.

Distillation for Claude 3 Haiku in Amazon Bedrock is now available in preview. Learn more in the AWS launch blog and documentation.

Lower prices for Claude 3.5 Haiku

In addition to the faster version on Trainium2, customers can continue to access Claude 3.5 Haiku on the Anthropic API, Amazon Bedrock, and Google Cloud’s Vertex AI.

To make this model even more accessible for a wide range of use cases, we’re lowering the price of Claude 3.5 Haiku to $0.80 per million input tokens and $4 per million output tokens across all platforms.
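
To compare the two price points in this post, here is a small cost sketch. It assumes the $0.80/$4 rates apply to standard inference and the $1/$5 rates apply to latency-optimized inference, and it ignores any other fees or discounts. The `cost` helper, tier names, and token volumes are hypothetical.

```python
from decimal import Decimal

# USD per million (input, output) tokens. Assumption: tier mapping as labeled.
PRICES = {
    "standard": (Decimal("0.80"), Decimal("4")),
    "latency_optimized": (Decimal("1"), Decimal("5")),
}


def cost(tier: str, input_tokens: int, output_tokens: int) -> Decimal:
    """Hypothetical helper: token cost in USD for the given tier."""
    input_rate, output_rate = PRICES[tier]
    return (input_tokens * input_rate + output_tokens * output_rate) / 1_000_000


# Hypothetical workload: 10M input tokens and 2M output tokens.
for tier in PRICES:
    print(f"{tier}: ${cost(tier, 10_000_000, 2_000_000):.2f}")
# standard: $16.00
# latency_optimized: $20.00
```

Because both rates scale by the same factor, the latency-optimized tier costs 25% more under these assumptions regardless of the input/output mix.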

Get started

Starting today, model distillation and the faster Claude 3.5 Haiku are available in preview in Amazon Bedrock. Developers seeking the optimal balance of price, performance, and speed now have more Claude models to choose from:

  • Claude 3.5 Haiku with latency optimization, powered by Trainium2, for general use cases
  • Claude 3 Haiku, distilled to deliver frontier performance, for high-volume, repetitive use cases

To get started, visit the Amazon Bedrock console. We can’t wait to see what you build.
