Turning conversation into knowledge: how Slack builds human-agent teams

A conversation with Jaime DeLanghe, Chief Product Officer at Slack.

This is the second post in our series on building human-agent teams. The first shared what we've learned building teams with multiplayer AI at Anthropic. In this article, we share best practices from a company that was thinking about human-agent teams long before AI arrived.

Jaime DeLanghe joined Slack in 2017 to work on search and machine learning, with a mission to turn workplace conversation into institutional knowledge. Now the company's Chief Product Officer, she has believed from the start that achieving this goal requires people to work in the open, keeping conversations, decisions, and work in progress in channels anyone at the company can read and search. In her recent essay, "The Work is the Conversation," she makes the same case for agents: the conversation around the work is the context agents need in order to be useful, and to finally help us reach the decades-old goal of turning scattered knowledge into productivity.

To learn what this looks like in practice at Slack, we talked with Jaime about her best practices for building effective human-agent teams and spreading these new ways of working.

Treat your conversation history like a knowledge base

For years, the promise that workplace conversation—the "exhaust" of people working together—would compound into organizational knowledge never materialized.

"I have so many research papers from the early days at Slack that showed that, actually, no, conversation doesn't turn into knowledge," Jaime says. "You wish it did, but really it's just a lot of stuff that just hangs out there and people still have to repeat themselves."

Making sense of all that exhaust simply wasn't humanly possible. Now it's an agent's job.

How to put this into practice:

  • Default to public channels. Agents can only learn from what they can see. Decisions made in DMs or private threads are invisible to them, and they stay lost to the organization.
  • Ask agents for the reasoning, not just the record. Instead of searching for what was decided, ask an agent to reconstruct why it was decided, and how the context has shifted since.
  • Widen the surface area. Tools like Slack and Claude are stitching meetings, emails, calendars, and document repositories together. The more of that context you connect, the less your team repeats itself.

Learn when to hand off tasks between agents and humans

The core rhythm of a human-agent team is a cycle of handoffs. Powered by Claude in Slack, agents handle the production work—drafting, summarizing, monitoring, preparing—and pass the results to a person. The person reviews, decides, and redirects, then hands the work back for agents to carry out the next step.
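
One way to picture that rhythm is as a loop in which the agent produces, the person decides, and feedback flows into the next round. Here is a minimal sketch in Python, not Slack's or Claude's actual implementation. The names (handoff_loop, Review, stub_agent, stub_reviewer) and the three-round cap are hypothetical, and the stubs stand in for a real model call and a real person.

```python
from dataclasses import dataclass
from typing import Callable, Optional


@dataclass
class Review:
    """Hypothetical record of a human decision on one draft."""
    approved: bool
    feedback: str = ""


def handoff_loop(
    task: str,
    agent: Callable[[str, str], str],
    reviewer: Callable[[str], Review],
    max_rounds: int = 3,  # assumption: a cap so work cannot cycle forever
) -> Optional[str]:
    """Alternate agent drafts and human reviews until a draft is approved."""
    feedback = ""
    for _ in range(max_rounds):
        draft = agent(task, feedback)  # the agent does the production work
        review = reviewer(draft)       # the person reviews and decides
        if review.approved:
            return draft
        feedback = review.feedback     # the redirect shapes the next draft
    return None  # no approval: the task stays with the person


def stub_agent(task: str, feedback: str) -> str:
    """Hypothetical stand-in for a model call; echoes the latest feedback."""
    return f"{task} ({feedback})" if feedback else task


def stub_reviewer(draft: str) -> Review:
    """Hypothetical stand-in for a person who wants escalations flagged."""
    if "escalations" in draft:
        return Review(approved=True)
    return Review(approved=False, feedback="flag escalations")


result = handoff_loop("Workshop recap", stub_agent, stub_reviewer)
print(result)  # Workshop recap (flag escalations)
```

In this sketch, only the reviewer can approve a draft, so the agent never signs off on its own work.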

The way Jaime starts her week shows this cycle in practice.

"It's Monday morning, and I've just had my daily briefing that an agent has built for me," Jaime says.

Also waiting for her review are a recap of the previous week's product workshops with flagged escalations, a report on AI developments across the web, briefings for the day's meetings, and a stale bio she'd handed to an agent to rewrite. At the end of each loop, a human reviews the agent's work and decides what happens next.

How to put this into practice:

  • Start the day with agent-built briefings. Recaps, escalations, meeting prep, and web roundups are great tasks for agents to drive, with human review.
  • Anchor the work in a shared channel. Post all work there so that humans and agents can triage it together, with humans setting the priorities.
  • Make lightweight signals actionable. In Jaime's channel, an emoji reaction adds an item to a task list, and an agent picks it up.
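
The emoji-to-task pattern takes little machinery. This is a minimal sketch, not how Jaime's channel is actually wired: it accepts events shaped like Slack's reaction_added event and queues each flagged message once. The trigger emoji, the ReactionQueue class, and the sample IDs are all assumptions made for illustration.

```python
from collections import deque
from typing import Optional, Tuple

TRIGGER_EMOJI = "inbox_tray"  # assumption: any emoji the team agrees on


class ReactionQueue:
    """Hypothetical in-memory task list fed by emoji reactions."""

    def __init__(self) -> None:
        self._pending = deque()  # tasks waiting for an agent, oldest first
        self._seen = set()       # messages that were already queued

    def handle(self, event: dict) -> bool:
        """Queue the reacted-to message; return True if it was added."""
        if event.get("type") != "reaction_added":
            return False
        if event.get("reaction") != TRIGGER_EMOJI:
            return False
        # A message is identified by its channel and timestamp.
        key = (event["item"]["channel"], event["item"]["ts"])
        if key in self._seen:
            return False  # a second teammate reacting adds no duplicate
        self._seen.add(key)
        self._pending.append(key)
        return True

    def next_task(self) -> Optional[Tuple[str, str]]:
        """Hand the oldest task to an agent, or None if the list is empty."""
        return self._pending.popleft() if self._pending else None


# Made-up channel ID and timestamp, for illustration only.
sample_event = {
    "type": "reaction_added",
    "reaction": "inbox_tray",
    "item": {"type": "message", "channel": "C123", "ts": "1700000000.000100"},
}

tasks = ReactionQueue()
print(tasks.handle(sample_event))  # True
print(tasks.handle(sample_event))  # False
```

A real version would likely persist the list and have the agent reply in the message's thread, so the result stays visible in the shared channel.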

Assign clear roles to agents

Working with a fleet of specialized Claude agents can feel disorienting if your mental model is a one-on-one chatbot. Jaime's approach is social rather than technical: "I like to think that agents are kind of like coworkers."

Just as human teammates have roles and responsibilities, agents should have clear goals and focus areas. "If the value of the agent feels mandated rather than very clearly felt and understood by the people using it, it's really hard to remember what the thing is for," she says.

How to put this into practice:

  • Route routine, transactional tasks to a general agent. Rather than asking people to remember which specialized tool does what, set up one agent to handle repetitive tasks, like filing a help desk ticket or pulling last week's metrics into a status update.
  • Let value be felt, not mandated. If people can't articulate what an agent is for, it may be time to retire it.
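
The routing idea can be sketched as a single entry point that picks the right handler, so nobody has to remember tool names. This is a rough illustration under stated assumptions: it uses plain keyword matching where a real agent would more likely rely on a model to interpret the request, and the handlers, keywords, and fallback message are all hypothetical.

```python
from typing import Callable, Dict


def file_ticket(request: str) -> str:
    """Hypothetical stand-in for a help desk integration."""
    return f"ticket filed: {request}"


def pull_metrics(request: str) -> str:
    """Hypothetical stand-in for a metrics integration."""
    return f"status update drafted: {request}"


# Assumption: one keyword per routine task, in place of model-based routing.
ROUTES: Dict[str, Callable[[str], str]] = {
    "ticket": file_ticket,
    "metrics": pull_metrics,
}


def general_agent(request: str) -> str:
    """Dispatch a request to its one matching handler, or defer to a person."""
    text = request.lower()
    matches = [handler for word, handler in ROUTES.items() if word in text]
    if len(matches) != 1:
        # Unknown or ambiguous requests go to a human instead of a guess.
        return f"needs a human: {request}"
    return matches[0](request)


print(general_agent("Open a ticket for my laptop"))
# ticket filed: Open a ticket for my laptop
```

The routing table doubles as a job description: if nobody can say what belongs in it, the agent's role is probably unclear.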

Default shared channels to public; go private on purpose

Slack has recommended public-by-default channels since its earliest days: "You're building a shared understanding, a shared context for all of the work that's going to come next," Jaime says.

She suggests keeping channels public unless there is a specific reason to gate context and knowledge. The more information agents can draw on to inform their work, the more effective they'll be as teammates.

Open context compounds: new people onboard into a shared history instead of an empty inbox, and no one has to repeat themselves. Now agents benefit too, and the context and working memory they build flow back to humans.

How to put this into practice:

  • Keep business-as-usual work in the open. Make non-sensitive projects, announcements, and Q&A channels public so that agent coworkers can gain the knowledge they need to be most useful.
  • Remember your agents read what your team reads. A private channel is a blind spot for every agent that reports on the work discussed there.
  • Let psychological safety drive the line. Once genuinely sensitive material is walled off, the main reason work retreats into DMs isn't secrecy; it's discomfort with being seen mid-process. People should feel confident doing everyday work in the open, rough drafts and half-formed questions included, trusting their coworkers to meet it in good faith. And that openness compounds: "you gain trust by giving trust."
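
The blind-spot effect can be shown with a small model of what an agent can read. This sketch assumes a simplified rule, that an agent sees public channels plus any private channel it was invited to; real access depends on how the agent is installed and permissioned. The Channel class, the function, and the channel names are hypothetical.

```python
from dataclasses import dataclass
from typing import List, Set, Tuple


@dataclass(frozen=True)
class Channel:
    """Hypothetical, simplified view of a channel."""
    name: str
    project: str
    is_private: bool


def split_by_visibility(
    channels: List[Channel], project: str, invited_to: Set[str]
) -> Tuple[List[str], List[str]]:
    """Return (readable, blind_spots) among one project's channels."""
    readable, blind_spots = [], []
    for channel in channels:
        if channel.project != project:
            continue  # only channels relevant to the report matter here
        # Assumed rule: public channels are readable, private ones need an invite.
        if not channel.is_private or channel.name in invited_to:
            readable.append(channel.name)
        else:
            blind_spots.append(channel.name)
    return readable, blind_spots


# Made-up workspace, for illustration only.
workspace = [
    Channel("launch-updates", "launch", is_private=False),
    Channel("launch-decisions", "launch", is_private=True),
    Channel("hiring", "people", is_private=True),
]

print(split_by_visibility(workspace, "launch", invited_to=set()))
# (['launch-updates'], ['launch-decisions'])
```

In this example, an agent's launch report would cover the updates but miss the decisions behind them, while the sensitive hiring channel stays private without affecting the report.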

Spread adoption by showing the art of the possible

The fastest way to learn a new way of working is to watch a teammate do it. Jaime has seen this at Salesforce, where employees share skills, debugging tips, and workflow tricks in a company-wide channel called How I Slackbot, which by her count has thousands of members. In that channel, which is public by default, a trick from a sales process can end up reshaping an engineering process.

Inside Slack, a push to get product managers using Claude "was the most self-organized thing you could possibly imagine." One PM asked the developer experience lead to help him get set up, then wrote a canvas showing what he did and how he did it. Other PMs copied the format. Teams organized workshops and built their own Git repos.

How to put this into practice:

  • Stand up a company-wide show-and-tell channel. Give employees one public place to share skills, debugging tips, and workflow tricks, so a trick from one function can reshape another.
  • Encourage write-ups others can copy. A short "what I did and how" doc turns one person's setup into a team template or skill.

Measure outcomes, not activity

Since her early days at Slack, Jaime has grappled with the question of how to measure productivity. "Do we want people to send more messages?" she says. "Maybe not. Sending messages might not actually mean that they're getting more out of Slack. More messages can mean people can't find what they need, or can't say what they mean the first time."

Measuring the value of AI poses a similar problem, and for something this complex, simple metrics don't do the job. Token usage tells you the lights are on, which is important to know but says little about whether the work is getting better.
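
A toy calculation can show how activity and outcomes diverge. The sketch below is not a metric Slack reports: it compares raw question volume with a hypothetical repeat rate, the share of questions that duplicate an earlier one. The sample questions are made up, and exact matching after lowercasing is a crude stand-in for detecting similar questions.

```python
from typing import List


def repeat_rate(questions: List[str]) -> float:
    """Hypothetical metric: share of questions that repeat an earlier one."""
    if not questions:
        return 0.0
    # Assumption: case-insensitive exact match counts as "the same question".
    unique = {question.strip().lower() for question in questions}
    return (len(questions) - len(unique)) / len(questions)


# Made-up inputs, for illustration only.
week_a = ["vpn setup", "expense policy", "deploy steps", "team offsite"]
week_b = ["vpn setup", "VPN setup", "vpn setup",
          "expense policy", "deploy steps", "Deploy steps"]

print(len(week_a), repeat_rate(week_a))  # 4 0.0
print(len(week_b), repeat_rate(week_b))  # 6 0.5
```

The second week looks busier, yet half of its questions are repeats. Even a signal like this is only a proxy, not proof of business value.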

How to put this into practice:

  • Treat usage metrics as a pulse check, not proof of value. Activity tells you adoption is happening, not that it's working.
  • Be ready to use your own judgment. There's no clean way to prove that how people use these tools leads to better business results. As Jaime puts it, connecting the two still takes "a lot of leaps of faith," and no dashboard or usage stat will prove it for you.

Change how you work, together

Jaime's biggest piece of advice for organizations adopting human-agent teams is to reimagine every workflow: "We're going to have to figure out how to change the ways that we're working, not just do more of the same kind of work faster. And that is going to be a team sport."

Her biggest advice for building an effective human-agent team? Start soon, but start small. Bring a group of people into a shared channel with Claude, give them the same set of resources, and let them work. If Slack's experience is any guide, what they build will spread on its own.
