Uber's CISO on building an insider threat program for AI

Uber's CISO, Philip Martin, on the importance of monitoring and observability for AI agents, and how Uber's open-source tooling works alongside Enterprise Frontier Safeguards.

  • Category: Perspectives
  • Date: October 13, 2026
  • Reading time: 7 min

Uber runs one of the world's largest real-time marketplaces, with over 40 million trips and delivery orders a day. Philip Martin, Uber's Chief Information Security Officer (CISO), leads the team that protects Uber's data and the riders, drivers, and couriers who use the platform in the real world. His team started working with Claude on threat modeling before Claude Code existed, assembling context by hand. Now, with Claude Fable, Claude gathers that context itself from code, design docs, and ticket history.

Martin argues that AI agents need the same kind of insider threat program companies already run for their employees. We spoke with him about that idea, why he thinks so much about accidental misuse, and how Uber's open-source monitoring tools work alongside Enterprise Frontier Safeguards.

How are frontier models changing your security team's work?

The really big difference between prior models and today’s frontier models is their ability to incorporate additional context over long time horizons, and as a result, generate really specific outputs. When we're doing security reviews or threat modeling for a given service application, we can let the models consume a lot more context about the service, whether that's the code itself, design documents, issues in Jira, or historical context on what the service is supposed to do and what it interacts with.

I see the same thing emerging with teams of agents. I can imagine a world in the not-too-distant future where each service has an agent associated with it that understands that service very well, and those agents can talk to each other, the same way the services might in production, about the threat model: this is my threat model, this is where my data comes from. That team-of-agents effect will take us to the next level of efficacy.
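
To make the team-of-agents idea concrete, here is a minimal illustrative sketch, not a description of anything Uber has built. It assumes each agent can answer two questions (what are my threats, and where does my data come from) and that a review follows those answers upstream. ServiceAgent, its methods, and the service and threat names are all hypothetical, and plain data stands in for a model's reasoning.

```python
from dataclasses import dataclass, field


@dataclass
class ServiceAgent:
    """Hypothetical per-service agent; stored data stands in for an LLM."""

    service: str
    threats: set
    data_sources: list = field(default_factory=list)

    def describe(self):
        """Answer a peer: this is my threat model, these are my data sources."""
        return self.threats, self.data_sources

    def review(self):
        """Collect threat reports from this agent and every upstream agent."""
        reports = {}
        pending = [self]
        while pending:
            agent = pending.pop()
            if agent.service in reports:
                continue  # Already asked; this also stops dependency cycles.
            threats, sources = agent.describe()
            reports[agent.service] = set(threats)
            pending.extend(sources)
        return reports


# Hypothetical services: checkout reads from profiles, which reads from edge.
edge = ServiceAgent("edge", {"spoofed requests"})
profiles = ServiceAgent("profiles", {"personal data exposure"}, [edge])
checkout = ServiceAgent("checkout", {"payment fraud"}, [profiles])

print(sorted(checkout.review()))  # ['checkout', 'edge', 'profiles']
```

Following data sources means the review of checkout also surfaces a threat reported two hops away by edge, which a review confined to one service could miss.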

Uber worked with our team on Enterprise Frontier Safeguards. Why was this important for Uber?

One thing Anthropic and Uber have in common is a bone-deep focus on safety, albeit in very different contexts. When Uber thinks about safety, we think about rider safety, protecting personal data. Anthropic wants to prevent the misuse of its frontier models, but Uber needs to protect our customer data, our trade secrets, and any other proprietary information. Enterprise Frontier Safeguards allow us to strike this balance: the safeguards are in place, but our data is not accessible to Anthropic without our permission.

It gives us control of our data and control of the risk mitigation and the actions we decide to take after a safeguard is triggered. I think we share a responsibility to make sure these models are used safely and effectively in the world.

When your team walked us through the design, it was clear that you heard our feedback. You put us in the driver's seat. This allows us to protect our data while still being responsible stewards of the capabilities of these models.

How does Enterprise Frontier Safeguards fit with the safety monitoring you already run on AI deployments at Uber?

We've done a ton of work since the very beginning on how we deploy AI safely within Uber. We recently open-sourced a product called AI Detection and Response (ADR), designed to gather real-time telemetry and take real-time action in the agent harnesses we deploy.

It complements Anthropic's safeguards, because we now have access to enhanced data to detect when an agent is acting outside its bounds and respond in real time. We have our own view of what's going on, plus output from Anthropic's classifier, and we can integrate both into our overall detection environment, much like a traditional cybersecurity one. It's all about assembling context effectively to reach a decision as fast, and with as much certainty, as possible.

I think we'll see Enterprise Frontier Safeguards feed into ADR as a data source. Together with our LLM gateway, which builds a perimeter and controls how AI is used within Uber, those make up our overall AI security architecture.
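
One way several data sources could feed a single decision is sketched here, purely for illustration. It assumes every source can be reduced to a risk score between 0 and 1 per agent session, and it combines those scores with a noisy-OR rule, which treats the sources as independent. The Signal type, source labels, scores, thresholds, and the noisy-OR rule itself are assumptions; they are not the interfaces or logic of ADR, Uber's gateway, or Enterprise Frontier Safeguards.

```python
from collections import defaultdict
from dataclasses import dataclass
from math import prod


@dataclass(frozen=True)
class Signal:
    """Hypothetical normalized alert; not a real ADR or classifier format."""

    session: str
    source: str
    risk: float  # Assumed to lie in [0, 1].


def decide(signals, review_at=0.5, block_at=0.9):
    """Return one action per session. The thresholds are illustrative."""
    strongest = defaultdict(dict)
    for s in signals:
        per_source = strongest[s.session]
        # Keep only the strongest score per source so repeats do not stack.
        per_source[s.source] = max(s.risk, per_source.get(s.source, 0.0))

    actions = {}
    for session, per_source in strongest.items():
        # Noisy-OR (assumes independence): 1 - P(every source is a false alarm).
        combined = 1 - prod(1 - r for r in per_source.values())
        if combined >= block_at:
            actions[session] = "block"
        elif combined >= review_at:
            actions[session] = "review"
        else:
            actions[session] = "allow"
    return actions


# Made-up scores from three hypothetical sources.
signals = [
    Signal("a", "harness", 0.8),
    Signal("a", "classifier", 0.7),
    Signal("b", "gateway", 0.2),
    Signal("c", "harness", 0.4),
    Signal("c", "gateway", 0.3),
]
print(decide(signals))  # {'a': 'block', 'b': 'allow', 'c': 'review'}
```

Neither signal for session a crosses the blocking threshold alone, but together they reach 1 - (0.2 × 0.3) = 0.94. The thresholds and actions live in the deploying organization's code, so it keeps control of what happens after a safeguard is triggered.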

Where do you think defenders should focus next when it comes to securing AI systems?

Number one is real-time detection and intervention: getting as close as we can to the human entering a prompt in a harness, to be able to tell them, "You probably don't want to do that," or "The tool this model is about to call, the place it's about to connect to, is probably not something you want to happen."
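
As a rough illustration of that kind of intervention, a harness might check each tool call before running it and return a warning instead. This is a minimal sketch assuming a simple allowlist policy; the tool names, hosts, and the check_call and guarded_call functions are hypothetical and do not reflect how ADR works.

```python
from urllib.parse import urlsplit

# Hypothetical policy: which tools may run and which hosts they may reach.
ALLOWED_TOOLS = {"read_file", "http_get"}
ALLOWED_HOSTS = {"docs.example.com"}


def check_call(tool, args):
    """Return a warning for the human, or None if the call looks in bounds."""
    if tool not in ALLOWED_TOOLS:
        return f"Blocked: tool '{tool}' is outside this agent's role."
    if "url" in args:
        # Compare the parsed hostname, not a substring of the raw URL.
        host = urlsplit(args["url"]).hostname
        if host not in ALLOWED_HOSTS:
            return f"Blocked: connection to '{host}' is probably unintended."
    return None


def guarded_call(tool, args, execute):
    """Run the tool only if the check passes; otherwise surface the warning."""
    warning = check_call(tool, args)
    if warning is not None:
        return warning
    return execute(tool, args)


def fake_execute(tool, args):
    """Stand-in for the harness's real tool runner."""
    return f"ran {tool}"


print(guarded_call("http_get", {"url": "https://docs.example.com/a"}, fake_execute))
# ran http_get
print(guarded_call("http_get", {"url": "https://paste.example.net/"}, fake_execute))
# Blocked: connection to 'paste.example.net' is probably unintended.
```

Because the check runs before execution, the human sees the warning while the action can still be stopped, rather than in a log afterward.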

Number two is better understanding emerging patterns. We look at trends in model behavior and detect new behaviors we didn't know were possible. That becomes a cycle. We look at the data, in many cases with the assistance of LLMs, discover these behaviors as they appear, and build safeguards against them back into the real-time platform. Then new behaviors emerge, because constraints create new behaviors, and we find those too.
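
That cycle can be sketched as a loop over batches of telemetry. This illustration assumes a behavior can be summarized as a (tool, target) pair and that a previously unseen pair deserves review once it recurs. The function names, the recurrence threshold, and the sample events are hypothetical, and the is_risky callback stands in for analysis by people or LLMs.

```python
from collections import Counter


def discover(events, known, min_count=2):
    """Return unseen behaviors that recur at least min_count times (assumed)."""
    counts = Counter(e for e in events if e not in known)
    return {behavior for behavior, n in counts.items() if n >= min_count}


def run_cycle(batches, baseline, is_risky):
    """Enforce current rules, then learn new rules from what got through."""
    known = set(baseline)
    rules = set()
    stopped = 0
    for batch in batches:
        # Real-time step: drop events that an existing rule already blocks.
        passed = [e for e in batch if e not in rules]
        stopped += len(batch) - len(passed)
        # Analysis step: review new behaviors and promote risky ones to rules.
        for behavior in discover(passed, known):
            known.add(behavior)
            if is_risky(behavior):
                rules.add(behavior)
    return rules, stopped


# Made-up telemetry: once uploads are blocked, a new route appears.
batches = [
    [("read", "internal"), ("upload", "paste-site"), ("upload", "paste-site")],
    [("upload", "paste-site"), ("email", "external"), ("email", "external")],
]
rules, stopped = run_cycle(
    batches, {("read", "internal")}, lambda b: b[1] != "internal"
)
print(sorted(rules))  # [('email', 'external'), ('upload', 'paste-site')]
print(stopped)  # 1
```

Rules learned from one batch only take effect on the next, so each new behavior gets through at first. That lag is why the loop has to keep running.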

What would you tell other leaders who are hesitant about the monitoring that frontier models require?

AI adoption is a business imperative. It's coming whether we want it or not, and it's going to bring real benefits to businesses and people around the world. But there's also real potential for harm, and the stakes rise as models get more capable and take on more complex, autonomous work.

Every company already runs an insider threat program for its people. Nobody argues about that. We accept the sometimes onerous data retention, and we monitor things we'd rather not monitor, because we know humans occasionally act outside the bounds of their role, for any number of reasons.

Frontier models introduce the same risk. These models may be directed to act outside the constraints we expect them to operate within. So we need the equivalent capability for AI. That insider threat program for models is going to be essential to rolling these systems out safely and securely.

Learn more about Enterprise Frontier Safeguards.
