Understanding the business value of Claude Code

We share findings from an IDC study, sponsored by Anthropic, on how four enterprises use Claude Code across the software development life cycle and the value they have realized.

  • Category: Insights
  • Product: Claude Code
  • Date: December 3, 2026
  • Reading time: 4 min

As software engineering organizations adopt coding agents like Claude Code to accelerate and modernize the software development life cycle (SDLC), leaders need to understand where these tools add value and how to measure it.

To better understand the impact of Claude Code on our enterprise customers, we sponsored an IDC Business Value Solution Brief for Claude Code. The new study examines how four U.S. organizations use Claude Code across the software development life cycle and estimates its impact on developer time savings, software delivery speed, and code modernization.

For the study, IDC interviewed engineering leaders at companies in financial services, manufacturing, healthcare, and professional services about how they use Claude Code, where in the SDLC they see the most value, and how Claude Code is shaping the future of their teams' work. The interviews took place in Q1 and early Q2 of 2026, when most of the organizations were only months into broad production use.

IDC found these enterprises were under sustained pressure to ship software faster, modernize aging systems, and do more with the engineers they have. Each redirected the capacity Claude Code freed up into areas such as backlog work, technical debt, modernization, and experimentation.

According to the study, software engineering teams using Claude Code reported an average time saving of 46.7% across the four organizations, the equivalent of 18.7 hours of capacity per developer in a 40-hour week. The savings were spread across the software development life cycle, with time freed on tasks such as repetitive coding, design, debugging, and testing. IDC estimates that this time is worth $49.6 million in developer staff-time value per organization per year, based on an average of 1,063 developers per organization.
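To see how these figures fit together, here is a minimal sketch of the arithmetic in Python. The four constants come from the study, and the function name is hypothetical.

```python
# Figures reported in the IDC study.
TIME_SAVING = 0.467          # average share of time saved
HOURS_PER_WEEK = 40          # baseline working week
DEVELOPERS = 1_063           # average developers per organization
REPORTED_VALUE = 49_600_000  # staff-time value per organization per year (USD)


def hours_freed(time_saving: float, hours_per_week: float) -> float:
    """Hypothetical helper: weekly hours freed per developer."""
    return time_saving * hours_per_week


weekly_hours = hours_freed(TIME_SAVING, HOURS_PER_WEEK)
value_per_developer = REPORTED_VALUE / DEVELOPERS

print(f"Hours freed per week: {weekly_hours:.1f}")         # 18.7
print(f"Value per developer: ${value_per_developer:,.0f}")  # $46,660
```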

In this study, IDC shares:

  • How developers redirect their time with Claude Code, with less spent on boilerplate and repetitive coding
  • What changed in the software delivery process, including faster feature development and an increase in releases per application per year
  • How onboarding to legacy or unfamiliar code became faster, with fewer escalations
  • Where DevOps, platform, and site reliability engineering teams found the most time savings
  • Why long-deferred migrations came within reach, with code modernization and migration initiatives moving over 50% faster on average
  • Where human judgment still matters most, including product direction, prioritization, and compliance

The organizations in the study gave Claude Code more of the routine SDLC work and kept product direction, prioritization, compliance decisions, and other critical work with their employees. The study is written for technology, engineering, and finance leaders deciding where agentic coding fits in their organization and what to measure as they adopt it.

To learn more, request the full report or check out the report snapshot.

We hope you find this study useful as a reference point for your own evaluations. You can test its assumptions against your own numbers using the Claude Code analytics dashboard and its Value tab, contribution metrics (in beta), and, for eligible Claude Enterprise customers, smart reports.
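One way to run that comparison is to estimate savings team by team and roll them up, since teams can differ in size, cost, and time saved. The sketch below assumes staff-time value equals developers × time saving × annual cost per developer. The `Team` type, the function names, and every team figure are hypothetical placeholders, not data from the study or fields exported by the analytics dashboard.

```python
from dataclasses import dataclass


@dataclass(frozen=True)
class Team:
    """Hypothetical record describing one engineering team."""
    name: str
    developers: int
    time_saving: float  # fraction of time saved, e.g. 0.30 for 30%
    annual_cost: float  # annual cost per developer (USD)


def weighted_time_saving(teams: list[Team]) -> float:
    """Average time saving, weighted by each team's headcount."""
    headcount = sum(t.developers for t in teams)
    if headcount == 0:
        raise ValueError("teams must include at least one developer")
    return sum(t.developers * t.time_saving for t in teams) / headcount


def staff_time_value(teams: list[Team]) -> float:
    """Assumption: value = developers * time_saving * annual_cost, summed over teams."""
    return sum(t.developers * t.time_saving * t.annual_cost for t in teams)


# Placeholder inputs: replace with your own measurements.
teams = [
    Team("Application", developers=200, time_saving=0.30, annual_cost=120_000),
    Team("Platform", developers=50, time_saving=0.20, annual_cost=140_000),
]

print(f"Weighted time saving: {weighted_time_saving(teams):.1%}")   # 28.0%
print(f"Staff-time value: ${staff_time_value(teams) / 1e6:.1f}M")  # $8.6M
```

Weighting by headcount keeps a small team with an unusually high or low saving from skewing the organization-wide figure.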

Get started with Claude Code for Enterprise today.
