Claude Cowork and chat come together for Enterprise

  • Product: Claude Enterprise
  • Date: October 23, 2026
  • Reading time: 2 min

Editor's note: Mentions of Max in this post from before October 30, 2026 include what are now the Max and Ultra plans.

Chat and Cowork first came together for Pro and Max plans in September. The same unified Claude experience is now generally available for Claude Enterprise plans.

Chat and Cowork are now one Claude on web, desktop, and mobile, so your team can ask a quick question or hand over a full project in the same conversation. Agentic work runs in a cloud environment that Anthropic manages, and Claude Enterprise admins control access by role and manage usage with a new Efficient mode.

One Claude for every task

Team members no longer choose between chat and Cowork before they start work with Claude. Conversations begin as a chat, and a simple question still gets a quick answer. When a task needs to run code or work with files, Claude continues in the cloud and returns the finished document, analysis, or deck. Because the work runs in the cloud, it keeps going after someone closes their laptop, and they can pick it up on the web, desktop, or mobile. Chats, projects, connectors, skills, and plugins carry over to the new unified experience.

Organizations are already seeing value from the unified Claude experience across their teams.

Maintaining security

If your organization has already approved Claude chat, the unified experience builds on the enterprise controls you already use, including single sign-on (SSO) and the Compliance API. Anthropic still encrypts data in transit and at rest and, by default, doesn’t use it for model training.

Claude does agentic work in cloud sessions, each running in its own isolated virtual machine. Network egress is off by default for Claude Enterprise, and connector credentials stay outside the sandbox. Because that work runs in one environment that Anthropic manages, your security team gets central visibility and control over it. The security best practices guide on the Anthropic Trust Center covers the full architecture.
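
To make those two properties concrete, here is a minimal sketch of the general pattern: deny-by-default egress, plus a broker that holds credentials outside the sandbox. It is not Anthropic's implementation. The class names, the host allowlist, and the broker design are all assumptions for illustration.

```python
from dataclasses import dataclass, field
from typing import Callable
from urllib.parse import urlparse


@dataclass
class EgressPolicy:
    """Hypothetical policy: an empty allowlist means egress is off."""

    allowed_hosts: set[str] = field(default_factory=set)

    def permits(self, url: str) -> bool:
        # Only hosts that were explicitly added are reachable.
        return urlparse(url).hostname in self.allowed_hosts


class ConnectorBroker:
    """Hypothetical broker, assumed to run outside the sandbox."""

    def __init__(self, tokens: dict[str, str], send: Callable[[str, str], str]):
        self._tokens = tokens  # connector name -> credential
        self._send = send      # performs the authenticated request

    def call(self, connector: str, request: str) -> str:
        # The caller names a connector; the broker attaches the credential
        # and returns only the response.
        return self._send(self._tokens[connector], request)


policy = EgressPolicy()  # default: nothing is allowed
broker = ConnectorBroker(
    tokens={"docs": "example-token"},  # hypothetical connector and token
    send=lambda token, request: f"results for {request}",  # stand-in transport
)

print(policy.permits("https://example.com/data"))  # False
print(broker.call("docs", "q3 plan"))              # results for q3 plan
```

In this kind of design, code running in the session can ask a connector for data without ever holding the token it would need to call that service directly.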

Managing cost

Claude Enterprise pricing stays usage-based, and the newest Claude models are more efficient than their predecessors. Under usage-based billing, Claude Opus 5.5 costs 40% less to run than Claude Opus 5 on typical workloads, and Claude Sonnet 5.5 costs up to 30% less than Claude Sonnet 5 for most work.
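
As a rough sketch of what those percentages mean for a budget, the snippet here applies them to monthly baselines. The dollar amounts and the function name are hypothetical, and it assumes your workload mix stays the same after switching models.

```python
def projected_spend(baseline_usd: int, percent_less: int) -> float:
    """Return spend after a percentage reduction from the baseline."""
    return baseline_usd * (100 - percent_less) / 100


# Hypothetical monthly baselines, not real billing data.
opus_5_spend = 10_000
sonnet_5_spend = 4_000

opus_5_5 = projected_spend(opus_5_spend, 40)           # typical workloads
sonnet_5_5_best = projected_spend(sonnet_5_spend, 30)  # "up to", so best case

print(f"Opus 5.5: ${opus_5_5:,.2f}")                       # Opus 5.5: $6,000.00
print(f"Sonnet 5.5 (best case): ${sonnet_5_5_best:,.2f}")  # Sonnet 5.5 (best case): $2,800.00
```

Because the Sonnet figure is an upper bound on savings, treat its result as the lowest likely spend rather than a forecast.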

Depending on the task, agentic work can use more tokens than a quick chat. Claude Enterprise admins have four controls for managing this usage:

  • Efficient mode is a new setting that keeps the unified Claude experience on Sonnet and Haiku models.
  • Model entitlements set which models each role can use.
  • Spend limits apply at the organization, group, and member level.
  • Pooled group budgets give a group one shared monthly amount to draw from.
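
One way to picture these controls working together is the small model sketched here. All names and amounts are hypothetical. It follows two rules: Efficient mode keeps work on Sonnet and Haiku models, and every request counts against both the member's own limit and the group's pool, with usage pausing once either is used up and the organization limit as the ceiling.

```python
from dataclasses import dataclass

EFFICIENT_MODELS = {"sonnet", "haiku"}  # families Efficient mode keeps


@dataclass
class Budget:
    """Hypothetical monthly limit in USD."""

    limit: int
    spent: int = 0

    def has_room(self) -> bool:
        return self.spent < self.limit


def try_run(model: str, cost: int, allowed: set[str], budgets: list[Budget]) -> bool:
    # Usage pauses once an applicable limit is used up.
    if model not in allowed or not all(b.has_room() for b in budgets):
        return False
    for budget in budgets:
        budget.spent += cost
    return True


org = Budget(limit=1_000)
pool = Budget(limit=100)  # one pooled group budget shared by both members
member_a, member_b = Budget(limit=80), Budget(limit=80)
allowed = EFFICIENT_MODELS  # Efficient mode is on

print(try_run("opus", 10, allowed, [org, pool, member_a]))    # False
print(try_run("sonnet", 70, allowed, [org, pool, member_a]))  # True
print(try_run("sonnet", 30, allowed, [org, pool, member_b]))  # True
print(try_run("sonnet", 10, allowed, [org, pool, member_b]))  # False
```

The last request fails even though the second member has spent only 30 of their 80, because the group's shared 100 is used up.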

Getting started

The unified Claude experience is generally available today for Claude Enterprise plans. Admins can manage the rollout in Organization settings. Organizations that use zero data retention for Claude Code stay on their current configuration.

Update, December 15, 2026: The unified Claude experience is now available for Claude Enterprise organizations that use customer-managed encryption keys (CMEK) or a HIPAA-ready configuration. With CMEK, an Owner can turn it on today. See what CMEK covers. With a HIPAA-ready configuration, the Primary Owner first applies the unified HIPAA configuration, and then an Owner can turn it on. See what's covered for HIPAA.

See the admin setup guide for details. If you're an existing Claude Enterprise customer, you'll receive an email about the rollout for your organization.
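
The rollout paths in this section can be summarized as a small decision function. This is only a sketch: the function and its configuration labels are hypothetical, and it takes one configuration at a time.

```python
def rollout_steps(configuration: str) -> list[str]:
    """Return enablement steps for a hypothetical organization profile."""
    if configuration == "zdr_for_claude_code":
        return ["Stay on the current configuration"]
    if configuration == "hipaa_ready":
        return [
            "Primary Owner applies the unified HIPAA configuration",
            "Owner turns on the unified experience",
        ]
    if configuration == "cmek":
        return ["Owner turns on the unified experience"]
    return ["Admin manages the rollout in Organization settings"]


for step in rollout_steps("hipaa_ready"):
    print(step)
```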
