Get to production faster with the upgraded Anthropic Console

We've redesigned the Anthropic Console to give you and your teammates one place to build, test, and iterate on AI deployments with Claude.

Developers can now share prompts and collaborate with teammates directly in the Anthropic Console. We've also added support for our latest model, Claude 3.7 Sonnet, along with control over its extended thinking budget.

Build reliable AI applications

Prompt quality strongly influences how well a model performs on a given task. The Anthropic Console already streamlines AI development with tools to write, evaluate, and optimize prompts.

Write prompts: Use the Workbench, an interactive environment for testing API calls, to structure your prompts, incorporate examples, and integrate external tools.

A screenshot of the Workbench.

Automatically generate prompts: Describe what you want to achieve, and Claude will use prompt engineering techniques such as chain-of-thought reasoning to create an effective, precise, and reliable prompt.

A screenshot of the prompt generator.

Evaluate model responses: Test your prompts against real-world scenarios with automatic test case generation and side-by-side output comparison. Run test suites, grade response quality, and use the results to decide which prompts to deploy.

A screenshot of two prompts being evaluated in a side-by-side comparison.

Improve prompts: Automatically refine prompts using advanced prompt engineering techniques. This is ideal for adapting prompts that were originally written for other AI models, as well as for optimizing hand-written prompts.
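To make the evaluation step concrete, here is a minimal sketch of the underlying idea: run each prompt variant over the same test cases, keep the outputs side by side, and score them. It is not how the Console implements evaluation. The prompts, test cases, exact-match grader, and `stub_model` (a stand-in for a real call to Claude) are all hypothetical.

```python
from typing import Callable

# Hypothetical prompt variants; {review} is filled in for each test case.
PROMPTS = {
    "A": "Classify the sentiment: {review}",
    "B": "Reply with one word, positive or negative.\n<review>{review}</review>",
}

# Hypothetical test cases as (input, expected label) pairs.
TEST_CASES = [
    ("Great battery life", "positive"),
    ("Broke after a day", "negative"),
]


def stub_model(prompt: str) -> str:
    """Hypothetical stand-in for a model call, so the sketch runs offline."""
    label = "positive" if "Great" in prompt else "negative"
    # Mimics a model that is terse only when the prompt asks for one word.
    return label if "one word" in prompt else f"The sentiment is {label}."


def evaluate(model: Callable[[str], str], prompts: dict, cases: list):
    """Return each prompt's outputs and its exact-match pass rate."""
    outputs, scores = {}, {}
    for name, template in prompts.items():
        outputs[name] = [model(template.format(review=text)) for text, _ in cases]
        # Assumed grader: case-insensitive exact match with the expected label.
        passed = sum(
            out.strip().lower() == expected
            for out, (_, expected) in zip(outputs[name], cases)
        )
        scores[name] = passed / len(cases)
    return outputs, scores


outputs, scores = evaluate(stub_model, PROMPTS, TEST_CASES)
for i, (text, _) in enumerate(TEST_CASES):
    # One row per test case: the input, then each variant's output.
    print(text, "|", outputs["A"][i], "|", outputs["B"][i])
print(scores)  # {'A': 0.0, 'B': 1.0}
```

Both variants pick the right sentiment here, but only B passes a strict format check. Reading the outputs next to the scores is what reveals that difference.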

After finalizing your prompt, click “Get Code” for a production-ready API call you can deploy immediately.
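As a rough picture of what such a call contains, the sketch below wraps a structured prompt with one example in an HTTP request, using only the Python standard library. It is not the code the Console generates. The prompt text and helper names are hypothetical.

```python
import json
import os
import urllib.request

API_URL = "https://api.anthropic.com/v1/messages"
API_VERSION = "2026-10-21"
MODEL = "claude-opus-5-6"

# Hypothetical finalized prompt: instructions plus one worked example.
SYSTEM_PROMPT = (
    "Classify each support ticket as billing, technical, or other.\n"
    "<example>Ticket: I was charged twice. Category: billing</example>"
)


def build_request(ticket: str, api_key: str) -> urllib.request.Request:
    """Hypothetical helper: package the prompt and ticket as a POST request."""
    body = {
        "model": MODEL,
        "max_tokens": 1024,
        "system": SYSTEM_PROMPT,
        "messages": [{"role": "user", "content": f"Ticket: {ticket}"}],
    }
    return urllib.request.Request(
        API_URL,
        data=json.dumps(body).encode("utf-8"),
        headers={
            "x-api-key": api_key,
            "anthropic-version": API_VERSION,
            "content-type": "application/json",
        },
        method="POST",
    )


key = os.environ.get("ANTHROPIC_API_KEY")
request = build_request("The app crashes on launch.", key or "placeholder")
if key:
    # Only contact the API when a real key is configured.
    with urllib.request.urlopen(request) as response:
        print(json.load(response)["content"])
```

Reading the key from an environment variable keeps it out of the source code, which matters once the snippet is shared or committed.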

Collaborate with shareable prompts

Developers, domain experts, product managers, and QA specialists often need to collaborate on prompts to achieve optimal results. Previously, teams resorted to copying and pasting prompts between documents or chat applications, leading to version control issues and knowledge silos.

A screenshot of a prompt that has been shared.

Shareable prompts in the Anthropic Console now give you a central place to develop, refine, and standardize prompts across your organization. Team members work from a shared library of prompts, which makes it easier to establish best practices and keep quality consistent across your Claude-powered applications.

Optimize prompts for extended thinking

Claude 3.7 Sonnet, our latest and most intelligent model to date, can produce near-instant responses or extended, step-by-step thinking that is made visible to the user.

While prompting generally works the same with extended thinking enabled, we've made it easy to optimize prompts to make the most of this new capability. Simply specify the prompt will be used with extended thinking on, and Claude will generate the best responses possible. You can also use the Anthropic Console to control the budget for thinking by setting a max number of thinking tokens.
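The same budget can be expressed in a request body. Below is a minimal sketch, assuming a `thinking` field with `budget_tokens`, a minimum budget of 1,024 tokens, thinking tokens that count toward `max_tokens`, and a response split into `thinking` and `text` blocks. Check these details and the model ID against the current API documentation. The helper names are hypothetical, and the sample response is hand-written for illustration.

```python
MODEL = "claude-3-7-sonnet-20250219"  # Assumed model ID.
MIN_BUDGET = 1024  # Assumed minimum thinking budget, in tokens.


def thinking_request(prompt: str, budget_tokens: int, answer_tokens: int = 2048) -> dict:
    """Hypothetical helper: build a request body with a capped thinking budget."""
    if budget_tokens < MIN_BUDGET:
        raise ValueError(f"budget_tokens must be at least {MIN_BUDGET}")
    if answer_tokens <= 0:
        raise ValueError("answer_tokens must be positive")
    return {
        "model": MODEL,
        # Assumption: thinking counts toward max_tokens, so add room for the answer.
        "max_tokens": budget_tokens + answer_tokens,
        "thinking": {"type": "enabled", "budget_tokens": budget_tokens},
        "messages": [{"role": "user", "content": prompt}],
    }


def split_blocks(content: list) -> tuple:
    """Hypothetical helper: separate visible thinking from the final answer."""
    thinking = "".join(b["thinking"] for b in content if b["type"] == "thinking")
    answer = "".join(b["text"] for b in content if b["type"] == "text")
    return thinking, answer


body = thinking_request("What is 17 * 24?", budget_tokens=8000)
print(body["max_tokens"])  # 10048

# Hand-written content in the assumed response shape, not real model output.
sample = [
    {"type": "thinking", "thinking": "17 * 24 = 17 * 20 + 17 * 4 = 340 + 68."},
    {"type": "text", "text": "408"},
]
thinking, answer = split_blocks(sample)
print(answer)  # 408
```

Deriving `max_tokens` from the budget keeps it larger than `budget_tokens`, so raising the thinking budget does not shrink the space left for the answer.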

Get started

The upgraded Anthropic Console is now available to all users. Log in to get started or explore our documentation to learn more.
