Using Claude Code: session management and 1M context

How you manage sessions, context, and compaction in Claude Code shapes your results more than you might expect. Here's a practical guide to making the right call at every turn.

  • Product: Claude Code
  • Date: April 15, 2026
  • Reading time: 8 min

We released /usage, a new slash command that helps you understand your Claude Code usage. The feature was informed by a number of conversations with customers.

What came up again and again in those conversations is how differently users manage their sessions, especially now that Claude Code has a context window of 1 million tokens.

Do you keep just one or two sessions open in a terminal? Do you start a new session with every prompt? When do you use compact, rewind or subagents? What causes a bad compact or a bad session?

There’s a surprising amount of detail here that can shape your experience with Claude Code, and almost all of it comes down to managing your context window.

A quick primer on context, compaction and context rot

The context window is everything the model can "see" at once when generating its next response. It includes your system prompt, the conversation so far, every tool call and its output, and every file that's been read. Claude Code has a context window of one million tokens.
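
To make that concrete, here is a minimal sketch of how each of those pieces draws from the same token budget. The Entry type, the helper names, and the sample sizes are all assumptions for illustration, not how Claude Code counts tokens. The 2.5-characters-per-token estimate follows the models overview, which puts 1M tokens at roughly 2.5M Unicode characters on the current tokenizer.

```python
from dataclasses import dataclass

WINDOW_TOKENS = 1_000_000  # window size stated in this post


@dataclass
class Entry:
    """Hypothetical record for one item in the context window."""
    kind: str
    text: str


def estimate_tokens(text: str) -> int:
    # About 2.5 characters per token, rounded up. A rough average, not an exact count.
    return -(-len(text) * 2 // 5)


def usage_by_kind(context: list[Entry]) -> dict[str, int]:
    """Sum the estimated tokens for each kind of entry."""
    totals: dict[str, int] = {}
    for entry in context:
        totals[entry.kind] = totals.get(entry.kind, 0) + estimate_tokens(entry.text)
    return totals


# Made-up session: one prompt, one tool call, one large file read.
context = [
    Entry("system", "s" * 8_000),
    Entry("user", "fix the login bug"),
    Entry("tool_call", "read auth.ts"),
    Entry("file", "x" * 120_000),
]
totals = usage_by_kind(context)
used = sum(totals.values())
print(totals)  # {'system': 3200, 'user': 7, 'tool_call': 5, 'file': 48000}
print(f"{used / WINDOW_TOKENS:.1%} of the window used")  # 5.1% of the window used
```

In this toy session your own message is seven tokens, while the single file read accounts for nearly all of the usage.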

Unfortunately, filling the context comes at a slight cost to performance, often called context rot: model performance degrades as context grows, because attention gets spread across more tokens and older, irrelevant content starts to distract from the current task.
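
A deliberately simplified picture of that spreading, assuming a single softmax attention step: suppose one relevant token has score $s$ and the other $n - 1$ tokens all have score $0$. The symbols and numbers are illustrative assumptions, not measurements of any Claude model.

$$
w_{\text{relevant}} = \frac{e^{s}}{e^{s} + (n - 1)}
$$

$$
e^{s} = 1000:\qquad
n = 1{,}001 \;\Rightarrow\; w = \frac{1000}{2000} = 0.5,
\qquad
n = 100{,}001 \;\Rightarrow\; w = \frac{1000}{101000} \approx 0.01
$$

The relevant token's score never changes in this sketch, yet its share of attention shrinks as irrelevant tokens pile up around it.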

The context window is a hard limit, so as you near the end of it, the task you’ve been working on is automatically summarized into a shorter description and the model continues the work in a new context window. We call this compaction. You can also trigger compaction yourself.
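
The mechanic can be sketched as a threshold check after each message. The function names, word counts standing in for tokens, and the stub summarizer are all assumptions here; this shows the idea rather than Claude Code's actual logic.

```python
from typing import Callable


def append_with_compaction(
    history: list[str],
    message: str,
    compact_at: int,
    summarize: Callable[[list[str]], str],
) -> list[str]:
    """Add a message, then collapse the history if the window is nearly full."""
    history = history + [message]
    # Assumption: word count is a stand-in for token count.
    used = sum(len(m.split()) for m in history)
    if used >= compact_at:
        return [summarize(history)]  # the new window starts from the summary alone
    return history


def stub_summary(messages: list[str]) -> str:
    # Hypothetical stand-in for the model writing a real summary.
    return f"summary of {len(messages)} messages"


history: list[str] = []
for msg in ["read the config file", "run the test suite", "fix failing test"]:
    history = append_with_compaction(history, msg, compact_at=10, summarize=stub_summary)

print(history)  # ['summary of 3 messages']
```

The first two messages total 8 words and fit; the third brings the count to 11, past the toy trigger of 10 words, so the history is replaced.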

Every turn as a branching point

Say you've asked Claude to do something and it has just finished. You now have some information in context (tool calls, tool outputs, your instructions) and a surprising number of options for what to do next:

  • Continue: send another message in the same session
  • /rewind (Esc Esc): jump back to a previous message and try again from there
  • /clear: start a new session, usually with a brief you've distilled from what you just learned
  • /compact: summarize the session so far and keep going on top of the summary
  • Subagents: delegate the next chunk of work to an agent with its own clean context, and pull only its result back in

While the most natural course is just to continue, the other four options exist to help manage your context.

When to start a new session

When should you keep a long-running session, and when should you start a new one? Our general rule of thumb: when you start a new task, start a new session.

A 1M context window lets you do longer tasks more reliably, such as building a full-stack app from scratch, but context rot can still set in.

Sometimes the next task is related, and some (though not all) of the existing context is still needed, such as when you write the documentation for a feature you just implemented. You could start a new session, but Claude would have to reread the files you just wrote, which would be slower and more expensive.
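
One rough way to frame that trade-off is to compare the tokens a new session would have to reread against the stale tokens the current session would keep carrying. The file names, token counts, and the compare_options helper are made up for illustration.

```python
def compare_options(context: dict[str, int], needed: set[str]) -> dict[str, dict[str, int]]:
    """Hypothetical helper: token trade-off of continuing vs. starting fresh."""
    relevant = sum(tokens for name, tokens in context.items() if name in needed)
    stale = sum(context.values()) - relevant
    return {
        # Continuing rereads nothing but keeps everything, useful or not.
        "continue": {"reread": 0, "stale": stale},
        # A new session drops the stale tokens but must reload what it needs.
        "new_session": {"reread": relevant, "stale": 0},
    }


# Assumed token counts after implementing a feature.
context = {"feature.ts": 12_000, "feature.test.ts": 8_000, "debug logs": 40_000}
options = compare_options(context, needed={"feature.ts", "feature.test.ts"})
print(options["continue"])     # {'reread': 0, 'stale': 40000}
print(options["new_session"])  # {'reread': 20000, 'stale': 0}
```

The larger the relevant share of the window, the stronger the case for staying in the same session.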

Rewinding instead of correcting

In Claude Code, double-tapping Esc (or running /rewind) lets you jump back to any previous message and re-prompt from there. The messages after that point are dropped from the context.

Rewinding is often a better way to correct course. Say Claude reads five files, tries an approach, and it doesn't work. Your instinct may be to type "that didn't work, try X instead." But the better move may be to rewind to just after the file reads and re-prompt with what you learned: "Don't use approach A, the foo module doesn't expose that. Go straight to B."
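
A minimal sketch of the difference, assuming the context is just a list of (role, text) pairs. The rewind function and the sample messages are hypothetical; the point is which entries the model still sees on the next turn.

```python
Message = tuple[str, str]  # assumed shape: (role, text)


def rewind(history: list[Message], keep: int, prompt: str) -> list[Message]:
    """Hypothetical helper: keep the first `keep` messages, then re-prompt."""
    return history[:keep] + [("user", prompt)]


history: list[Message] = [
    ("user", "add retry logic"),
    ("tool", "contents of five files"),
    ("assistant", "trying approach A"),
    ("tool", "approach A failed"),
]

# Correcting appends, so the failed attempt stays in context.
corrected = history + [("user", "that didn't work, try B instead")]

# Rewinding keeps the file reads and drops the failed attempt.
rewound = rewind(history, keep=2, prompt="Don't use approach A. Go straight to B.")

print(len(corrected), len(rewound))  # 5 3
```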

You can also use “summarize from here” or the /rewind slash command to have Claude summarize what it learned and write a handoff message: a note from its future self, which tried something that didn’t work, to the earlier iteration of Claude.
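
The handoff idea can be sketched as summarizing only the tail of the history instead of discarding it. The function names, the "LESSON:" tag, and the stub that collects tagged lines are assumptions standing in for the model's own summary.

```python
from typing import Callable


def summarize_from(
    history: list[str], index: int, summarize: Callable[[list[str]], str]
) -> list[str]:
    """Hypothetical helper: keep history[:index], replace the rest with a handoff."""
    return history[:index] + [summarize(history[index:])]


def stub_handoff(tail: list[str]) -> str:
    # Assumption: useful findings are tagged "LESSON: " so a stub can pick them out.
    prefix = "LESSON: "
    lessons = [line[len(prefix):] for line in tail if line.startswith(prefix)]
    return "Handoff: " + "; ".join(lessons)


history = [
    "read five files",
    "long stack trace",
    "LESSON: foo does not expose that",
    "more failing test output",
]
result = summarize_from(history, index=1, summarize=stub_handoff)
print(result)  # ['read five files', 'Handoff: foo does not expose that']
```

The early file reads survive verbatim, and the failed attempt is reduced to the one finding worth keeping.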

Compacting vs. launching a fresh session

Once a session gets long, you have two ways to shed extraneous context: /compact or /clear (and start fresh). They feel similar but behave very differently.

/compact asks the model to summarize the conversation so far, then replaces the history with that summary. It's lossy, but you don't have to write anything yourself, and Claude may be more thorough than you would be about including important learnings or files. You can also steer it by passing instructions (/compact focus on the auth refactor, drop the test debugging).

With /clear, you write down what matters ("we're refactoring the auth middleware, the constraint is X, the files that matter are A and B, we've ruled out approach Y") and start clean. It's more work, but the resulting context is exactly what you decided was relevant.
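
The core difference is who authors the new context. This sketch models both under loose assumptions: a keyword filter stands in for the model's steered summary, and the function names, parameters, and sample history are all hypothetical.

```python
def compact(history: list[str], focus: str) -> list[str]:
    """Derived from the history; you only supply a hint."""
    # Assumption: a keyword match stands in for the model's summarization.
    kept = [line for line in history if focus in line]
    return ["Summary: " + "; ".join(kept)]


def clear(goal: str, constraint: str, files: list[str], ruled_out: str) -> list[str]:
    """Takes no history at all; the brief you write is the whole context."""
    return [
        f"Goal: {goal}. Constraint: {constraint}. "
        f"Files: {', '.join(files)}. Ruled out: {ruled_out}."
    ]


history = ["auth: moved token check", "test debugging output", "auth: renamed handler"]

compacted = compact(history, focus="auth")
fresh = clear("refactor the auth middleware", "X", ["A", "B"], "approach Y")

print(compacted)  # ['Summary: auth: moved token check; auth: renamed handler']
print(fresh[0])
```

Note the signatures: compact reads the history and can surface details you forgot, while clear can only contain what you typed.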

What causes a bad autocompact?

If you run a lot of long sessions, you may have noticed that some compactions turn out particularly badly. We’ve often found that this happens when the model can’t predict the direction your work is going.

For example, suppose autocompact fires after a long debugging session and summarizes the investigation, and your next message is "now fix that other warning we saw in bar.ts."

Because the session was focused on debugging, that other warning may have been dropped from the summary.

Context rot makes this worse: the model is at its least intelligent point exactly when it compacts. With one million tokens of context, you have more time to run /compact proactively with a description of what you want to do next.
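
A toy model of this failure, assuming the summarizer keeps only the session's dominant topic unless told otherwise. The topic tags, the notes, and the keep_topics parameter are invented for illustration; a real summary is far more nuanced.

```python
from collections import Counter


def compact(notes: list[tuple[str, str]], keep_topics: tuple[str, ...] = ()) -> list[str]:
    """Hypothetical summarizer over (topic, text) notes."""
    # Assumption: with no hint, only the most frequent topic looks important.
    dominant, _ = Counter(topic for topic, _ in notes).most_common(1)[0]
    keep = {dominant, *keep_topics}
    return [text for topic, text in notes if topic in keep]


notes = [
    ("debugging", "reproduced the crash"),
    ("warning", "warning in bar.ts"),
    ("debugging", "found the root cause"),
    ("debugging", "patched the handler"),
]

automatic = compact(notes)                            # no idea what comes next
proactive = compact(notes, keep_topics=("warning",))  # steered by your hint

print("warning in bar.ts" in automatic)  # False
print("warning in bar.ts" in proactive)  # True
```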

Subagents and fresh context windows

Subagents tend to work well when you know in advance that a chunk of work will produce a lot of intermediate output you won't need again.

When Claude spawns a subagent via the Agent tool, that subagent gets its own fresh context window. It can do as much work as it needs to, and then synthesize its results so only the final report comes back to the parent.

The mental test we use at Anthropic: will I need this tool output again, or just the conclusion?
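
A minimal sketch of that isolation, using a codebase search as the delegated work. The run_subagent function and the sample files are hypothetical and do not represent the Agent tool's interface; a local list simply plays the role of the child's context window.

```python
def run_subagent(task: str, files: dict[str, str], needle: str) -> str:
    """Hypothetical subagent: reads everything, returns only a short report."""
    child_context = [task]  # fresh window, separate from the parent's
    hits = []
    for name, text in files.items():
        child_context.append(text)  # intermediate output stays with the child
        if needle in text:
            hits.append(name)
    # Only this string is returned; child_context is discarded.
    return f"Read {len(child_context) - 1} files; '{needle}' found in: {', '.join(hits)}"


# Made-up codebase with bulky file contents.
files = {
    "auth.ts": "verifyToken(req)\n" * 500,
    "db.ts": "query(sql)\n" * 500,
    "routes.ts": "verifyToken(ctx)\n" * 500,
}

parent_context = ["where is verifyToken used?"]
parent_context.append(run_subagent("search the codebase", files, "verifyToken"))
print(parent_context[-1])  # Read 3 files; 'verifyToken' found in: auth.ts, routes.ts
```

The parent gains one line instead of three files, which is the right trade only if you won't need those files again.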

Claude Code will call subagents automatically, but you can also ask for one explicitly. For example:

  • “Spin up a subagent to verify the result of this work based on the following spec file”
  • “Spin off a subagent to read through this other codebase and summarize how it implemented the auth flow, then implement it yourself in the same way”
  • “Spin off a subagent to write the docs on this feature based on my git changes”

Putting it together

To help you choose a context management feature, this table outlines common situations, which tool to reach for, and why.

| Situation | Consider reaching for | Why |
| --- | --- | --- |
| Same task, context is still relevant | Continue | Everything in the window is still load-bearing; don't pay to rebuild it. |
| Claude went down a wrong path | Rewind (double-Esc) | Keep the useful file reads, drop the failed attempt, re-prompt with what you learned. |
| Mid-task but the session is bloated with stale debugging/exploration | /compact <hint> | Low effort; Claude decides what mattered. Steer it with instructions if needed. |
| Starting a genuinely new task | /clear | Zero rot; you control exactly what carries forward. |
| Next step will generate lots of output you'll only need the conclusion from (codebase search, verification, doc writing) | Subagent | Intermediate tool noise stays in the child's context; only the result comes back. |
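
These situations can also be read as a short checklist to run at the end of each turn. The suggest function and its flags are hypothetical, and the order of the checks is an assumption, since several situations can apply at once.

```python
def suggest(
    new_task: bool = False,
    wrong_path: bool = False,
    noisy_next_step: bool = False,
    bloated: bool = False,
) -> str:
    """Hypothetical checklist; the precedence of the checks is an assumption."""
    if new_task:
        return "/clear"    # you decide what carries forward
    if wrong_path:
        return "rewind"    # keep the reads, drop the failed attempt
    if noisy_next_step:
        return "subagent"  # intermediate output stays in the child's context
    if bloated:
        return "/compact"  # add a hint about what comes next
    return "continue"      # the context is still load-bearing


print(suggest())                               # continue
print(suggest(wrong_path=True, bloated=True))  # rewind
```

Rewinding is checked before compacting here because dropping a failed attempt often removes much of the bloat on its own.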

We look forward to seeing what you build.

Get started with Claude Code today.

About the author: Thariq Shihipar is a member of technical staff at Anthropic, working on Claude Code.

Using Claude Code: session management and 1M context | Claude by Anthropic