Using CLAUDE.md files: Customizing Claude Code for your codebase

A practical guide for using CLAUDE.md files to optimize your use of Claude Code.

  • Product: Claude Code
  • Date: November 25, 2025
  • Reading time: 13 min

If you use AI coding agents, you face a familiar challenge: how do you give them enough context to understand your architecture, conventions, and workflows without repeating yourself?

The problem compounds as your codebase grows. Complex module relationships, domain-specific patterns, and team conventions are hard to infer from the code alone. You end up explaining the same architectural decisions, testing requirements, and code style preferences at the start of every conversation.

A CLAUDE.md file solves this by giving Claude persistent context about your project. Think of it as a configuration file that Claude automatically incorporates into every conversation, so it starts each session knowing your project structure, coding standards, and preferred workflows.

In this article, we walk through how to structure your CLAUDE.md and share best practices and tips for getting the most out of Claude Code.

What is a CLAUDE.md file?

CLAUDE.md is a special configuration file that provides Claude with project-specific context. You can place it in your repository root to share it with your team, in parent directories for monorepo setups, or in your home folder to apply it to all of your projects.
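
Because a file can sit at any of these levels, it helps to see which ones exist for a given working directory. Here is a minimal sketch that lists them. It assumes the home-folder copy lives at ~/.claude/CLAUDE.md, and find_claude_md is a hypothetical helper, not Claude Code's own lookup logic.

```python
from pathlib import Path


def find_claude_md(start: Path, home: Path) -> list[Path]:
    """Hypothetical helper: list existing CLAUDE.md files, broadest scope first."""
    start = start.resolve()
    # Assumption: the user-level file lives at ~/.claude/CLAUDE.md.
    candidates = [home / ".claude" / "CLAUDE.md"]
    # Path.parents yields the nearest parent first, so reverse it to go outermost-in.
    for directory in [*reversed(start.parents), start]:
        candidates.append(directory / "CLAUDE.md")
    return [path for path in candidates if path.is_file()]


if __name__ == "__main__":
    for found in find_claude_md(Path.cwd(), Path.home()):
        print(found)
```

Run from a package inside a monorepo, this would list your personal file, the repository-level file, and the package-level file, if each exists.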

Here’s an example CLAUDE.md that you might have in your repository:

# Project Context

When working with this codebase, prioritize readability over cleverness. Ask clarifying questions before making architectural changes.

## About This Project

FastAPI REST API for user authentication and profiles. Uses SQLAlchemy for database operations and Pydantic for validation.

## Key Directories

- `app/models/` - database models
- `app/api/` - route handlers
- `app/core/` - configuration and utilities

## Standards

- Type hints required on all functions
- pytest for testing (fixtures in `tests/conftest.py`)
- PEP 8 with 100 character lines

## Common Commands
```bash
uvicorn app.main:app --reload  # dev server
pytest tests/ -v               # run tests
```

## Notes

All routes use `/api/v1` prefix. JWT tokens expire after 24 hours.

A well-configured CLAUDE.md changes how Claude works with your project. The file serves several purposes: providing architectural context, establishing workflows, and connecting Claude to your development tools. Each addition should solve a real problem you have encountered, not a theoretical concern about what Claude might need.

This file can document common bash commands, core utilities, code style guidelines, testing instructions, repository conventions, developer environment setup, and project-specific warnings. There is no required format. We recommend keeping it concise and human-readable: treat it like documentation that both humans and Claude need to understand quickly.

Your CLAUDE.md file becomes part of Claude's system prompt. Every conversation starts with this context already loaded, eliminating the need to explain basic project information repeatedly.

Getting started with /init

Creating a CLAUDE.md from scratch can feel daunting, especially in an unfamiliar codebase.

The /init command automates this process by analyzing your project and generating a starter configuration.

Run /init in any Claude Code session:

cd your-project
claude
/init

Claude examines your codebase (package files, existing documentation, configuration files, and code structure) and then generates a CLAUDE.md tailored to your project. The generated file typically includes the build commands, test instructions, key directories, and coding conventions it detected.

Think of /init as a starting point, not a finished product. The generated CLAUDE.md captures obvious patterns but may miss nuances specific to your workflow. Review what Claude produces and refine it based on your team's actual practices.
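
To see why a generated draft needs review, consider what can be read off the file system alone. This toy sketch is not how /init works internally; the marker-to-command table, the skip list, and draft_claude_md are all hypothetical.

```python
from pathlib import Path

# Hypothetical mapping from a marker file to commands it often implies.
MARKERS = {
    "pyproject.toml": ["pytest"],
    "package.json": ["npm install", "npm test"],
    "Makefile": ["make"],
}
# Hypothetical list of directories that add noise to a project map.
SKIP = {"node_modules", "__pycache__"}


def draft_claude_md(root: Path) -> str:
    """Hypothetical helper: build a draft from top-level files and folders only."""
    commands = [
        command
        for marker, candidates in MARKERS.items()
        if (root / marker).is_file()
        for command in candidates
    ]
    directories = sorted(
        entry.name
        for entry in root.iterdir()
        if entry.is_dir() and not entry.name.startswith(".") and entry.name not in SKIP
    )
    lines = ["# Project Context", "", "## Key Directories"]
    lines += [f"- `{name}/`" for name in directories]
    lines += ["", "## Common Commands"]
    lines += [f"- `{command}`" for command in commands]
    return "\n".join(lines) + "\n"


if __name__ == "__main__":
    print(draft_claude_md(Path.cwd()))
```

Directories and likely commands fall out easily. Anything your team agreed on but never wrote down leaves no trace in the repository, so you have to add it yourself.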

You can also use /init on existing projects that already have a CLAUDE.md. Claude will review the current file and suggest improvements based on what it learns from exploring your codebase.

After running /init, consider these next steps:

  • Review the generated content for accuracy
  • Add workflow instructions Claude couldn't infer (branch naming conventions, deployment processes, code review requirements)
  • Remove generic guidance that doesn't apply to your project
  • Commit the file to version control so your team benefits
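
Part of the accuracy review can be scripted. Here is a small sketch that flags paths mentioned in CLAUDE.md that do not exist on disk. It assumes paths are written in backticks and are relative to the repository root; missing_paths is a hypothetical name.

```python
import re
from pathlib import Path

# Matches single-backtick spans that contain no whitespace, such as `app/api/`.
BACKTICKED = re.compile(r"`([^`\s]+)`")


def missing_paths(text: str, root: Path) -> list[str]:
    """Hypothetical helper: return backticked relative paths that do not exist."""
    missing = []
    for token in BACKTICKED.findall(text):
        # Assumption: a relative path contains a slash; skip routes and URLs.
        is_relative_path = (
            "/" in token and not token.startswith("/") and "://" not in token
        )
        if is_relative_path and not (root / token).exists():
            missing.append(token)
    return missing


if __name__ == "__main__":
    claude_md = Path("CLAUDE.md")
    if claude_md.is_file():
        for path in missing_paths(claude_md.read_text(encoding="utf-8"), Path(".")):
            print(f"Not found: {path}")
```

The same check stays useful later, when a refactor moves a directory and the file falls out of date.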

The /init command works well for getting oriented quickly, but the real value comes from iterating on the generated file over time. As you work with Claude Code, use the # key to add instructions you find yourself repeating. These additions accumulate into a CLAUDE.md that reflects how your team actually works.

How to structure your CLAUDE.md

The following sections show you how to structure content for maximum impact: navigating complex architectures, tracking progress on multi-step tasks, integrating custom tools, and preventing rework through consistent workflows.

Give Claude a map

Explaining your project architecture, key libraries, and coding style becomes tedious when you do it for every new task. Claude should know how your codebase is structured without being reminded each time.

Add a project summary and high-level directory structure to your CLAUDE.md. This gives Claude immediate orientation when navigating your codebase.

A simple tree output showing key directories helps Claude understand where different components live:

.
├── main.py
├── logs
│   └── application.log
└── modules
    ├── cli.py
    ├── logging_utils.py
    ├── media_handler.py
    └── player.py

Include information about your main dependencies, architectural patterns, and any non-standard organizational choices. If you use domain-driven design, microservices, or specific frameworks, document that. Claude uses this map to make better decisions about where to find code and where to make changes.
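
If you want to regenerate the directory map as the project changes, a short script can do it. This is a minimal sketch; the tree function, the ignore list, and the default depth of two levels are illustrative assumptions you should adjust to your repository.

```python
from pathlib import Path

# Assumption: these names are noise for a high-level map.
IGNORED = {".git", ".venv", "__pycache__", "node_modules"}


def tree(root: Path, depth: int = 2, prefix: str = "") -> list[str]:
    """Hypothetical helper: render root as tree lines, at most depth levels deep."""
    if depth == 0:
        return []
    entries = sorted(entry for entry in root.iterdir() if entry.name not in IGNORED)
    lines = []
    for index, entry in enumerate(entries):
        is_last = index == len(entries) - 1
        connector = "└── " if is_last else "├── "
        lines.append(prefix + connector + entry.name)
        if entry.is_dir():
            # Keep the vertical guide only while more siblings follow.
            extension = "    " if is_last else "│   "
            lines.extend(tree(entry, depth - 1, prefix + extension))
    return lines
```

Call tree(Path(".")) from the repository root, join the lines with newlines, and paste the result into CLAUDE.md. The depth limit keeps the map at the level of orientation rather than a full file listing.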

Connect Claude to your tools

Claude inherits your development environment, but it needs guidance on which custom tools and scripts to use. Your team likely has specialized utilities for deployment, testing, or code generation that Claude should know about.

Document your custom tools in CLAUDE.md with usage examples. Include tool names, basic usage patterns, and when to invoke them. If your tool provides help documentation through a --help flag, mention that so Claude knows to check it. For complex tools, add examples of common invocations your team uses regularly.
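
One way to keep such an entry accurate is to build it from the tool's own argument parser. In this sketch, deploy.py, its arguments, and claude_md_entry are all hypothetical; the point is that each documented invocation is parsed before it is written down.

```python
import argparse
import shlex


def build_parser() -> argparse.ArgumentParser:
    """Parser for a hypothetical in-house script; argparse adds --help automatically."""
    parser = argparse.ArgumentParser(prog="deploy.py", description="Deploy the service.")
    parser.add_argument("environment", choices=["staging", "production"])
    parser.add_argument("--dry-run", action="store_true", help="print the plan only")
    return parser


def claude_md_entry(parser: argparse.ArgumentParser, when: str, examples: list[str]) -> str:
    """Hypothetical helper: render the name, when to use it, and checked examples."""
    lines = [
        f"### {parser.prog}",
        f"- When to use: {when}",
        f"- Run `{parser.prog} --help` for all options",
    ]
    for example in examples:
        # parse_args exits with an error if the example no longer matches the tool.
        parser.parse_args(shlex.split(example))
        lines.append(f"- Example: `{parser.prog} {example}`")
    return "\n".join(lines)


if __name__ == "__main__":
    print(claude_md_entry(build_parser(), "after tests pass", ["staging --dry-run"]))
```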

Claude functions as an MCP (Model Context Protocol) client, connecting to MCP servers that extend its capabilities. Configure these through project settings, global configuration, or checked-in .mcp.json files. The --mcp-debug flag helps troubleshoot connection issues when tools don't appear as expected.
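
As a rough illustration of the checked-in option, this sketch adds a server to .mcp.json without disturbing existing entries. It assumes the file has a top-level mcpServers object whose entries take command and args fields; confirm the schema against the current documentation. The add_mcp_server helper is hypothetical.

```python
import json
from pathlib import Path


def add_mcp_server(config_path: Path, name: str, command: str, args: list[str]) -> dict:
    """Hypothetical helper: add or replace one server entry and keep the rest."""
    config = {}
    if config_path.exists():
        config = json.loads(config_path.read_text(encoding="utf-8"))
    # Assumption: servers are listed by name under a top-level "mcpServers" key.
    servers = config.setdefault("mcpServers", {})
    servers[name] = {"command": command, "args": args}
    config_path.write_text(json.dumps(config, indent=2) + "\n", encoding="utf-8")
    return config
```

A call might look like add_mcp_server(Path(".mcp.json"), "team-tools", "python", ["tools/mcp_server.py"]), where the server name and script path are placeholders. Because the file is checked in, keep credentials out of it.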

For example, if you have a Slack MCP server configured for your organization and you need Claude to understand how to use it, include something like this in CLAUDE.md:

### Slack MCP
- Posts to #dev-notifications channel only
- Use for deployment notifications and build failures
- Do not use for individual PR updates (those go through GitHub webhooks)
- Rate limited to 10 messages per hour

Learn more about MCP fundamentals and best practices.

For more information on setting permissions for Claude Code, see the settings.json documentation at code.claude.com.

Define standard workflows

When Claude jumps straight into code changes without planning, the result is often rework. Claude might implement a solution that misses requirements, choose the wrong architectural approach, or break existing functionality.

You need Claude to think before acting. Define standard workflows in your CLAUDE.md that Claude should follow for different types of tasks. A solid default workflow addresses four questions before making changes:

  1. Is this a question about current state that requires investigation first?
  2. Does this need a detailed plan before implementation?
  3. What additional information is missing?
  4. How will effectiveness be tested?

Specific workflows might include explore-plan-code-commit for features, test-driven development for algorithmic work, or visual iteration for UI changes. Document your testing requirements, commit message format, and any approval steps. When Claude knows your workflow upfront, it structures work to match your team's actual process rather than guessing.

An example workflow instruction might be:

1) Before modifying code in the following locations: X, Y, Z
	- Consider how it might affect A, B, C
	- Construct an implementation plan
	- Develop a test plan that will validate the following functions...
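
The rule behind an instruction like this is a lookup from locations to the areas they affect. Here is a minimal sketch of that lookup, which you could use to check a change yourself. The locations, the affected areas, and affected_areas are hypothetical stand-ins for your own list.

```python
from pathlib import PurePosixPath

# Hypothetical mapping: protected location -> areas a change there may affect.
PROTECTED = {
    "app/models": ["database schema", "API responses"],
    "app/core": ["configuration", "authentication"],
}


def affected_areas(changed_files: list[str]) -> list[str]:
    """Hypothetical helper: list the areas a plan should cover, sorted and unique."""
    areas = set()
    for name in changed_files:
        parents = PurePosixPath(name).parents
        for location, impacts in PROTECTED.items():
            # Compare whole path components so "app/core_utils" does not match "app/core".
            if PurePosixPath(location) in parents:
                areas.update(impacts)
    return sorted(areas)


if __name__ == "__main__":
    print(affected_areas(["app/models/user.py", "README.md"]))
```

The lines printed by git diff --name-only make a natural input. A non-empty result means the change needs an implementation plan and a test plan first.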

Additional tips for working with Claude Code

Beyond configuring your CLAUDE.md file, three additional techniques improve how you work with Claude Code.

Keep context fresh

A long Claude Code session accumulates irrelevant context. File contents from earlier tasks, command outputs that no longer matter, and tangential conversations fill Claude's context window. As the signal-to-noise ratio drops, Claude struggles to stay focused on the current task.

Use /clear between distinct tasks to reset the context window. This removes the accumulated history but keeps your CLAUDE.md configuration, so Claude approaches the next problem with fresh context. Think of it as closing one work session and opening another.

When you finish debugging authentication and switch to implementing a new API endpoint, clear the context. The authentication details no longer matter and distract from the new work.
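
A toy model makes the signal-to-noise argument concrete. The Session class and every token count here are made up for illustration; they are not measurements or a description of Claude Code's internals.

```python
from dataclasses import dataclass, field


@dataclass
class Session:
    """Hypothetical model: fixed CLAUDE.md context plus per-task history."""

    claude_md_tokens: int
    history: list[tuple[str, int]] = field(default_factory=list)

    def add(self, task: str, tokens: int) -> None:
        self.history.append((task, tokens))

    def clear(self) -> None:
        # Stands in for /clear: history is dropped, CLAUDE.md stays.
        self.history.clear()

    def relevant_share(self, task: str) -> float:
        """Fraction of the context that is CLAUDE.md or belongs to this task."""
        relevant = sum(tokens for name, tokens in self.history if name == task)
        total = sum(tokens for _, tokens in self.history)
        return (self.claude_md_tokens + relevant) / (self.claude_md_tokens + total)


if __name__ == "__main__":
    session = Session(claude_md_tokens=1_000)  # illustrative sizes only
    session.add("auth-debugging", 15_000)
    session.add("new-endpoint", 4_000)
    print(session.relevant_share("new-endpoint"))  # 0.25

    session.clear()
    session.add("new-endpoint", 4_000)
    print(session.relevant_share("new-endpoint"))  # 1.0
```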

Use subagents for distinct phases

Long conversations accumulate context that interferes with new tasks. Say you've debugged a complex authentication flow, and now you need a security review of that same code. The debugging details color Claude's security analysis and can cause it to overlook issues or focus on concerns you have already resolved.

Tell Claude to use a subagent for each distinct phase of work. Subagents maintain isolated context, so information from earlier tasks does not interfere with new analysis. After implementing a payment processor, instruct Claude to "use a subagent to perform a security review of that code" rather than continuing in the same conversation.

Subagents work best for multistep workflows where each phase requires different perspectives. Implementation needs architectural context and feature requirements; security review needs fresh eyes focused solely on vulnerabilities. Context separation keeps both analyses sharp.
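
If you run the same review phase often, you may want a reusable definition for it. This sketch assumes project subagents are markdown files in .claude/agents/ with name, description, and tools fields in YAML frontmatter; check the current documentation for the exact format. The write_subagent helper, the security-reviewer name, and its prompt are hypothetical.

```python
import tempfile
from pathlib import Path


def write_subagent(
    project: Path, name: str, description: str, tools: list[str], prompt: str
) -> Path:
    """Hypothetical helper: write a subagent definition and return its path."""
    # Assumption: definitions live in .claude/agents/ and use YAML frontmatter.
    path = project / ".claude" / "agents" / f"{name}.md"
    path.parent.mkdir(parents=True, exist_ok=True)
    # Values are written unquoted, so keep them free of YAML special characters.
    header = [
        "---",
        f"name: {name}",
        f"description: {description}",
        "tools: " + ", ".join(tools),
        "---",
    ]
    path.write_text("\n".join(header) + "\n\n" + prompt + "\n", encoding="utf-8")
    return path


if __name__ == "__main__":
    # The demo writes to a temporary folder; pass your project root for real use.
    with tempfile.TemporaryDirectory() as folder:
        created = write_subagent(
            Path(folder),
            "security-reviewer",
            "Reviews finished code for vulnerabilities",
            ["Read", "Grep", "Glob"],
            "Review the given code for vulnerabilities only. Do not edit files.",
        )
        print(created.read_text(encoding="utf-8"))
```

Limiting the reviewer to read-only tools matches its role: it reports findings and leaves the changes to the implementation phase.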

Create custom commands

Repetitive prompts waste time. You find yourself typing "review this code for security issues" or "analyze this for performance problems" over and over, and each time you have to remember the exact phrasing that gets good results.

Custom slash commands store these prompts as markdown files in your .claude/commands/ directory. Create a file named performance-optimization.md containing your preferred performance optimization prompt, and it becomes available as /performance-optimization in any conversation in that project. Commands accept arguments through $ARGUMENTS or numbered placeholders like $1 and $2, so you can pass specific files or parameters.

For example, performance-optimization.md might look like this:

# Performance Optimization

Analyze the provided code for performance bottlenecks and optimization opportunities. Conduct a thorough review covering:

## Areas to Analyze

### Database & Data Access
- N+1 query problems and missing eager loading
- Lack of database indexes on frequently queried columns
- Inefficient joins or subqueries
- Missing pagination on large result sets
- Absence of query result caching
- Connection pooling issues

### Algorithm Efficiency
- Time complexity issues (O(n²) or worse when better exists)
- Nested loops that could be optimized
- Redundant calculations or repeated work
- Inefficient data structure choices
- Missing memoization or dynamic programming opportunities

### Memory Management
- Memory leaks or retained references
- Loading entire datasets when streaming is possible
- Excessive object instantiation in loops
- Large data structures kept in memory unnecessarily
- Missing garbage collection opportunities

### Async & Concurrency
- Blocking I/O operations that should be async
- Sequential operations that could run in parallel
- Missing Promise.all() or concurrent execution patterns
- Synchronous file operations
- Unoptimized worker thread usage

### Network & I/O
- Excessive API calls (missing request batching)
- No response caching strategy
- Large payloads without compression
- Missing CDN usage for static assets
- Lack of connection reuse

### Frontend Performance
- Render-blocking JavaScript or CSS
- Missing code splitting or lazy loading
- Unoptimized images or assets
- Excessive DOM manipulations or reflows
- Missing virtualization for long lists
- No debouncing/throttling on expensive operations

### Caching
- Missing HTTP caching headers
- No application-level caching layer
- Absence of memoization for pure functions
- Static assets without cache busting

## Output Format

For each issue identified:
1. **Issue**: Describe the performance problem
2. **Location**: Specify file/function/line numbers
3. **Impact**: Rate severity (Critical/High/Medium/Low) and explain expected performance degradation
4. **Current Complexity**: Include time/space complexity where applicable
5. **Recommendation**: Provide specific optimization strategy
6. **Code Example**: Show optimized version when possible
7. **Expected Improvement**: Quantify performance gains if measurable

If code is well-optimized:
- Confirm optimization status
- List performance best practices properly implemented
- Note any minor improvements possible

**Code to review:**
```
$ARGUMENTS
```
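
The placeholders behave like simple template substitution. This sketch approximates the idea so you can preview a prompt; it is not Claude Code's implementation. $ARGUMENTS receives the whole argument string, $0 is the first argument and $1 the second, arguments split on shell-style quoting, and a numbered placeholder with no matching argument stays unchanged. The expand function is hypothetical.

```python
import re
import shlex

# Matches $ARGUMENTS or a numbered placeholder such as $1.
PLACEHOLDER = re.compile(r"\$(ARGUMENTS|\d+)")


def expand(template: str, raw_args: str) -> str:
    """Hypothetical helper: fill a command template with the typed arguments."""
    # Positional arguments follow shell-style quoting rules.
    positional = shlex.split(raw_args)

    def substitute(match: re.Match) -> str:
        key = match.group(1)
        if key == "ARGUMENTS":
            return raw_args
        index = int(key)  # $0 refers to the first argument, $1 to the second.
        return positional[index] if index < len(positional) else match.group(0)

    return PLACEHOLDER.sub(substitute, template)


if __name__ == "__main__":
    print(expand("Review $0 for $1 issues", "app/api/users.py caching"))
    # Review app/api/users.py for caching issues
```

Use $ARGUMENTS when the command takes one free-form input, and numbered placeholders when each argument has its own role in the prompt.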

You don't need to write custom command files manually. Ask Claude to create them for you:

Create a custom slash command called /performance-optimization that analyzes code for database query issues, algorithm efficiency, memory management, and caching opportunities.

Claude will write the markdown file to .claude/commands/performance-optimization.md, and the command will be available immediately.

Start simple, expand deliberately

It's tempting to create a comprehensive CLAUDE.md right away. Resist that urge.

CLAUDE.md is added to Claude Code's context in every conversation, so every line takes up room that the task itself could use. Keep it concise. One option is to break information into separate markdown files and reference them from CLAUDE.md.
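
Once the content is split, it is worth checking that the references resolve and how much text they point to. This sketch assumes references are written as @path/to/file.md relative to CLAUDE.md and uses word count as a rough proxy for size; word_counts is a hypothetical helper.

```python
import re
from pathlib import Path
from typing import Optional

# Assumption: references look like @docs/testing.md at the start of a word.
REFERENCE = re.compile(r"(?<!\S)@([\w./-]+\.md)\b")


def word_counts(claude_md: Path) -> dict[str, Optional[int]]:
    """Hypothetical helper: words per file, with None for a broken reference."""
    text = claude_md.read_text(encoding="utf-8")
    counts: dict[str, Optional[int]] = {claude_md.name: len(text.split())}
    for reference in REFERENCE.findall(text):
        target = claude_md.parent / reference
        if target.is_file():
            counts[reference] = len(target.read_text(encoding="utf-8").split())
        else:
            counts[reference] = None
    return counts


if __name__ == "__main__":
    if Path("CLAUDE.md").is_file():
        for name, words in word_counts(Path("CLAUDE.md")).items():
            print(name, "missing" if words is None else f"{words} words")
```

If referenced files are loaded automatically, their size counts toward the same context budget, so look at the total rather than at CLAUDE.md alone.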

Don't include sensitive information such as API keys, credentials, database connection strings, or details of security vulnerabilities, especially if you commit the file to version control. Since CLAUDE.md becomes part of Claude's system prompt, treat it as documentation that could be shared publicly.
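
A quick pattern check before committing can catch the most obvious slips. This is a minimal sketch with three illustrative patterns and a hypothetical scan function; it will miss many kinds of secrets and does not replace a dedicated scanner or a human review.

```python
import re
from pathlib import Path

# Illustrative patterns only; real secrets take many other forms.
PATTERNS = {
    "connection string": re.compile(r"\b\w+://[^\s:/@]+:[^\s@]+@"),
    "assigned secret": re.compile(
        r"(api[_-]?key|secret|token|password)\w*\s*[:=]\s*\S{8,}", re.IGNORECASE
    ),
    "private key": re.compile(r"-----BEGIN [A-Z ]*PRIVATE KEY-----"),
}


def scan(text: str) -> list[tuple[int, str]]:
    """Hypothetical helper: return (line number, label) for each suspicious match."""
    return [
        (number, label)
        for number, line in enumerate(text.splitlines(), start=1)
        for label, pattern in PATTERNS.items()
        if pattern.search(line)
    ]


if __name__ == "__main__":
    if Path("CLAUDE.md").is_file():
        for number, label in scan(Path("CLAUDE.md").read_text(encoding="utf-8")):
            print(f"CLAUDE.md line {number}: possible {label}")
```

The report gives the line number and label but not the matched text, so the check does not copy a secret into your logs.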

Make CLAUDE.md work for you

CLAUDE.md files turn Claude Code from a general-purpose assistant into a tool configured for your codebase. Start simple, with the basic project structure and build instructions, then expand based on actual friction points in your workflow.

The most effective CLAUDE.md files solve real problems: they document the commands you type repeatedly, capture the architectural context that takes ten minutes to explain, and establish workflows that prevent rework. Your file should reflect how your team actually develops software, not theoretical best practices that sound good but don't match reality.

Treat customization as an ongoing practice rather than a one-time setup task. Projects change, teams learn better patterns, and new tools enter your workflow. A well-maintained CLAUDE.md evolves with your codebase, continuously reducing the friction of working with AI assistance on complex software.

Get started with Claude Code today.