Using Claude Opus 5.5 as your daily driver for knowledge work

Opus 5.5 is the default model in Claude on Pro, Max, Ultra, and Team plans. Here's how it compares with our other models, and how to get the most from it for knowledge work.

  • Date: November 12, 2026
  • Reading time: 12 min

Claude Opus 5.5 is now the default model in Claude on Pro, Max, Ultra, and Team plans. We recommend it as your daily driver for knowledge work, meaning the model you leave selected when you work with Claude on research, analysis, and writing, or on producing memos, reports, spreadsheets, and decks.

If you or your team have been using Sonnet for daily work and saving Opus for heavy analysis or complex projects, it’s worth reconsidering that split. A more capable model can finish a task with less work, and using fewer tokens can offset much of its higher price per token.
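
A rough way to see the trade-off is to compare cost per task instead of price per token. The symbols here are ours, for illustration only: $p$ is a price per token, $n$ is a token count, $k$ is how many times more the capable model charges per token, and $r$ is the fraction of tokens it needs for the same task. This sketch assumes $k$ and $r$ are the same for input and output.

$$
C_{\text{base}} = p_{\text{in}}\,n_{\text{in}} + p_{\text{out}}\,n_{\text{out}},
\qquad
C_{\text{capable}} = (k\,p_{\text{in}})(r\,n_{\text{in}}) + (k\,p_{\text{out}})(r\,n_{\text{out}}) = k\,r\,C_{\text{base}}
$$

The two models cost the same per task when $r = 1/k$. Opus 5.5's listed input and output prices are both twice Sonnet 5.5's, so $k = 2$: under these assumptions, using half the tokens breaks even, and a hypothetical $r = 0.75$ makes the task cost 1.5 times as much rather than twice as much.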

Here's how the current models compare:

How our models compare for knowledge work

| Model | Use it for | Price per million tokens (input / output)* | Relative speed |
| --- | --- | --- | --- |
| Claude Haiku 5.5 | Quick lookups and high-volume work where speed matters most | $0.10 / $0.50 | Fastest |
| Claude Sonnet 5.5 | Quick, well-scoped tasks, and polished documents, slides, and spreadsheets from a clear brief | $2 / $10 | Fast |
| Claude Opus 5.5 | Most knowledge work: research, analysis, and finished docs, decks, and spreadsheets that need judgment | $4 / $20 | Moderate |
| Claude Fable 5.2 | The most ambitious, open-ended technical work, in fields like coding, finance, and the sciences | $8 / $40 | Moderate |

*Prices are for usage billed by the token (see the model comparison). Haiku 5.5's prices apply to prompts up to 100k tokens; longer prompts cost $0.50 / $2.50 per million tokens. On Pro, Max, Ultra, and Team plans, higher-priced models use your limits faster. Outside limited-time launch offers, Pro plans and standard seats on Team and seat-based Enterprise plans don’t include Fable 5.2 in their limits, so it runs on usage credits.
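
If you're billed by the token, the listed prices turn into a per-request estimate with a little arithmetic. This is a minimal sketch: the dictionary keys and the `request_cost` helper are hypothetical labels rather than API identifiers, and it assumes 100k means exactly 100,000 tokens and that Haiku's long-prompt rate applies to the whole request.

```python
# USD per million tokens as (input, output), from the comparison table.
# The keys are hypothetical labels, not API model identifiers.
PRICES = {
    "haiku-5.5": (0.10, 0.50),
    "sonnet-5.5": (2.00, 10.00),
    "opus-5.5": (4.00, 20.00),
    "fable-5.2": (8.00, 40.00),
}
HAIKU_LONG_PROMPT_PRICES = (0.50, 2.50)
HAIKU_PROMPT_LIMIT = 100_000  # Assumption: "100k" means exactly 100,000 tokens.


def request_cost(model: str, input_tokens: int, output_tokens: int) -> float:
    """Hypothetical helper: estimate the USD cost of one request."""
    input_price, output_price = PRICES[model]
    # Assumption: the long-prompt rate covers every token in the request.
    if model == "haiku-5.5" and input_tokens > HAIKU_PROMPT_LIMIT:
        input_price, output_price = HAIKU_LONG_PROMPT_PRICES
    return (input_tokens * input_price + output_tokens * output_price) / 1_000_000


# Hypothetical workload: 50,000 tokens in, 5,000 tokens out.
for name in PRICES:
    print(f"{name}: ${request_cost(name, 50_000, 5_000):.4f}")
```

The loop holds token counts fixed across models, so it shows price differences only. In practice, models and effort settings use different numbers of tokens on the same task, so plug in counts from your own work.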

Haiku 5.5 is our fastest and least expensive model, built for quick lookups and high-volume work like writing summaries and sorting data. It’s also our first Haiku model with effort controls, so you can ask for a more careful pass before switching to a larger model. It’s best suited to short, narrowly scoped tasks. For longer analysis, switch to Opus 5.5.

Sonnet 5.5 is faster and cheaper than Opus 5.5 for well-scoped tasks with a clear brief, like turning finished notes into a polished document or building a deck from a slide template. At higher effort settings, however, Sonnet 5.5's cost per task gets close to Opus 5.5's, so if you find yourself pushing Sonnet to Extra high or Max effort, consider switching to Opus 5.5.

Opus 5.5 is built for complex work that needs careful judgment, like research, financial analysis, and producing finished docs, decks, and spreadsheets. The next section explains why we recommend it for daily knowledge work.

Fable 5.2 is best for your most demanding reasoning and long-running work, like deep multi-step research or coding that you can hand off to a large team of subagents that run for hours. For most knowledge work, start with Opus 5.5 and move to Fable 5.2 when a project’s scope and complexity call for it. Fable 5.2 is available on all paid plans, though how it draws on your usage depends on your plan.

Whichever model you're on, if Claude didn’t do as well as you expected, try a higher effort setting before moving up a model. If it had the context, clearly tried, and still got it wrong, move up a model.
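
That rule of thumb, together with the advice to switch rather than push Sonnet to Extra high or Max, can be sketched as a small decision function. The `next_attempt` helper is hypothetical. It uses the five effort levels these models support, from Low to Max, restarts at the new model's default effort on the API after moving up a model (High for Sonnet 5.5 and Fable 5.2, Medium for Opus 5.5), and assumes that missing context means retrying with the same settings.

```python
from typing import Optional

MODELS = ["Haiku 5.5", "Sonnet 5.5", "Opus 5.5", "Fable 5.2"]
# Effort levels, lowest to highest.
EFFORTS = ["Low", "Medium", "High", "Extra high", "Max"]
# Each model's default effort on the API.
DEFAULT_EFFORT = {
    "Haiku 5.5": "Medium",
    "Sonnet 5.5": "High",
    "Opus 5.5": "Medium",
    "Fable 5.2": "High",
}


def next_attempt(
    model: str, effort: str, had_context: bool, raised_effort: bool
) -> Optional[tuple]:
    """Hypothetical helper: pick (model, effort) after a disappointing result."""
    if not had_context:
        # Assumption: supply the missing files or brief, then retry as is.
        return model, effort

    higher = EFFORTS[EFFORTS.index(effort) + 1 :]
    # Past High, Sonnet's cost per task nears Opus's, so switch instead.
    sonnet_too_high = model == "Sonnet 5.5" and higher[:1] not in (["Medium"], ["High"])
    if higher and not raised_effort and not sonnet_too_high:
        return model, higher[0]

    bigger = MODELS[MODELS.index(model) + 1 :]
    if bigger:
        return bigger[0], DEFAULT_EFFORT[bigger[0]]  # Restart at its default effort.
    # No larger model is left, so raise effort if possible; otherwise stop.
    return (model, higher[0]) if higher else None


print(next_attempt("Opus 5.5", "Medium", True, False))  # ('Opus 5.5', 'High')
print(next_attempt("Sonnet 5.5", "High", True, False))  # ('Opus 5.5', 'Medium')
```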

Opus 5.5 does its best work on documents, research, finance, and charts

Opus 5.5 follows instructions precisely and stays in scope, so the spreadsheets, slides, and documents it produces often need little editing. It's careful with figures and sources, too. In one internal research test, Opus 5.5 wrote reports on a company's quarterly performance using only a saved snapshot of the web, in which the company’s earnings release was hard to locate. An automated grader checked every figure and quote against the pages in that snapshot and failed a report if even one was invented. Across effort settings, 16 of its 18 reports passed.
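
To make that all-or-nothing rule concrete, here's a toy version that uses literal string matching. It isn't the grader from the test: the regular expressions, the `unsupported_claims` and `passes` helpers, and the sample text are all hypothetical.

```python
import re

# Assumption: figures look like 12, 1,200, $4.2, or 15%.
FIGURE = re.compile(r"\$?\d+(?:,\d{3})*(?:\.\d+)?%?")
# Assumption: quotes are wrapped in straight double quotes.
QUOTE = re.compile(r'"([^"]+)"')


def unsupported_claims(report: str, pages: list) -> list:
    """Hypothetical helper: list figures and quotes missing from the pages."""
    source = " ".join(" ".join(pages).split())  # Collapse whitespace.
    source_figures = set(FIGURE.findall(source))
    missing = [f for f in FIGURE.findall(report) if f not in source_figures]
    for quote in QUOTE.findall(report):
        # Ignore commas and periods at the edges of the quote.
        text = " ".join(quote.split()).strip(" .,")
        if text not in source:
            missing.append(text)
    return missing


def passes(report: str, pages: list) -> bool:
    """Hypothetical helper: one unsupported figure or quote fails the report."""
    return not unsupported_claims(report, pages)


# Made-up snapshot and reports, for illustration only.
snapshot = ['Revenue was $4.2 billion, up 12%. "Demand stayed strong," the CFO said.']
good = 'Revenue rose 12% to $4.2 billion, and the CFO said "Demand stayed strong."'
bad = "Revenue rose 15% to $4.2 billion."

print(passes(good, snapshot))             # True
print(unsupported_claims(bad, snapshot))  # ['15%']
```

Literal matching is blunt. It would accept a real number attached to the wrong unit or metric and reject a figure correctly derived from the source, so treat it as a first pass on your own reports.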

Its writing is clearer than that of earlier models, too. Opus 5.5 puts the most important information first, uses less jargon, and follows the writing rules you give it, and on longer tasks it says plainly what it did, what it found, and what it needs from you. That also makes its work easier to check, which we count as a safety benefit as well as a practical one.

John Ruelas, a staff software engineer at Ramp, said: “It writes like a good colleague, and follows our writing rules. A design spec came out usable with very minimal edits, and when it rewrote one of our prompts I preferred its version to my own.”

Financial analysis is another strength. Opus 5.5 reads dense filings, financial models, and charts accurately and keeps track of context across a whole project or deal. In another internal test, it analyzed a proposed merger between two fictional HR software companies, building a financial model in Excel and then turning it into an executive presentation on whether the deal made sense at its price. It finished in 63 minutes, compared with 93 for Opus 5 on the same task, at half the cost, and produced a more thorough model and an easier-to-read presentation.

Frank Corrao, who leads central equity quant research engineering at investment firm Walleye Capital, said that at higher effort settings, Opus 5.5 “detected that the minute indexing in our own instructions was off by one and corrected for it, noting that this would cost it points with the grader. It was right, and no model we’ve tested had caught and acted on that before.”

Opus 5.5 is our best Opus model for vision. It reads dense documents, charts, screenshots, and diagrams accurately, which makes it reliable for pulling data out of documents. Even at its lowest effort setting, it read values off dense charts more accurately than Opus 5 did at its highest.

Getting more out of Opus 5.5

Each new model is a reason to retest what you hand to Claude and to drop prompting habits built for older models.

Try these tasks first

  • Ask for a finished file. If you want a spreadsheet or a document, ask for the spreadsheet or document rather than an outline to build from. More often than not, Opus 5.5 can get from your request to the finished file in one pass.
  • Have it check long documents. Give it a long plan, report, or deck and ask it to find mistakes and inconsistencies. Opus 5.5 catches details that are easy to miss in long documents, such as a chart in a deck that doesn’t match its source data.
  • Hand it a research question. Ask a question without a set answer and have it pull sources together, work through long documents, and write up what it finds as a memo, report, or deck.
  • Try visual work. Its vision gains carry over to design, so try it for prototyping an interface, building a website, or illustrating a concept.

[Illustration: tasks for Claude Opus 5.5]

Change these prompting habits

  • Connect Claude to your work files and systems. This is one of the most useful steps for getting output that fits your work. With connectors, Claude can fetch what a task needs from your files and systems instead of working only from what you paste in. On Team and Enterprise plans, an owner has to turn a connector on before members can use it.
  • Say what done looks like in your first message. Instead of prompting Claude with instructions one at a time, describe your goal, the finished output, and when you want it to stop and ask. Opus 5.5 carries long, multipart work through to the end better than Opus 5 did.
  • Delete “think hard” and “think carefully.” Thinking is always on for Opus 5.5, and it decides how much to think based on your request and the effort level. In our testing, removing those lines made replies start sooner, with no clear drop in quality.
  • Start at Medium effort. Medium is the default for Opus 5.5, and on our coding and knowledge-work evaluations, Opus 5.5 at Medium matched or beat Opus 5 at High. Higher settings think longer and cost more without always producing better work, so move up to High when Medium stalls. To change the setting, click the model name next to the send button and choose Effort.
  • Attach the chart instead of retyping it. Share the chart, screenshot, or diagram itself rather than copying its numbers into the prompt. Workarounds built for earlier models, like transcribing a chart's values, may no longer be needed.
  • Name the styles you don't want. For design work, a general instruction like “avoid a generic look” tends to swap one default style for another. Naming specific patterns to avoid, such as a cream background or pill-shaped buttons, works better.
  • Give it your house style. Paste your brand or writing guidelines into the request, or point Claude to your best existing decks, for example in a Google Drive folder it can reach through a connector, and ask it to match them. Expect a few rounds before it's exactly right.

[Illustration: prompting habits for Claude Opus 5.5]
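
Several of these habits fit into a single first message. If your team sends similar requests often, one possible way to keep them consistent is a small template like this sketch. The `build_brief` helper, its field labels, and the sample values are hypothetical, and plain prose that covers the same points should work too.

```python
from typing import Optional, Sequence


def build_brief(
    goal: str,
    deliverable: str,
    stop_and_ask: str,
    avoid: Sequence[str] = (),
    style_source: Optional[str] = None,
) -> str:
    """Hypothetical helper: put the whole request into one first message."""
    # Say what done looks like: the goal, the output, and when to check in.
    lines = [
        f"Goal: {goal}",
        f"Finished output: {deliverable}",
        f"Stop and ask me when: {stop_and_ask}",
    ]
    if avoid:
        # Name specific patterns instead of saying "avoid a generic look".
        lines.append("Avoid: " + ", ".join(avoid))
    if style_source:
        lines.append(f"Match the style of: {style_source}")
    return "\n".join(lines)


# Made-up request, for illustration only.
brief = build_brief(
    goal="explain the variance in the attached quarterly budget",
    deliverable="a finished slide deck that opens with the answer",
    stop_and_ask="two source files disagree on a figure",
    avoid=["cream background", "pill-shaped buttons"],
    style_source="the decks in the connected Google Drive folder",
)
print(brief)
```

The template leaves out “think hard” and any step-by-step instructions, so the approach stays with Claude.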

The Medium-effort finding held for early testers, too. Zimu Li, Member of Technical Staff at Factory, said, “Claude Opus 5.5 is the first model we’d default to at medium effort. In our testing it matched Opus 5 on high effort, while using 20 to 25% fewer output tokens.”

Testing Opus 5.5 on a demo project

Here's what all this looks like on one project we worked through in a demo. At a hypothetical retail company, revenue growth had slowed over the past year, leadership had four theories about why, and an analyst had a folder of material: spreadsheets of sales by store, PDFs from the latest leadership off-site, and other files. With Opus 5.5 at Medium effort, the prompt read, roughly:

Growth slowed a lot this year. Leadership has a couple of theories about why; they're in [my manager's] note. Everything I have is in the uploaded folder. Please test each of the four theories against the data and tell me which ones hold up.

The prompt doesn't tell Claude to think hard, and it doesn't say which file to check for which theory. It states the goal and what the final output looks like, and leaves the approach to Claude.

Claude found that the data didn't support any of the four theories, though one couldn't be fully ruled out. It then proposed an explanation that nobody had raised: new stores had opened too close to existing ones and were drawing sales away from them. The pattern was muddy with the stores listed by city, but clear once they were filtered by proximity to a new store. Claude backed the finding with a regression of the sales impact against the distance between new and existing stores.
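
For a sense of what that kind of check involves, here's a minimal sketch using ordinary least squares. It isn't the analysis from the demo: the store coordinates and sales changes are made up, the `fit_line` helper is hypothetical, and it assumes a straight-line relationship with distance to the nearest new store on a flat map measured in kilometers.

```python
import math

# Made-up data: (x, y) positions in km on a flat map.
new_stores = [(0, 0), (20, 0)]
# Made-up existing stores: (position, year-over-year sales change in %).
existing_stores = [
    ((1, 0), -10),
    ((0, 2), -9),
    ((17, 0), -6),
    ((20, 4), -4),
    ((3, 4), -1),
]


def fit_line(xs: list, ys: list) -> tuple:
    """Hypothetical helper: ordinary least squares fit of y = slope * x + intercept."""
    mean_x, mean_y = sum(xs) / len(xs), sum(ys) / len(ys)
    sxy = sum((x - mean_x) * (y - mean_y) for x, y in zip(xs, ys))
    sxx = sum((x - mean_x) ** 2 for x in xs)
    slope = sxy / sxx
    return slope, mean_y - slope * mean_x


# Assumption: only the nearest new store matters for each existing store.
distances = [
    min(math.dist(pos, new) for new in new_stores) for pos, _ in existing_stores
]
changes = [change for _, change in existing_stores]

slope, intercept = fit_line(distances, changes)
print(f"slope {slope:.2f}, intercept {intercept:.2f}")  # slope 2.30, intercept -12.90
```

A positive slope means stores farther from a new opening lost less, which is the pattern you'd expect if new stores were drawing sales away. A real analysis would need many more stores, and the slope alone shows a correlation rather than a cause.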

Next, Claude turned the analysis into a document that holds charts and interactive elements alongside text, including a slider showing how sales change with the distance between a new store and an existing one. A teammate reviewed the doc at the same time.

The manager then asked Claude to turn the doc into board slides that opened with the answer. For teammates who don't use Claude, docs export to Word, PDF, or Google Docs, and decks export to PowerPoint, PDF, or Google Slides.

To see the whole project, including the Q&A, watch the Opus 5.5 for Work session on demand.

Try Opus 5.5 on your own work

Pick something you'd normally split across several requests, like a research memo, a variance analysis, or a deck built from an existing doc. Give Opus 5.5 the files and a description of the finished result in one message, leave it at Medium effort, and compare the result with what you're used to getting from other models.
