Claude can now search the web

Claude can now search the web to deliver up-to-date, cited information in conversational responses across all plans.

  • Product: Claude Platform
  • Date: March 20, 2025
  • Reading time: 3 min

Update: Web search is now available globally on all Claude plans. (May 27, 2025)

You can now have Claude search the internet to give you more up-to-date and relevant responses. With web search, Claude has access to the latest events and information, boosting its accuracy on tasks that benefit from the most recent data.

When Claude incorporates information from the web into its responses, it provides direct citations so you can easily fact-check sources. Instead of leaving you to sift through search results yourself, Claude processes relevant sources and delivers them in a conversational format. This enhancement supplements Claude's extensive knowledge base with real-time insights, so its answers draw on more current information.

Popular ways to use Claude with web search:

  • Sales teams can transform account planning and drive higher win rates by analyzing industry trends to learn prospects' key initiatives and pain points, leading to more informed conversations.
  • Financial analysts can assess current market data, earnings reports, and industry trends to make better investment decisions and inform financial model assumptions.
  • Researchers can build stronger grant proposals and literature reviews by searching across primary sources on the web, spotting emerging trends, and identifying gaps in the current literature.
  • Shoppers can compare product features, prices, and reviews across multiple sources to make more informed purchase decisions.

Getting started

At launch, web search is available in feature preview for all paid Claude users in the United States. Support for users on our free plan and in more countries is coming soon. To get started, toggle on web search in your profile settings and start a conversation with Claude 3.7 Sonnet. When applicable, Claude will search the web to inform its response.
