Introducing web search on the Anthropic API

Claude can now search the web through the API, giving developers access to real-time, cited information for building up-to-date AI applications.

  • Product: Claude Platform
  • Date: May 7, 2025
  • Reading time: 6 min

Update (September 10, 2025): You can now add the web fetch tool to your requests, and Claude will fetch and analyze content from any webpage URL.

Today, we're introducing web search on the Anthropic API, a new tool that gives Claude access to current information from across the web. With web search enabled, developers can build Claude-powered applications and agents that deliver up-to-date insights.

Power AI agents with the latest information from the web

Developers can now augment Claude’s comprehensive knowledge with current, real-world data by enabling the web search tool when making requests to the Messages API.
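Here is a minimal sketch of what enabling the tool can look like, using only the Python standard library. The helper names build_request_body and send are hypothetical.

```python
import json
import os
import urllib.request

# Messages API endpoint.
API_URL = "https://api.anthropic.com/v1/messages"


def build_request_body(question):
    """Hypothetical helper: a Messages API body with web search enabled."""
    return {
        "model": "claude-opus-5-6",
        "max_tokens": 1024,
        "messages": [{"role": "user", "content": question}],
        # Listing the tool makes it available.
        "tools": [{"type": "web_search_20250305", "name": "web_search"}],
    }


def send(body):
    """Hypothetical helper: POST the body and return the parsed JSON reply."""
    request = urllib.request.Request(
        API_URL,
        data=json.dumps(body).encode("utf-8"),
        headers={
            "x-api-key": os.environ["ANTHROPIC_API_KEY"],
            "anthropic-version": "2026-10-21",
            "content-type": "application/json",
        },
        method="POST",
    )
    with urllib.request.urlopen(request) as response:
        return json.load(response)


# Print the body without sending it.
body = build_request_body("What changed in the latest TypeScript release?")
print(json.dumps(body, indent=2))
```

With an API key set in the environment, calling send(body) would submit the request. The tools entry is the only part of the body that is specific to web search.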

When Claude receives a request that might benefit from up-to-date information or specialized knowledge, it reasons about whether a web search would produce a more accurate response. If so, Claude generates a targeted search query, retrieves relevant results, analyzes them for key information, and provides a comprehensive answer with citations back to the source material.
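One way to observe this query, results, and answer sequence is to walk the content blocks of a response. The sketch below assumes the block types and field names shown in the comments, which this post does not define. The summarize_steps helper and the sample response are hypothetical.

```python
def summarize_steps(content):
    """Hypothetical helper: describe each content block in one line."""
    steps = []
    for block in content:
        kind = block.get("type")
        if kind == "server_tool_use":  # assumed: the query Claude generated
            steps.append(f"search: {block['input']['query']}")
        elif kind == "web_search_tool_result":  # assumed: what came back
            results = block["content"]
            if isinstance(results, list):
                steps.append(f"results: {len(results)}")
            else:
                # Assumed: a failed search returns an object, not a list.
                steps.append("results: error")
        elif kind == "text":
            steps.append(f"text: {block['text']}")
    return steps


# Made-up response content, trimmed to the fields read above.
sample_content = [
    {"type": "server_tool_use", "input": {"query": "example library changelog"}},
    {"type": "web_search_tool_result", "content": [{"url": "https://example.com/log"}]},
    {"type": "text", "text": "The changelog lists one new feature."},
]

for step in summarize_steps(sample_content):
    print(step)
# search: example library changelog
# results: 1
# text: The changelog lists one new feature.
```

Under these assumptions, a response made up only of text blocks would indicate that Claude answered without searching.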

Claude can also operate agentically, running a series of searches in which earlier results inform later queries, to do light research and generate a more comprehensive answer. Developers can cap the number of searches by adjusting the max_uses parameter. Behind the scenes, Claude may also refine its queries to deliver a more accurate response.
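To show how a cap like max_uses bounds progressive searching, here is a toy model of the loop. It is an illustration only, not Claude's actual implementation. Every function name and the tiny index are hypothetical stand-ins for the search step and for Claude's choice of the next query.

```python
# Hypothetical stand-in for the web: maps a query to its results.
FAKE_INDEX = {
    "latest release": ["v2 shipped"],
    "v2 shipped": ["v2 changes the config format"],
}


def fake_search(query):
    """Hypothetical search step: look the query up in the toy index."""
    return FAKE_INDEX.get(query, [])


def fake_refine(findings):
    """Hypothetical reasoning step: pick a follow-up query, or None to stop."""
    last = findings[-1] if findings else None
    return last if last in FAKE_INDEX else None


def progressive_search(question, max_uses):
    """Search until no follow-up query remains or max_uses is reached."""
    findings = []
    query = question
    for _ in range(max_uses):
        findings.extend(fake_search(query))
        query = fake_refine(findings)  # earlier results shape the next query
        if query is None:
            break
    return findings


print(progressive_search("latest release", max_uses=1))
# ['v2 shipped']
print(progressive_search("latest release", max_uses=5))
# ['v2 shipped', 'v2 changes the config format']
```

In this model the cap is an upper bound rather than a target: the second call stops after two searches even though five were allowed.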

With web search, developers can now build AI solutions that tap into current information without needing to manage their own web search infrastructure.

Use cases

Web search enables Claude to power applications across industries that benefit from real-time data and specialized knowledge. Use cases include:

  • Financial services: Build AI agents that analyze real-time stock prices, market trends, and regulatory updates.
  • Legal research: Create tools that access recent court decisions, regulatory changes, and legal news.
  • Developer tools: Enable Claude to reference the latest API documentation, GitHub releases, and technology updates.
  • Productivity: Build agents that incorporate the latest company reports, competitive intelligence, or industry research.

Build with trust and control

Every web-sourced response includes citations to source materials, enabling users to verify information directly. This is particularly valuable for sensitive use cases that require accuracy and accountability.
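An application will often want to show those citations as a source list. This is a minimal sketch, assuming that text blocks carry an optional citations list with url and title fields. Those field names, the collect_sources helper, and the sample data are assumptions made for illustration.

```python
def collect_sources(content):
    """Hypothetical helper: unique (title, url) pairs in first-seen order."""
    sources = {}
    for block in content:
        if block.get("type") != "text":
            continue
        # Assumed field; "or []" covers both a missing and a null value.
        for citation in block.get("citations") or []:
            # setdefault keeps the first title seen for each URL.
            sources.setdefault(citation["url"], citation["title"])
    return [(title, url) for url, title in sources.items()]


# Made-up response content: two cited passages share one source.
sample_content = [
    {"type": "text", "text": "Here is what I found."},
    {"type": "text", "text": "The rule changed.",
     "citations": [{"url": "https://example.com/a", "title": "Notice A"}]},
    {"type": "text", "text": "It applies next year.",
     "citations": [{"url": "https://example.com/a", "title": "Notice A"},
                   {"url": "https://example.com/b", "title": "Notice B"}]},
]

for number, (title, url) in enumerate(collect_sources(sample_content), start=1):
    print(f"[{number}] {title}: {url}")
# [1] Notice A: https://example.com/a
# [2] Notice B: https://example.com/b
```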

[Image: a screenshot of the UX showing blocked domains.]

Organizations can maintain additional control through the following admin settings:

  • Domain allow lists: Specify which domains Claude can search and retrieve information from, ensuring that results come only from approved sources.
  • Domain block lists: Prevent Claude from accessing certain domains that may contain sensitive, competitive, or inappropriate content for your organization.
  • Organization-level management: Administrators can allow or prohibit web search use at the organization level.
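The three settings above can be pictured as a single permission check. This sketch models their intent and is not Anthropic's enforcement logic. The function names are hypothetical, and in this sketch a listed domain also covers its subdomains.

```python
from urllib.parse import urlparse


def matches(host, domains):
    """In this sketch, a listed domain also covers its subdomains."""
    return any(host == d or host.endswith("." + d) for d in domains)


def is_permitted(url, search_enabled=True, allow_list=None, block_list=()):
    """Hypothetical model of the three admin settings."""
    if not search_enabled:  # organization-level management
        return False
    host = urlparse(url).hostname or ""
    if matches(host, block_list):  # domain block list
        return False
    # With no allow list, anything that is not blocked is permitted.
    return allow_list is None or matches(host, allow_list)


print(is_permitted("https://docs.example.com/x", allow_list=["example.com"]))  # True
print(is_permitted("https://example.org/x", allow_list=["example.com"]))       # False
print(is_permitted("https://example.net/x", block_list=["example.net"]))       # False
```

An allow list denies by default, which suits workflows restricted to approved sources. A block list permits by default and excludes only the domains you name.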

Enhance Claude Code with web search

Web search is also now available in Claude Code, adding the latest information from the web to development workflows.

With web search enabled, Claude Code can access current API documentation, technical articles, and other information on development tools and libraries. This is particularly valuable when working with new or rapidly evolving frameworks, troubleshooting obscure errors, or implementing features that require version-specific API references.

Customer Spotlight: Poe

Quora is bringing web search to its AI platform, Poe.

“Anthropic's web search tool is a welcome addition to the Poe platform. It is cost effective and delivers search results with impressive speed, which will benefit people who need access to real-time information while using Claude models on Poe,” said Spencer Chan, Head of Poe Product, Quora.

Customer Spotlight: Adaptive.ai

Adaptive is an AI tool for consumers to create end-to-end apps.

“Anthropic’s web search delivers consistently thorough results that have outperformed other tools we’ve tested. The depth and accuracy of Claude’s responses and its ability to function as a research agent will make a significant difference in how effectively we enable our customers to build web-enabled products,” said Dennis Xu, Co-founder, Adaptive.

Getting started

Web search is now available on the Anthropic API for Claude 3.7 Sonnet, the upgraded Claude 3.5 Sonnet, and Claude 3.5 Haiku at $10 per 1,000 searches plus standard token costs.
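At $10 per 1,000 searches, each search costs $0.01 before tokens. The sketch below adds that fee to token costs for a rough per-request estimate. The estimate_cost helper is hypothetical, and the token counts and per-million-token prices in the example are placeholders rather than actual rates.

```python
from decimal import Decimal

# From the pricing above: $10 per 1,000 searches.
PRICE_PER_SEARCH = Decimal("10") / 1000


def estimate_cost(searches, input_tokens, output_tokens, input_price, output_price):
    """Hypothetical helper. Token prices are in dollars per million tokens."""
    search_cost = searches * PRICE_PER_SEARCH
    token_cost = (input_tokens * input_price + output_tokens * output_price) / 1_000_000
    return search_cost + token_cost


# Placeholder token counts and prices; substitute your model's real rates.
cost = estimate_cost(3, 20_000, 1_000, Decimal("2"), Decimal("10"))
print(f"${cost:.2f}")  # $0.08 (0.03 search + 0.04 input + 0.01 output)
```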

To get started, enable the web search tool in your API requests. Explore our documentation and pricing to learn more.
