We’re expanding the Claude Startups program to help founders build

  • Date: October 6, 2026
  • Reading time: 6 min

Update, October 13, 2026: Our current cohort is now full, and we’re not accepting new applications right now. Visit the Claude Startups page for more details and answers to common questions.

Today we’re expanding Claude Startups, our program for founders building companies on Claude. Member benefits include a year of the Claude Team plan, API credits, special offers on tools that help with running an AI-native company, office hours with Anthropic’s Applied AI team, and more.

Why we’re expanding the program

It’s never been easier to turn an idea into a product. A small team can build a prototype in record time, and people without a coding background can ship working software. But an idea is only the first step. When anyone can build quickly, it’s harder to know what will set your product apart, especially as the models underneath it keep improving. Founders also have to cover the costs of getting started, and finding and setting up the right tools takes time. This is where a close partnership helps: time with the people building the models can help founders learn where those models are heading, decide where to differentiate, and work through these challenges early.

This is why we created Claude Startups. Since we launched the program earlier this year, members have received Claude credits and tools, a connection to a community of builders, and access to ecosystem news and product features. Many fast-growing AI-native companies have joined the program, and in this next phase we’re opening it up to more.

Start building today

We want founders who build on Claude to succeed, and the most useful thing we can do is give you access to our models and products from the beginning. Claude gets meaningfully more capable every few months, and a company built for what’s coming can put new models to use the day they launch.

Claude Startups members can get up to $7,000 in Claude products and credits to build*:

  • A free year of Claude Team: up to five Premium seats for companies new to Team.
  • A one-time API credit of $1,000: available as soon as you’re approved, so you can wire up the API, test a few ideas, and run early evals right away.
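
To see where the $7,000 figure comes from and how it shifts with team size, here is a minimal sketch of the arithmetic. It uses the numbers in the first footnote: $100 per Premium seat per month for a year, plus the $1,000 credit. The function and parameter names are hypothetical, and it assumes every seat is a Premium seat at that price, so treat the result as a rough estimate rather than a quote.

```python
MAX_PREMIUM_SEATS = 5   # the free year covers up to five Premium seats
MONTHS_PER_YEAR = 12


# Hypothetical helper for illustration; not an Anthropic tool or API.
def package_value(seats: int, seat_price: int = 100, api_credit: int = 1_000) -> int:
    """Estimate the dollar value of the free Team year plus the API credit."""
    if not 0 <= seats <= MAX_PREMIUM_SEATS:
        raise ValueError(f"seats must be between 0 and {MAX_PREMIUM_SEATS}")
    # Assumption: every seat is Premium and priced at seat_price per month.
    team_value = seats * seat_price * MONTHS_PER_YEAR
    return team_value + api_credit


print(package_value(5))  # 7000: $6,000 in seats plus the $1,000 credit
print(package_value(2))  # 3400: $2,400 in seats plus the $1,000 credit
```

Under these assumptions the credit is fixed and each seat adds $1,200, so only a five-seat team reaches the full $7,000.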

Tools to run an AI-native company

The new Claude Startup Stack is a set of benefits for the tools a startup runs on, from sales to design to data engineering. Members can receive discounts and credits worth up to $45,000 from companies building with Claude**.

Additional benefits

Members also get a support system for growing their business, from reaching new customers to solving technical problems with our team and learning alongside other founders.

  • Stay close to Anthropic: Members can book virtual office hours with Anthropic’s Applied AI team.
  • Reach Claude users: Claude Marketplace is where people using Claude find connectors and plugins, so an approved listing puts your product in front of them across Claude’s apps. Members get hands-on help building their listing and submitting it for review.
  • Connect with community: Get access to events like Founder House, hackathons, and meetups (space is limited), as well as our Startup Newsletter, which includes product and ecosystem news and a chance to be featured.

Apply today

Startups founded in the last five years or funded in the last two are eligible to apply. We created this program because we believe the benefits of AI will reach most people through the companies that build on top of models, rather than through the models alone. That makes partnering closely with founders and developers central to our mission. AI will equip them to deliver faster scientific discoveries, entirely new categories of products, and more capable businesses. Claude Startups is how we’re helping more of those companies get started and supporting them as they grow.

Visit the Claude Startups page to learn more and apply.

To learn how startups use Claude Code day to day, see The Claude Code guide for startups.

*Based on one year of Claude Team with five Premium seats at $100 per seat per month, billed annually ($6,000), and the one-time credit ($1,000). Actual value depends on your number and type of seats. Credits are subject to our Supplemental Credit Terms.

**Based on the combined maximum value of all Claude Startup Stack offers at partner list prices as of September 2026. Actual value depends on which offers you redeem, your plan, and your team size. Offers are provided by partners and subject to their terms. Your company may not be able to receive or combine all offers.
