What 1,000 small business owners taught us about AI

Lina Ochman, Head of U.S. SMB at Anthropic, shares what she learned during our Claude SMB Tour, and what’s next for the program.

  • Category: Perspectives
  • Product: Claude for Small Business
  • Author: Lina Ochman
  • Date: September 10, 2026
  • Reading time: 13 min

Most AI tools and training are built for large companies and venture-backed startups. Small businesses generate 44% of U.S. GDP and employ close to half the private-sector workforce, yet they have largely been left to figure it out alone. Because Anthropic is a public benefit corporation, part of our job is leveling the playing field for AI. In this case, that means helping frontier AI reach small businesses and entrepreneurs on the same timeline it reaches the Fortune 500.

So in May we launched Claude for Small Business, a Claude Cowork plugin built alongside QuickBooks, PayPal, HubSpot, Canva, DocuSign, and other popular small business tools. It connects Claude to the tools owners already use and does the back-office work that eats up their evenings. We also released our new AI Fluency for Small Businesses course, created with PayPal and focused on the workflows, tools, and broader needs of small business owners.

Over the following six weeks, our team and our build partner Tenex ran free, half-day workshops in Chicago, Tulsa, Dallas, Hamilton Township in New Jersey, Baton Rouge, Birmingham, Salt Lake City, Baltimore, San Jose, and Indianapolis. Each stop paired AI fluency training with a hands-on Claude Cowork session where roughly 100 business owners opened their laptops and automated something real in their business. More than 1,000 SMB owners and operators came through, and I had the good fortune of hearing their stories.

They shared their excitement, frustrations, and hopes for bringing AI into their work, from automating payroll to removing the tedious, manual tasks that distract them from their favorite parts of the job. Most came to learn a new approach to AI fluency and pick up a tangible AI workflow, and many left with a community of peers to learn from and to experiment alongside with this powerful new technology.

Here is what they taught us and where we’re taking the program next.

Lesson 1: AI levels the playing field for non-technical entrepreneurs and their employees

Who showed up mattered as much as how many. Eighty percent of registrants run companies with 5 to 50 employees, and the industries skewed toward the physical economy: construction, manufacturing, logistics, trades, and the professional services firms that serve them. A father who built a 100-person commercial cleaning company on paper schedules came with the daughter who is taking it over so they could automate scheduling together. Tony Severino, a Chicago-area painting contractor who has run his own firm since 1984, now has Claude read PDF blueprints floor by floor to help him prep bids. At an industrial systems integrator outside Dallas, field technicians photograph an unlabeled part on the shop floor and Claude identifies it in seconds, replacing a manual process that used to take hours.

The pattern that surprised me most is how many owners and operators with no software background are using AI to build creative tooling specific to their pain points.

For example, Mike Teso, owner of Liberty Trailers, a three-plant trailer manufacturer in Indiana, built a reconciliation tool for a newly acquired factory in about 15 minutes. His IT director, who had spent years saying he did not need AI, replaced paper production schedules with live dashboards in days rather than months.

In particular, owners who launched their businesses before the dawn of AI were eager to use it. They saw AI as a valuable tool for saving time and resources, both by doing technical and operational work and by helping them delegate it. Many viewed AI as a leg up, giving them skills they wouldn’t otherwise have access to.

Lesson 2: Owners are using AI to manage important work, but worry about accuracy

When we asked registrants what they wanted AI to do, they described some of the most important operational jobs: pull the numbers from three systems into the Monday report, or turn this afternoon's discovery call into a new business proposal. About two-thirds of these requests were about running the business and a third about growing it, and reporting was the single most common use case, outside of marketing work.

AI acts as an equalizer for businesses when resources are tight. A five-person trucking compliance shop in Tennessee lost 60% of its clients in a market downturn, then got 30 days' notice from its core software vendor. The team rebuilt the system themselves with Claude, cut their fuel tax filing error rate from 7% to zero, and are now set up to handle twice their old peak volume with the same five people.

Still, underneath this excitement sat a common apprehension: that something important would fall through the cracks. Working with AI was new to them, and business owners frequently talked about learning to validate its results rather than take them at face value.

What resonated most with business owners was the idea of treating Claude like a new employee at first, building trust and confidence in its abilities over time. We give tactical guidance on how to evaluate outputs with discernment, both in our AI Fluency course and during the workshops themselves.

As a result, Rick Smith, owner of Broadcast Blinds, now prompts Claude to flag when it's assuming versus when it knows. Severino once caught Claude using a floor-area multiplier instead of real wall measurements on an early bid, and he now asks Claude to “show me your work.”
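
To see why that catch matters, here is a minimal sketch comparing the two ways of estimating paintable wall area. The rooms, their dimensions, the 2.5 multiplier, and the function names are all hypothetical values chosen for illustration, not figures from Severino's bid, and the sketch ignores doors and windows.

```python
# Hypothetical rooms: name -> (length, width, ceiling height), in feet.
ROOMS = {
    "office": (20, 15, 9),
    "storage": (12, 10, 9),
    "hallway": (40, 6, 12),
}

# Assumption: a made-up rule of thumb, wall area = 2.5 x floor area.
FLOOR_MULTIPLIER = 2.5


def measured_wall_area(length, width, height):
    """Perimeter times ceiling height (doors and windows not subtracted)."""
    return 2 * (length + width) * height


def assumed_wall_area(length, width):
    """Shortcut based on floor area alone; ceiling height plays no part."""
    return length * width * FLOOR_MULTIPLIER


measured_total = sum(measured_wall_area(l, w, h) for l, w, h in ROOMS.values())
assumed_total = sum(assumed_wall_area(l, w) for l, w, _ in ROOMS.values())

# "Show your work": print both figures per room, labeled by where they came from.
for name, (l, w, h) in ROOMS.items():
    print(f"{name}: measured {measured_wall_area(l, w, h)} sq ft, "
          f"assumed {assumed_wall_area(l, w):.0f} sq ft")
print(f"total: measured {measured_total} sq ft, assumed {assumed_total:.0f} sq ft")
```

With these made-up numbers, the shortcut gives 1,650 square feet against a measured 2,130. Most of the gap comes from the long, tall hallway, the kind of miss that a single total hides and a room-by-room breakdown exposes.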

As the model gains context on their day-to-day workflows and organizational needs, owners can delegate more work for it to handle autonomously.

You can learn these concepts in depth in our AI Fluency for Small Businesses course.

Lesson 3: Data and governance top the list of concerns

In our pre-launch survey of 503 small business decision-makers, data security was the most-cited barrier to AI adoption. At every tour stop, questions about data privacy, security, and governance were the first to be asked: Is my data used to train your models? If I connect QuickBooks, what exactly can Claude see? If an agent browses the web for me, can a malicious page hijack it?

Owners hear conflicting things from vendors, consultants, and headlines, and they want one plain-language source of truth. This confusion has a cost: in our product data, owners who feel confident enough to connect their tools get far more value, and when there’s doubt, adoption stalls.

The business owners furthest along in their AI adoption journey have answered the trust question for themselves by deliberately keeping a person in the driver's seat. At KBSO Consulting, a women-led, 40-person engineering firm in Indianapolis, new hires review every Claude-generated summary, by design, as on-the-job training. A husband-and-wife branding agency in New Jersey automated their entire proposal-to-contract flow but kept a human "send" on every prospecting email. And HireEffect, a 20-person back-office firm in Dallas that handles clients' payroll data, built PII redaction and a registry of every Claude workflow before rolling it out to staff.
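
Three of these safeguards (PII redaction, a workflow registry, and a human "send") are simple enough to sketch together. The example below is a rough illustration, not how any of these companies built theirs: the two redaction patterns, the registry contents, and every name in the code are hypothetical.

```python
import re
from dataclasses import dataclass
from typing import List, Optional

# Assumption: only two illustrative PII patterns; real redaction needs many more.
PII_PATTERNS = {
    "SSN": re.compile(r"\b\d{3}-\d{2}-\d{4}\b"),
    "EMAIL": re.compile(r"\b[\w.+-]+@[\w-]+(?:\.[\w-]+)+\b"),
}

# Hypothetical registry: workflow name -> the person who owns it.
WORKFLOW_REGISTRY = {"prospecting-email": "Dana"}


def redact(text: str) -> str:
    """Replace matched PII with a label before the text is shared with a model."""
    for label, pattern in PII_PATTERNS.items():
        text = pattern.sub(f"[{label}]", text)
    return text


@dataclass
class Draft:
    workflow: str
    body: str
    approved_by: Optional[str] = None  # stays None until a person signs off


def send(draft: Draft, outbox: List[str]) -> None:
    """Queue a draft only if its workflow is registered and a person approved it."""
    if draft.workflow not in WORKFLOW_REGISTRY:
        raise PermissionError(f"unregistered workflow: {draft.workflow}")
    if draft.approved_by is None:
        raise PermissionError("a person must approve this draft first")
    outbox.append(draft.body)


safe_notes = redact("New hire SSN 123-45-6789, contact pat@example.com")
print(safe_notes)  # New hire SSN [SSN], contact [EMAIL]

outbox: List[str] = []
draft = Draft("prospecting-email", "Thanks for the call. Proposal attached.")
draft.approved_by = "Dana"  # the human "send"
send(draft, outbox)
```

The design point is that the default is to stop: nothing leaves until a named person approves it. Pattern matching like this misses names, addresses, and unusual formats, which is one more reason to keep a reviewer in the loop.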

It was obvious we had more to do to educate owners about trust and security.

You control whether your conversations are used to improve Claude, and on Team and Enterprise plans we don't train on them by default. Your existing permissions carry over (if an employee can't see it in QuickBooks today, they can't see it through Claude), and we build strong security and safeguards into our product and our models. You can find more information here and here.

Lesson 4: Building agents can be intimidating, until you kick off the first workflow

The tour opened my eyes to another barrier to AI adoption: a gap in AI fluency, the ability to understand and use AI well. Before launch, 81% of the small business owners we surveyed said they were open to new AI tools, and their top pain point was employees being unsure how or when to use them.

The tour confirmed it: many attendees already used Claude chat daily but hadn't tried Cowork, skills, or connectors. Quentin Durr, who left an 18-year banking career to go all in at the growth systems company he co-founded, told us plainly: “I’ve used AI models for years, but it wasn’t until skills and connectors came along that I found real use cases in my actual work.” Others told us features arrive faster than they can track, and that any training they write for their team goes stale almost immediately.

What closed the gap was time on the keyboard with someone nearby to help. Once small business owners built their first workflow, they felt empowered to keep building and, in turn, to deploy production agents. Across 635 exit surveys, the most-cited highlight was the guided build session, and the most common request was more of it. Nearly two-thirds of attendees asked for hands-on help implementing AI after the workshop.

For many, getting started with Claude Cowork was the hardest part. It’s a new way of working that brings AI and agents into common small business tools like Microsoft 365, PayPal, and Intuit QuickBooks, and as with any new tool, the learning curve can be steep. Still, once they set up Claude Cowork and implemented their first workflow (e.g., building a virtual chief of staff or automating payroll), the impact was nearly instant.

At our last stop, the CEO of a 30-person manufacturer told me, "You were able to help me do the things I was scared of doing" with AI. For most, a few hours of guided practice was all it took to move beyond using a chatbot and start running multi-step tasks.

To help get you started, we recommend installing Claude for Small Business (available on any plan!) and asking Claude to “help me get onboarded onto the small business plug-in.”

Lesson 5: Small business owners want to learn from their peers

Every room on this tour was filled by a local partner. Chambers of commerce, regional AI hubs, and economic development organizations invited their members.

After the build session, the most-cited highlight in the exit surveys was hearing how other owners had solved the same problem, and attendees asked for a shared repository of peer use cases more often than any product feature. Owners grouped up by industry, traded numbers, and asked for the attendee list so they could keep comparing notes.

Roughly one in five attendees was already a consultant or educator teaching other small businesses, and several owners have taken on that role since. For instance, Pat Miller runs Small Business Owners Community, a nationwide solopreneur group, and a daily podcast he says could not exist without Claude Cowork handling production; he now teaches Claude to other solo founders.

After our Birmingham workshop, Carrie Rollwagen, an SVP at the 35-person web firm Infomedia, built a two-hour internal Claude training that has filled four times and moved staff from administrative work into creative roles without shrinking the team.

The most effective teacher for a small business owner is another small business owner using AI to tackle similar challenges.

What's next

The Claude SMB Tour was both inspiring and eye-opening: business owners were excited and empowered by AI, yet lacked the resources and community necessary to adopt it at scale. We know there’s a need, and we know we can’t meet it alone, so we launched the Claude SMB Trainer Program, a new initiative to bring Claude workshops to small and medium-sized business communities across the United States.

We’re kicking off the program with two sessions, in San Francisco and New York City, focused on giving community and AI partner organizations the tools they need to teach AI fluency best practices (inspired by our SMB-focused course) and lead hands-on learning.

We’re also excited to share that part two of our Claude SMB Tour begins this fall. We’ll visit an all-new slate of cities, starting with Boston on September 16, and collect even more feedback from small businesses and entrepreneurs to improve our product. Stay tuned for more details.

We can’t wait to see you on the road!

Get started with Claude for Small Business today.
