What is Model Context Protocol? Connect AI to your world

Connect AI assistants to your tools without custom integrations using Model Context Protocol.

  • Product: Claude apps
  • Date: October 31, 2025
  • Reading time: 10 min

AI models are only as good as the context provided to them. AI assistants like Claude can answer questions and perform an impressive range of tasks, but if they can't access the data or tools they need, they're limited in what they can do for you. The usual workaround is copying and pasting context from one tab to another, whether you're editing a document in Google Drive, replying to a thread in Slack, or updating code in an IDE. This process is slow and manual, and it risks leaving out important context.

The Model Context Protocol (MCP) offers a solution that is open and widely available across all AI apps and assistants. In this article, you'll learn what MCP is, how it works and why it matters, and who it's for. You'll see examples of MCP in action and understand how you can start using or building with MCP today.

What is the Model Context Protocol (MCP)?

The Model Context Protocol is an open standard that defines how large language models (LLMs) communicate with external systems.

Think of MCP as USB-C for LLMs. Just as USB-C provides a universal connector for your phone, laptop, and other devices, MCP provides a universal format for LLMs to connect with external systems. Before USB-C, each kind of device needed its own cable: Lightning for iPhone, micro-USB for Android, proprietary connectors for cameras. As more devices adopted USB-C, one cable came to work across the ecosystem.

MCP brings this same simplicity to AI integrations. Before MCP, every application and database required custom code to connect with LLMs. Google Drive needed its own integration, Slack needed another, Figma yet another. Now, MCP provides a single, standardized format for connecting these tools to Claude and other AI applications.
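To make "a single, standardized format" concrete: MCP messages use JSON-RPC 2.0, and a client invokes a tool with the tools/call method. The minimal sketch below builds two such requests for different services. The helper function, tool names, and arguments are hypothetical and do not reflect the real Google Drive or Slack integrations.

```python
import json


def make_tool_call(request_id: int, tool: str, arguments: dict) -> str:
    """Hypothetical helper: serialize an MCP tools/call request as JSON-RPC 2.0."""
    message = {
        "jsonrpc": "2.0",
        "id": request_id,  # lets the client match the response to this request
        "method": "tools/call",
        "params": {"name": tool, "arguments": arguments},
    }
    return json.dumps(message)


# Assumed tool names and arguments, for illustration only.
drive_call = make_tool_call(1, "search_files", {"query": "Q3 plan"})
slack_call = make_tool_call(2, "post_message", {"channel": "general", "text": "Done"})

print(drive_call)
print(slack_call)
```

The envelope is the same for both services; only the request id, tool name, and arguments change.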

Where did MCP come from?

MCP was created at Anthropic by David Soria Parra and Justin Spahr-Summers. The idea grew out of David's frustration with constantly copying code between Claude Desktop and his Integrated Development Environment (IDE). He recognized this as a classic M×N problem, where each of M applications needs its own integration with each of N tools, and pitched Justin on building a protocol to solve it. They modeled MCP on the popular Language Server Protocol and open-sourced it in November 2024 with Anthropic's support so that the entire AI ecosystem could benefit.
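A rough back-of-the-envelope sketch shows why the M×N framing matters. It assumes every application needs to reach every tool and that each side implements a shared protocol exactly once; the counts of 5 applications and 20 tools are made up for illustration.

```python
def custom_integrations(apps: int, tools: int) -> int:
    """Without a shared protocol: one integration per (app, tool) pair."""
    return apps * tools


def protocol_implementations(apps: int, tools: int) -> int:
    """With a shared protocol: one client per app plus one server per tool."""
    return apps + tools


# Assumed counts, for illustration only.
APPS, TOOLS = 5, 20

print(custom_integrations(APPS, TOOLS))       # 100
print(protocol_implementations(APPS, TOOLS))  # 25
```

Under these assumptions, supporting one more tool costs one new server instead of five new integrations.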

How does MCP work?

MCP has two sides. AI agents and chatbots like Claude implement MCP Clients, which connect to MCP Servers. Applications like Notion, Canva, or Figma provide those MCP Servers to make their tools and data available.

By building an MCP Client, the developers of an AI agent or chatbot give it access to thousands of MCP Servers built by the community, a straightforward way to extend its capabilities. Agents can also reach MCP Servers behind your firewall through MCP tunnels. By building an MCP Server, companies and developers make their products readily available to AI, opening a new way to deliver value to their users.

Because MCP is open source, anyone can build an MCP Server or Client.
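The two roles can be sketched in a few lines: the server advertises tools, and the client first discovers them with tools/list and then invokes one with tools/call. This is a simplified in-process model that skips the initialization handshake and the transport layer. The class names and the get_page tool are hypothetical and are not part of any MCP SDK.

```python
class ToyServer:
    """Hypothetical server side: exposes one tool to any client."""

    PAGES = {"roadmap": "Ship v2 in March"}  # assumed sample data

    def handle(self, request: dict) -> dict:
        reply = {"jsonrpc": "2.0", "id": request["id"]}
        if request["method"] == "tools/list":
            reply["result"] = {"tools": [{
                "name": "get_page",  # assumed tool name
                "description": "Return the text of a page by title.",
                "inputSchema": {
                    "type": "object",
                    "properties": {"title": {"type": "string"}},
                    "required": ["title"],
                },
            }]}
        elif request["method"] == "tools/call":
            # Only one tool exists, so this sketch does not check the tool name.
            title = request["params"]["arguments"]["title"]
            reply["result"] = {"content": [{"type": "text", "text": self.PAGES[title]}]}
        else:
            # -32601 is the JSON-RPC code for "method not found".
            reply["error"] = {"code": -32601, "message": "Method not found"}
        return reply


class ToyClient:
    """Hypothetical client side: numbers requests and sends them to a server."""

    def __init__(self, server: ToyServer):
        self._server = server
        self._last_id = 0

    def request(self, method: str, params: dict) -> dict:
        self._last_id += 1
        return self._server.handle(
            {"jsonrpc": "2.0", "id": self._last_id, "method": method, "params": params}
        )


client = ToyClient(ToyServer())
tools = client.request("tools/list", {})["result"]["tools"]
answer = client.request("tools/call", {"name": "get_page", "arguments": {"title": "roadmap"}})

print([tool["name"] for tool in tools])        # ['get_page']
print(answer["result"]["content"][0]["text"])  # Ship v2 in March
```

The client class contains nothing specific to this server. The tool's name, description, and input schema all arrive at runtime through discovery.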

Why is MCP important?

MCP allows LLMs to go beyond chat and perform real-world tasks: reading an email thread and sending a reply, accessing a codebase and deploying an update, or reviewing a design brief and generating a first draft. The protocol creates a foundation for LLMs to connect with external systems, tools, and applications to access data and take actions. This provides:

Universal compatibility for AI

AI assistants gain access to thousands of tools: Once an AI assistant implements an MCP client, it can connect to thousands of MCP-compatible applications, from specialized coding tools to enterprise workflow platforms, without a custom integration for each one.

Tools and applications connect to every compatible AI assistant at once: Companies like Notion, Figma, or Asana build a single MCP server that works with any AI assistant that has implemented an MCP client. Developers build one integration instead of one per assistant.
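Both directions of this compatibility can be illustrated with a small sketch: one assistant connects to several servers through the same code path, and one server serves several assistants unchanged. Servers are modeled as plain functions here, and the labels, tool names, and name-prefixing scheme are assumptions made for the example.

```python
def make_server(tools: dict):
    """Hypothetical helper: wrap a dict of functions as a simplified server."""

    def handle(method: str, params: dict) -> dict:
        if method == "tools/list":
            return {"tools": [{"name": name} for name in tools]}
        if method == "tools/call":
            text = tools[params["name"]](**params["arguments"])
            return {"content": [{"type": "text", "text": text}]}
        raise ValueError(f"unsupported method: {method}")

    return handle


class Assistant:
    """Hypothetical assistant with one generic connection routine."""

    def __init__(self):
        self.routes = {}

    def connect(self, label: str, server) -> None:
        # Assumed convention: prefix tool names so two servers cannot collide.
        for tool in server("tools/list", {})["tools"]:
            self.routes[f"{label}.{tool['name']}"] = (server, tool["name"])

    def call(self, qualified_name: str, arguments: dict) -> str:
        server, name = self.routes[qualified_name]
        result = server("tools/call", {"name": name, "arguments": arguments})
        return result["content"][0]["text"]


# Assumed servers and tools, for illustration only.
docs = make_server({"search": lambda query: f"docs hit: {query}"})
tasks = make_server({"search": lambda query: f"task hit: {query}"})

first, second = Assistant(), Assistant()
first.connect("docs", docs)
first.connect("tasks", tasks)   # one assistant, many servers
second.connect("docs", docs)    # one server, many assistants

print(first.call("tasks.search", {"query": "launch"}))  # task hit: launch
print(second.call("docs.search", {"query": "launch"}))  # docs hit: launch
```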

An open, AI-native ecosystem

Anyone can build and share: Because MCP is an open standard, servers published by developers or companies are compatible with any MCP client. This openness has produced a thriving ecosystem of thousands of community-built servers, bringing new tools and applications to AI assistants faster.

Software becomes AI-accessible by design: Traditional software is built for humans using web interfaces. MCP provides a parallel interface designed for AI interaction, allowing applications to become AI-native. The result is better, more reliable integrations between AI models and the tools people already use.
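One way to picture this parallel interface: where a person sees a web form, a model sees a tool definition with a name, a description, and a JSON Schema for its inputs. The sketch below uses a hypothetical create_ticket tool and a deliberately minimal check for required fields, not a full JSON Schema validator.

```python
# Assumed tool, standing in for a "new ticket" web form.
CREATE_TICKET = {
    "name": "create_ticket",
    "description": "Create a ticket in the issue tracker.",
    "inputSchema": {
        "type": "object",
        "properties": {
            "title": {"type": "string", "description": "Short summary"},
            "priority": {"type": "string", "enum": ["low", "medium", "high"]},
        },
        "required": ["title"],
    },
}


def missing_arguments(tool: dict, arguments: dict) -> list:
    """Hypothetical helper: list required fields absent from the arguments."""
    required = tool["inputSchema"].get("required", [])
    return [field for field in required if field not in arguments]


print(missing_arguments(CREATE_TICKET, {"priority": "high"}))    # ['title']
print(missing_arguments(CREATE_TICKET, {"title": "Fix login"}))  # []
```

Because the expected inputs are machine-readable, a malformed call can be caught before it reaches the application.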

A foundational protocol for agents

MCP gives AI agents the infrastructure to access any number of services and tools, enabling end-to-end task automation. As more applications adopt the protocol, AI agents that can independently handle complex, multi-step workflows become increasingly practical.

Who is MCP for?

Developers get a standardized way to build integrations once and have them work with any compatible AI. Enterprises gain secure, IT-controlled AI connectivity that scales across their organization. Consumers can connect their favorite tools to AI instantly, with no technical knowledge required.

For developers: one standard for connecting AI to applications

Developers can follow a single standard to connect external products to their AI applications and agents. This simplifies building integrations, increases the number of products available to connect to, and improves the quality and security of connections across the ecosystem.

Building an agent that will connect to many applications? Building an application that will connect to many agents? Either way, MCP gives you access to an ecosystem of compatible tools through one streamlined integration.

For enterprises: secure, scalable AI connectivity across your organization

Enterprises can drive internal adoption of AI tools and applications more effectively because MCP simplifies connecting their systems to AI. The more of an organization's systems AI can reach, the more capable and useful it is for staff.

For consumers: instant access to your favorite tools

MCP connects end users' favorite AI assistants to their work tools, making it easier to automate tasks and avoid copying and pasting across tabs. In short, MCP gives AI greater access to your world.

In Claude, MCP Servers are known as Connectors, and they give you a straightforward way to link Claude to your favorite work apps.

Connectors (MCP) in action

The value of MCP becomes clear when you see it in action with the tools you already use. Here are some examples of Connectors, the MCP-powered integrations in Claude:

Canva in Claude

The Canva Connector allows Claude to generate new designs directly within Canva by calling the tools that Canva provides through MCP.

Notion and Linear in Claude

Using the Notion and Linear Connectors, Claude can access your pages in Notion and use them to update tickets in Linear. Here, MCP lets Claude turn unstructured context from one system into organized tickets in a separate project management system.
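The shape of this workflow can be sketched as a read from one server followed by writes to another. Everything below is a stand-in: the tool names, the ticket IDs, and the sample notes are hypothetical and are not the actual Notion or Linear Connector tools. A regular expression also replaces the step where Claude would read and interpret the page.

```python
import re

# Assumed sample data standing in for a notes page and an issue tracker.
PAGES = {"standup": "Weekly notes\nENG-12: fix merged\nLunch moved to 1pm\nENG-15: blocked on review"}
TICKETS = {"ENG-12": [], "ENG-15": []}


def call_tool(server: str, name: str, arguments: dict) -> str:
    """Hypothetical stand-in for an MCP client sending tools/call to a server."""
    if (server, name) == ("notes", "read_page"):
        return PAGES[arguments["title"]]
    if (server, name) == ("tracker", "add_comment"):
        TICKETS[arguments["ticket"]].append(arguments["text"])
        return "ok"
    raise ValueError(f"unknown tool: {server}/{name}")


# Step 1: read unstructured context from the first server.
page = call_tool("notes", "read_page", {"title": "standup"})

# Step 2: pick out ticket updates (a regex here; a model in the real workflow).
updates = re.findall(r"^(ENG-\d+): (.+)$", page, flags=re.MULTILINE)

# Step 3: write structured updates to the second server.
for ticket, note in updates:
    call_tool("tracker", "add_comment", {"ticket": ticket, "text": note})

print(TICKETS)  # {'ENG-12': ['fix merged'], 'ENG-15': ['blocked on review']}
```

The two servers never talk to each other in this sketch; the caller carries the context between them.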

Figma in Claude Code

The Figma Connector allows Claude to access designs within Figma. This lets Claude Code create working prototypes of websites, applications, or user interfaces based on designs created in Figma.

Available Claude Connectors

Claude Connectors include integrations for:

  • Notion for workspace documentation
  • Linear for issue tracking
  • Stripe for payment data
  • Canva and Figma for design assistance
  • HubSpot for automating CRM tasks
  • Sentry for error tracking
  • ...and many more

Each connector takes just a few seconds to configure and then becomes part of Claude's working context. Beyond Claude, the open-source MCP Registry lists a broader ecosystem of MCP servers.

Start exploring MCP

There are two ways to start, depending on your needs.

Connectors in Claude

Connectors are pre-built integrations that give Claude instant access to tools, databases, and applications. Open Claude, browse the available connectors, and click to add them.

Build custom MCP connections

MCP is open source, so anyone can use it to connect AI to applications. The Model Context Protocol documentation walks through how to build with MCP.

Getting started

If you want to try MCP, start by browsing for a Claude Connector you can use right away.

If no MCP server exists for the tool you need, creating your own takes some work but isn't too complex if you know TypeScript or Python. The Model Context Protocol quickstart has working examples you can adapt to your needs.
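To give a sense of what a local server does, here is a minimal sketch using only the standard library: it reads newline-delimited JSON-RPC messages, answers the initialize handshake, and serves one tool. The add tool, the server and client names, and the choice to echo back the client's protocol version are assumptions for illustration. It omits most error handling and is not a complete implementation of the specification.

```python
import io
import json

# Assumed tool, for illustration only.
ADD_TOOL = {
    "name": "add",
    "description": "Add two numbers.",
    "inputSchema": {
        "type": "object",
        "properties": {"a": {"type": "number"}, "b": {"type": "number"}},
        "required": ["a", "b"],
    },
}


def dispatch(method: str, params: dict):
    """Return a result dict, or None if the request is not supported."""
    if method == "initialize":
        return {
            # Simplification: accept whichever version the client proposes.
            "protocolVersion": params["protocolVersion"],
            "capabilities": {"tools": {}},
            "serverInfo": {"name": "demo-server", "version": "0.1.0"},  # assumed
        }
    if method == "tools/list":
        return {"tools": [ADD_TOOL]}
    if method == "tools/call" and params["name"] == "add":
        args = params["arguments"]
        return {"content": [{"type": "text", "text": str(args["a"] + args["b"])}]}
    return None


def serve(reader, writer) -> None:
    """Read one JSON message per line and write one reply per request."""
    for line in reader:
        message = json.loads(line)
        if "id" not in message:
            continue  # notifications carry no id and get no reply
        reply = {"jsonrpc": "2.0", "id": message["id"]}
        result = dispatch(message["method"], message.get("params", {}))
        if result is None:
            # Simplification: one error code for every unsupported request.
            reply["error"] = {"code": -32601, "message": "Unsupported request"}
        else:
            reply["result"] = result
        writer.write(json.dumps(reply) + "\n")
        writer.flush()


# Simulate a client session with in-memory streams.
session = [
    {"jsonrpc": "2.0", "id": 1, "method": "initialize", "params": {
        "protocolVersion": "2025-06-18", "capabilities": {},
        "clientInfo": {"name": "demo-client", "version": "0.1.0"}}},
    {"jsonrpc": "2.0", "method": "notifications/initialized"},
    {"jsonrpc": "2.0", "id": 2, "method": "tools/call",
     "params": {"name": "add", "arguments": {"a": 2, "b": 3}}},
]
output = io.StringIO()
serve(io.StringIO("".join(json.dumps(m) + "\n" for m in session)), output)
replies = [json.loads(line) for line in output.getvalue().splitlines()]

print(replies[-1]["result"]["content"][0]["text"])  # 5
```

Passing sys.stdin and sys.stdout to serve would run the same loop over standard input and output. For real projects, the official SDKs handle the handshake and message framing for you.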

FAQ

Does MCP only work with Claude?

No. MCP is an open-source protocol. Claude pioneered its adoption, and other AI providers have since adopted it too, so anyone can connect to the same ecosystem of MCP servers.

Not for using connectors. Browse, install, authenticate. That's it. Building custom MCP servers requires TypeScript or Python knowledge, but the growing connector library covers most mainstream tools.

How do permissions work?

Each server requests specific permissions before Claude can access it. You can approve or deny access, and you can revoke permissions at any time.
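The approve, deny, and revoke cycle can be modeled as a gate that the application checks before forwarding a call. This is a conceptual sketch rather than Claude's actual mechanism; the class, the server label, and the permission names are hypothetical.

```python
class PermissionGate:
    """Hypothetical gate: denies access unless the user has approved it."""

    def __init__(self):
        self._granted = set()

    def approve(self, server: str, permission: str) -> None:
        self._granted.add((server, permission))

    def revoke(self, server: str, permission: str) -> None:
        # discard() does nothing if the permission was never granted.
        self._granted.discard((server, permission))

    def allows(self, server: str, permission: str) -> bool:
        return (server, permission) in self._granted


gate = PermissionGate()
gate.approve("notes", "read")  # assumed server label and permission name

print(gate.allows("notes", "read"))   # True
print(gate.allows("notes", "write"))  # False

gate.revoke("notes", "read")
print(gate.allows("notes", "read"))   # False
```

Denying by default means that anything you have not explicitly approved stays blocked.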

How does MCP handle performance and large datasets?

MCP uses efficient transports. For local servers, the stdio transport adds minimal overhead. For remote servers, server-sent events (SSE) and Streamable HTTP can maintain persistent connections, and response streaming helps prevent timeouts on large data operations. The protocol also supports pagination, filtering, and partial responses for handling large datasets.
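As one example, MCP list operations such as tools/list paginate with a cursor: the server includes nextCursor when more results remain, and the client sends that value back as cursor. In the sketch below, the tool names, the page size, and the use of a list offset as the cursor are assumptions; a client must treat cursors as opaque strings.

```python
# Assumed data and page size, for illustration only.
TOOLS = [{"name": f"tool_{i}"} for i in range(5)]
PAGE_SIZE = 2


def list_tools(params: dict) -> dict:
    """Hypothetical server handler: return one page of tools."""
    start = int(params.get("cursor", 0))  # this server encodes an offset in the cursor
    end = start + PAGE_SIZE
    result = {"tools": TOOLS[start:end]}
    if end < len(TOOLS):
        result["nextCursor"] = str(end)
    return result


def fetch_all_tools() -> list:
    """Hypothetical client loop: request pages until nextCursor is absent."""
    tools, params = [], {}
    while True:
        page = list_tools(params)
        tools.extend(page["tools"])
        if "nextCursor" not in page:
            return tools
        # Pass the cursor back unchanged, without interpreting it.
        params = {"cursor": page["nextCursor"]}


print(len(fetch_all_tools()))  # 5
```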
