New in Claude Managed Agents: run agents on a schedule and store environment variables in vaults
Starting today, Claude Managed Agents can run on a schedule and securely access CLI tools and other authenticated services. Both features are now available in public beta on the Claude Platform.
Scheduled deployments: run agents on a schedule
Agents can now run on a schedule, completing routine work automatically. A scheduled deployment runs a Claude Managed Agent on a cron schedule. Each time the schedule fires, the agent starts a new session and completes its task, with no scheduler for you to build or host.
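To make the cron model concrete, here is a minimal sketch of how a standard five-field cron expression can map to runs. It assumes only `*` and comma-separated numbers are used. The function names, job names, and expressions are hypothetical and are not the Claude Platform API; the platform hosts the real scheduler for you.

```python
from datetime import datetime, timedelta


def field_matches(spec: str, value: int) -> bool:
    # Assumption: only "*" and lists like "1,15" are supported (no ranges or steps).
    return spec == "*" or value in {int(part) for part in spec.split(",")}


def cron_matches(expr: str, when: datetime) -> bool:
    """Return True if the cron expression fires at this minute."""
    minute, hour, dom, month, dow = expr.split()
    dom_ok = field_matches(dom, when.day)
    dow_ok = field_matches(dow, when.isoweekday() % 7)  # cron counts Sunday as 0
    # Standard cron: if both day fields are restricted, either one may match.
    if dom != "*" and dow != "*":
        day_ok = dom_ok or dow_ok
    else:
        day_ok = dom_ok and dow_ok
    return (field_matches(minute, when.minute)
            and field_matches(hour, when.hour)
            and field_matches(month, when.month)
            and day_ok)


# Hypothetical schedules: every night at 02:00, and Mondays at 09:00.
schedules = {"nightly-sync": "0 2 * * *", "weekly-scan": "0 9 * * 1"}

# Walk one week minute by minute; each match stands for one new session.
start = datetime(2024, 1, 1)  # a Monday
week = [start + timedelta(minutes=m) for m in range(7 * 24 * 60)]
sessions = {name: sum(cron_matches(expr, t) for t in week)
            for name, expr in schedules.items()}
print(sessions)  # {'nightly-sync': 7, 'weekly-scan': 1}
```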
Use scheduled deployments for recurring work like a nightly data sync, a weekly compliance scan, or a daily digest. Once a deployment is live, you can pause, resume, or archive it at any time, or trigger additional runs on demand.
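One way to picture these controls is as a small state machine. The sketch below is illustrative only: the class and method names are hypothetical. Check the documentation for the exact behavior.

```python
from dataclasses import dataclass, field
from enum import Enum


class State(Enum):
    ACTIVE = "active"
    PAUSED = "paused"
    ARCHIVED = "archived"


@dataclass
class Deployment:
    """Hypothetical model of a scheduled deployment, not a real SDK class."""
    name: str
    state: State = State.ACTIVE
    sessions: list = field(default_factory=list)  # what triggered each new session

    def on_schedule(self) -> None:
        # Scheduled fires start a session only while the deployment is active.
        if self.state is State.ACTIVE:
            self.sessions.append("schedule")

    def run_now(self) -> None:
        self.sessions.append("manual")

    def pause(self) -> None:
        self.state = State.PAUSED

    def resume(self) -> None:
        self.state = State.ACTIVE

    def archive(self) -> None:
        self.state = State.ARCHIVED


digest = Deployment("daily-digest")
digest.on_schedule()  # starts a session
digest.pause()
digest.on_schedule()  # skipped while paused
digest.resume()
digest.run_now()      # extra run on demand
digest.on_schedule()  # starts a session again
print(digest.sessions)  # ['schedule', 'manual', 'schedule']
```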

Teams are already using scheduled deployments to automate recurring work:
- Rakuten uses scheduled deployments to analyze spreadsheet data and produce reports and decks on a weekly or monthly schedule. Its teams also use them to monitor production logs and metrics, so product managers can see application health without creating a dashboard.
- Actively AI uses Managed Agents to power cross-account agentic search for sales teams. Scheduled deployments refresh answers regularly and replaced the scheduling infrastructure the team had built itself, simplifying its stack.
- Ando uses scheduled deployments to keep hiring and sales teams moving. Agents autonomously watch channels for proposed next steps, follow up when those steps are due, and send meeting reminders.
Vaults: store environment variables to authenticate CLIs and other tools
Vaults securely store environment variables and credentials for Claude Managed Agents. At runtime, agents reference secrets like API keys through environment variables, so they can authenticate CLI tools and other services without credentials being hardcoded into prompts or code.
Agents connect to external systems through direct API calls, CLIs, and MCP. CLIs are a fast, lightweight integration path because agents can drive existing command-line tools directly through a shell. Register an API key with an environment variable name and the domains it may be sent to, and the CLIs installed in an agent's sandbox can use it to make authenticated API calls.
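From the CLI's side, this is the familiar pattern of reading a named environment variable and sending it in a request header. A minimal sketch follows; the variable name `EXAMPLE_API_KEY`, the URL, and the bearer-token header are assumptions for illustration, since each CLI defines its own.

```python
import os
import urllib.request


def build_request(url: str, env_name: str) -> urllib.request.Request:
    """Build (but do not send) an authenticated request from an environment variable."""
    token = os.environ.get(env_name)
    if not token:
        raise RuntimeError(f"{env_name} is not set")
    # Assumption: this hypothetical CLI authenticates with a bearer token.
    return urllib.request.Request(url, headers={"Authorization": f"Bearer {token}"})


# Stand-in for the value the sandbox would supply under the registered name.
os.environ["EXAMPLE_API_KEY"] = "value-from-sandbox"
request = build_request("https://api.example.com/v1/items", "EXAMPLE_API_KEY")
print(request.get_header("Authorization"))  # Bearer value-from-sandbox
```

The tool knows only the variable's name, so no credential appears in its source or in the agent's prompt.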
The agent never sees your key because the sandbox holds only a placeholder. The real key is attached at the network boundary, and only on requests to domains you allow. To change a key, update it in the vault, and running sessions pick up the new value on their next call. This works with most CLIs that send their key in an HTTP request, including the Browserbase, KERNEL, Notion, Ramp, and Sentry CLIs. Browserbase and KERNEL give Managed Agents browser capabilities for the first time, so agents can navigate and interact with the web alongside their other tools.
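The placeholder swap at the network boundary can be sketched as follows. This is a simplified model, not the platform's implementation: the names and sample values are made up for the example.

```python
from dataclasses import dataclass
from urllib.parse import urlsplit


@dataclass
class VaultEntry:
    """Hypothetical vault record; the sandbox only ever sees `placeholder`."""
    placeholder: str
    value: str
    allowed_domains: frozenset


def attach_secret(url: str, headers: dict, entry: VaultEntry) -> dict:
    """Return outbound headers, with the real key only for approved hosts."""
    parts = urlsplit(url)
    if parts.hostname not in entry.allowed_domains:
        return dict(headers)  # the real key is not attached
    # An updated key applies on the next call.
    return {name: text.replace(entry.placeholder, entry.value)
            for name, text in headers.items()}


entry = VaultEntry("PLACEHOLDER_123", "key-v1", frozenset({"api.example.com"}))
sandbox_headers = {"Authorization": "Bearer PLACEHOLDER_123"}

allowed = attach_secret("https://api.example.com/v1", sandbox_headers, entry)
other = attach_secret("https://other.example.org/", sandbox_headers, entry)
entry.value = "key-v2"  # change the key in the vault
rotated = attach_secret("https://api.example.com/v1", sandbox_headers, entry)

print(allowed["Authorization"])  # Bearer key-v1
print(other["Authorization"])    # Bearer PLACEHOLDER_123
print(rotated["Authorization"])  # Bearer key-v2
```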

Teams are using environment variables in vaults to give agents secure access to authenticated tools:
- Notion uses environment variables in vaults to roll out its CLI alongside MCP tools, adding file-upload capabilities to its agents without API tokens ever being handed to the model.
- Browserbase built its public catalog of browser skills using the browse CLI, authenticated through vaults. A scheduled deployment periodically validates the catalog to keep it accurate.
- KERNEL uses environment variables in vaults to securely connect an agent to the databases where it tracks usage and customer conversations. The agent flags usage surges as they happen, so the team can confirm with customers whether the activity is intended.
- Milana uses environment variables in vaults to securely connect its AI product engineer to a customer's codebase. The agent finds and fixes bugs automatically, and large-scale data analysis now runs faster than before.
“Environment variables in vaults let us securely roll out the Notion CLI, meeting our security team’s strict guidelines by ensuring sensitive API tokens are never handed to agents. The CLI is complementary to MCP tools, enabling file-upload capabilities in Claude Managed Agents.”
“Teams across Rakuten use scheduled deployments to analyze data in a spreadsheet and produce a report or deck on a weekly or monthly schedule. Our power users put it on production logs and metrics, so a product manager can see the health of their application without creating an analytics dashboard.”
“Most of our users prefer to work with fewer agents rather than many. With scheduled deployments, they can bundle more capabilities into one autonomous agent. For example, an agent can watch multiple sales and hiring processes, check in with the right people for updates, and push next steps along.”
“We built a cross-account agentic search system on Claude Managed Agents that lets sales teams ask things like which accounts to reach out to today. Since customers want those answers refreshed regularly, we replaced the scheduling infrastructure we'd built ourselves with scheduled deployments, which greatly simplified our stack and improved our product cycles.”
“With Claude Managed Agents, we grounded our agent on a customer's actual codebase. We found it easy to work with and got high-quality results almost instantly. The key unlock was environment variables in vaults, which let our agent invoke private APIs through a CLI without exposing credentials. Large-scale data analysis is now dramatically faster, and with outcomes we can ensure the quality of every output.”
“Environment variables in vaults enabled our engineering team to combine two major compute primitives: the agent and the browser. At Browserbase, we used Claude Managed Agents with the browse CLI to generate our public catalog of browser skills that help agents navigate the web, and scheduled deployments run periodic validation on our public catalog.”
“Usage on Kernel's browser infrastructure can surge quickly, often right after a customer deploys. With environment variables in vaults, our agent now connects directly to the databases where we track usage and customer conversations. It pulls 30 days of daily usage in seconds, flags surges as they happen, and helps our team confirm with customers that the activity is intended.”
Getting started
Explore our documentation to learn more or visit the Claude Console to deploy your first agent.