Working at the frontier: How Balyasny Asset Management evaluates and governs Claude Fable 5

Balyasny Asset Management (BAM) Chief AI Officer Charlie Flanagan on why the firm uses Claude Fable 5 and the role of safeguards in deploying frontier intelligence safely and reliably across the organization.

  • Product: Claude Platform, Claude Code
  • Date: September 17, 2026
  • Reading time: 9 min

Balyasny Asset Management (BAM) is a global, multi-strategy investment firm that manages roughly $38 billion in assets and supports a team of about 2,000 investment professionals and staff. Charlie Flanagan, Chief AI Officer, spoke with Anthropic about how the firm evaluates new models on thousands of real financial tasks, why it built its own platform for running agents, and what changed with the launch of Claude Fable 5.

How has frontier AI changed for BAM in 2026?

2026 is the year we moved from AI systems that do search to AI systems that do work.

The key change has been not just the models, but the harnesses around them, such as Claude Code. They allow the AI solutions we build to take on vastly more complex and longer-running tasks. The ability to give an AI an outcome rather than a prompt, and have it keep working until complete, has been a gamechanger.

A practical example is merger-arbitrage analysis. When a deal is announced, agents now build the initial deal-analysis package. They estimate how likely the deal is to close and how long it will take, extract the key economic and legal terms, identify conditions and milestones, and flag the areas that need investor judgment.

A year ago, those steps were fragmented across manual research and separate tools; we did not have an agent that could reliably sustain the full multi-step workflow to a usable conclusion. That work used to take three to five days. Now it takes less than one. The agent runs for approximately 30 minutes, with human review before any material output is relied on.
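A minimal sketch of what such a deal-analysis package and its review gate might look like. The field names, the sample prices, and the two-outcome pricing model used for the close probability are illustrative assumptions, not BAM's method; the model assumes a cash deal and ignores the time value of money.

```python
from dataclasses import dataclass, field
from typing import Dict, List, Optional


def implied_close_probability(current: float, offer: float, fallback: float) -> float:
    """Assumed two-outcome model: current = p * offer + (1 - p) * fallback, solved for p."""
    if offer <= fallback:
        raise ValueError("offer price must exceed the fallback price")
    p = (current - fallback) / (offer - fallback)
    return min(1.0, max(0.0, p))  # clamp to a valid probability


@dataclass
class DealPackage:
    """Hypothetical container for the agent's first-pass output."""
    target: str
    close_probability: float
    expected_days_to_close: int
    key_terms: Dict[str, str] = field(default_factory=dict)
    conditions: List[str] = field(default_factory=list)
    needs_judgment: List[str] = field(default_factory=list)
    reviewed_by: Optional[str] = None

    def can_be_relied_on(self) -> bool:
        # Nothing is usable until a named person has reviewed it.
        return self.reviewed_by is not None


# Placeholder values for a fictional deal.
package = DealPackage(
    target="ExampleCo",
    close_probability=implied_close_probability(current=47.0, offer=50.0, fallback=40.0),
    expected_days_to_close=120,
    key_terms={"consideration": "cash"},
    conditions=["shareholder vote", "antitrust clearance"],
    needs_judgment=["antitrust timeline"],
)
print(package.close_probability)   # 0.7
print(package.can_be_relied_on())  # False
```

Keeping the items that need investor judgment in their own field lets the reviewer go straight to them instead of rereading the whole package.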

We use Anthropic's frontier models, but most of the infrastructure is built in-house at BAM, including the execution harness, data access, and review controls.

How did you evaluate Claude Fable 5 before turning it on?

One thing we did years ago which has served us extremely well was invest in robust evaluation systems. We test new models on thousands of real-world financial tasks with verifiable outcomes, across equities, macro, and commodities, rather than relying on general benchmarks or isolated demonstrations. It has allowed us to make data-driven decisions around model choice and routing, and is something I think all enterprises should invest in.

We test both the model on its own and how it performs inside our agentic environment, with the same tools, files, and requirements our users have. Can it plan the work, choose and use the right tools, find and analyze evidence, recover from errors, check its intermediate results, and produce a grounded deliverable? We also look for specific failure modes, like numerical errors, missed coverage, unsupported conclusions, and retrieval problems.
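One way to score verifiable tasks while tallying those four failure modes is sketched here. The task schema, the numeric tolerance, the detection rules, and the sample data are all assumptions for illustration rather than BAM's evaluation system.

```python
import math
from collections import Counter
from dataclasses import dataclass
from typing import Callable, FrozenSet, List, Tuple


@dataclass(frozen=True)
class Task:  # hypothetical schema
    prompt: str
    expected_value: float
    required_items: FrozenSet[str]
    required_sources: FrozenSet[str]


@dataclass(frozen=True)
class Output:  # hypothetical schema
    value: float
    covered_items: FrozenSet[str]
    retrieved_sources: FrozenSet[str]
    cited_sources: FrozenSet[str]


def failure_modes(task: Task, out: Output) -> List[str]:
    found = []
    if not math.isclose(out.value, task.expected_value, rel_tol=1e-3):  # assumed tolerance
        found.append("numerical_error")
    if task.required_items - out.covered_items:
        found.append("missed_coverage")
    # Unsupported: no citations, or citations to sources that were never retrieved.
    if not out.cited_sources or out.cited_sources - out.retrieved_sources:
        found.append("unsupported_conclusion")
    if task.required_sources - out.retrieved_sources:
        found.append("retrieval_problem")
    return found


def evaluate(tasks: List[Task], system: Callable[[str], Output]) -> Tuple[float, Counter]:
    counts, passed = Counter(), 0
    for task in tasks:
        modes = failure_modes(task, system(task.prompt))  # the system sees only the prompt
        counts.update(modes)
        passed += not modes
    return passed / len(tasks), counts


# Placeholder tasks and canned answers standing in for a real model or agent.
doc = frozenset({"doc1"})
tasks = [
    Task("q1", 12.0, frozenset({"margin"}), doc),
    Task("q2", 5.0, frozenset({"supply", "demand"}), doc),
]
canned = {
    "q1": Output(12.0, frozenset({"margin"}), doc, doc),
    "q2": Output(5.5, frozenset({"supply"}), doc, doc),
}
rate, counts = evaluate(tasks, lambda prompt: canned[prompt])
print(rate)          # 0.5
print(dict(counts))  # {'numerical_error': 1, 'missed_coverage': 1}
```

Because the system under test is just a callable, the same tasks can score a bare model and the same model inside an agent environment.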

On the relevant subset, Fable achieved 89.4% versus 86.1% for the prior production model, across thousands of tasks. Where it stood out most was complex planning, analysis, and agentic execution.
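A quick calculation puts those two scores in context, assuming they are pass rates on pass/fail tasks. The exact task count is not given, so the sample sizes here are hypothetical, and the unpaired two-proportion z-statistic is a stand-in chosen for simplicity.

```python
import math

new, old = 0.894, 0.861  # reported scores, assumed here to be pass rates

gain_points = (new - old) * 100
error_reduction = 1 - (1 - new) / (1 - old)  # miss rate falls from 13.9% to 10.6%


def z_statistic(p1: float, p2: float, n: int) -> float:
    """Pooled two-proportion z-statistic with n tasks per model."""
    pooled = (p1 + p2) / 2
    standard_error = math.sqrt(2 * pooled * (1 - pooled) / n)
    return (p1 - p2) / standard_error


print(f"{gain_points:.1f} points")        # 3.3 points
print(f"{error_reduction:.1%}")           # 23.7%
for n in (200, 2000):                     # hypothetical task counts
    print(n, f"{z_statistic(new, old, n):.1f}")
# 200 1.0
# 2000 3.2
```

Under these assumptions, the same gap is indistinguishable from noise at 200 tasks and clears the usual 1.96 threshold at 2,000. If both models ran the same tasks, a paired test such as McNemar's would be the better fit.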

The surprising result was a set of economics problems we have tested that we have never had a model complete successfully, until Fable. We initially treated the result as a potential evaluation issue because it represented a material step change versus every model we had tested. We reran the evaluation, independently checked the task and scoring logic, and reviewed the result with Anthropic before concluding that the improvement was real. It was a wow moment.
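Two of those checks, rerunning the task and auditing the scoring logic, can be sketched roughly as follows. The helper names, the sample answers, and the deliberately buggy scorer are hypothetical.

```python
from typing import Callable, List

Scorer = Callable[[str], bool]


def audit_scorer(scorer: Scorer, reference: str, known_wrong: List[str]) -> List[str]:
    """A sound scorer accepts the reference answer and rejects known-wrong ones."""
    issues = []
    if not scorer(reference):
        issues.append(f"rejects reference answer {reference!r}")
    issues += [f"accepts wrong answer {a!r}" for a in known_wrong if scorer(a)]
    return issues


def rerun_pass_rate(solve: Callable[[], str], scorer: Scorer, runs: int = 5) -> float:
    """Fraction of repeated attempts that the scorer accepts."""
    return sum(scorer(solve()) for _ in range(runs)) / runs


def lenient(answer: str) -> bool:
    return "2.5" in answer  # deliberate bug: the substring also matches "12.5"


def strict(answer: str) -> bool:
    return answer.strip() == "2.5"


wrong = ["12.5", "3.0", ""]  # placeholder answers
print(audit_scorer(lenient, "2.5", wrong))       # ["accepts wrong answer '12.5'"]
print(audit_scorer(strict, "2.5", wrong))        # []
print(rerun_pass_rate(lambda: "12.5", lenient))  # 1.0
```

The last line shows why a rerun alone is not enough: a faulty scorer passes a wrong answer every time.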

Today, our investment teams use Fable as their go-to frontier model for systematic and coding work. We give them guidance on when to use Fable versus other models, based on efficiency and cost.
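That kind of guidance could be written down as a simple rule: use the cheapest model whose evaluation score meets the bar for the task. A minimal sketch, in which the rule itself, the model names, the costs, and the scores are all placeholder assumptions:

```python
from dataclasses import dataclass
from typing import Dict, List


@dataclass(frozen=True)
class ModelProfile:  # hypothetical structure
    name: str
    relative_cost: float
    scores: Dict[str, float]  # task type -> internal evaluation score


def route(task_type: str, min_score: float, catalog: List[ModelProfile]) -> str:
    """Return the cheapest model that meets the quality bar for this task type."""
    eligible = [m for m in catalog if m.scores.get(task_type, 0.0) >= min_score]
    if not eligible:
        raise LookupError(f"no model meets {min_score} on {task_type}")
    return min(eligible, key=lambda m: m.relative_cost).name


# Placeholder numbers, not real prices or evaluation results.
catalog = [
    ModelProfile("frontier", 5.0, {"coding": 0.90, "summary": 0.95}),
    ModelProfile("standard", 1.0, {"coding": 0.75, "summary": 0.93}),
]
print(route("coding", 0.85, catalog))   # frontier
print(route("summary", 0.90, catalog))  # standard
```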

How are you thinking about safety with today's frontier models?

We treat safety as a product and operating-model question, not as a one-time model-selection exercise. The relevant questions are not only what the model can do, but what data it can access, what tools it can use, what actions it can take, what must remain human-approved, and how we will know when something has gone wrong.

That means putting controls around the model rather than assuming the model itself is the control. We use approved data boundaries, least-privilege access, tool-level permissions, logging and traceability, human review for material outputs, and clear escalation paths for edge cases. We also test adversarial and failure scenarios before broadening access.

Those controls were a day-one priority, and security did not fundamentally change with Fable. A more capable model does not receive broader authority simply because it can reason or plan more effectively. Models can use only the tools and data sources approved for that user and task, and they cannot grant themselves more access. Investment judgment and accountability remain with people.
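A minimal sketch of controls that sit around the model: a gateway that denies by default, scopes tools to a user and task, holds material actions for approval, and logs every decision. The class, tool names, and grant format are hypothetical, not BAM's implementation.

```python
from typing import Any, Callable, Dict, Iterable, List, Optional, Tuple


class ToolGateway:
    """Hypothetical policy layer between an agent and its tools."""

    def __init__(
        self,
        tools: Dict[str, Callable[..., Any]],
        grants: Dict[Tuple[str, str], Iterable[str]],
        material: Iterable[str],
    ) -> None:
        self._tools = dict(tools)
        # Grants are copied at construction; no method is offered to widen them.
        self._grants = {key: frozenset(names) for key, names in grants.items()}
        self._material = frozenset(material)
        self.log: List[Dict[str, Any]] = []

    def call(self, user: str, task: str, tool: str, args: Dict[str, Any],
             approver: Optional[str] = None) -> Tuple[str, Any]:
        allowed = self._grants.get((user, task), frozenset())  # deny by default
        if tool not in allowed:
            decision = "denied"
        elif tool in self._material and approver is None:
            decision = "needs_review"
        else:
            decision = "allowed"
        # Refused calls are logged too, so they can be traced and escalated.
        self.log.append({"user": user, "task": task, "tool": tool,
                         "decision": decision, "approver": approver})
        if decision != "allowed":
            return decision, None
        return decision, self._tools[tool](**args)


gateway = ToolGateway(
    tools={"read_filing": lambda ticker: f"filing:{ticker}",
           "publish_note": lambda text: "published"},
    grants={("alice", "research"): ["read_filing", "publish_note"]},
    material=["publish_note"],
)
print(gateway.call("alice", "research", "read_filing", {"ticker": "XYZ"}))
# ('allowed', 'filing:XYZ')
print(gateway.call("alice", "research", "publish_note", {"text": "draft"}))
# ('needs_review', None)
print(gateway.call("bob", "research", "read_filing", {"ticker": "XYZ"}))
# ('denied', None)
```

The model does not appear anywhere in the policy, so swapping in a stronger one changes nothing about what it may do. In a real deployment, the user, task, and approver would come from authenticated systems outside the agent's control.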

Where does BAMAgent fit in?

Looking ahead, the direction of travel is toward more capable agents that can take longer-running, multi-step actions. That makes governance more important, not less. For us, that has meant building BAMAgent, our internal platform for securely deploying agents into approved enterprise workflows. It gives agents the tools and systems they need, but only those tools and systems. We have been building it for six months now and it supports thousands of autonomous agents working 24/7.

BAMAgent is the next step beyond our chat platform. Chat helps people take in and synthesize information. BAMAgent does the work: multi-step research and analysis that can run for hours or days, with agents working in parallel, and it ends in something a person can review. It can build and maintain a company research package, prepare for an earnings or macro event, or turn new evidence into financial scenarios. The agent plans the work, uses approved internal systems, runs the analysis, checks its intermediate outputs, and returns a research artifact, model, or decision-support package.
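That plan, run, check, and return cycle might be reduced to something like the sketch here. BAMAgent's internals are not described, so the function names, the retry limit, and the stub planner and tools are assumptions, and the steps are treated as independent so they can run in parallel.

```python
from concurrent.futures import ThreadPoolExecutor
from typing import Any, Callable, Dict, List, Tuple

Step = Tuple[str, str]  # hypothetical step format: (tool name, argument)
Tools = Dict[str, Callable[[str], Any]]


def run_step(step: Step, tools: Tools, check: Callable[[Any], bool],
             max_attempts: int = 2) -> Dict[str, Any]:
    """Run one step, retrying when its intermediate output fails the check."""
    name, arg = step
    for _ in range(max_attempts):  # assumed retry limit
        result = tools[name](arg)
        if check(result):
            return {"step": step, "status": "ok", "result": result}
    return {"step": step, "status": "failed_check", "result": None}


def run_agent(goal: str, plan: Callable[[str], List[Step]], tools: Tools,
              check: Callable[[Any], bool]) -> Dict[str, Any]:
    steps = plan(goal)
    unapproved = {name for name, _ in steps} - set(tools)
    if unapproved:
        raise PermissionError(f"plan uses unapproved tools: {sorted(unapproved)}")
    with ThreadPoolExecutor() as pool:
        # map returns results in the order of the plan.
        results = list(pool.map(lambda s: run_step(s, tools, check), steps))
    return {"goal": goal, "results": results, "status": "awaiting_review"}


# Stubs standing in for a model-driven planner and approved internal systems.
tools = {"filings": lambda t: f"filings for {t}", "estimates": lambda t: None}
artifact = run_agent(
    "earnings prep",
    plan=lambda goal: [("filings", "XYZ"), ("estimates", "XYZ")],
    tools=tools,
    check=lambda result: result is not None,
)
print([r["status"] for r in artifact["results"]])  # ['ok', 'failed_check']
print(artifact["status"])                          # awaiting_review
```

Failed steps stay in the artifact instead of being dropped, so the reviewer can see where the gaps are.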

Fable is our preferred model for the planning and analysis stages. A mistake there flows through every deliverable that follows, so we want the strongest available model deciding how to break down a problem, which evidence matters, and how to reconcile conflicting signals. That is what lets the agent work like a capable coworker.
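A toy model shows why the planning stage has so much leverage. It assumes that one plan feeds every deliverable, that a flawed plan spoils all of them, and that errors are independent; the error rates are made-up placeholders.

```python
from typing import List


def expected_flawed(plan_error: float, step_errors: List[float]) -> float:
    """Expected number of flawed deliverables.

    A deliverable is sound only if the shared plan and its own step both succeed.
    """
    return sum(1 - (1 - plan_error) * (1 - q) for q in step_errors)


# Hypothetical rates: ten deliverables, 10% error at every stage.
baseline = expected_flawed(0.10, [0.10] * 10)
better_plan = expected_flawed(0.05, [0.10] * 10)             # halve the plan's error rate
better_step = expected_flawed(0.10, [0.05] + [0.10] * 9)     # halve one step's error rate

print(f"{baseline:.3f}")     # 1.900
print(f"{better_plan:.3f}")  # 1.450
print(f"{better_step:.3f}")  # 1.855
```

With these numbers, improving the single planning stage removes ten times as many expected errors as the same improvement to one downstream step.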

Every enterprise should be developing a strategy to move toward a hosted-agent model that allows enterprise management and enforcement while maximizing the utility of agents for users.

What has Claude Fable 5 made possible for BAM?

The reaction has been incredibly positive. Ultimately, people care about what this technology can unlock in their day-to-day work.

In one example, a BAMAgent ran a tax-loss harvesting analysis. It explored 90,000 database tables, found the relevant mutual fund holdings data, and built its own weighting system. After a review by our team, the result was more comprehensive than what a traditional approach would have produced.

Separately, our Chief Economist has configured an agent workflow that reduces a recurring central-bank analysis from roughly two days to approximately 30 minutes, with the economist retaining review and judgment.

Fable contributes the reasoning, synthesis, and multi-step problem-solving. BAM's harness provides the workflow design, approved data and tool access, retrieval context, permissions, monitoring, and human-review controls. Both are necessary for a production-quality result.

As models become increasingly powerful, what's next on your AI roadmap?

This is the year we go from people having tools to having teammates. Much like a teammate, agents will become more useful over time as you work with them, complete more complex tasks, and start to do work proactively to help.

We already have some teams running over 300 agents doing analysis over new data and information constantly. It helps the teams both be faster to insights and not miss anything.

It also changes the question we ask. We used to build expert systems and teach people to automate the processes they already had. Now we ask whether there is a better way to reach the outcome.

The limits are really just our own imagination. The tools, data, and models are now at a point where they can do real work for hours on end; it's up to us to continue to reimagine what is possible. It is going to be an incredibly exciting next 12 months.
