Working at the frontier: How Cognition trusts Claude Fable 5 to work through the night

Silas Alberti, SVP of Research at Cognition, has tested nearly every Claude model inside Devin, the company's AI software engineer. Claude Fable 5 is the first he'd trust to leave running overnight.

  • Date: July 10, 2026
  • Reading time: 6 min

Cognition is young, even by Silicon Valley standards. It built Devin, its autonomous AI software engineer, in early 2024, at a time when the basic mechanics of an agent barely held together.

Devin takes on the work engineers never quite get to: codebase migrations, the backlog of bugs, the features that keep slipping. With customers ranging from high-growth startups to Fortune 500 companies, the bar is high. Code written by Devin has to be reliable and production-ready; a small bug introduced quietly can cause real problems downstream.

Alberti’s team trains and tests the models behind Devin and has run nearly every Claude generation since the start. He traces the first real jump to Claude 3.6 Sonnet in late 2024. It was the first model that could reliably chain tools and hold a multi-step task. When the team plugged it into Devin, internal usage tripled.

That history makes him hard to impress. Cognition has watched models ace a benchmark and then fall apart the moment its engineers tried to use them. "We've been burned like this a bunch of times," Alberti says. So the team trusts its own engineers over any score. Its most discerning developers put each new model through a real day of work, and the bar is whether the resulting code is something they'd actually keep.

As Alberti puts it, "we trust no eval."

Where earlier models hit their limit

For all that progress, one ceiling remained: how long an agent could run before it lost the thread.

"Before Fable, you could delegate agents that could stay on-task for a couple of minutes, maybe an hour," Alberti says. After that, sessions drifted. Give an earlier model five ideas to weigh at once, and it would lose track and get confused. On one database migration, a prior Opus model technically finished the job but introduced a series of subtle bugs along the way.

Incident triage showed the same pattern. Earlier models tended to stay at the surface of the logs instead of digging for the relevant line, and because they were trained to give an answer no matter what, they'd "confidently claim the first plausible thing they discover and then stop." Engineers learned to tune them out.
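
The gap between skimming logs and digging through them can be shown with a toy sketch. It is not how Devin or any Claude model triages. The log format, service names, sample lines, dependency map, and both functions are hypothetical, and walking upstream to an earlier error is just one simple stand-in for digging deeper.

```python
from dataclasses import dataclass


@dataclass(frozen=True)
class LogLine:
    """Hypothetical log record; real formats will differ."""
    ts: int  # seconds since the start of the incident window
    service: str
    level: str
    message: str


def first_plausible(logs: list[LogLine]) -> LogLine:
    """Surface triage: blame the newest error (assumes at least one exists)."""
    return max((x for x in logs if x.level == "ERROR"), key=lambda x: x.ts)


def trace_upstream(logs: list[LogLine], depends_on: dict[str, str]) -> LogLine:
    """Move upstream as long as a dependency started failing earlier."""
    first_error: dict[str, LogLine] = {}
    for line in sorted(logs, key=lambda x: x.ts):
        if line.level == "ERROR":
            first_error.setdefault(line.service, line)  # keep the earliest
    suspect = first_error[first_plausible(logs).service]
    while True:
        upstream = first_error.get(depends_on.get(suspect.service, ""))
        # Each step needs a strictly earlier timestamp, so the loop terminates.
        if upstream is None or upstream.ts >= suspect.ts:
            return suspect
        suspect = upstream


# Made-up sample data, for illustration only.
logs = [
    LogLine(100, "db", "ERROR", "connection pool exhausted"),
    LogLine(101, "web", "INFO", "request received"),
    LogLine(102, "api", "ERROR", "query timed out"),
    LogLine(105, "web", "ERROR", "502 from api"),
]
depends_on = {"web": "api", "api": "db"}

print(first_plausible(logs).message)             # 502 from api
print(trace_upstream(logs, depends_on).message)  # connection pool exhausted
```

Both answers sound plausible, but the first names a symptom. An earlier upstream error is still only a lead, not proof of a cause.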

Cognition evaluates frontier models against a series of benchmarks, including Frontier Code.

Claude Fable 5 clears Cognition's own bar

Cognition grades models on Frontier Code, a benchmark it built because existing ones kept rewarding code that passed tests but wouldn't survive in a real codebase. Alberti calls it an "anti-slop" standard. On its hardest subset, the prior Opus model scored around 10%. Claude Fable 5 scored about 30%, roughly three times as high.

The team's first reaction was suspicion. "Is there a bug? This can't be true." Usually a benchmark jump comes with engineers arguing for weeks over whether the model is actually better in practice. This time the dogfooding agreed with the numbers. "It was kind of a shocker, honestly," Alberti says.

"The biggest thing we noticed was the horizon, how long it can be self-sufficient," he says. "There have been tasks where I was about to go to bed and I was like, 'Okay, just please keep working on this and don't stop until I wake up.' And then I wake up, and it's been working for eight hours straight and actually making real progress. I hadn't seen that before."

The horizon held because Claude Fable 5 stayed clear-headed in messy context. It was the first model to properly use Cognition's internal debugging tools, paging through logs in the browser and drawing conclusions despite the noise. On a migration that had tripped up earlier models, it stated the invariants it would hold itself to, then executed against them. On triage, it pinned down the root cause and said what it didn't know, which Alberti says is what actually rebuilds trust.

He puts the jump in a small class of true step changes, the kind that come roughly once a year.
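
Stating invariants first and then executing against them is a habit that translates directly into code. Below is a minimal sketch, assuming a toy SQLite migration from dollar amounts to integer cents. The tables, data, invariants, and `migrate` helper are hypothetical and are not taken from Cognition's migration.

```python
import sqlite3

# Hypothetical invariants, written before the migration runs.
# Each query counts violations, so zero means the invariant holds.
INVARIANTS = {
    "no rows lost":
        "SELECT COUNT(*) FROM orders_v1 WHERE id NOT IN (SELECT id FROM orders_v2)",
    "no rows invented":
        "SELECT COUNT(*) FROM orders_v2 WHERE id NOT IN (SELECT id FROM orders_v1)",
    "amounts preserved":
        "SELECT COUNT(*) FROM orders_v1 a JOIN orders_v2 b USING (id) "
        "WHERE ABS(a.dollars * 100 - b.cents) >= 0.5",
}


def migrate(db: sqlite3.Connection, insert_sql: str) -> list[str]:
    """Run the copy, commit only if every invariant holds, return violations."""
    db.execute(insert_sql)  # sqlite3 opens a transaction before an INSERT
    broken = [name for name, query in INVARIANTS.items()
              if db.execute(query).fetchone()[0] > 0]
    if broken:
        db.rollback()
    else:
        db.commit()
    return broken


# Made-up sample data, for illustration only.
db = sqlite3.connect(":memory:")
db.execute("CREATE TABLE orders_v1 (id INTEGER PRIMARY KEY, dollars REAL)")
db.execute("CREATE TABLE orders_v2 (id INTEGER PRIMARY KEY, cents INTEGER)")
db.executemany("INSERT INTO orders_v1 VALUES (?, ?)", [(1, 0.29), (2, 5.0)])
db.commit()

# Subtle bug: CAST truncates, and 0.29 * 100 is just under 29 in floating point.
truncating = ("INSERT INTO orders_v2 "
              "SELECT id, CAST(dollars * 100 AS INTEGER) FROM orders_v1")
rounding = ("INSERT INTO orders_v2 "
            "SELECT id, CAST(ROUND(dollars * 100) AS INTEGER) FROM orders_v1")

first_try = migrate(db, truncating)
second_try = migrate(db, rounding)
print(first_try)   # ['amounts preserved']
print(second_try)  # []
```

The truncating version technically finishes without an error. Only the stated invariant catches the lost cent and rolls the change back.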

Alberti and his team are building Devin, powered by models like Claude, to tackle more complex, longer-running workloads.

What’s next

Cognition's founding bet was that agents should run in the cloud for hours at a time. For the company's first year, the models weren't there yet.

Alberti says Claude Fable 5 makes the full version of that bet viable, and some of it is already in the product. Devin can watch a Slack channel and jump into an issue without being tagged, or monitor production and triage a spike on its own. When it gets one of those right, he says, it feels "like a real engineer on the team."

He expects this to become the default for engineering teams. In a year or two, he says, 90% of agent sessions will be proactive ones that find a problem, scan the codebase, and message you with the fix.
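
What makes such a session proactive is that a signal starts it, not a person. A rough sketch of that trigger follows, assuming a rolling mean plus standard deviation threshold on per-minute error counts. The technique, the parameter values, and the `start_session` callback are all assumptions for illustration, not Devin's monitoring logic or API.

```python
from collections.abc import Callable, Sequence
from statistics import mean, pstdev


def is_spike(history: Sequence[int], latest: int,
             k: float = 3.0, min_spread: float = 1.0) -> bool:
    """Flag values more than k spreads above the recent mean (assumed rule)."""
    # min_spread keeps a nearly flat history from firing on tiny changes.
    return latest > mean(history) + k * max(pstdev(history), min_spread)


def watch(errors_per_minute: Sequence[int],
          start_session: Callable[[str], None],  # hypothetical agent hook
          window: int = 5) -> None:
    """Compare each sample with the preceding window and hand off spikes."""
    for minute in range(window, len(errors_per_minute)):
        latest = errors_per_minute[minute]
        if is_spike(errors_per_minute[minute - window:minute], latest):
            start_session(f"Triage error spike at minute {minute}: {latest} errors")


# Made-up samples; a list stands in for the agent's task queue.
tasks: list[str] = []
watch([2, 3, 2, 4, 3, 3, 40], tasks.append)
print(tasks)  # ['Triage error spike at minute 6: 40 errors']
```

The trigger is the easy part. A production version would likely also need deduplication and rate limits so one incident doesn't spawn many sessions.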

"A lot of these things we've always wanted to build at the company are now possible," Alberti says.
