Working at the frontier: How Hebbia builds AI for financial diligence that can't miss a detail

Hebbia builds research and diligence software for financial professionals, and tests every new model against finance evals tied to expert outcomes. In testing, Claude Fable 5 posted the biggest accuracy gain its research team has recorded, and tracked complex queries that prior models kept dropping.

  • Date: July 13, 2026
  • Reading time: 8 min

Hebbia is an AI platform built for the rigor of institutional finance, serving more than a third of the top 50 asset managers along with tier-1 investment banks and law firms. Divya Mehta, the company's founding product manager, spends roughly half her time with its largest investment banking, private equity, and credit customers.

Those customers make decisions based on analyses that span thousands of dense documents, where a wrong number can change the outcome of an entire deal.

How Hebbia holds the line on accuracy

A banker or investor weighing an opportunity has to work through all the data that could affect the decision, including the company's public filings, its credit agreements, internal documents, and structured data such as CRM records. Hebbia's meta-prompting turns plain-language requests into prompts, and Claude then runs each step of the analysis across hundreds of documents. Each answer lands in its own cell on a grid in Hebbia's Matrix, which keeps the analysis transparent, traceable, and steerable.
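
One way to picture that grid is the minimal sketch below, which assumes documents are rows and questions are columns. It is an illustration, not Hebbia's implementation: Cell, expand_request, build_grid, fake_model, and the sample documents are all hypothetical, a fixed template stands in for meta-prompting, and a keyword lookup stands in for Claude.

```python
from dataclasses import dataclass
from typing import Callable


# Hypothetical names throughout; this is not Hebbia's API.
@dataclass(frozen=True)
class Cell:
    document: str  # the source this answer came from
    prompt: str    # the exact prompt that produced it
    answer: str


def expand_request(question: str) -> str:
    # Assumption: a fixed template stands in for meta-prompting.
    return f"Answer using only the supplied document.\nQuestion: {question}"


def build_grid(
    docs: dict[str, str],
    questions: list[str],
    ask: Callable[[str, str], str],
) -> dict[tuple[str, str], Cell]:
    grid = {}
    for question in questions:
        prompt = expand_request(question)
        for name, text in docs.items():
            # One cell per (document, question) pair.
            grid[(name, question)] = Cell(name, prompt, ask(prompt, text))
    return grid


def fake_model(prompt: str, text: str) -> str:
    # Stand-in for a model: return the first line containing the prompt's last word.
    keyword = prompt.split()[-1].rstrip("?").lower()
    matches = (line for line in text.splitlines() if keyword in line.lower())
    return next(matches, "not found")


# Made-up sample documents.
docs = {"filing": "Revenue: 10m", "credit_agreement": "Maturity: 2030"}
grid = build_grid(docs, ["What is the revenue?", "What is the maturity?"], fake_model)
```

Because each cell keeps its document and prompt, a reviewer could check or rerun a single answer without redoing the rest of the grid.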

Keeping those answers accurate at scale is the work of Hebbia's applied AI research team, led by Adithya Ramanathan. For Ramanathan, the point of that work is finding signals: getting a model to draw on the right data, in the right context, and surface what a customer wants to know.

"When you're connecting it to the right data and putting it in the right ecosystem," Ramanathan says, "that's when you get the alpha that finance professionals actually chase."

Getting there means running every new model through Hebbia's finance-specific benchmark, head to head against the model it would replace, and expanding what the benchmark measures with each release to keep pace as models improve. The benchmark is built to be hard on purpose.

"The bar is extremely high, and our customers hold us to that extremely high bar—and rightfully so," Mehta says. "At the end of the day, they're making investment decisions at a very large scale based on the analysis and final work product built in Hebbia."

The team at Hebbia runs every new Claude model through finance-specific benchmarks, head to head against the model it would replace.
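
A head-to-head run like this could be sketched as follows, assuming each task has a single expert answer and exact-match grading. Hebbia's actual benchmark and grading are not described here, so head_to_head, the bucket names, and the toy tasks and answers are hypothetical.

```python
from typing import Callable, Optional

Model = Callable[[str], Optional[str]]


# Hypothetical helper; exact-match grading is a simplifying assumption.
def head_to_head(
    tasks: dict[str, str], incumbent: Model, candidate: Model
) -> dict[str, list[str]]:
    report = {"both_right": [], "fixed": [], "regressed": [], "both_wrong": []}
    for task, expert_answer in tasks.items():
        old_ok = incumbent(task) == expert_answer
        new_ok = candidate(task) == expert_answer
        if old_ok and new_ok:
            report["both_right"].append(task)
        elif new_ok:
            report["fixed"].append(task)      # only the new model is right
        elif old_ok:
            report["regressed"].append(task)  # only the old model is right
        else:
            report["both_wrong"].append(task)
    return report


# Made-up tasks; dict lookups stand in for two models.
tasks = {"t1": "a", "t2": "b", "t3": "c"}
old_model = {"t1": "a", "t2": "x", "t3": "c"}.get
new_model = {"t1": "a", "t2": "b", "t3": "x"}.get
report = head_to_head(tasks, old_model, new_model)
```

In this toy run both models score two out of three, yet the per-task buckets expose a regression that the matching totals would hide.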

Clearing Hebbia's evals by the widest margin yet

Joe Renner, a researcher on the applied AI team, runs each new Claude model against that benchmark, a battery of tests that replicate the core tasks of knowledge workers in finance. One test covers question answering and citation finding over financial documents. Another runs through Hebbia's agent system, with the tools its chat product uses, on the kind of open-ended, multi-source analysis a customer actually does.
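
A question-answering and citation test can score two things separately: whether the answer is right and whether the cited evidence is. The sketch below assumes case-insensitive exact match for answers and counts a citation as matched when it overlaps the expected set. Those rules, along with Response, score, and the sample data, are hypothetical rather than Hebbia's definitions.

```python
from dataclasses import dataclass


# Hypothetical types and scoring rules, not Hebbia's metric definitions.
@dataclass(frozen=True)
class Response:
    answer: str
    citations: frozenset[str]  # for example, page identifiers


def score(predicted: list[Response], expected: list[Response]) -> dict[str, float]:
    if not expected or len(predicted) != len(expected):
        raise ValueError("need one prediction per expected response")
    correct = cited = 0
    for got, want in zip(predicted, expected):
        # Assumption: case-insensitive exact match on the answer.
        correct += got.answer.strip().lower() == want.answer.strip().lower()
        # Assumption: any shared citation counts as a match.
        cited += bool(got.citations & want.citations)
    n = len(expected)
    return {"accuracy": correct / n, "citation_match": cited / n}


# Made-up data: the first prediction cites the right page but misreads it.
expected = [Response("4.5x", frozenset({"p12"})), Response("2030", frozenset({"p3"}))]
predicted = [Response("5.0x", frozenset({"p12"})), Response("2030", frozenset({"p3"}))]
metrics = score(predicted, expected)
```

Keeping the two scores apart helps distinguish a model that found the wrong passage from one that found the right passage and misread it.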

Claude Fable 5 cleared both tests by the widest margin Renner had measured. On the question-answering and citation test, it posted about a 20% relative gain in accuracy on financial documents, the best he had seen from any new model. Citation match held roughly steady, and Renner believes the gain comes from the model better understanding the evidence it finds.
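
A relative gain is measured against the baseline score, so it is not the same as a gain in percentage points. Assuming the usual definition, with a_old and a_new as hypothetical symbols for the two accuracy scores and a purely illustrative baseline (the underlying scores are not given here):

```latex
% Assumed definition; 0.60 and 0.72 are illustrative, not reported scores.
\text{relative gain} = \frac{a_{\text{new}} - a_{\text{old}}}{a_{\text{old}}},
\qquad
\frac{0.72 - 0.60}{0.60} = 0.20
```

Under that made-up baseline, a 20% relative gain corresponds to 12 percentage points of accuracy.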

"It comes down to two seemingly fundamental qualities: the ability to find the right information from a dense data set, and then synthesize it correctly," Mehta says. "These seem like fundamental model capabilities, but they have massive impact when we think about finance and research workflows." On the agent run, Claude Fable 5 held every part of a multi-part request at once, answering each one and citing every answer back to its source.

Claude Fable 5 also showed more reach. On open-ended analysis, it reasoned from a wider cross-section of the data and arrived at conclusions the team thought were worth a closer look. Renner traces that to how the model holds a long task together: it keeps every part of a request in view, prompts its own sub-agents and tools so the right facts come back, and grounds each claim in the source rather than inferring it.
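
Two of those behaviors, covering every part of a request and grounding each claim, can be checked from the outside. The sketch below shows one possible audit, assuming each claim carries a verbatim quote from its source. Claim, audit, and the sample data are hypothetical and do not describe how Hebbia or the model works internally.

```python
from dataclasses import dataclass


# Hypothetical structure: a claim tied to a request part and a quoted source.
@dataclass(frozen=True)
class Claim:
    part: str
    source: str
    quote: str


def audit(
    parts: list[str], claims: list[Claim], sources: dict[str, str]
) -> tuple[list[str], list[Claim]]:
    answered = {claim.part for claim in claims}
    dropped = [part for part in parts if part not in answered]
    # Assumption: "grounded" means a non-empty quote appears verbatim in the source.
    ungrounded = [
        claim
        for claim in claims
        if not claim.quote or claim.quote not in sources.get(claim.source, "")
    ]
    return dropped, ungrounded


# Made-up request with three parts, one of which goes unanswered.
sources = {"filing": "Revenue grew 8%. Margins were flat."}
claims = [
    Claim("growth", "filing", "Revenue grew 8%"),
    Claim("margins", "filing", "Margins expanded"),  # not in the source
]
dropped, ungrounded = audit(["growth", "margins", "risks"], claims, sources)
```

A verbatim match only shows that the quote exists; whether it supports the claim still takes a closer read.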

Setting a new standard for deal diligence with Claude Fable 5

The information that gives customers an edge usually sits in unstructured, proprietary documents.

Those documents have been harder to analyze at scale than the structured, quantitative data finance already models well. Hebbia built Matrix to make that qualitative work systematic, and every model generation widens what it can take on.

That might mean a data room with thousands of documents, where the work is finding the relevant signal, citing it, and drafting each section of an investment memo. Or it might mean analyzing every document tied to a credit deal (the credit agreement, amendments, and side letters, each running to hundreds of dense technical pages) and extracting the full covenant package, financial terms and operating restrictions alike, from that unstructured mass.

"These are actually the types of documents that Anthropic models have always done really well at," Mehta says.
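
Once terms are extracted from a credit agreement, its amendments, and its side letters, they still have to be assembled into one covenant package. A minimal sketch of that last step follows, assuming the most recently effective document governs each term. Real precedence is a legal question the documents themselves settle, and Term, consolidate, and the sample values are hypothetical.

```python
from dataclasses import dataclass
from datetime import date


# Hypothetical record for one extracted covenant term.
@dataclass(frozen=True)
class Term:
    name: str
    value: str
    source: str      # kept so the final package can cite its origin
    effective: date


def consolidate(extracted: list[Term]) -> dict[str, Term]:
    package = {}
    # Assumption: the latest effective date wins, so later terms overwrite earlier ones.
    for term in sorted(extracted, key=lambda t: t.effective):
        package[term.name] = term
    return package


# Made-up terms: an amendment changes one covenant and leaves the other alone.
package = consolidate([
    Term("max_leverage", "5.5x", "amendment_1", date(2024, 6, 1)),
    Term("max_leverage", "5.0x", "credit_agreement", date(2023, 1, 15)),
    Term("asset_sales", "lender consent", "credit_agreement", date(2023, 1, 15)),
])
```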

With earlier Sonnet and Opus models, Matrix could already pull out and synthesize a credit agreement's covenants, the dense protections a lender writes in for itself. With Claude Fable 5, Hebbia is reaching for the rest of the job, the multi-step analysis on top of those covenants: comparing them against live monitoring data, flagging risks, and producing a first draft of the covenant review and an internal memo. Credit firms used to pay outside teams a great deal to produce that review by hand.
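
The comparison and flagging steps might look like the sketch below for financial covenants, assuming each one is a positive numeric ceiling or floor. Covenant, review, the 10% cushion, the status labels, and all figures are hypothetical, not Hebbia's method.

```python
from dataclasses import dataclass


# Hypothetical model of a financial covenant with a positive numeric limit.
@dataclass(frozen=True)
class Covenant:
    metric: str
    limit: float
    is_ceiling: bool  # True for a maximum, False for a minimum


def review(
    covenants: list[Covenant], monitoring: dict[str, float], cushion: float = 0.10
) -> dict[str, str]:
    flags = {}
    for cov in covenants:
        actual = monitoring.get(cov.metric)
        if actual is None:
            flags[cov.metric] = "no data"  # surface gaps instead of passing them
            continue
        gap = cov.limit - actual if cov.is_ceiling else actual - cov.limit
        headroom = gap / cov.limit  # room left, as a fraction of the limit
        if headroom < 0:
            flags[cov.metric] = "breach"
        elif headroom < cushion:  # the cushion is an assumed early-warning band
            flags[cov.metric] = "watch"
        else:
            flags[cov.metric] = "ok"
    return flags


# Made-up covenants and monitoring figures.
covenants = [
    Covenant("leverage", 5.0, True),
    Covenant("interest_coverage", 2.0, False),
    Covenant("liquidity", 25.0, False),
]
flags = review(covenants, {"leverage": 4.8, "interest_coverage": 1.8})
```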

Claude Fable 5 enables Matrix, Hebbia's AI platform built for financial professionals, to take on longer-running, multi-step tasks like synthesizing credit agreement covenants.

What's next

Now that models like Claude Fable 5 can carry this work end to end, the relevant comparison is with the specialist hours they replace.

Before AI, when a managing director needed a deck to pitch a CEO, it would take a junior banker two to three days to learn the company, pull financials, and build slides. In the pre-Opus days, the time to a first draft shrank by 12 to 24 hours, and with earlier Opus models on Hebbia, Mehta says, it dropped further, to about a day end to end. Hebbia has since codified the whole job into a Matrix that gathers data across sources in a set of deterministic agentic steps, runs the analysis, and builds the final deck, financial model, and internal research in a couple of minutes. The banker can spend the saved time on which buyers to pursue and how to position them. Claude Fable 5 tightens the process further, she says.

Decomposing the work into steps still matters, "no matter how brilliant the model is," because firms want control over which documents feed the analysis and how each step is built. So Hebbia is adopting the Claude Agent SDK to compose these jobs as smaller, repeatable, checked steps rather than a single model run.
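
The pattern of smaller, checked steps can be sketched in plain Python. This example does not use the Claude Agent SDK and is not Hebbia's pipeline; Step, run_pipeline, the allowlist, and the sample data are hypothetical, and simple functions stand in for model calls.

```python
from dataclasses import dataclass
from typing import Callable


# Hypothetical names; none of these come from the Claude Agent SDK.
@dataclass(frozen=True)
class Step:
    name: str
    run: Callable[[dict], dict]     # reads the state, returns new fields
    check: Callable[[dict], bool]   # validates this step's output


def run_pipeline(steps: list[Step], documents: dict, allowed: set[str]) -> dict:
    # The firm's allowlist decides which documents feed the analysis.
    state = {"docs": {k: v for k, v in documents.items() if k in allowed}}
    for step in steps:
        output = step.run(state)
        if not step.check(output):
            # Stop here so a bad result never reaches later steps.
            raise ValueError(f"check failed at step: {step.name}")
        state = {**state, **output}
    return state


steps = [
    Step("gather", lambda s: {"figures": list(s["docs"].values())},
         lambda out: len(out["figures"]) > 0),
    Step("analyze", lambda s: {"total": sum(s["figures"])},
         lambda out: out["total"] >= 0),
    Step("draft", lambda s: {"memo": f"Total: {s['total']}"},
         lambda out: bool(out["memo"])),
]

# Made-up documents, each reduced to a single figure.
documents = {"q1": 100, "q2": 120, "unvetted": 999}
result = run_pipeline(steps, documents, allowed={"q1", "q2"})
```

A failure names the step that caused it, which is harder to recover from a single model run.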

"Compressing the deal lifecycle has a massive impact on a firm's ability to compete for those investments," Mehta says. She hears it in customer conversations. Two or three years ago the questions were defensive, about hallucinations and whether the math was right. "Today, those conversations have changed completely. They're: how can I automate more of my workflow? How do I sequence more steps together? How can I generate ten, fifteen, twenty slide decks in one click with high fidelity and consistency?"

More from this series: Rakuten and Cognition
