Working at the frontier: How Thomson Reuters builds AI for high-stakes professional work

Joel Hron, CTO at Thomson Reuters, has spent years putting AI inside products trusted by lawyers and accountants. Here is why he considers Claude Fable 5 a critical evolution in what’s possible with AI for knowledge work.

  • Product: Claude Platform, Claude Enterprise, Claude Code
  • Date: July 8, 2026
  • Reading time: 9 min

Thomson Reuters, a global content and technology company, has spent more than 175 years building trusted content and technology for professionals and institutions making consequential decisions. Today, that same mission is shaping how the company builds AI for legal, tax, accounting, compliance, and other high-stakes professional workflows.

"We're a technology company focused on professions that demand accuracy and precision," says Joel Hron, CTO of Thomson Reuters.

Its products are the reference tools those professions run on: Westlaw and Practical Law for legal research and practical guidance, CoCounsel Legal, Thomson Reuters' professional-grade legal AI platform, is designed to make legal professionals better at their jobs, with answers they can defend and outcomes that provide real value. Hron joined Thomson Reuters four years ago when his startup was acquired by the company, working at the intersection of product, technology, and strategy. In that time period, he says, AI has reshaped what it means to build software. Choosing the right technology partners has never been more important.

The bar for selecting the LLMs that power these products is unusually concrete. Hron and his team evaluate a new model by asking whether its output can withstand the level of professional review lawyers apply before relying on anything in their own work.

Evaluating models for legal work

Plenty of companies can build a legal AI tool, but far fewer can build one a lawyer would put their name on. Thomson Reuters brings three advantages to professional AI that general-purpose systems cannot easily replicate: authoritative content, deep domain expertise, and workflow integration.

The reason a lawyer can rely on a Westlaw answer is not the model on its own, says Hron. It is decades of curated case law, the work of 2,700+ domain experts across the globe who annotate and enhance that content every day, and the evaluations Thomson Reuters builds on top of models like Claude. "That human professional is still the one who is accountable for the end work product."

Claude is a valuable model partner, but the professional-grade system comes from the combination of Anthropic's frontier models with Thomson Reuters' authoritative content, deep domain expertise, workflow integration, and evaluation infrastructure.

Thomson Reuters describes this approach as Fiduciary-Grade AI™: AI grounded in authoritative content, shaped by deep domain expertise, and embedded directly into professional workflows, so outputs are transparent, verifiable, and defensible when the stakes are high.

That accountability is why verification matters more here than fluency. Thomson Reuters rebuilt legal research around agents tuned for "not just search and not just retrieval, but citation validation and verification." The requirement is a system that helps validate citations and surface sources clearly, so professionals can review, verify, and apply their judgment with confidence.
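The gap between retrieving a source and validating a citation can be made concrete with a minimal sketch. It is not Thomson Reuters' system: the Citation type, the verify function, the in-memory corpus, and the sample text are all hypothetical, and plain substring matching stands in for whatever checks a production system would run.

```python
from dataclasses import dataclass


@dataclass(frozen=True)
class Citation:
    """Hypothetical shape: a source identifier plus the quoted text."""
    source_id: str
    quote: str


def normalize(text: str) -> str:
    # Ignore differences in case and whitespace when comparing.
    return " ".join(text.lower().split())


def verify(citations: list[Citation], corpus: dict[str, str]) -> list[tuple[Citation, str]]:
    """Label every citation so a reviewer sees failures as well as matches."""
    results = []
    for citation in citations:
        source = corpus.get(citation.source_id)
        quote = normalize(citation.quote)
        if source is None:
            status = "source not found"
        elif quote and quote in normalize(source):
            status = "quote matched"
        else:
            status = "quote not found"
        results.append((citation, status))
    return results


# Assumption: made-up documents and quotes, for illustration only.
corpus = {"doc-1": "The notice must be delivered  in writing within 30 days."}
draft = [
    Citation("doc-1", "delivered in writing"),
    Citation("doc-1", "within 60 days"),
    Citation("doc-9", "any text"),
]
report = verify(draft, corpus)
for citation, status in report:
    print(f"{citation.source_id}: {status}")
```

Nothing is silently dropped here. A matched quote only shows that the words exist in the source; whether the source supports the argument is still the professional's call.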

The change shows up in what customers report. Research that "would take dozens of hours," Hron says, now arrives "in a matter of minutes," giving professionals a high-quality starting point they can evaluate, refine, and act on. "Deep research has been a profound shift in how to think about legal research."

Building an agent-first product

For Thomson Reuters, building agents isn't about creating a smarter chatbot. It is a new way to deliver existing products. Hron and his team set out to teach an agent to use all the tools the company used to offer as standalone software. A single agent now has simultaneous access to hundreds of company tools.

That shift changed how Thomson Reuters evaluated models. "Our big test for Claude is to really assess how good it is at making plans and using these tools effectively and correctly," he says.
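One simple way to picture a test like that is to grade the agent's recorded tool calls rather than its final answer. The sketch below is an assumption about how such a check might look, not the evaluation Thomson Reuters runs; the tool names, their required arguments, and the score_trace function are hypothetical.

```python
# Hypothetical tool catalog: tool name -> required argument names.
REQUIRED_ARGS = {
    "search_cases": {"query"},
    "fetch_document": {"doc_id"},
    "check_citation": {"doc_id", "quote"},
}


def score_trace(trace: list[tuple[str, dict]], expected_order: list[str]) -> dict:
    """Score tool use (well-formed calls) and planning (key steps in order)."""
    valid = sum(
        1
        for name, args in trace
        if name in REQUIRED_ARGS and REQUIRED_ARGS[name] <= set(args)
    )
    # `in` consumes the iterator, so this tests for an ordered subsequence:
    # extra calls are allowed, but the expected steps must appear in order.
    names = iter(name for name, _ in trace)
    in_order = all(step in names for step in expected_order)
    return {
        "valid_call_rate": valid / len(trace) if trace else 0.0,
        "plan_in_order": in_order,
    }


# Assumption: a made-up trace whose third call omits the "quote" argument.
trace = [
    ("search_cases", {"query": "notice period"}),
    ("fetch_document", {"doc_id": "doc-1"}),
    ("check_citation", {"doc_id": "doc-1"}),
    ("check_citation", {"doc_id": "doc-1", "quote": "in writing"}),
]
score = score_trace(trace, ["search_cases", "fetch_document", "check_citation"])
print(score)  # {'valid_call_rate': 0.75, 'plan_in_order': True}
```

Keeping the two scores separate distinguishes a model that plans well but calls tools carelessly from one that makes clean calls in the wrong order.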

CoCounsel Legal shows what that looks like. It used to run separate skills one after another. Rebuilt on the Claude Agent SDK, it now plans, delegates, and orchestrates across tools and content sources in real time, so a professional can define the outcome instead of dictating every step. Customer data remains protected and is not used to train third-party models.
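The difference between dictating steps and defining an outcome can be sketched in a few lines. This toy version does not use the Claude Agent SDK and is not how CoCounsel Legal is built: it swaps in rule-based backward chaining where a real agent would have a model do the planning, and the tools, state keys, and achieve function are hypothetical.

```python
# Hypothetical registry: output -> (tool name, inputs it needs, stub function).
# Assumption: the dependencies contain no cycles.
PRODUCERS = {
    "sources": ("search", ("question",), lambda s: ["doc-1", "doc-2"]),
    "verified": ("validate", ("sources",), lambda s: s["sources"][:1]),
    "memo": (
        "draft",
        ("question", "verified"),
        lambda s: f"{s['question']} See {s['verified'][0]}.",
    ),
}


def achieve(goal: str, state: dict) -> list[str]:
    """Produce `goal` in `state`, returning the names of the tools that ran."""
    if goal in state:
        return []  # Already available, so no tool call is needed.
    if goal not in PRODUCERS:
        raise KeyError(f"no tool produces {goal!r}")
    name, needs, run = PRODUCERS[goal]
    steps = []
    for need in needs:
        steps += achieve(need, state)  # Satisfy each input first.
    state[goal] = run(state)
    return steps + [name]


fresh = {"question": "Is notice required?"}
full_plan = achieve("memo", fresh)
print(full_plan)  # ['search', 'validate', 'draft']

prepared = {"question": "Is notice required?", "verified": ["doc-7"]}
short_plan = achieve("memo", prepared)
print(short_plan)  # ['draft']
```

The caller asks for a memo both times, and the sequence of tools adapts to what is already on hand. A fixed pipeline of skills would have run all three steps in both cases.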

Hron traces the choice back to how the two companies started working together. Thomson Reuters was one of Anthropic's earliest enterprise customers, and the deciding factor wasn't a benchmark. "The number one thing that spoke to us was Anthropic's approach to building enterprise AI," he says, citing transparency, safety, and responsible AI development. The first proof point was deep research in legal, which the two teams built together as they noticed that Anthropic's engineers used the tools the way Thomson Reuters was already shipping them.

What knowledge work demands of a model

Product, operations, and business teams across the company use Claude Cowork for process automation and light prototyping.

Across those projects, Hron's team has settled on four things a model has to do before Thomson Reuters trusts it.

First, the model, as part of the CoCounsel Legal system, has to check its own citations. Rather than retrieve a source and move on, the system has to validate what it cites before presenting its findings to a human for final review and verification.

Second, it has to hold steady across long chains of tool calls. Longer tasks demand better context management and dependable tool use over an extended run. A model has to keep the thread across many steps and many systems, so an agent finishes real work instead of stalling halfway through.

Third, it has to bring a person into the work itself, not just hand over an answer. For the hardest jobs, Hron wants a model that will "bring the human into the loop of developing a work product rather than just relying on the agent to one shot an answer."

And finally, it has to free up time for work the Thomson Reuters team didn't have the bandwidth to tackle before. The company is developing advanced drafting capabilities for complex legal work, including motions, the kind of filings professionals would otherwise "spend days or weeks perfecting," he says. The task "always required far too much context and precision" for earlier models. With Claude Fable 5, it's now within reach.
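Two of those requirements, holding steady over a long run and involving a person midway, can be sketched together as a small loop. It is an illustration under stated assumptions rather than any company's design: the Step type, the run function, the retry count, and the stub tools are hypothetical, and a fixed-size window of recent results stands in for real context management.

```python
from collections import deque
from dataclasses import dataclass
from typing import Callable


@dataclass
class Step:
    """Hypothetical unit of work; `review` marks a human checkpoint."""
    name: str
    action: Callable[[dict], str]
    review: bool = False


def run(goal: str, steps: list[Step], ask_human: Callable[[str, str], str],
        retries: int = 2, window: int = 2) -> dict:
    # The goal and step names persist; only the latest results are kept in full.
    context = {"goal": goal, "done": [], "recent": deque(maxlen=window)}
    for step in steps:
        for attempt in range(retries + 1):
            try:
                result = step.action(context)
                break
            except TimeoutError:
                if attempt == retries:
                    raise  # Out of retries: surface the failure.
        if step.review:
            # The reviewer's version is what later steps build on.
            result = ask_human(step.name, result)
        context["done"].append(step.name)
        context["recent"].append(result)
    return context


# Assumption: a stub tool that times out once and then succeeds.
outcomes = iter([TimeoutError(), "research notes"])


def flaky_research(context: dict) -> str:
    outcome = next(outcomes)
    if isinstance(outcome, Exception):
        raise outcome
    return outcome


steps = [
    Step("research", flaky_research),
    Step("outline", lambda ctx: "A, B", review=True),
    Step("draft", lambda ctx: "draft of " + ctx["recent"][-1]),
]
# A stand-in reviewer who adds a third argument to the outline.
final = run("draft a motion", steps, lambda name, result: result + ", C")
print(final["recent"][-1])  # draft of A, B, C
```

Because the checkpoint sits at the outline, the reviewer's change shapes the draft instead of arriving as a correction afterward.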

The ROI of AI

Hron takes a contrarian view on AI's return on investment, one other leaders rolling out models might find useful. "If you try to optimize too much for the rate of return calculation, you miss the forest for the trees," he says. He wants teams to feel the cultural and mindset shift before they tune for cost per task. Once that mindset shift happens, the returns follow on their own.

He still tracks traditional engineering measures like DevOps Research and Assessment (DORA) metrics and time from idea to production, and he points to an internal error-remediation tool built on Claude that took a production issue from three hours of root cause analysis to a four-minute fix. "The ability to get back to health within minutes versus hours is a material difference."
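To put a rough number on that difference, the two durations can be compared directly. This sketch assumes three hours and four minutes are comparable measures of time back to health, which the anecdote implies but does not spell out; the speedup helper is hypothetical.

```python
from datetime import timedelta


def speedup(before: timedelta, after: timedelta) -> float:
    """Hypothetical helper: how many times shorter `after` is than `before`."""
    return before / after  # Dividing two timedeltas yields a float ratio.


# Assumption: both figures measure the same span of recovery work.
before = timedelta(hours=3)
after = timedelta(minutes=4)
print(speedup(before, after))  # 45.0
print(before - after)          # 2:56:00
```

That is a 45-fold reduction for one incident, an anecdote rather than an average across incidents.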

The deeper change, according to Hron, is to the work itself.

"The act of writing lines of code is no longer the job," Hron says of his engineers; the skills that matter most now are systems thinking, judgment, and taste. He sees the same pattern spreading past engineering, with AI making people "more T-shaped," able to reach across product, design, and finance rather than staying in one lane.

What's next

Employees at Thomson Reuters use Claude Code to get up to speed on codebases and build long-running agents.

Hron and his team are eager to push the boundaries with Claude Fable 5 and future Claude models: longer-horizon work, better context management, and tool calling they can count on across the chain of tasks an agent runs.

He is just as eager to use these models in his own work. Claude Code has let him "be far more technical again": it now takes him minutes rather than a day to come up to speed on a codebase he hasn't touched in months. He also turns to Claude Cowork to take on the perspective of a CFO or strategy officer and pressure-test ideas.

Those are the directions models like Claude Fable 5 are being built around, and for work that ultimately has to hold up in court, Hron sees them as the next frontier worth pushing. After all, professional AI has to work in environments where being almost right is not good enough.
