Working at the frontier: How Rakuten builds agents overnight with Claude Fable 5

Yusuke Kaji, General Manager of AI for Business at Rakuten, has been testing Claude models since Sep 2024. Here’s why he thinks Claude Fable 5 is a step change for long-running enterprise agents.

  • Product: Claude Code, Claude Cowork, Claude Platform
  • Date: July 20, 2026
  • Reading time: 9 min

As General Manager of AI for Business at Rakuten, Yusuke Kaji’s job is to “find the seeds of transformative innovation and scale them across the company.”

One of those seeds was Claude.

Since March 2025, Rakuten has used Claude to speed up software development with Claude Code, stand up agents across its business functions, and power AI features for millions of customers. According to Kaji, Rakuten chose to partner with Anthropic for its enterprise focus, leadership, and product taste.

Across nearly a dozen model launches, he's watched the work he can hand to an agent keep growing: first using Claude Code to ship production software, then building custom Claude Managed Agents for teams across the company. He likens testing a new model to embarking on a “new quest.”

“The way a good leader prepares stretch goals for their people, we prepare stretch tasks for a new Claude,” he adds. “Maybe Claude is nudging us to stretch, too.”

When he tested Claude Fable 5, something felt different. The model could run on its own for far longer than its predecessors and, for the first time, could check its own work and complete nuanced tasks overnight while Kaji slept.

That extra autonomy is what lets Rakuten hand its agents bigger, longer-running jobs and transform the way its teams work.

Building an AI-native workforce

Rakuten is remaking itself around AI, a project it calls AI-nization: a company-wide effort to infuse AI into everything it does for customers, business partners, and employees. When Claude Managed Agents arrived, Rakuten deployed agents across product, sales, marketing, and finance inside a week, plugged into Slack, Microsoft Teams, and the company's own task system.

For Kaji and his team, the constraint on building agents used to be who could write code; now, it's who understands the business problem.

"The modern corporation is designed to minimize the cost of communication," he says. "I believe agents like Claude Code can shine when we work with them to minimize the cost of new innovation as well, like a quick transition from idea to production." Give a capable person agents that hold context and taste, and "it allows the hidden talent to unlock their potential and scale their potential 100 times more."

But running agents in every function around the clock surfaces a new constraint: human judgment. While Rakuten's agents close issues roughly 10x faster across every domain, the number of tasks the organization takes on keeps rising. Adding more agents doesn't add judgment. So the faster the agents run, the more the organization's progress depends on a person closing the loop.
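
A toy model makes the bottleneck concrete. This is a minimal sketch, assuming a fixed share of tasks needs human sign-off and reviewers have a fixed daily capacity. The function name, its parameters, and every number except the roughly 10x speedup are hypothetical, not Rakuten's figures.

```python
def org_throughput(agent_rate: float, review_share: float, review_capacity: float) -> float:
    """Tasks closed per day, capped by the slower of agents and reviewers.

    Hypothetical model: agent_rate is tasks/day agents can finish,
    review_share is the fraction needing sign-off (0 to 1), and
    review_capacity is sign-offs/day people can give.
    """
    if review_share == 0:
        return agent_rate  # nothing waits on a person
    # Reviewers can clear at most review_capacity / review_share tasks overall.
    return min(agent_rate, review_capacity / review_share)


# Illustrative numbers only.
before = org_throughput(50, 0.5, 40)           # agents are the limit
faster = org_throughput(500, 0.5, 40)          # 10x agents, reviewers are the limit
fewer_checks = org_throughput(500, 0.125, 40)  # 10x agents, less sign-off needed
print(before, faster, fewer_checks)  # 50 80.0 320.0
```

Under these assumptions, a tenfold speedup lifts output only from 50 to 80 tasks a day. Once reviewers are saturated, what moves the total is the share of work that needs a person.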

Powering agents that run for hours, unattended

For most builders, the hardest part of building long-running agents is setting them up to succeed with minimal oversight. Connecting an agent to the right tools and context is one thing, but in Kaji’s experience, there were always limits to how long it could go without a human in the loop to validate its work.

Before Claude Fable 5, setting an agent loose on a multi-hour task without human oversight was always a gamble. "If they choose the right path in the first step, everything is fine," Kaji says. "But if they choose the wrong direction in the first pass, the agent spends significant time to fix the path, or even fails to reach the destination." On a job meant to run five hours or a full day, one early wrong assumption could burn the entire run, and the only way to catch it was a person checking in.

The failure mode was a lack of self-verification. Any model can take a wrong first step. The problem with earlier models was that they didn't check their own work as they went, so an early wrong turn went unnoticed. It compounded over the run and produced a suboptimal result hours later.
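
The compounding can be sketched with simple probability. The sketch assumes each step goes wrong independently with the same chance, that one uncaught error spoils the run, and that a self-check catches and repairs some share of errors. The names and numbers are hypothetical, not measurements of any model.

```python
def clean_run_probability(steps: int, error_rate: float, catch_rate: float = 0.0) -> float:
    """Chance a run finishes with no uncaught wrong turn.

    Assumption: steps fail independently, and a caught error is fully repaired.
    """
    uncaught = error_rate * (1 - catch_rate)  # error happens AND slips past the check
    return (1 - uncaught) ** steps            # every step must come through clean


# Illustrative numbers only: 100 steps, 2% chance of a wrong turn per step.
unchecked = clean_run_probability(100, 0.02)
checked = clean_run_probability(100, 0.02, catch_rate=0.9)
print(round(unchecked, 2), round(checked, 2))  # 0.13 0.82
```

The per-step error rate is the same in both cases. Only the checking differs, which suggests why verification matters more the longer a run gets.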

According to Kaji, Claude Fable 5 changes the calculus for days-long agentic runs because it checks its own work as it goes, far more often than any prior model.

"We tested Fable, and we love its capability for self-reflection and self-verification," Kaji says. "Compared with previous models, it understands its mistake before I point it out at 2 a.m. or 3 a.m.—so that I can sleep."

What sets Claude Fable 5 apart

Kaji’s team cites three behaviors that distinguish Claude Fable 5 from its predecessors and signal a step change in frontier intelligence:

  • It re-checks its own assumptions. When the state of the task changes midway, Fable 5 notices and corrects a wrong assumption before acting on it, rather than committing to a bad path and discovering it hours later.
  • It returns to first principles at each step. It re-validates its work against the original intent without being told, making the course correction Kaji once had to make himself when a run started down the wrong path.
  • It matches the team's taste. Even with minimal guidance, its judgment on ambiguous calls lines up with theirs. Kaji has a name for this, a term he coined: taste alignment. "Taste alignment is smoother with Fable than any previous model from your company, or any other model we’ve used."

Most importantly, longer autonomy changes the unit of work Kaji can delegate.

"Before Fable, we had to break work into well-defined chunks for the agent to execute," he says. Now he can hand over a whole task and run several at once.

Claude Fable 5 changes what happens between handoff and result. It reflects at each step, catches a bad early assumption, and finds its own way back to first principles, re-navigating to the right outcome without anyone steering it. Because the model self-corrects mid-run, sign-off becomes feasible for the first time, and the unit of work Kaji delegates shifts from the task to the decision. The agents also carry memory between runs: "Our agents with memory remember what went wrong in past sessions and avoid repeating those mistakes."
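
One way to picture that pattern is as a plain loop: check each candidate step against the original intent, record what failed, and skip it next session. This is a rough analogy in ordinary code, not how Claude Fable 5 or Rakuten's agents work internally. Memory, run_task, and the staging-only example are all hypothetical.

```python
from dataclasses import dataclass, field
from typing import Callable


@dataclass
class Memory:
    """Hypothetical store of actions rejected in earlier sessions."""
    rejected: set[str] = field(default_factory=set)


def run_task(
    steps: list[list[str]],
    fits_intent: Callable[[list[str]], bool],
    memory: Memory,
) -> tuple[list[str], int]:
    """Pick one action per step; return the plan and the number of wrong turns."""
    plan: list[str] = []
    wrong_turns = 0
    for candidates in steps:
        for action in candidates:
            if action in memory.rejected:
                continue  # known mistake, do not repeat it
            # Re-validate the whole plan so far, not just the newest action.
            if fits_intent(plan + [action]):
                plan.append(action)
                break
            memory.rejected.add(action)  # remember the miss for later runs
            wrong_turns += 1
        else:
            # No candidate fits: this is the decision a person should make.
            raise RuntimeError("escalate to a human")
    return plan, wrong_turns


def staging_only(plan: list[str]) -> bool:
    """Hypothetical intent: nothing in the plan may touch production."""
    return all("prod" not in action for action in plan)


steps = [["edit prod config", "edit staging config"], ["run tests"]]
memory = Memory()
first = run_task(steps, staging_only, memory)
second = run_task(steps, staging_only, memory)
print(first[1], second[1])  # 1 0
```

The first session takes one wrong turn and corrects it before committing; the second avoids it altogether. A person is pulled in only when no option fits the intent.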

As a result, the absolute number of tasks keeps climbing, but the number that truly need a human stays small enough to focus on. Not having to jump in and steer mid-run is, he says, the biggest productivity win of all: it lets his team spend its time on the decisions only people should make, and it keeps an AI-native organization accelerating instead of stalling on human course correction.

Balancing cost and efficiency

Frontier capability comes at a frontier price, and Kaji is direct that cost decides how widely he can deploy.

"As a large enterprise, we want to balance intelligence and cost," he says. His team measures task completion ratio alongside cost per task, then sends Fable 5 the work where the extra capability changes the outcome and lets smaller models keep the rest.
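
Those two metrics are enough to sketch a routing rule. The version here is one plausible reading, assuming each type of task has an estimated value when completed: use the frontier model only when its expected gain exceeds its extra cost. The rule, the names, and the figures are hypothetical, not Rakuten's actual policy or pricing.

```python
from dataclasses import dataclass


@dataclass(frozen=True)
class Stats:
    """Hypothetical measurements for one model on one type of task."""
    completion_ratio: float  # share of tasks finished, 0 to 1
    cost_per_task: float     # average spend per attempt


def route(small: Stats, frontier: Stats, task_value: float) -> str:
    """Choose a model; task_value is an assumed payoff per completed task."""
    expected_gain = (frontier.completion_ratio - small.completion_ratio) * task_value
    extra_cost = frontier.cost_per_task - small.cost_per_task
    return "frontier" if expected_gain > extra_cost else "small"


# Illustrative numbers only.
routine = route(Stats(0.95, 0.5), Stats(0.97, 4.0), task_value=20)
overnight = route(Stats(0.40, 5.0), Stats(0.85, 30.0), task_value=200)
print(routine, overnight)  # small frontier
```

On the routine task both models nearly always finish, so the premium buys little. On the long run the gap in completion is wide enough to cover the higher price.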

For Kaji, two things make the math work in Fable 5's favor: it gets more done with fewer tokens and fewer wrong turns, and it needs less hand-holding.

What’s next

The frontier Kaji is testing now isn't individual speed. It's getting agents to coordinate people. Claude Code has sped up his own work and his colleagues', but the hard part of any organization is the alignment between people, matching one person's context and taste to another's. He's exploring agents that "coordinate or organize, more like a manager," holding the nuance that usually gets lost between team members.

"We do not see AI agents as future colleagues or competitors. They are systems around us." And he holds Anthropic to its own advice: build for the model coming in three or six months rather than the one in front of you.

"I think we as a society still haven't found the model–task fit yet for Claude Fable 5," he says, "but it already stands out as a model that crossed the line and came over to our world."

Get started with Claude Fable 5.
