Working at the frontier: Why Base44 trusts Claude Fable 5 with their most challenging engineering work

Yoav Orlev, Head of Product at Base44, joined the vibe-coding platform as its first employee and has seen his team build on every Claude model since Sonnet 4. Here's why he thinks Claude Fable 5 is the first model that reasons about software the way a senior engineer would, and what that frees the rest of his team to build.

  • Product: Claude Platform
  • Date: July 15, 2026
  • Reading time: 6 min

Base44 is a vibe-coding platform that lets anyone, regardless of technical ability, build full-stack applications and websites. Its customers range from small businesses with no developers to companies building complete SaaS products.

Yoav Orlev, who joined Base44 as its first employee and now runs product, says one of the most satisfying parts of his work is seeing small businesses use the platform to build things they otherwise lacked the time, budget, or know-how for, whether that’s a digital storefront or a shift-management application for restaurant staff. His team’s mission is to keep widening the product’s capabilities while keeping it usable for everyone.

The Base44 product and engineering teams have always moved quickly, especially when shipping small- or medium-scope features. But changes to the platform’s core that touched multiple interdependent parts could be entrusted only to the most senior engineers.

One such bottleneck was Base44's system prompt and its hundreds of permutations, which vary by whether someone is on their first app or their fifth, whether they are a free user or a subscriber, and what category and features the app being built has. Another was the native mobile infrastructure, which only engineers with mobile expertise could change.
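To see how a single system prompt turns into hundreds of permutations, here is a minimal sketch. The sketch builds a prompt from independent fragments; the fragment text, categories, features, and function names are all hypothetical, not Base44's actual prompt or code.

```python
from itertools import combinations, product

# All fragments, categories, and features below are hypothetical.
BASE = "You build full-stack web apps."
EXPERIENCE = {
    "first_app": "Explain each step in plain language.",
    "returning": "Skip the introductions.",
}
PLAN = {
    "free": "Stay within free-plan limits.",
    "subscriber": "Paid capabilities are available.",
}
CATEGORIES = ["storefront", "scheduling", "crm", "game"]
FEATURES = ["auth", "payments", "uploads", "email"]


def feature_sets(features):
    """Yield every subset of features, from none to all."""
    for size in range(len(features) + 1):
        yield from combinations(features, size)


def build_prompt(experience, plan, category, features):
    """Join the fragments that apply to one user and one app."""
    parts = [BASE, EXPERIENCE[experience], PLAN[plan], f"App category: {category}."]
    parts += [f"Support {feature}." for feature in features]
    return "\n".join(parts)


# 2 experience levels x 2 plans x 4 categories x 16 feature subsets
variants = {
    build_prompt(e, p, c, f)
    for e, p, c, f in product(EXPERIENCE, PLAN, CATEGORIES, feature_sets(FEATURES))
}
print(len(variants))  # 256
```

In this sketch, each additional on/off feature doubles the count, and an edit to the shared base text reaches every variant at once.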

Earlier Claude models, which have powered Base44’s app generation engine since it launched in early 2025, couldn't be trusted with that work, Orlev suggests. When a model got stuck on an error, for example, it would keep reworking the code in front of it instead of recognizing that the fix probably already existed elsewhere in the codebase and searching for it.

“The decision on what to do next is a crucial one and most of the time [earlier] models would take, I would say, a naive approach,” he says.

Claude Fable 5 was the first model the team tested that could reason as if it had an understanding of how software is built, Orlev says.

Trusting Fable 5 with the most complex product and engineering jobs

Base44 runs each new Claude model through evals across different app types, measuring latency, cost, and build errors. The team also runs tests like building a Minecraft clone to see how a model handles game physics and mechanics.
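One simple way to roll up those three measurements is sketched here, assuming each eval run is recorded as one row. The `Run` record, the `summarize` helper, the choice of median and mean, and every number are hypothetical placeholders, not Base44's harness or results.

```python
from collections import defaultdict
from dataclasses import dataclass
from statistics import fmean, median


@dataclass(frozen=True)
class Run:
    """One hypothetical eval run: a model building one app."""
    model: str
    app_type: str
    latency_s: float
    cost_usd: float
    build_errors: int


def summarize(runs):
    """Group runs by (model, app type) and compute one row of metrics per group."""
    groups = defaultdict(list)
    for run in runs:
        groups[(run.model, run.app_type)].append(run)
    return {
        key: {
            "median_latency_s": median(r.latency_s for r in group),
            "mean_cost_usd": fmean(r.cost_usd for r in group),
            # Share of runs that hit at least one build error.
            "error_rate": sum(r.build_errors > 0 for r in group) / len(group),
        }
        for key, group in groups.items()
    }


# Placeholder values for illustration only.
runs = [
    Run("model_a", "storefront", 40.0, 0.50, 0),
    Run("model_a", "storefront", 60.0, 0.70, 2),
    Run("model_a", "game", 90.0, 1.00, 0),
]
report = summarize(runs)
for key, metrics in report.items():
    print(key, metrics)
```

Keeping app types separate means a regression in one category, such as games, isn't hidden by an overall average.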

With Claude Fable 5, two things stood out: it finished tasks in far fewer turns, and it built more complete apps from the first prompt, including the edge cases that earlier models skipped.

So the team pointed it at a task previously reserved for the most senior engineers: rebuilding the Base44 system prompt. After about an hour of back-and-forth questions, Claude Fable 5 ran on its own for four hours and returned 90% to 95% of what they needed. Using Base44's A/B testing infrastructure, the team measured and shipped the changes that afternoon.

While it worked, Claude Fable 5 also flagged a gap in Base44's own evals: the team wasn't testing for cache hits, even though a prompt change can break the cache, and at the scale of millions of users that drives up cost. The model surfaced the blind spot and corrected it.
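A toy model shows why a prompt change can break the cache and how an eval might catch it. This sketch assumes a cache that only reuses an exact prefix seen in an earlier request, uses character counts in place of tokens, and ignores cache expiry and any charge for writing to the cache. The function names, the cached-input price, and the threshold are hypothetical, not Base44's eval or any provider's pricing.

```python
CACHED_PRICE = 0.1  # hypothetical: cached input costs 10% of uncached input


def cached_fraction(requests):
    """Share of input served from cache; each request is a list of text segments."""
    seen = set()
    cached = total = 0
    for segments in requests:
        size = hit = 0
        for i, segment in enumerate(segments):
            size += len(segment)
            prefix = tuple(segments[: i + 1])
            if prefix in seen:
                hit = size  # longest prefix already sent by an earlier request
            seen.add(prefix)
        cached += hit
        total += size
    return cached / total


def relative_cost(hit_rate):
    """Input cost relative to running with no cache at all."""
    return (1 - hit_rate) + hit_rate * CACHED_PRICE


def passes_cache_check(baseline, candidate, max_drop=0.05):
    """Fail the eval if the hit rate falls by more than max_drop (hypothetical limit)."""
    return cached_fraction(baseline) - cached_fraction(candidate) <= max_drop


shared = "x" * 900  # stands in for instructions common to every user
per_user = [f"user {n}".ljust(100) for n in range(10)]

shared_first = [[shared, user] for user in per_user]
user_first = [[user, shared] for user in per_user]  # same text, reordered

for name, requests in [("shared first", shared_first), ("user first", user_first)]:
    rate = cached_fraction(requests)
    print(f"{name}: hit rate {rate:.2f}, relative cost {relative_cost(rate):.2f}")
# shared first: hit rate 0.81, relative cost 0.27
# user first: hit rate 0.00, relative cost 1.00
```

Both layouts contain the same text, so an eval that scores only the generated app could pass both, while a hit-rate check would flag the reordered one.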

When Claude Fable 5 got stuck on a change to the harness behind Base44's in-app agent, it reasoned that the same problem had probably been solved elsewhere in the codebase, went to investigate that part, and came back with the fix. "This reasoning of 'this probably has been solved somewhere else, so I should go there to investigate' is something we haven't seen so often in other models," Orlev says.

Orlev compares working with Claude Fable 5 to working with a senior engineer. A junior engineer needs every step specified and constant checking; a senior one only needs a briefing on the goal and the reason behind it.

This type of work extends beyond the engineering team, too. When a product manager wanted to bring native mobile app building into Base44, he pointed Claude Fable 5 at the job. After roughly two and a half hours, he had a working environment that covered about 90% of what the team needed to move to production.

Before Claude Fable 5, this type of work had to wait for Base44's top three engineers or a specialist to free up. Now, the model executes tasks while Orlev's team reviews, tests, and approves the code before shipping it.

Claude Fable 5 gives Base44's product, engineering, and design teams confidence to build more ambitious parts of their Superagents platform.

What’s next

As Claude model capabilities advance, so do the Base44 team’s goals for the platform. The team aims to turn Base44 from a tool that builds apps into one that also helps people manage and grow what they've built. Base44 Superagents, now public, run workflows around those apps.

Because the team can trust Fable 5 with complex tasks, Orlev now encourages product managers and designers to build in parts of the platform they previously avoided for fear of breaking something.

“Fable has given us the confidence to make bolder moves with the business,” Orlev says. “It’s bringing the product to a whole new area and possibilities that before that we were, I would say, scared to do.”
