Workload Authorization Grant: an open standard for secure agent access

  • Product: Claude Managed Agents, Claude Tag
  • Date: December 8, 2026
  • Reading time: 5 min

Today we're introducing support for Workload Authorization Grant (WAG), an open standard built on OAuth that lets agents access tools and systems with a traceable identity and scoped access. This gives enterprises more control and visibility over their agents, making it easier to scale them securely.

WAG is co-authored by Anthropic and is supported in Claude Tag and Claude Managed Agents in beta.

Agents need their own credentials for scalable and secure access to systems

Authorization today often assumes a person is behind every request. This works when an agent acts for one person and can use that person's sign-in. It breaks down when agents work on behalf of teams and organizations, where they often rely on a shared API key or a service account instead. When credentials aren't tied to a single agent:

  • Systems can't tell which agent is calling
  • Agents often get more access than they need
  • Cutting off one agent means replacing the key for all of them

With WAG, each agent gets its own short-lived credential from its platform, such as Claude Tag or Claude Managed Agents. The agent presents this credential to a system's authorization server, which checks that a trusted platform issued it and returns an access token. There are no shared keys, and access is scoped to the agent's permissions.
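
To make that exchange concrete, here is a minimal sketch of the idea rather than the WAG wire format. The 45-second lifetime follows the grants that Claude Managed Agents issues, which expire at most 45 seconds after they're issued. The claim names, the function and class names, the scopes, and the URL are placeholders for illustration. An HMAC stands in for the platform's signature so the example runs on the standard library alone; see the specification for the actual credential format.

```python
import base64
import hashlib
import hmac
import json
import secrets
import time


def _mac(body: str, key: bytes) -> str:
    # Stand-in for the platform's signature.
    return hmac.new(key, body.encode(), hashlib.sha256).hexdigest()


def issue_grant(platform: str, key: bytes, agent_id: str,
                audience: str, ttl: int = 45) -> str:
    """Hypothetical platform side: mint a short-lived credential for one agent."""
    claims = {"iss": platform, "sub": agent_id, "aud": audience,
              "exp": int(time.time()) + ttl}
    body = base64.urlsafe_b64encode(json.dumps(claims).encode()).decode()
    return f"{body}.{_mac(body, key)}"


class AuthorizationServer:
    """Hypothetical system side: trade a valid credential for an access token."""

    def __init__(self, audience, trusted_platforms, permissions):
        self.audience = audience
        self.trusted_platforms = trusted_platforms  # platform -> verification key
        self.permissions = permissions              # (platform, agent) -> scopes

    def exchange(self, grant: str) -> dict:
        body, _, mac = grant.partition(".")
        claims = json.loads(base64.urlsafe_b64decode(body))
        key = self.trusted_platforms.get(claims["iss"])
        if key is None or not hmac.compare_digest(_mac(body, key), mac):
            raise PermissionError("not issued by a trusted platform")
        if claims["aud"] != self.audience or claims["exp"] <= time.time():
            raise PermissionError("wrong audience or expired")
        # Grant only what this agent may do.
        granted = self.permissions.get((claims["iss"], claims["sub"]), set())
        if not granted:
            raise PermissionError("no permitted scopes")
        return {"access_token": secrets.token_urlsafe(24),
                "agent": claims["sub"],
                "scope": " ".join(sorted(granted))}


# Hypothetical platform, agent, URL, and scopes.
platform_key = secrets.token_bytes(32)
server = AuthorizationServer(
    audience="https://auth.example.com",
    trusted_platforms={"platform-a": platform_key},
    permissions={("platform-a", "agent-1"): {"tickets:read"}},
)
grant = issue_grant("platform-a", platform_key, "agent-1", "https://auth.example.com")
token = server.exchange(grant)
print(token["scope"])  # tickets:read
```

In this sketch the agent receives only read, because the server consults that specific agent's permissions.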

This approach gives enterprises more visibility and control. Each agent can be traced across systems and given only the access it needs. Because there is no shared key, one agent's access can be revoked without affecting other deployments.
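
The toy registry that follows suggests why per-agent tokens make tracing and revocation straightforward. It is a sketch, not part of WAG: the class, its methods, the agent names, and the scope are hypothetical, and a production system would likely persist this state and also rely on token expiry.

```python
import secrets


class TokenRegistry:
    """Hypothetical in-memory store that ties every token to one agent."""

    def __init__(self):
        self._tokens = {}      # token -> (agent_id, scopes)
        self._revoked = set()  # agent IDs that have been cut off
        self.audit_log = []    # (agent_id, scope, allowed) for each request

    def issue(self, agent_id: str, scopes: set) -> str:
        if agent_id in self._revoked:
            raise PermissionError(f"{agent_id} is revoked")
        token = secrets.token_urlsafe(24)
        self._tokens[token] = (agent_id, frozenset(scopes))
        return token

    def revoke(self, agent_id: str) -> None:
        # Only this agent is affected; no other token needs to be rotated.
        self._revoked.add(agent_id)

    def authorize(self, token: str, scope: str) -> bool:
        agent_id, scopes = self._tokens.get(token, (None, frozenset()))
        allowed = scope in scopes and agent_id not in self._revoked
        # Requests with a known token are attributed to a specific agent.
        self.audit_log.append((agent_id, scope, allowed))
        return allowed


# Hypothetical agents and scope.
registry = TokenRegistry()
triage = registry.issue("triage-agent", {"logs:read"})
report = registry.issue("report-agent", {"logs:read"})

registry.revoke("triage-agent")
print(registry.authorize(triage, "logs:read"))  # False
print(registry.authorize(report, "logs:read"))  # True
```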

Agent platforms, MCP servers, and identity providers add support

WAG is an open standard, so any agent platform, Model Context Protocol (MCP) server, or identity provider can adopt it:

  • Agent platforms issue WAGs so agents can operate across an organization with access that its security team can see and control. Claude Managed Agents issues WAGs from a credential vault, so long-running agents can reach MCP servers without stored API keys. In Claude Tag, admins use federated agent access to choose which Slack channels can reach a system.
  • MCP servers accept WAGs so agents can take actions through them, with every request tied to a specific agent. Datadog and PostHog support WAG in their MCP servers. Datadog's agents, built on Claude Managed Agents, use WAG to sign in to the Datadog MCP server and complete tasks for users.
  • Identity providers (IdPs) sit between agents and MCP servers, so a server needs to trust only a company's identity provider rather than each agent platform separately. Defakto, an agentic IdP, supports WAG today, and Okta is building support.
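
A rough count shows what an identity provider in the middle can save. This sketch assumes every MCP server must accept agents from every platform and that the company uses a single identity provider; the function names and the numbers of platforms and servers are hypothetical.

```python
from itertools import product


def direct_trust(platforms, servers):
    """Each server trusts each platform: one (truster, trusted) pair per combination."""
    return set(product(servers, platforms))


def brokered_trust(platforms, servers, idp):
    """The identity provider trusts each platform; each server trusts only the provider."""
    return {(idp, p) for p in platforms} | {(s, idp) for s in servers}


# Hypothetical deployment: 4 agent platforms and 10 MCP servers.
platforms = [f"platform-{i}" for i in range(4)]
servers = [f"server-{i}" for i in range(10)]

print(len(direct_trust(platforms, servers)))           # 40
print(len(brokered_trust(platforms, servers, "idp")))  # 14
```

Under these assumptions, the number of trust relationships to configure grows as platforms plus servers instead of platforms times servers, and adding a platform changes only the identity provider's configuration.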

CVS Health uses WAG to connect agents built on Claude Managed Agents to its internal MCP servers. Because CVS Health added this setup to its supported reference architecture, teams across the organization can build agents without an administrator configuring each one by hand.

Built as an open standard

WAG is proposed as an IETF draft, co-authored by engineers from Anthropic, Defakto, Okta, OpenAI, and Ping Identity. It builds on OAuth, the standard most apps already use to grant access. We encourage developers of agent platforms and MCP servers to learn more about supporting WAG.

Getting started

WAG is available today as a public beta in Claude Tag and as a private beta in Claude Managed Agents for hosted and self-hosted deployments. To get started, explore the docs for Claude Tag or request access for Claude Managed Agents.

If you're building an MCP server, you can learn how to accept WAGs from Claude Managed Agents, or use the protocol extension to add support for any agent platform.

To adopt WAG in an agent platform or other tool, read the specification and follow its development on GitHub.
