Secure access to the Claude Platform with Workload Identity Federation

  • Product: Claude Platform
  • Date: June 17, 2026
  • Reading time: 3 min

Workload Identity Federation (WIF) is now generally available on the Claude Platform. WIF works with any identity provider that complies with OpenID Connect (OIDC) and covers all Claude API endpoints, including calls made through our first-party SDKs and Claude Code.

With WIF for workloads and the ant auth login command for interactive sessions, developers never have to handle a static API key when building with the Claude Platform.

How Workload Identity Federation works

WIF replaces static API keys with short-lived, scoped credentials issued at request time. Whether you're a two-person startup running GitHub Actions or an enterprise with detailed credential policies, you can now authenticate with the Claude Platform the same way you authenticate with the rest of your stack.
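
Short-lived credentials change one habit on the client side: instead of reading a key once at startup, a workload holds a token only until shortly before it expires. Here is a minimal sketch of that pattern. AccessToken, TokenCache, the fetch callback, and the 60-second margin are this sketch's own names and values, chosen for illustration.

```python
import time
from dataclasses import dataclass
from typing import Callable, Optional


@dataclass(frozen=True)
class AccessToken:
    """Hypothetical container for a short-lived credential."""
    value: str
    expires_at: float  # Unix timestamp, in seconds


class TokenCache:
    """Hypothetical helper: reuse a token until it is close to expiring."""

    def __init__(
        self,
        fetch: Callable[[], AccessToken],  # assumption: obtains a fresh token
        margin_s: float = 60.0,            # assumption: illustrative margin
        clock: Callable[[], float] = time.time,
    ) -> None:
        self._fetch = fetch
        self._margin_s = margin_s
        self._clock = clock
        self._token: Optional[AccessToken] = None

    def get(self) -> str:
        # Fetch on first use, or once the token is within the margin of expiry.
        if (
            self._token is None
            or self._clock() >= self._token.expires_at - self._margin_s
        ):
            self._token = self._fetch()
        return self._token.value
```

Refreshing a little early makes it less likely that a token expires while a request is in flight.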

With WIF, there are no static Anthropic credentials to create, rotate, or leak. Workloads authenticate with the identity they already have: an AWS IAM role, a GCP or Kubernetes service account, an Azure managed identity, a GitHub Actions token, or an identity from Okta or another OIDC-compliant provider.
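
To make "the identity they already have" concrete, this sketch shows one way a workload could pick up its OIDC token on two of those platforms. The two ACTIONS_ID_TOKEN variables are the ones GitHub Actions exposes to jobs granted the id-token: write permission. The function names and the WORKLOAD_TOKEN_FILE variable (assumed to point at a Kubernetes projected service account token) are hypothetical, and the audience value is whatever your provider's setup guide calls for.

```python
import json
import os
import urllib.parse
import urllib.request
from pathlib import Path
from typing import Mapping


def github_token_request(audience: str, env: Mapping[str, str]) -> urllib.request.Request:
    """Hypothetical helper: build the request for a GitHub Actions OIDC token."""
    # The runner-provided URL already has a query string, so append with "&".
    url = (
        env["ACTIONS_ID_TOKEN_REQUEST_URL"]
        + "&audience="
        + urllib.parse.quote(audience, safe="")
    )
    bearer = env["ACTIONS_ID_TOKEN_REQUEST_TOKEN"]
    return urllib.request.Request(url, headers={"Authorization": f"Bearer {bearer}"})


def load_identity_token(audience: str, env: Mapping[str, str] = os.environ) -> str:
    """Hypothetical helper: return the workload's platform-issued OIDC token."""
    if "ACTIONS_ID_TOKEN_REQUEST_URL" in env:
        request = github_token_request(audience, env)
        with urllib.request.urlopen(request, timeout=10) as response:
            return json.load(response)["value"]  # GitHub returns the JWT here
    # Assumption: WORKLOAD_TOKEN_FILE names a projected token file whose
    # audience was set in the pod spec. Re-read it each time, since it rotates.
    return Path(env["WORKLOAD_TOKEN_FILE"]).read_text().strip()
```

In both branches the platform mints the token, so nothing long-lived needs to be stored in the repository or the cluster.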

We're also introducing service accounts to the Claude Platform, so each workload can have its own identity, roles, and audit trail instead of a shared API key. First, a federation rule binds an external identity to a service account. Then, when a workload requests access, the Claude Platform verifies the workload's signed OIDC token, matches its claims against your federation rules, and issues a short-lived access token bounded by the service account's roles. Every exchange and request is recorded against that service account in your audit logs.
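
The verify, match, and issue sequence can be sketched as a toy model. It is not the Claude Platform's implementation: the data shapes and function names are the sketch's own, and the token lifetime is left to the caller. To stay dependency-free it also swaps in HMAC (HS256) signatures, whereas OIDC providers typically sign with asymmetric keys published as a JWKS.

```python
import base64
import hashlib
import hmac
import json
import secrets
from dataclasses import dataclass


def b64(data: bytes) -> str:
    return base64.urlsafe_b64encode(data).rstrip(b"=").decode()


def unb64(text: str) -> bytes:
    return base64.urlsafe_b64decode(text + "=" * (-len(text) % 4))


def sign(claims: dict, key: bytes) -> str:
    """Stand-in for the identity provider (HS256 for simplicity)."""
    head = b64(json.dumps({"alg": "HS256", "typ": "JWT"}).encode())
    body = b64(json.dumps(claims).encode())
    mac = hmac.new(key, f"{head}.{body}".encode(), hashlib.sha256).digest()
    return f"{head}.{body}.{b64(mac)}"


def verify(token: str, issuer_keys: dict, now: float) -> dict:
    head, body, sig = token.split(".")
    claims = json.loads(unb64(body))  # untrusted until the signature checks out
    key = issuer_keys.get(claims.get("iss"))
    if key is None:
        raise PermissionError("unknown issuer")
    expected = hmac.new(key, f"{head}.{body}".encode(), hashlib.sha256).digest()
    if not hmac.compare_digest(expected, unb64(sig)):
        raise PermissionError("bad signature")
    if claims["exp"] <= now:
        raise PermissionError("token expired")
    return claims


@dataclass(frozen=True)
class Rule:
    """Toy federation rule binding an identity to a service account."""
    issuer: str
    claims: dict  # claims the token must carry, e.g. {"ref": "refs/heads/main"}
    service_account: str

    def matches(self, claims: dict) -> bool:
        return (
            claims["iss"] == self.issuer
            and all(claims.get(k) == v for k, v in self.claims.items())
        )


def exchange(token, issuer_keys, rules, roles, audit, now, ttl_s):
    """Trade a signed identity token for a short-lived access token."""
    claims = verify(token, issuer_keys, now)
    for rule in rules:
        if rule.matches(claims):
            account = rule.service_account
            audit.append({"service_account": account, "sub": claims["sub"]})
            return {
                "access_token": secrets.token_urlsafe(32),
                "roles": sorted(roles[account]),  # bounded by the account's roles
                "expires_at": now + ttl_s,        # short-lived
            }
    raise PermissionError("no federation rule matched")
```

In this model a valid signature alone grants nothing: the token's claims must also match a rule before any access token is issued.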

Set up your first workload in minutes

The Claude Console has a guided setup flow for configuring workload identities. The setup validates each step and finishes with a test command that confirms your workload can authenticate.
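
If the test command fails, it can help to look at what your workload's token actually claims. This sketch is not the Console's test command; it is a hypothetical local check (the preflight name and its messages are assumptions) that decodes a JWT payload without verifying the signature and compares the standard iss, aud, and exp claims with the values you expect.

```python
import base64
import json
import time
from typing import List, Optional


def read_claims(token: str) -> dict:
    """Decode a JWT payload. Debugging only: the signature is NOT checked."""
    payload = token.split(".")[1]
    padded = payload + "=" * (-len(payload) % 4)  # restore base64url padding
    return json.loads(base64.urlsafe_b64decode(padded))


def preflight(token: str, issuer: str, audience: str,
              now: Optional[float] = None) -> List[str]:
    """Hypothetical helper: list claim mismatches (empty means none found)."""
    now = time.time() if now is None else now
    claims = read_claims(token)
    # A JWT "aud" claim may be a single string or a list of strings.
    aud = claims.get("aud", [])
    audiences = [aud] if isinstance(aud, str) else aud

    problems = []
    if claims.get("iss") != issuer:
        problems.append(f"issuer is {claims.get('iss')!r}, expected {issuer!r}")
    if audience not in audiences:
        problems.append(f"audience {audience!r} not in {audiences!r}")
    if claims.get("exp", 0) <= now:
        problems.append("token is expired or has no exp claim")
    return problems
```

Print the decoded claims rather than the token itself, so a live credential does not end up in build logs.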

Run your whole organization without static keys

WIF also works with the Admin API for organization management, and you can give federation rules fine-grained scopes to enforce least-privilege access.
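
One way to reason about least privilege is as an intersection: a token gets only what both the rule's scope and the service account's roles allow. The mapping and function below are this sketch's own helpers.

```python
from typing import Iterable, Set

# The admin role and two of the scopes a rule can pair with it.
ROLE_SCOPES = {
    "admin": {"workspace:developer", "org:admin"},
}


def effective_scopes(account_roles: Iterable[str], rule_scopes: Iterable[str]) -> Set[str]:
    """Grant only scopes allowed by both the roles and the rule."""
    allowed: Set[str] = set()
    for role in account_roles:
        allowed |= ROLE_SCOPES.get(role, set())  # unknown roles add nothing
    return allowed & set(rule_scopes)


# A job runs as an admin account, but its rule asks for Claude API access in its workspace only.
print(sorted(effective_scopes(["admin"], ["workspace:developer"])))  # ['workspace:developer']
```

Under this model, a rule can narrow what a service account may do but can never widen it.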

Federation configuration is also fully programmatic for organizations operating at scale. New Admin API endpoints let you create and update issuers, service accounts, and federation rules.
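
With create and update endpoints available, federation settings can live in version control and be reconciled by a script. A minimal sketch of the planning half follows. It makes no API calls, and its config layout is the script's own, not the Admin API's schema. Issuers and service accounts come before the rules that reference them.

```python
from typing import Dict, List, Tuple

# Rules reference issuers and service accounts, so they come last.
ORDER = ("issuers", "service_accounts", "federation_rules")

Config = Dict[str, Dict[str, dict]]  # kind -> name -> hypothetical spec


def plan(desired: Config, current: Config) -> List[Tuple[str, str, str]]:
    """Hypothetical planner: list the (action, kind, name) steps to apply."""
    steps = []
    for kind in ORDER:
        existing = current.get(kind, {})
        wanted = desired.get(kind, {})
        for name in sorted(wanted):
            if name not in existing:
                steps.append(("create", kind, name))
            elif existing[name] != wanted[name]:
                steps.append(("update", kind, name))
    return steps


# Sample names, for illustration only.
desired = {
    "issuers": {"ci-idp": {"issuer_url": "https://idp.example"}},
    "service_accounts": {"ci-bot": {}},
    "federation_rules": {"ci-main": {"issuer": "ci-idp", "account": "ci-bot"}},
}
current = {
    "issuers": {"ci-idp": {"issuer_url": "https://idp.example"}},
    "service_accounts": {},
}

for step in plan(desired, current):
    print(step)
```

Separating the plan from the API calls lets a reviewer approve the changes first, and an empty plan means nothing needs to be created or updated.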

Getting started

API keys work alongside WIF, so you can migrate one workload at a time. Read the setup guides for each identity provider, or open the Claude Console to connect your first workload.
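
For code that builds its own HTTP requests, a gradual migration can be as small as a per-workload switch. In this sketch, the AUTH_MODE variable, the auth_headers function, and the get_access_token callback are hypothetical. The federated access token is sent as a bearer token in the Authorization header.

```python
import os
from typing import Callable, Dict, Mapping


def auth_headers(
    get_access_token: Callable[[], str],  # hypothetical: returns a WIF token
    env: Mapping[str, str] = os.environ,
) -> Dict[str, str]:
    """Hypothetical helper: choose one credential for this workload."""
    mode = env.get("AUTH_MODE", "api_key")  # hypothetical per-workload switch
    if mode == "wif":
        # The access token is sent as a bearer token.
        return {"authorization": f"Bearer {get_access_token()}"}
    if mode == "api_key":
        return {"x-api-key": env["ANTHROPIC_API_KEY"]}
    raise ValueError(f"unknown AUTH_MODE: {mode!r}")
```

The switch is explicit on purpose: a misconfigured rule fails loudly instead of silently falling back to the old key, so you know when that key is safe to retire.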
