Workspaces in the Anthropic API Console

Workspaces make it easier for developers to manage multiple Claude deployments at once.

  • Product: Claude Platform
  • Date: September 10, 2024
  • Reading time: 3 min

We're introducing Workspaces in the Anthropic API Console to help developers efficiently manage multiple Claude deployments. Workspaces are separate environments that let you organize resources, streamline access controls, and set custom spend and rate limits at a more granular level.

Managing multiple deployments

For developers using Claude across different use cases and environments (like development, staging, and production), Workspaces provide an abstraction layer between your overall organization and individual API keys.
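
One way to picture this layering is as a small hierarchy: an organization contains workspaces, and each workspace holds its own API keys. Here is a minimal sketch that covers workspace-scoped keys, each of which belongs to one workspace. The classes, method, and key names are hypothetical and only illustrate the idea; they are not part of any Anthropic SDK.

```python
from dataclasses import dataclass, field


@dataclass
class Workspace:
    """Hypothetical model: one environment or use case, plus its keys."""
    name: str
    api_key_names: list = field(default_factory=list)


@dataclass
class Organization:
    """Hypothetical model: the top level that contains every workspace."""
    workspaces: list

    def workspace_for_key(self, key_name):
        # A workspace-scoped key belongs to one workspace,
        # so the first match is the only match.
        for workspace in self.workspaces:
            if key_name in workspace.api_key_names:
                return workspace
        raise KeyError(key_name)


# Hypothetical key names, grouped by environment.
org = Organization([
    Workspace("development", ["dev-laptop", "dev-ci"]),
    Workspace("staging", ["staging-app"]),
    Workspace("production", ["prod-app"]),
])

print(org.workspace_for_key("dev-ci").name)  # prints "development"
```

In this model, any workspace-scoped key can be traced back to a single workspace.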

[Product image showing different workspaces]

With Workspaces, you can:

  • Set granular spend limits: Cap monthly spend for each workspace, giving you fine-grained control over your API costs.
  • Group related resources: Organize API keys, usage data, and settings into logical groups that align with your projects or environments.
  • Manage rate limits: Adjust rate limits for each workspace independently, while staying within the overall organization rate limits, to better manage the load across various deployments.
  • Streamline access control: Improve account security by assigning user permissions at the workspace level.
  • Monitor usage efficiently: See API usage and costs broken down by workspace, making it easier to track and optimize your resource allocation.
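
To see how workspace limits can sit inside organization limits, here is a rough mental model rather than a description of how the API enforces them. It assumes a simple fixed-window request counter and a known cost per request. The class names, limit values, and costs are all hypothetical.

```python
from collections import defaultdict
from dataclasses import dataclass


@dataclass
class Limits:
    """Hypothetical per-workspace settings."""
    requests_per_minute: int
    monthly_spend_cents: int


class LimitTracker:
    """Illustrative fixed-window counter (an assumption, not the API's method)."""

    def __init__(self, org_requests_per_minute, workspaces):
        self.org_rpm = org_requests_per_minute
        self.workspaces = workspaces
        self.requests = defaultdict(int)  # requests in the current minute
        self.spend = defaultdict(int)     # cents spent this month

    def allow(self, workspace, cost_cents):
        limits = self.workspaces[workspace]
        # The organization limit applies to all workspaces combined.
        if sum(self.requests.values()) >= self.org_rpm:
            return False
        # Each workspace also has its own rate and spend limits.
        if self.requests[workspace] >= limits.requests_per_minute:
            return False
        if self.spend[workspace] + cost_cents > limits.monthly_spend_cents:
            return False
        self.requests[workspace] += 1
        self.spend[workspace] += cost_cents
        return True

    def new_minute(self):
        # Reset the rate window; monthly spend carries over.
        self.requests.clear()


# Hypothetical limits and a flat cost of 10 cents per request.
tracker = LimitTracker(5, {
    "development": Limits(2, 1_000),
    "production": Limits(4, 50_000),
})
dev = [tracker.allow("development", 10) for _ in range(3)]
prod = [tracker.allow("production", 10) for _ in range(4)]

print(dev)                  # [True, True, False]
print(prod)                 # [True, True, True, False]
print(dict(tracker.spend))  # {'development': 20, 'production': 30}
```

In this sketch, development stops at its own limit of 2 requests. Production stops at 3 of its 4 because the organization-wide limit of 5 is reached first.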

Getting started

Workspaces are now available to all Anthropic API users in our Console. To get started, create a Workspace with a workspace-scoped API key in the Console. To learn more, explore the detailed guides in our Help Center.
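
Once each environment has its own key, your application only needs to pick the right one. The sketch below builds (but does not send) a Messages API request, assuming one environment variable per workspace. The variable naming scheme, the `build_request` helper, and the placeholder key and model values are hypothetical.

```python
import json
import os
import urllib.request


def build_request(environment, model, prompt, env=os.environ):
    """Hypothetical helper: build a request with one workspace's key."""
    # Assumed naming scheme, e.g. ANTHROPIC_API_KEY_STAGING.
    api_key = env[f"ANTHROPIC_API_KEY_{environment.upper()}"]
    body = json.dumps({
        "model": model,
        "max_tokens": 256,
        "messages": [{"role": "user", "content": prompt}],
    }).encode("utf-8")
    return urllib.request.Request(
        "https://api.anthropic.com/v1/messages",
        data=body,
        headers={
            "x-api-key": api_key,
            "anthropic-version": "2026-10-21",
            "content-type": "application/json",
        },
        method="POST",
    )


# Placeholder values only; in practice, keys come from the real environment.
demo_env = {"ANTHROPIC_API_KEY_STAGING": "placeholder-staging-key"}
request = build_request("staging", "MODEL_NAME", "Hello", demo_env)
print(request.get_method(), request.full_url)
```

With a real key and model name, you could send the request with `urllib.request.urlopen(request)`. The request body stays the same across environments; only the key changes.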
