What’s new in Claude: Turning Claude into your thinking partner

Over the past several weeks, we've released features that help Claude transform your most creative ideas into finished work. Here's how.

  • Product: Claude apps
  • Date: November 20, 2025
  • Reading time: 3 min

Your best work doesn't happen all at once. It starts as a rough idea, then takes shape through conversation, iteration, and building.

We've shipped a lot of new features in Claude over the past few months, including memory, voice, and file creation. Together, they add up to something bigger: Claude as a thinking partner. Claude doesn't just answer questions anymore; it stays with you through the messy process of thinking and building. Here's how it works.

Remember your conversations

A good thinking partner doesn't make you start from scratch every time. With memory, Claude now keeps track of your preferences, projects, and working style, so context carries forward across conversations. Tell Claude you prefer prose over bullet points, or that you're planning a Q1 launch, and it'll remember.

Think out loud

Sometimes you need to talk through an idea before it's ready to write down. Voice mode lets you have natural conversations with Claude on mobile, whether you're brainstorming, asking a quick question, or working through a problem. Dictation is available on mobile and desktop when you'd rather talk than type.

Work wherever you are

A thinking partner isn't useful if it's stuck in one place, so Claude now meets you where you're working. On mobile, it can draft messages, create calendar invites, or make plans using your location.

In your browser, Claude in Chrome can handle forms, extract data, and automate repetitive steps. And when connected to tools like Notion, Canva, Slack, Linear, and Figma, Claude can pull in context and take action directly.

When you're ready to build, Claude can run analyses and create polished documents, spreadsheets, and presentations, or help you prototype websites and interactive tools right in the conversation.

No matter where you start, Claude helps you get it done.

Try Claude today.
