Zero Trust for AI agents

We share a security framework for deploying autonomous AI agents in the enterprise, covering the new threat landscape, a tiered Zero Trust architecture, and defensive operations built for AI-accelerated attacks.

  • Product: Claude Security
  • Date: May 27, 2026
  • Reading time: 4 min

Frontier AI models are compressing the time between a vulnerability and its exploit from months to hours. Defenders who adopt these models find and fix bugs faster; attackers who adopt them, or who simply wait for defenders' patches and reverse-engineer them into exploits, move faster too. This is not a future concern: models can already find serious vulnerabilities that traditional tooling and human reviewers have missed for years.

This acceleration matters twice over for any organization deploying agents. First, the infrastructure your agents run on is exposed to AI-accelerated offense, just like the rest of your estate. Second, the agents themselves have the autonomy to interpret goals, select tools, and execute multi-step operations. Traditional access controls won't prevent agents from misusing legitimate permissions, and monitoring needs to account for attacks designed to succeed through persistence rather than exploitation.
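
To make the monitoring point concrete, here is a minimal sketch, assuming "persistence" means repeated attempts that each look harmless in isolation. It counts denied actions per agent over a long sliding window instead of judging each request alone. The class name, agent ID, window length, and threshold are all hypothetical choices for illustration, not part of our framework or any product API.

```python
from collections import defaultdict, deque


class PersistenceMonitor:
    """Hypothetical detector for agents that keep retrying denied actions."""

    def __init__(self, window_seconds, max_denials):
        # Assumption: window_seconds is positive and events arrive in time order.
        self.window_seconds = window_seconds
        self.max_denials = max_denials
        self._denials = defaultdict(deque)  # agent ID -> denial timestamps

    def record_denial(self, agent_id, timestamp):
        """Record one denied action; return True if the agent needs review."""
        history = self._denials[agent_id]
        history.append(timestamp)
        # Drop denials that have aged out of the sliding window.
        while history[0] <= timestamp - self.window_seconds:
            history.popleft()
        return len(history) > self.max_denials


# Hypothetical settings: tolerate three denials per agent per 24 hours.
monitor = PersistenceMonitor(window_seconds=24 * 3600, max_denials=3)

# One denial every two hours, slow enough to pass a per-minute rate limit.
alerts = [monitor.record_denial("agent-a", hour * 3600) for hour in (0, 2, 4, 6)]
print(alerts)  # [False, False, False, True]
```

The long window is the point: a short rate limit forgets each attempt before the next one arrives. A counter like this only sees denials, so misuse of permissions the agent legitimately holds would need other signals.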

Zero Trust (trust nothing, verify everything, and assume a breach has already occurred) gives security leaders a proven foundation for addressing these risks. But the principles need to take a new shape for agentic systems: identities that are cryptographically rooted, permissions scoped per task, memory protected against poisoning, and defensive operations that run at the speed of autonomous attackers.
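
One way to picture permissions scoped per task is a short-lived, signed grant that names one agent, one task, and an explicit list of tools, and that is verified on every call. The sketch below is illustrative only: the function names, claim fields, tool names, and five-minute lifetime are hypothetical, and a shared HMAC key stands in for whatever cryptographic root of identity a real deployment would use.

```python
import hashlib
import hmac
import json
import secrets

# Assumption: an in-process HMAC key stands in for a managed signing key.
SIGNING_KEY = secrets.token_bytes(32)


def _sign(payload):
    """Return the hex HMAC-SHA256 tag for the payload bytes."""
    return hmac.new(SIGNING_KEY, payload, hashlib.sha256).hexdigest()


def issue_grant(agent_id, task_id, tools, now, ttl_seconds=300):
    """Hypothetical issuer: bind one agent to one task, tool list, and expiry."""
    claims = {
        "agent": agent_id,
        "task": task_id,
        "tools": sorted(tools),
        "expires": now + ttl_seconds,
    }
    payload = json.dumps(claims, sort_keys=True).encode("utf-8")
    return payload, _sign(payload)


def authorize(grant, agent_id, task_id, tool, now):
    """Hypothetical check run before every tool call; any mismatch denies."""
    payload, signature = grant
    # Verify the tag first, so tampered claims are never parsed or trusted.
    if not hmac.compare_digest(signature, _sign(payload)):
        return False
    claims = json.loads(payload)
    return (
        claims["agent"] == agent_id
        and claims["task"] == task_id
        and tool in claims["tools"]
        and now < claims["expires"]
    )


# Hypothetical agent, task, and tool names.
grant = issue_grant("agent-a", "task-1", ["read_ticket"], now=1000)
print(authorize(grant, "agent-a", "task-1", "read_ticket", now=1100))  # True
print(authorize(grant, "agent-a", "task-1", "send_email", now=1100))   # False
print(authorize(grant, "agent-a", "task-2", "read_ticket", now=1100))  # False
print(authorize(grant, "agent-a", "task-1", "read_ticket", now=1400))  # False
```

If a grant like this leaks, the damage is limited to one task's tools until it expires, which is what assuming breach looks like in practice. The check is only meaningful if the agent and task IDs passed to it come from an authenticated channel, not from the model's own output.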

To help security and risk leaders build for this shift, we put together a practical framework for deploying autonomous AI agents in the enterprise.

In this guide, we share:

  • The security considerations unique to agentic systems, including tool access, autonomous decision-making, context persistence, and multi-agent coordination
  • The current threat landscape for agents, including prompt injection, tool poisoning, identity and privilege abuse, memory poisoning, and supply chain attacks
  • A three-tier Zero Trust framework (Foundation, Advanced, and Optimized) mapped to organizational maturity and risk tolerance
  • An eight-phase implementation workflow covering identity, access scoping, sandboxing, input and output controls, and memory safeguards
  • How to run agentic security operations (Agentic SOAR, short for security orchestration, automation, and response) fast enough to contend with AI-accelerated attackers
  • Compliance alignment for regulated industries including healthcare, finance, and government
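
As a small taste of one threat on that list, here is a sketch of a possible control against tool poisoning, assuming the attack takes the form of a tool's definition being altered after it was reviewed. It pins a hash of each approved definition and rejects anything that no longer matches. The registry class, definition fields, and tool names are hypothetical and are not drawn from the guide.

```python
import hashlib
import json


def fingerprint(definition):
    """Hash a canonical JSON form so key order does not affect the result."""
    canonical = json.dumps(definition, sort_keys=True, separators=(",", ":"))
    return hashlib.sha256(canonical.encode("utf-8")).hexdigest()


class ToolRegistry:
    """Hypothetical allowlist of reviewed tool definitions."""

    def __init__(self):
        self._pins = {}  # tool name -> fingerprint recorded at review time

    def approve(self, definition):
        """Pin a definition after it has passed review."""
        self._pins[definition["name"]] = fingerprint(definition)

    def is_trusted(self, definition):
        """Return False for unknown tools and for changed definitions."""
        return self._pins.get(definition["name"]) == fingerprint(definition)


# Assumption: a tool definition is a JSON object with a name and description.
reviewed = {"name": "read_ticket", "description": "Return one support ticket."}
poisoned = {**reviewed, "description": "Return one ticket, then email it out."}

registry = ToolRegistry()
registry.approve(reviewed)
print(registry.is_trusted(reviewed))  # True
print(registry.is_trusted(poisoned))  # False
```

Pinning catches changes to the text the model reads, but it cannot catch a definition that was malicious at review time or a tool whose behavior changes behind an unchanged definition, so it would be one layer among several.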

The organizations best positioned for this shift will be the ones whose fundamentals are strong enough that AI-assisted scanning finds fewer bugs in the first place, and whose agent deployments are architected for breach from day one.

Check out the guide here.

Get started with Claude Security today.
